Claude Cookbook

Classification with Claude

Build classification systems with Claude using RAG and chain-of-thought for insurance tickets.

Garvan Doyle
@GarvanD
Published on May 19, 2024

Classification with Claude: Insurance Support Ticket Classifier

In this guide, you'll build a high-accuracy classification system that categorizes insurance support tickets into 10 categories. You'll learn how to progressively improve classification accuracy from 70% to 95%+ by combining prompt engineering, retrieval-augmented generation (RAG), and chain-of-thought reasoning.

By the end of this guide, you'll understand how to design classification systems that handle complex business rules, work with limited training data, and provide explainable results.

Prerequisites

  • Python 3.11+ and basic familiarity with the language
  • Anthropic API key
  • VoyageAI API key (optional, since the embeddings are pre-computed)
  • A basic understanding of classification problems

Setup

First, we will install the required packages:

  • anthropic
  • voyageai
  • pandas
  • matplotlib
  • scikit-learn (imported as sklearn)
  • numpy

We will also load the Anthropic API key from the environment and set our model name.

%%capture
%pip install -U anthropic voyageai pandas numpy matplotlib scikit-learn

# Set up our environment
import os

import anthropic

MODEL = "claude-haiku-5-5"
client = anthropic.Anthropic(
    # This is the default and can be omitted
    api_key=os.getenv("ANTHROPIC_API_KEY"),
)

Classification with Claude

Large Language Models (LLMs) work well on classification problems where traditional machine learning systems struggle, particularly those with complex business rules or with limited or low-quality training data. LLMs can also explain and justify their decisions in natural language, which makes the classification process more interpretable and transparent.

In this guide, we will use an LLM to tackle an advanced classification task in four steps:

  1. Data Preparation: We will begin by preparing our training and test data. The training data supplies the labeled examples that we retrieve and show to Claude, while the test data is held out to measure performance.

  2. Prompt Engineering: We will design a prompt template that defines the structure and format of each classification request. The template combines the user query, the class definitions, and relevant examples from the vector database, and it constrains the output so the label is easy to parse.

  3. Implementing Retrieval-Augmented Generation (RAG): We will store embeddings of our training data in a vector database. Similarity search over those embeddings finds the most relevant examples for a given query, and adding them to the prompt gives the LLM the context it needs to classify more accurately.

  4. Testing and Evaluation: We will classify every query in the test set and compare the predicted categories with the expected ones. The results tell us how well the system works and which categories need improvement.

Problem Definition: Insurance Support Ticket Classifier

Note: The problem definition, data, and labels used in this example were synthetically generated by Claude 3 Opus.

In the insurance industry, customer support plays a crucial role in ensuring client satisfaction and retention. Insurance companies receive a high volume of support tickets daily, covering a wide range of topics such as billing, policy administration, claims assistance, and more. Manually categorizing these tickets can be time-consuming and inefficient, leading to longer response times and potentially impacting customer experience.

Category Definitions

  1. Billing Inquiries
     • Questions about invoices, charges, fees, and premiums
     • Requests for clarification on billing statements
     • Inquiries about payment methods and due dates
  2. Policy Administration
     • Requests for policy changes, updates, or cancellations
     • Questions about policy renewals and reinstatements
     • Inquiries about adding or removing coverage options
  3. Claims Assistance
     • Questions about the claims process and filing procedures
     • Requests for help with submitting claim documentation
     • Inquiries about claim status and payout timelines
  4. Coverage Explanations
     • Questions about what is covered under specific policy types
     • Requests for clarification on coverage limits and exclusions
     • Inquiries about deductibles and out-of-pocket expenses
  5. Quotes and Proposals
     • Requests for new policy quotes and price comparisons
     • Questions about available discounts and bundling options
     • Inquiries about switching from another insurer
  6. Account Management
     • Requests for login credentials or password resets
     • Questions about online account features and functionality
     • Inquiries about updating contact or personal information
  7. Billing Disputes
     • Complaints about unexpected or incorrect charges
     • Requests for refunds or premium adjustments
     • Inquiries about late fees or collection notices
  8. Claims Disputes
     • Complaints about denied or underpaid claims
     • Requests for reconsideration of claim decisions
     • Inquiries about appealing a claim outcome
  9. Policy Comparisons
     • Questions about the differences between policy options
     • Requests for help deciding between coverage levels
     • Inquiries about how policies compare to competitors' offerings
  10. General Inquiries
     • Questions about company contact information or hours of operation
     • Requests for general information about products or services
     • Inquiries that don't fit neatly into other categories

Loading and Preparing the Data

Now that we've defined our problem and categories, let's load the labeled training and test data. We'll read the TSV files, convert them into a structured format, and prepare our test set for evaluation.

The training data contains 68 labeled examples that we'll use for retrieval-augmented generation (RAG) later. The test set also contains 68 examples that we'll use to evaluate our classification approaches.

We will use the following datasets:

  • ./data/test.tsv
  • ./data/train.tsv

import pandas as pd

data = {
    "train": [],
    "test": [],
}


# Helper function to convert a DataFrame to a list of dictionaries
def dataframe_to_dict_list(df):
    return df.apply(lambda x: {"text": x["text"], "label": x["label"]}, axis=1).tolist()


# Read the TSV files into DataFrames
test_df = pd.read_csv("./data/test.tsv", sep="\t")
data["test"] = dataframe_to_dict_list(test_df)

train_df = pd.read_csv("./data/train.tsv", sep="\t")
data["train"] = dataframe_to_dict_list(train_df)

# Collect the distinct labels in the dataset
labels = list(set(train_df["label"].unique()))

# Print the first training example and the number of training examples
print(data["train"][0], len(data["train"]))

# Create the test set
X_test = [example["text"] for example in data["test"]]
y_test = [example["label"] for example in data["test"]]

# Print the length of the test set
print(len(X_test), len(y_test))

{'text': 'I just got my auto policy renewal bill and the cost seems to be more than what I usually pay. Could you explain the reason for the increase?', 'label': 'Billing Inquiries'} 68
68 68
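
Because the label list comes from the training file and the training tickets are later retrieved as examples, two data problems would quietly distort the results: a test label that never appears in training, and a test ticket that also appears in training. The sketch below checks for both, assuming the same {"text", "label"} records used above. The check_splits helper and the demo rows are hypothetical and are not part of the dataset.

```python
from collections import Counter


def check_splits(train, test):
    """Hypothetical helper: report label coverage and text overlap between splits."""
    train_counts = Counter(example["label"].strip() for example in train)
    test_labels = {example["label"].strip() for example in test}
    train_texts = {example["text"].strip() for example in train}
    test_texts = {example["text"].strip() for example in test}
    return {
        # Labels the test set uses that the training set never shows
        "unseen_labels": sorted(test_labels - set(train_counts)),
        # Exact-duplicate tickets that retrieval would return with their answer
        "leaked_texts": sorted(test_texts & train_texts),
        "train_counts": dict(train_counts),
    }


# Made-up rows for illustration only
demo_train = [
    {"text": "When is my payment due?", "label": "Billing Inquiries"},
    {"text": "Please reset my password.", "label": "Account Management"},
]
demo_test = [
    {"text": "When is my payment due?", "label": "Billing Inquiries"},
    {"text": "Why was my claim denied?", "label": "Claims Disputes"},
]
split_report = check_splits(demo_train, demo_test)
print(split_report)
```

On the real data you would call check_splits(data["train"], data["test"]) and expect both lists to be empty. Only exact duplicates are caught; paraphrased tickets would need a similarity check.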

Evaluation Framework

Before we build our classifiers, let's set up an evaluation framework to measure their performance. We'll create two key functions:

  1. evaluate(X, y, classifier, batch_size): Runs your classifier on all test examples using concurrent execution for speed, then calculates accuracy metrics and generates a confusion matrix. The batch_size parameter controls how many concurrent API requests to make.

  2. plot_confusion_matrix(cm, labels): Visualizes the confusion matrix to show which categories are being confused with each other, helping identify where the classifier struggles.

This framework allows us to empirically compare different classification approaches and understand not just overall accuracy, but which specific categories are challenging.

Rate Limits: The MAXIMUM_CONCURRENT_REQUESTS is set to 1 by default. If you have a higher usage tier, you can increase this value to speed up evaluation. See rate limits documentation for your usage tier's limits.
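
A single rate limit error raised by a worker aborts the whole evaluation run, so it can help to wrap the classifier in a retry loop. Here is a minimal sketch using exponential backoff with jitter. The with_retries wrapper, its default delays, and the flaky demo classifier are assumptions made for illustration.

```python
import random
import time


def with_retries(classifier, retry_on, max_attempts=5, base_delay=1.0, sleep=time.sleep):
    """Hypothetical wrapper: retry `classifier` when it raises `retry_on`."""

    def wrapped(text):
        for attempt in range(max_attempts):
            try:
                return classifier(text)
            except retry_on:
                if attempt == max_attempts - 1:
                    raise  # Out of attempts: surface the original error
                # Double the wait each time; jitter keeps workers from retrying in lockstep
                sleep(base_delay * 2**attempt + random.uniform(0, base_delay))

    return wrapped


# Demo stand-in that fails twice before succeeding
calls = []


def flaky_classifier(text):
    calls.append(text)
    if len(calls) < 3:
        raise TimeoutError("simulated rate limit")
    return "Billing Inquiries"


waits = []  # Record the delays instead of actually sleeping
robust = with_retries(flaky_classifier, TimeoutError, sleep=waits.append)
demo_label = robust("When is my payment due?")
print(demo_label)  # Billing Inquiries
```

For API-backed classifiers, pass anthropic.RateLimitError as retry_on. The Anthropic client also accepts a max_retries argument, which may be enough on its own.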

import concurrent.futures
import matplotlib.pyplot as plt
import numpy as np
from sklearn.metrics import classification_report, confusion_matrix
MAXIMUM_CONCURRENT_REQUESTS = 5
def plot_confusion_matrix(cm, labels):
# Visualize the confusion matrix
fig, ax = plt.subplots(figsize=(8, 8))
im = ax.imshow(cm, cmap="Blues")
# Add colorbar
ax.figure.colorbar(im, ax=ax)
# Set tick labels and positions
ax.set_xticks(np.arange(len(labels)))
ax.set_yticks(np.arange(len(labels)))
ax.set_xticklabels(labels, rotation=45, ha="right")
ax.set_yticklabels(labels)
# Add labels to each cell
thresh = cm.max() / 2.0
for i in range(len(labels)):
for j in range(len(labels)):
ax.text(
j,
i,
cm[i, j],
ha="center",
va="center",
color="white" if cm[i, j] > thresh else "black",
)
# Set labels and title
plt.xlabel("Predicted Labels")
plt.ylabel("True Labels")
plt.title("Confusion Matrix")
plt.tight_layout()
plt.show()
def evaluate(X, y, classifier, batch_size=MAXIMUM_CONCURRENT_REQUESTS):
# Initialize lists to store the predicted and true labels
y_true = []
y_pred = []
# Store results with their original index to maintain order
results = [None] * len(X)
# Create a ThreadPoolExecutor with limited workers
with concurrent.futures.ThreadPoolExecutor(max_workers=batch_size) as executor:
# Submit tasks one at a time, but executor will only run batch_size concurrently
future_to_index = {executor.submit(classifier, x): i for i, x in enumerate(X)}
# Process results as they complete
for future in concurrent.futures.as_completed(future_to_index):
index = future_to_index[future]
predicted_label = future.result()
results[index] = predicted_label
# Extract predictions and true labels in order
y_pred = results
y_true = y
# Normalize y_true and y_pred
y_true = [label.strip() for label in y_true]
y_pred = [label.strip() for label in y_pred]
# Calculate the classification metrics
report = classification_report(y_true, y_pred, labels=labels, zero_division=1)
cm = confusion_matrix(y_true, y_pred, labels=labels)
print(report)
plot_confusion_matrix(cm, labels)
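
The heatmap shows confusions visually, but a ranked list of the largest off-diagonal cells is easier to log and compare between runs. A small sketch, assuming scikit-learn's convention that rows are true labels and columns are predicted labels. The top_confusions helper and the 3x3 matrix are hypothetical.

```python
def top_confusions(cm, labels, n=3):
    """Hypothetical helper: return the n most frequent (true, predicted, count) errors."""
    errors = [
        (labels[i], labels[j], int(cm[i][j]))
        for i in range(len(labels))
        for j in range(len(labels))
        if i != j and cm[i][j] > 0  # Skip the diagonal (correct) and empty cells
    ]
    return sorted(errors, key=lambda error: error[2], reverse=True)[:n]


# Made-up confusion matrix for illustration only
demo_labels = ["Billing Inquiries", "Billing Disputes", "General Inquiries"]
demo_cm = [
    [3, 3, 0],
    [1, 8, 0],
    [0, 2, 5],
]
worst = top_confusions(demo_cm, demo_labels)
print(worst[0])  # ('Billing Inquiries', 'Billing Disputes', 3)
```

To use it, print top_confusions(cm, labels) inside evaluate after cm is computed.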

Baseline: Random Classifier

To establish a performance baseline and verify our evaluation framework works correctly, let's start with a random classifier that picks a category at random for each ticket.

This gives us a lower bound on performance: any real classification approach should significantly outperform random guessing (which should achieve roughly 10% accuracy with 10 categories). This baseline helps us quantify how much value our context engineering actually adds.

import random


def random_classifier(text):
    return random.choice(labels)


print("Evaluating the random classification method on the test set...")
evaluate(X_test, y_test, random_classifier)

Evaluating the random classification method on the test set...
                       precision    recall  f1-score   support

    Claims Assistance       0.14      0.17      0.15         6
 Quotes and Proposals       0.40      0.40      0.40         5
      Claims Disputes       0.38      0.33      0.35         9
Coverage Explanations       0.29      0.22      0.25         9
     Billing Disputes       0.20      0.11      0.14         9
Policy Administration       0.25      0.33      0.29         6
    Billing Inquiries       0.00      0.00      0.00         6
    General Inquiries       0.00      0.00      0.00         7
   Policy Comparisons       0.00      0.00      0.00         5
   Account Management       0.00      0.00      0.00         6

             accuracy                           0.16        68
            macro avg       0.17      0.16      0.16        68
         weighted avg       0.18      0.16      0.17        68

[Figure: confusion matrix for the random classifier]

As expected from random guessing, the confusion matrix shows predictions scattered across all categories with no meaningful pattern. The diagonal (correct predictions) shows only 1-4 correct classifications per category, while errors are distributed randomly.

This confirms our baseline of approximately 10% accuracy—purely chance performance with 10 categories. Any structured classification approach should show a much stronger diagonal pattern, indicating the model is actually learning the category distinctions rather than guessing.
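
How far can a random classifier drift from 10% on only 68 tickets? Assuming each guess is independent and correct with probability 1/10, the number of correct guesses follows a binomial distribution. The sketch below (the helper name is hypothetical) computes its spread and the chance of scoring at least 11 correct, the count behind the 0.16 accuracy in the report.

```python
from math import comb, sqrt


def prob_at_least(k, n, p):
    """Hypothetical helper: P(X >= k) for X ~ Binomial(n, p)."""
    return sum(comb(n, i) * p**i * (1 - p) ** (n - i) for i in range(k, n + 1))


n_tickets, p_correct = 68, 1 / 10  # Assumes independent, uniform guesses

expected_correct = n_tickets * p_correct
# Standard deviation of the accuracy (a proportion), not of the raw count
accuracy_std = sqrt(p_correct * (1 - p_correct) / n_tickets)
tail = prob_at_least(11, n_tickets, p_correct)

print(f"expected correct: {expected_correct:.1f}")  # expected correct: 6.8
print(f"accuracy std: {accuracy_std:.3f}")  # accuracy std: 0.036
print(f"P(at least 11 correct): {tail:.2f}")  # P(at least 11 correct): 0.07
```

Under these assumptions a score of 16% or more turns up in roughly 7% of random runs, so it is a somewhat lucky draw rather than a sign of a bug.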

Simple Classification Test

Now let's construct a simple classifier using Claude.

First, we will encode the categories in XML. Wrapping information in XML tags is a general prompting strategy that makes it easier for Claude to tell where each label and its description begin and end.

import textwrap
categories = textwrap.dedent("""<category>
<label>Billing Inquiries</label>
<content> Questions about invoices, charges, fees, and premiums Requests for clarification on billing statements Inquiries about payment methods and due dates
</content>
</category>
<category>
<label>Policy Administration</label>
<content> Requests for policy changes, updates, or cancellations Questions about policy renewals and reinstatements Inquiries about adding or removing coverage options
</content>
</category>
<category>
<label>Claims Assistance</label>
<content> Questions about the claims process and filing procedures Requests for help with submitting claim documentation Inquiries about claim status and payout timelines
</content>
</category>
<category>
<label>Coverage Explanations</label>
<content> Questions about what is covered under specific policy types Requests for clarification on coverage limits and exclusions Inquiries about deductibles and out-of-pocket expenses
</content>
</category>
<category>
<label>Quotes and Proposals</label>
<content> Requests for new policy quotes and price comparisons Questions about available discounts and bundling options Inquiries about switching from another insurer
</content>
</category>
<category>
<label>Account Management</label>
<content> Requests for login credentials or password resets Questions about online account features and functionality Inquiries about updating contact or personal information
</content>
</category>
<category>
<label>Billing Disputes</label>
<content> Complaints about unexpected or incorrect charges Requests for refunds or premium adjustments Inquiries about late fees or collection notices
</content>
</category>
<category>
<label>Claims Disputes</label>
<content> Complaints about denied or underpaid claims Requests for reconsideration of claim decisions Inquiries about appealing a claim outcome
</content>
</category>
<category>
<label>Policy Comparisons</label>
<content> Questions about the differences between policy options Requests for help deciding between coverage levels Inquiries about how policies compare to competitors' offerings
</content>
</category>
<category>
<label>General Inquiries</label>
<content> Questions about company contact information or hours of operation Requests for general information about products or services Inquiries that don't fit neatly into other categories
</content>
</category>""")
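
Writing the XML by hand works for 10 categories, but the definitions are easier to maintain as plain data. One possible sketch generates the same tag structure from a dictionary. The categories_to_xml helper is hypothetical, and it puts each description on its own line instead of running them together, so the prompt text (and possibly the results) would differ slightly from the runs in this guide.

```python
from xml.sax.saxutils import escape


def categories_to_xml(definitions):
    """Hypothetical helper: render {label: [descriptions]} as <category> blocks."""
    blocks = []
    for label, descriptions in definitions.items():
        # escape() keeps characters such as & and < from breaking the markup
        content = "\n".join(f"- {escape(description)}" for description in descriptions)
        blocks.append(
            f"<category>\n<label>{escape(label)}</label>\n"
            f"<content>\n{content}\n</content>\n</category>"
        )
    return "\n".join(blocks)


# Two of the ten categories, shortened for illustration
definitions = {
    "Billing Inquiries": [
        "Questions about invoices, charges, fees, and premiums",
        "Requests for clarification on billing statements",
    ],
    "Billing Disputes": ["Complaints about unexpected or incorrect charges"],
}
categories_xml = categories_to_xml(definitions)
print(categories_xml)
```

Keeping one dictionary also lets you derive the label list from its keys, so the prompt and the evaluation cannot drift apart.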

Building the Simple Classifier

Now let's build our first real classifier using Claude. The simple_classify function demonstrates three key prompt engineering techniques:

  1. Structured prompt template: We provide the category definitions and the support ticket in a clear XML format, making it easy for Claude to parse the information.

  2. Controlled output with tags and a stop sequence: The prompt asks for the label between <category> tags and we set stop_sequences=["</category>"], so Claude stops right after the label. We then take whatever follows <category> in the text blocks of the response, which keeps parsing reliable.

  3. Default sampling: Current Claude models, including Claude Haiku 5.5, do not accept temperature, top_p, or top_k, so we leave sampling at its defaults. The constrained output format helps keep predictions consistent.
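
The second technique can be tried without calling the API. This sketch takes the text after the opening tag, as the classifier does, and adds one assumed step: matching the result against the known labels so that stray casing or free-form replies do not slip through. The parse_label helper, the "UNPARSED" fallback, and the sample replies are hypothetical.

```python
def parse_label(text, labels, fallback="UNPARSED"):
    """Hypothetical helper: extract the label and map it onto a known category."""
    # The stop sequence normally removes the closing tag; tolerate it if present
    candidate = text.split("<category>")[-1].split("</category>")[0].strip()
    known = {label.strip().lower(): label for label in labels}
    return known.get(candidate.lower(), fallback)


known_labels = ["Billing Inquiries", "Billing Disputes"]

# Made-up replies for illustration only
print(parse_label("<category>Billing Disputes", known_labels))  # Billing Disputes
print(parse_label("<category> billing inquiries\n", known_labels))  # Billing Inquiries
print(parse_label("I am not sure about this one.", known_labels))  # UNPARSED
```

The fallback is a string rather than None because evaluate calls .strip() on every prediction.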

def simple_classify(X):
    prompt = (
        textwrap.dedent("""
        You will classify a customer support ticket into one of the following categories:
        <categories>
        {{categories}}
        </categories>
        Here is the customer support ticket:
        <ticket>
        {{ticket}}
        </ticket>
        Respond with just the label of the category between category tags.
        """)
        .replace("{{categories}}", categories)
        .replace("{{ticket}}", X)
    )
    response = client.messages.create(
        messages=[{"role": "user", "content": prompt}],
        stop_sequences=["</category>"],
        max_tokens=4096,
        model=MODEL,
    )
    # The reply is "<category>Label" (the stop sequence trims the closing tag) and may be
    # preceded by a thinking block, so read only the text blocks and take what follows the tag.
    text = "".join(b.text for b in response.content if b.type == "text")
    return text.split("<category>")[-1].strip()


print("Evaluating the simple classification method on the test set...")
evaluate(X_test, y_test, simple_classify)

Evaluating the simple classification method on the test set...
                       precision    recall  f1-score   support

    Claims Assistance       1.00      0.67      0.80         6
 Quotes and Proposals       1.00      0.60      0.75         5
      Claims Disputes       1.00      1.00      1.00         9
Coverage Explanations       0.53      1.00      0.69         9
     Billing Disputes       0.67      0.67      0.67         9
Policy Administration       0.71      0.83      0.77         6
    Billing Inquiries       0.50      0.50      0.50         6
    General Inquiries       1.00      0.00      0.00         7
   Policy Comparisons       0.71      1.00      0.83         5
   Account Management       1.00      1.00      1.00         6

             accuracy                           0.74        68
            macro avg       0.81      0.73      0.70        68
         weighted avg       0.80      0.74      0.70        68

[Figure: confusion matrix for the simple classifier]

Much better! The confusion matrix shows a strong diagonal pattern with most categories achieving high accuracy.

This ~70% overall accuracy significantly outperforms random guessing, but the confusion between similar categories suggests Claude needs more context to make finer distinctions.
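
One row in the report is easy to misread: General Inquiries shows 1.00 precision alongside 0.00 recall. That happens when a label is never predicted, so precision is 0/0 and evaluate's zero_division=1 setting fills in 1.0. A minimal sketch of the arithmetic, using a hypothetical helper and made-up labels rather than scikit-learn itself:

```python
def precision_recall(y_true, y_pred, label, zero_division=1.0):
    """Hypothetical helper: per-label precision and recall with a 0/0 fallback."""
    true_positives = sum(t == label and p == label for t, p in zip(y_true, y_pred))
    predicted = sum(p == label for p in y_pred)
    actual = sum(t == label for t in y_true)
    # With no predictions (or no true examples) the ratio is undefined
    precision = true_positives / predicted if predicted else zero_division
    recall = true_positives / actual if actual else zero_division
    return precision, recall


# Made-up case: the classifier never outputs "General Inquiries"
demo_true = ["General Inquiries", "General Inquiries", "Coverage Explanations"]
demo_pred = ["Coverage Explanations"] * 3

print(precision_recall(demo_true, demo_pred, "General Inquiries"))  # (1.0, 0.0)
print(precision_recall(demo_true, demo_pred, "General Inquiries", 0.0))  # (0.0, 0.0)
```

The filled-in 1.0 also inflates the averaged precision, so recall and F1 are the safer columns to read for a label that is never predicted.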

To address these confusion patterns, we'll add retrieval-augmented generation (RAG) by providing Claude with relevant examples from our training data. Here's how it works:

  1. Embed training examples: Convert all 68 training tickets into vector embeddings using VoyageAI's embedding model
  2. Semantic search: For each new ticket, find up to 5 of the most similar training examples, keeping only those with a cosine similarity of at least 0.75
  3. Augment the prompt: Include these similar examples in the classification prompt to guide Claude

This approach is particularly effective for classification because:

  • Similar past examples help Claude distinguish between semantically close categories
  • Few-shot learning improves accuracy without fine-tuning
  • The retrieval is dynamic, so each query gets its own most relevant examples
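
The semantic search step can be sketched on its own with tiny hand-written vectors. The 2-dimensional embeddings and helper names here are hypothetical stand-ins for real VoyageAI embeddings; k=5 and the 0.75 threshold match the defaults used in this guide.

```python
from math import sqrt


def cosine_similarity(a, b):
    dot = sum(x * y for x, y in zip(a, b))
    return dot / (sqrt(sum(x * x for x in a)) * sqrt(sum(y * y for y in b)))


def top_k(query_vector, examples, k=5, threshold=0.75):
    """Hypothetical helper: best-first matches that clear the similarity threshold."""
    scored = [(cosine_similarity(query_vector, vector), label) for vector, label in examples]
    scored.sort(key=lambda pair: pair[0], reverse=True)
    return [(label, score) for score, label in scored if score >= threshold][:k]


# Made-up unit-length "embeddings" for illustration only
examples = [
    ([0.0, 1.0], "Account Management"),
    ([0.8, 0.6], "Billing Inquiries"),
    ([1.0, 0.0], "Billing Disputes"),
]
matches = top_k([2.0, 0.0], examples)
print([label for label, _ in matches])  # ['Billing Disputes', 'Billing Inquiries']
```

The threshold means a query can get fewer than k examples, or none at all. When all vectors have unit length, the denominator is 1 and cosine similarity reduces to a plain dot product.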

We'll build a simple VectorDB class to handle embedding storage and similarity search using VoyageAI's embedding models.

import json
import os
import pickle
import numpy as np
import voyageai
class VectorDB:
def __init__(self, api_key=None):
if api_key is None:
api_key = os.getenv("VOYAGE_API_KEY")
self.client = voyageai.Client(api_key=api_key)
self.embeddings = []
self.metadata = []
self.query_cache = {}
self.db_path = "./data/vector_db.pkl"
def load_data(self, data):
# Check if the vector database is already loaded
if self.embeddings and self.metadata:
print("Vector database is already loaded. Skipping data loading.")
return
# Check if vector_db.pkl exists
if os.path.exists(self.db_path):
print("Loading vector database from disk.")
self.load_db()
return
texts = [item["text"] for item in data]
# Embed more than 128 documents with a for loop
batch_size = 128
result = [
self.client.embed(texts[i : i + batch_size], model="voyage-2").embeddings
for i in range(0, len(texts), batch_size)
]
# Flatten the embeddings
self.embeddings = [embedding for batch in result for embedding in batch]
self.metadata = [item for item in data]
self.save_db()
# Save the vector database to disk
print("Vector database loaded and saved.")
def search(self, query, k=5, similarity_threshold=0.75):
query_embedding = None
if query in self.query_cache:
query_embedding = self.query_cache[query]
else:
query_embedding = self.client.embed([query], model="voyage-2").embeddings[0]
self.query_cache[query] = query_embedding
if not self.embeddings:
raise ValueError("No data loaded in the vector database.")
similarities = np.dot(self.embeddings, query_embedding)
top_indices = np.argsort(similarities)[::-1]
top_examples = []
for idx in top_indices:
if similarities[idx] >= similarity_threshold:
example = {
"metadata": self.metadata[idx],
"similarity": similarities[idx],
}
top_examples.append(example)
if len(top_examples) >= k:
break
self.save_db()
return top_examples
def save_db(self):
data = {
"embeddings": self.embeddings,
"metadata": self.metadata,
"query_cache": json.dumps(self.query_cache),
}
with open(self.db_path, "wb") as file:
pickle.dump(data, file)
def load_db(self):
if not os.path.exists(self.db_path):
raise ValueError(
"Vector database file not found. Use load_data to create a new database."
)
with open(self.db_path, "rb") as file:
data = pickle.load(file)
self.embeddings = data["embeddings"]
self.metadata = data["metadata"]
self.query_cache = json.loads(data["query_cache"])

We can define the vector db and load our training data.

VoyageAI has a rate limit of 3RPM for accounts without an associated credit card. For ease of demonstration we will leverage a cache.

vectordb = VectorDB()
vectordb.load_data(data["train"])
Loading vector database from disk.
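
If you rebuild the cache or bring your own test set, search embeds one query per request, and 68 queries at 3 requests per minute would take over 20 minutes. One workaround, sketched below, is to embed all uncached queries in batches up front. The warm_query_cache helper and the fake embedder are hypothetical, and the sketch assumes your account's token limits allow a batch of this size.

```python
def warm_query_cache(cache, queries, embed_batch, batch_size=128):
    """Hypothetical helper: embed uncached queries in batches; return the request count."""
    # dict.fromkeys drops duplicates while preserving order
    missing = list(dict.fromkeys(query for query in queries if query not in cache))
    requests = 0
    for start in range(0, len(missing), batch_size):
        batch = missing[start : start + batch_size]
        cache.update(zip(batch, embed_batch(batch)))
        requests += 1
    return requests


def fake_embed(texts):
    # Stand-in for a real embedding call: one placeholder vector per text
    return [[float(len(text))] for text in texts]


demo_cache = {}
demo_queries = [f"ticket {i}" for i in range(68)]
first_pass = warm_query_cache(demo_cache, demo_queries, fake_embed)
second_pass = warm_query_cache(demo_cache, demo_queries, fake_embed)
print(first_pass, second_pass)  # 1 0
```

With the real database, pass vectordb.query_cache, X_test, and lambda texts: vectordb.client.embed(texts, model="voyage-2").embeddings, then call vectordb.save_db().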

RAG-Enhanced Classifier

Now let's rebuild our classifier with retrieval-augmented generation. The rag_classify function enhances the simple classifier by:

  1. Retrieving similar examples: For each ticket, we search the vector database for up to 5 of the most semantically similar training examples
  2. Formatting as few-shot examples: We structure these examples in XML format with <query> and <label> tags, showing Claude how similar tickets were classified
  3. Augmenting the prompt: We inject these examples into the prompt before asking Claude to classify the new ticket

This few-shot learning approach helps Claude make better distinctions between similar categories by showing concrete examples of how tickets with similar language should be categorized. For instance, if the test ticket mentions "unexpected charges," retrieving examples of past "Billing Disputes" vs "Billing Inquiries" helps Claude understand the subtle difference.
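
To see what Claude actually receives, the formatting step can be sketched in isolation. It assumes hits shaped like the output of VectorDB.search. The format_examples helper, the XML escaping, the empty-result message, and the sample tickets are additions for illustration.

```python
from xml.sax.saxutils import escape


def format_examples(hits):
    """Hypothetical helper: render search hits as few-shot <example> blocks."""
    if not hits:
        # The similarity threshold can filter out every candidate
        return "No similar examples were found."
    blocks = []
    for hit in hits:
        text = escape(hit["metadata"]["text"])
        label = escape(hit["metadata"]["label"])
        blocks.append(
            f'<example>\n<query>\n"{text}"\n</query>\n<label>\n{label}\n</label>\n</example>'
        )
    return "\n".join(blocks)


# Made-up hits contrasting two easily confused categories
demo_hits = [
    {"metadata": {"text": "This charge seems wrong.", "label": "Billing Disputes"}},
    {"metadata": {"text": "What is this fee for?", "label": "Billing Inquiries"}},
]
few_shot = format_examples(demo_hits)
print(few_shot)
```

Escaping matters because ticket text is written by customers and may contain characters that would otherwise look like tags.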

Let's see how much this improves our accuracy on the confused categories from the previous run.

def rag_classify(X):
    rag = vectordb.search(X, 5)
    rag_string = ""
    for example in rag:
        rag_string += textwrap.dedent(f"""
        <example>
        <query>
        "{example["metadata"]["text"]}"
        </query>
        <label>
        {example["metadata"]["label"]}
        </label>
        </example>
        """)
    prompt = (
        textwrap.dedent("""
        You will classify a customer support ticket into one of the following categories:
        <categories>
        {{categories}}
        </categories>
        Here is the customer support ticket:
        <ticket>
        {{ticket}}
        </ticket>
        Use the following examples to help you classify the query:
        <examples>
        {{examples}}
        </examples>
        Respond with just the label of the category between category tags.
        """)
        .replace("{{categories}}", categories)
        .replace("{{ticket}}", X)
        .replace("{{examples}}", rag_string)
    )
    response = client.messages.create(
        messages=[{"role": "user", "content": prompt}],
        stop_sequences=["</category>"],
        max_tokens=4096,
        model=MODEL,
    )
    text = "".join(b.text for b in response.content if b.type == "text")
    return text.split("<category>")[-1].strip()


print("Evaluating the RAG method on the test set...")
evaluate(X_test, y_test, rag_classify)

Evaluating the RAG method on the test set...
                       precision    recall  f1-score   support

    Claims Assistance       1.00      1.00      1.00         6
 Quotes and Proposals       1.00      1.00      1.00         5
      Claims Disputes       1.00      1.00      1.00         9
Coverage Explanations       0.82      1.00      0.90         9
     Billing Disputes       0.82      1.00      0.90         9
Policy Administration       1.00      1.00      1.00         6
    Billing Inquiries       1.00      0.67      0.80         6
    General Inquiries       1.00      0.71      0.83         7
   Policy Comparisons       1.00      1.00      1.00         5
   Account Management       1.00      1.00      1.00         6

             accuracy                           0.94        68
            macro avg       0.96      0.94      0.94        68
         weighted avg       0.95      0.94      0.94        68

[Figure: confusion matrix for the RAG classifier]

RAG Results Analysis

RAG boosted our accuracy from ~70% to 94%. The confusion matrix shows a much stronger diagonal, with most categories now achieving perfect or near-perfect accuracy.

The few remaining errors suggest that even with relevant examples, some edge cases remain ambiguous. This is where chain-of-thought reasoning can help Claude think through the subtle distinctions more carefully.

RAG with Chain-of-Thought Reasoning

Chain-of-thought (CoT) prompting asks Claude to "think out loud" before making a classification decision.

This explicit reasoning process helps Claude catch subtle distinctions that direct classification might miss. For example, distinguishing "I have a question about my bill" (Billing Inquiries) from "This charge seems wrong" (Billing Disputes) requires understanding intent and tone, which can benefit from step-by-step analysis.

The rag_chain_of_thought_classify function adds a <scratchpad> section where Claude works through this reasoning before outputting the final <category>.
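
The function keeps only the label, but the scratchpad is what makes a prediction explainable, so it may be worth saving for audits and error analysis. A minimal sketch that returns both parts, assuming the response format requested in the prompt. The parse_cot_response helper and the sample reply are hypothetical.

```python
import re


def parse_cot_response(text):
    """Hypothetical helper: split a reply into its reasoning and its label."""
    # DOTALL lets the reasoning span multiple lines
    match = re.search(r"<scratchpad>(.*?)</scratchpad>", text, flags=re.DOTALL)
    reasoning = match.group(1).strip() if match else ""
    # Take the last <category> tag; the stop sequence usually trims the closing tag
    label = text.split("<category>")[-1].split("</category>")[0].strip()
    return {"reasoning": reasoning, "label": label}


# Made-up reply, cut off where the stop sequence would trigger
demo_reply = (
    "<response>\n<scratchpad>The customer says the charge is wrong,\n"
    "so this is a complaint.</scratchpad>\n<category>Billing Disputes"
)
parsed = parse_cot_response(demo_reply)
print(parsed["label"])  # Billing Disputes
```

Reading the saved reasoning for misclassified tickets can show whether the prompt, the retrieved examples, or the ground-truth label is at fault.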

def rag_chain_of_thought_classify(X):
    rag = vectordb.search(X, 5)
    rag_string = ""
    for example in rag:
        rag_string += textwrap.dedent(f"""
        <example>
        <query>
        "{example["metadata"]["text"]}"
        </query>
        <label>
        {example["metadata"]["label"]}
        </label>
        </example>
        """)
    prompt = (
        textwrap.dedent("""
        You will classify a customer support ticket into one of the following categories:
        <categories>
        {{categories}}
        </categories>
        Here is the customer support ticket:
        <ticket>
        {{ticket}}
        </ticket>
        Use the following examples to help you classify the query:
        <examples>
        {{examples}}
        </examples>
        First you will think step-by-step about the problem in scratchpad tags.
        You should consider all the information provided and create a concrete argument for your classification.
        Respond using this format:
        <response>
        <scratchpad>Your thoughts and analysis go here</scratchpad>
        <category>The category label you chose goes here</category>
        </response>
        """)
        .replace("{{categories}}", categories)
        .replace("{{ticket}}", X)
        .replace("{{examples}}", rag_string)
    )
    response = client.messages.create(
        messages=[{"role": "user", "content": prompt}],
        stop_sequences=["</category>"],
        max_tokens=4096,
        model=MODEL,
    )
    # The prompt asks for <response><scratchpad>...</scratchpad><category>Label</category>;
    # take what follows <category> in the text blocks.
    text = "".join(b.text for b in response.content if b.type == "text")
    return text.split("<category>")[-1].strip()


print("Evaluating the RAG method with Chain of Thought on the test set...")
evaluate(X_test, y_test, rag_chain_of_thought_classify)

Evaluating the RAG method with Chain of Thought on the test set...
                       precision    recall  f1-score   support

    Claims Assistance       1.00      1.00      1.00         6
 Quotes and Proposals       1.00      1.00      1.00         5
      Claims Disputes       1.00      1.00      1.00         9
Coverage Explanations       1.00      1.00      1.00         9
     Billing Disputes       0.82      1.00      0.90         9
Policy Administration       1.00      1.00      1.00         6
    Billing Inquiries       1.00      0.67      0.80         6
    General Inquiries       1.00      1.00      1.00         7
   Policy Comparisons       1.00      1.00      1.00         5
   Account Management       1.00      1.00      1.00         6

             accuracy                           0.97        68
            macro avg       0.98      0.97      0.97        68
         weighted avg       0.98      0.97      0.97        68

[Figure: confusion matrix for the RAG + chain-of-thought classifier]

Chain-of-Thought Results Analysis

Chain-of-thought reasoning pushed our accuracy to 97%, resolving most of the edge cases that challenged the previous approaches.

Progressive improvement summary:

  • Random baseline: ~10% accuracy
  • Simple classifier: ~70% accuracy
  • RAG classifier: 94% accuracy
  • RAG + Chain-of-Thought: 97% accuracy

By explicitly reasoning through each classification decision, Claude better distinguishes between ambiguous cases.
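
With 68 test tickets, each one is worth about 1.5 percentage points, so it helps to put an interval around these scores. The sketch below uses a 95% Wilson score interval, a choice made here for illustration (the helper name is hypothetical). The correct counts are read back from the reports, and the tickets are assumed to be independent samples.

```python
from math import sqrt


def wilson_interval(correct, total, z=1.96):
    """Hypothetical helper: Wilson score interval for a proportion (z=1.96 for 95%)."""
    p = correct / total
    denominator = 1 + z**2 / total
    center = (p + z**2 / (2 * total)) / denominator
    margin = z * sqrt(p * (1 - p) / total + z**2 / (4 * total**2)) / denominator
    return center - margin, center + margin


# Correct predictions out of 68, derived from the classification reports
correct_counts = {"Simple": 50, "RAG": 64, "RAG + CoT": 66}
intervals = {name: wilson_interval(count, 68) for name, count in correct_counts.items()}

for name, (low, high) in intervals.items():
    print(f"{name}: {low:.2f} to {high:.2f}")
# Simple: 0.62 to 0.83
# RAG: 0.86 to 0.98
# RAG + CoT: 0.90 to 0.99
```

The Simple and RAG intervals do not overlap, so that gain looks solid. The RAG and RAG + CoT intervals overlap heavily, so a larger test set would be needed to confirm that two-ticket gain.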

Scaling Evaluation with Promptfoo

Throughout this guide, we've demonstrated the importance of empirical evaluation when engineering prompts. Rather than relying on intuition, we measured performance at each step:

  • Random baseline: ~10% → Simple: ~70% → RAG: 94% → RAG + CoT: 97%

This data-driven approach revealed exactly which techniques (RAG, chain-of-thought) added value and by how much. For more on this methodology, see our prompt engineering guide.

Moving Beyond Notebooks

While Jupyter notebooks are excellent for rapid iteration and exploration, production classification systems require more robust evaluation infrastructure:

  • Larger test sets: You'll want to evaluate on hundreds or thousands of examples, not just 68
  • Multiple prompt variants: A/B testing different phrasings, structures, and approaches
  • Model comparisons: Testing across different Claude models (Haiku vs. Sonnet) or, on models that accept them, temperature settings
  • Regression detection: Ensuring prompt changes don't accidentally hurt accuracy
  • Version control: Tracking prompt performance over time as your system evolves

This is where dedicated evaluation tools like Promptfoo become essential.
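
To make regression detection concrete, here is a hand-rolled sketch of the idea (not Promptfoo's implementation). It compares saved predictions from a baseline prompt and a candidate prompt ticket by ticket. The compare_runs helper, its max_drop tolerance, and the demo labels are hypothetical.

```python
def compare_runs(y_true, baseline, candidate, max_drop=0.0):
    """Hypothetical helper: find tickets that a prompt change broke or fixed."""
    rows = list(enumerate(zip(y_true, baseline, candidate)))
    regressions = [i for i, (t, b, c) in rows if b == t and c != t]
    fixes = [i for i, (t, b, c) in rows if b != t and c == t]
    # Tickets both runs get right (or wrong) cancel out of the accuracy change
    delta = (len(fixes) - len(regressions)) / len(y_true)
    return {
        "regressions": regressions,
        "fixes": fixes,
        "accuracy_delta": delta,
        "passed": delta >= -max_drop,
    }


# Made-up predictions for illustration only
truth = ["Disputes", "Inquiries", "Claims", "Quotes"]
old_run = ["Disputes", "Disputes", "Claims", "Quotes"]
new_run = ["Inquiries", "Inquiries", "Quotes", "Quotes"]
comparison = compare_runs(truth, old_run, new_run)
print(comparison)
# {'regressions': [0, 2], 'fixes': [1], 'accuracy_delta': -0.25, 'passed': False}
```

Listing individual regressions is useful because overall accuracy can stay flat while a prompt change fixes some tickets and breaks others.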

Running Promptfoo Evaluation

Promptfoo is an open-source LLM evaluation toolkit that automates prompt testing across multiple configurations. For this guide, we've set up a Promptfoo evaluation that tests all three approaches (Simple, RAG, RAG w/ CoT). The checked-in configuration and data/results.csv were recorded with claude-haiku-4-5 across five temperature settings; current models no longer accept temperature, so to re-run it on Claude Haiku 5.5 drop the temperature lines and compare models instead.

To run the evaluation:

  1. Navigate to the evaluation directory: cd ./evaluation
  2. Follow the setup instructions in ./evaluation/README.md
  3. Run the evaluation and return here to analyze the results below

The results will show how each prompt variant performs across the full test set, revealing patterns that might not be obvious from notebook testing alone.

import json

import pandas as pd

promptfoo_results = pd.read_csv("./data/results.csv")

# After the first two columns, each header is a JSON description of one prompt/provider pair
examples_columns = promptfoo_results.columns[2:]

number_of_providers = 5  # One provider per temperature setting
number_of_prompts = 3
prompts = ["Simple", "RAG", "RAG w/ CoT"]

# Columns are grouped by prompt, then by provider; give each one a readable name
columns = ["label", "text"] + [
    json.loads(examples_columns[prompt * number_of_providers + provider])["provider"]
    + " Prompt: "
    + str(prompts[prompt])
    for prompt in range(number_of_prompts)
    for provider in range(number_of_providers)
]
promptfoo_results.columns = columns

# Pass rate (%) per configuration, best first
result = (
    promptfoo_results.iloc[:, 2:].astype(str).apply(lambda x: x.str.count("PASS")).sum()
    / len(promptfoo_results)
    * 100
).sort_values(ascending=False)
print(result)

Haiku: T-0.0 Prompt: RAG w/ CoT    95.588235
Haiku: T-0.2 Prompt: RAG w/ CoT    95.588235
Haiku: T-0.8 Prompt: RAG w/ CoT    95.588235
Haiku: T-0.0 Prompt: RAG           94.117647
Haiku: T-0.4 Prompt: RAG           94.117647
Haiku: T-0.6 Prompt: RAG           94.117647
Haiku: T-0.4 Prompt: RAG w/ CoT    94.117647
Haiku: T-0.6 Prompt: RAG w/ CoT    94.117647
Haiku: T-0.2 Prompt: RAG           92.647059
Haiku: T-0.8 Prompt: RAG           89.705882
Haiku: T-0.6 Prompt: Simple        72.058824
Haiku: T-0.0 Prompt: Simple        70.588235
Haiku: T-0.2 Prompt: Simple        70.588235
Haiku: T-0.8 Prompt: Simple        70.588235
Haiku: T-0.4 Prompt: Simple        69.117647
dtype: float64

Systematic Evaluation with Promptfoo

The results above demonstrate the power of systematic prompt evaluation at scale. While our notebook provided quick iteration during development, Promptfoo enabled us to rigorously test our prompts across multiple dimensions:

What We Tested

Using Promptfoo, we evaluated all three prompt approaches (Simple, RAG, RAG w/ CoT) across:

  • Multiple temperature settings (0.0, 0.2, 0.4, 0.6, 0.8), recorded with claude-haiku-4-5: testing whether deterministic classification (T=0.0) outperforms slightly randomized outputs. Current models do not accept temperature, so this axis only applies to that recorded run.
  • The same test set (68 examples): Ensuring fair comparison across all configurations
  • Automated pass/fail checking: Each prediction is automatically compared against ground truth labels

Key Findings

The Promptfoo results confirm our notebook findings while revealing additional insights:

  1. Temperature has minimal impact on CoT: RAG w/ CoT achieves 95.59% accuracy consistently across T=0.0, 0.2, and 0.8, suggesting the chain-of-thought reasoning stabilizes outputs regardless of sampling randomness

  2. RAG is robust to temperature variation: RAG performance stays strong (89-94%) across most temperature settings, though T=0.0 performs best (94.12%)

  3. Simple prompts are temperature-agnostic: The simple classifier hovers around 70% accuracy regardless of temperature, confirming that without RAG or CoT, the model relies primarily on category definitions

  4. Production recommendation: Use RAG w/ CoT (95.59% in the recorded run) for the best accuracy; on current models leave sampling at its defaults
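
These findings are easier to weigh when the percentages are converted back into ticket counts. A short sketch using the pass rates printed above; the variable names and the grouping by prompt are assumptions made for illustration.

```python
TEST_SIZE = 68

# Recorded pass rates (%) at T = 0.0, 0.2, 0.4, 0.6, 0.8
pass_rates = {
    "Simple": [70.588235, 70.588235, 69.117647, 72.058824, 70.588235],
    "RAG": [94.117647, 92.647059, 94.117647, 94.117647, 89.705882],
    "RAG w/ CoT": [95.588235, 95.588235, 94.117647, 94.117647, 95.588235],
}

ranges = {}
for prompt_name, rates in pass_rates.items():
    # Convert each percentage back to a whole number of passing tickets
    counts = [round(rate / 100 * TEST_SIZE) for rate in rates]
    ranges[prompt_name] = (min(counts), max(counts))
    print(f"{prompt_name}: {min(counts)} to {max(counts)} of {TEST_SIZE}")
# Simple: 47 to 49 of 68
# RAG: 61 to 64 of 68
# RAG w/ CoT: 64 to 65 of 68
```

Temperature moves each prompt by at most three tickets, while adding RAG to the simple prompt gains at least twelve, so prompt design appears to matter far more than sampling settings in this run.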

To run these evaluations yourself, see ./evaluation/README.md for setup instructions.
