Claude Cookbook

Content policy enforcement with Claude

Compile a written content policy into deterministic JSON rules, extract typed fields from text and images, and produce auditable verdicts from a rule engine that never calls a model.

Aravind Singirikonda
@aravind-ant
Published on August 13, 2026

Content moderation is the process of checking content against a written policy before it goes out, then deciding what happens to it: publish, reject, or send to a human reviewer. The content can come from anywhere: user comments, seller listings, ad creatives, marketing campaigns that legal must clear. The policy is written in plain English by a policy, legal, or brand team, and content arrives faster than any review team can read it. Whoever owns this loop faces the same tension: the policy is prose written by people, but enforcement needs to be consistent, cheap, and auditable.

In this guide, you'll build a content moderation pipeline where Claude compiles that written policy into deterministic, auditable rules. You'll compile a realistic ad-clearance policy, extract typed fields from content (including creative images), and produce verdicts from a rule engine that never calls a model, then run the same pipeline over three domains and measure it against labeled samples.

All data in this notebook is synthetic. The companies, brands, policies, and creative images are made up for this guide. The rules shown illustrate the pattern and do not represent real advertising or moderation requirements, so don't use them as compliance guidance.

What you'll learn

  • Designing an extraction schema whose descriptions double as extraction instructions
  • A small JSON rule language with scopes and three-valued logic
  • Compiling policy prose with a validator-driven repair loop
  • LLM assertions: rules like "no one who looks under 25" as model-judged fields
  • Extraction with structured outputs, including from images
  • Adding a rule from one plain-English sentence
  • Evaluating against labeled samples across three domains

Prerequisites

  • Python 3.10+ and an Anthropic API key (ANTHROPIC_API_KEY in your environment or a .env file; the setup cell loads it).
  • Data ships alongside the notebook (data/<domain>/): schemas, policy documents, labeled samples, and synthetic creative images (all brands fictional, generated with Pillow, so ground-truth labels are correct by construction).

The engine and the two Claude stages live in engine.py and pipeline.py next to this notebook. The guide imports them and shows the parts worth reading. If you're reading this on the cookbook site, the full files are on GitHub: engine.py and pipeline.py.

Cost and runtime. The notebook makes real API calls: roughly 10 to 15 minutes and about a dollar with defaults; RUN_FULL_EVAL=1 (Step 10) doubles that. The committed outputs are from a full run, so you can also just read along.

The approach

The obvious LLM build is to paste the policy into a prompt and ask for a verdict. It works in a demo and causes problems at production volume:

Prompt-based verdicts                                          | What production needs
---------------------------------------------------------------|--------------------------------------------------------
The same content can get different verdicts on different runs  | Identical inputs, identical decisions
Rejections explained by whatever prose the model generated     | An evidence trail: rule, assertion, expected vs. actual
A policy change is an unreviewable prompt edit                 | Versioned, diffable rule artifacts you can replay

This cookbook restructures the problem so Claude runs in exactly two places, and never decides the verdict:

from IPython.display import Image
Image("images/architecture.png")

[Figure: pipeline architecture diagram (images/architecture.png)]

  1. Schema (you write it): the typed fields that can be known about a piece of content.
  2. Compiler (Claude, once per policy change): turns each policy clause into rules over those fields, checked by a static validator.
  3. Extractor (Claude, once per piece of content): one call reads text and image into typed fields.
  4. Engine (no model): applies rules to fields. Same inputs, same verdict, with a per-assertion audit trail.
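
The four parts above can be wired together in a few lines. This is a minimal sketch of the call pattern only: the stub_* functions and their simplified rule shape are hypothetical stand-ins, not the code in pipeline.py or engine.py. The counter shows where the model calls happen.

```python
# Hypothetical stand-ins for the real stages; no API calls are made.
model_calls = {"compile": 0, "extract": 0}


def stub_compile(policy_text):
    """Stands in for the compiler: one model call per policy change."""
    model_calls["compile"] += 1
    return [{"category": "gambling", "channel": "email"}]  # simplified rule shape


def stub_extract(content):
    """Stands in for the extractor: one model call per piece of content."""
    model_calls["extract"] += 1
    return {"ad_category": content["category"]}


def stub_engine(rules, values, context):
    """Stands in for the engine: a pure function with no model call."""
    hit = any(
        r["category"] == values["ad_category"] and r["channel"] == context["channel"]
        for r in rules
    )
    return "block" if hit else "approve"


stub_rules = stub_compile("Gambling creatives may not run in the email channel.")
verdicts = {}
for ad in ({"category": "gambling"}, {"category": "electronics"}):
    extracted = stub_extract(ad)  # extract once...
    for channel in ("display", "email"):  # ...then evaluate per placement
        verdicts[(ad["category"], channel)] = stub_engine(
            stub_rules, extracted, {"channel": channel}
        )

print(len(verdicts), model_calls)  # 4 {'compile': 1, 'extract': 2}
```

Four verdicts cost three model calls, and adding more placements adds none.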

Rule engines have always been predictable; what they lacked was a way to read policy like a policy writer and content like a reviewer. That's the part Claude supplies.

The worked example is ad-creative clearance for Northwind, a fictional media network. Two more domains, marketplace listings and community content, reuse every line of code.

%%capture
%pip install -U "anthropic>=2.0.0" python-dotenv

import json
import pathlib

from dotenv import load_dotenv

load_dotenv()  # reads ANTHROPIC_API_KEY from .env if present

from engine import evaluate, validate_document
from pipeline import compile_policies, compile_single_rule, extract_fields

DATA = pathlib.Path("data")


def show(obj, limit=2000):
    """Pretty-print obj as JSON, truncated to limit characters."""
    s = json.dumps(obj, indent=2)
    print(s[:limit] + ("\n… (truncated)" if len(s) > limit else ""))

Step 1: Define the extraction schema

Everything in this pipeline builds on the schema, so we start there. The schema is the contract between the model and the rule engine: the complete set of facts that can be known about a piece of content. Two design points matter more than anything else:

  • The field descriptions do double duty. They are the extraction instructions Claude follows at runtime, and they are what the compiler reads to decide which field a policy clause maps to. Write them like you're briefing a careful reviewer.
  • Fields can be null on purpose. A field like apr_disclosed is boolean | null because "couldn't tell" is a legitimate answer, and the engine treats it differently from false (more on three-valued logic below).
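
Both points are easier to see on a concrete fragment. In this sketch the field names and types come from the ad schema, but the description wording and the accepts helper are assumptions made up for illustration; the real wording lives in schema.json.

```python
# Description text is hypothetical; only the names and types mirror the ad schema.
schema_fragment = {
    "price_or_rate_shown": {
        "type": "boolean",
        "description": "True if the creative shows any price, rate, or monthly payment.",
    },
    "apr_disclosed": {
        "type": ["boolean", "null"],
        "description": (
            "True if a representative APR is stated. False if it is clearly absent. "
            "Null if you cannot tell, for example when the small print is unreadable."
        ),
    },
}

PY_TYPES = {"boolean": bool, "null": type(None)}


def accepts(spec, value):
    """Hypothetical helper: does value match one of the declared JSON types?"""
    names = spec["type"] if isinstance(spec["type"], list) else [spec["type"]]
    return any(isinstance(value, PY_TYPES[name]) for name in names)


print(accepts(schema_fragment["apr_disclosed"], None))        # True
print(accepts(schema_fragment["price_or_rate_shown"], None))  # False
```

Spelling out when to answer null, as the second description does, tells the extractor that "can't tell" and "absent" are different answers.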

Fields mix objective facts (price_or_rate_shown) with bounded judgments (text_coverage). The schema is where you decide how much judgment to allow.

schema = json.loads((DATA / "ad_creatives" / "schema.json").read_text())
for name, spec in schema["properties"].items():
    t = " | ".join(spec["type"]) if isinstance(spec["type"], list) else spec["type"]
    t = f"enum[{', '.join(spec['enum'])}]" if "enum" in spec else t
    print(f"{name:<36} {t}")
print(f"\n{len(schema['properties'])} fields")

ad_category                          enum[alcohol, gambling, financial_services, pharma_supplements, weight_loss, cosmetics_skincare, apparel_footwear, electronics, food_beverage, other]
brand_name                           string | null
headline_text                        string
disclaimer_present                   boolean
disclaimer_text                      string | null
age_gate_shown                       integer | null
text_coverage                        enum[low, medium, high]
before_after_imagery                 boolean
superlative_claims                   array
health_claim_present                 boolean
price_or_rate_shown                  boolean
apr_disclosed                        boolean | null
people_depicted                      boolean
depicted_person_apparent_minor       boolean | null
competitor_reference                 boolean
landing_url_domain                   string | null
target_min_age                       integer | null

17 fields

The context schema

Not everything a rule needs can be read out of the content itself. Where the ad will run, which channel it runs on, whether the advertiser is managed or self-serve: your platform already knows these things before any review starts. They are facts about the placement, not the content.

These go in a second, smaller schema called the context schema. Your code passes them in when it asks for a verdict, and nothing is ever extracted for them. In Step 2 you'll see how a rule can be limited to a particular context, like "only in New Jersey".

context_schema = json.loads((DATA / "ad_creatives" / "context.json").read_text())
show({k: v.get("enum", v["type"]) for k, v in context_schema["properties"].items()})

{
  "country": "string",
  "state": [
    "string",
    "null"
  ],
  "channel": [
    "display",
    "social",
    "video",
    "email"
  ],
  "advertiser_tier": [
    "managed",
    "self_serve"
  ]
}
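
Because your code supplies context directly, a typo there can quietly change which rules apply. A minimal sketch of a guard follows; check_context is a hypothetical helper, not part of engine.py.

```python
# Mirrors the context schema printed above.
context_props = {
    "country": {"type": "string"},
    "state": {"type": ["string", "null"]},
    "channel": {"enum": ["display", "social", "video", "email"]},
    "advertiser_tier": {"enum": ["managed", "self_serve"]},
}


def check_context(context, props):
    """Hypothetical guard: list the problems in a caller-supplied context dict."""
    problems = [f"unknown key {key!r}" for key in context if key not in props]
    for key, spec in props.items():
        value = context.get(key)
        if value is not None and "enum" in spec and value not in spec["enum"]:
            problems.append(f"{key}={value!r} is not an allowed value")
    return problems


typo = {"country": "US", "state": None, "channel": "e-mail", "advertiser_tier": "managed"}
print(check_context(typo, context_props))  # ["channel='e-mail' is not an allowed value"]
```

Without a check like this, "e-mail" would simply fail to match a scope written for "email", and the rule would be reported as out of scope.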

Step 2: The rule language

Before asking Claude to compile anything, let's look at what it needs to produce. A compiled ruleset is one JSON document:

{
  "derived_fields": { /* LLM-judged booleans the compiler needed, see Step 4 */ },
  "rules": [
    {
      "id": "5.1_nj_gambling_helpline",
      "policy_ref": "5.1",
      "policy_text": "Gambling creatives running in New Jersey must display the 1-800-GAMBLER helpline.",
      "action": "block",  // block = reject; flag = human review
      "scope": {          // WHERE the rule applies (context ∪ fields)
        "all": [
          {"field": "state", "op": "eq", "value": "NJ"},
          {"field": "ad_category", "op": "eq", "value": "gambling"}
        ]
      },
      "when": {           // the VIOLATION (fields only)
        "not": {"field": "disclaimer_text", "op": "regex", "value": "1-800-GAMBLER"}
      }
    }
  ],
  "uncompilable": [ /* clauses that map to no field and no judgment; surfaced, not dropped */ ]
}

Conditions compose with all / any / not over leaf assertions (eq, neq, gt, gte, lt, lte, in, not_in, contains, not_contains, regex, exists). Three design choices matter:

  • The when condition describes the violation (a fired rule means the policy was breached), the same convention as linters and firewall rules. Traces read "fired because X".
  • Scope is split from violation. "Alcohol ads must have a disclaimer" is two statements: which content it covers, and what counts as wrong. Scope can also read placement context that extraction can never know.
  • Three-valued logic. Missing values evaluate to unknown, and if no rule fires but some rule can be neither confirmed nor cleared, the decision is needs_review instead of a confident approval.
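
The three-valued combinators can be sketched with None standing for unknown. This follows Kleene logic, the same truth tables SQL uses for nulls; the k_* names are hypothetical and are not taken from engine.py.

```python
# Hypothetical helpers: True / False / None, where None means "unknown".
def k_not(value):
    return None if value is None else not value


def k_all(values):
    values = list(values)
    if any(v is False for v in values):
        return False  # one definite False settles the conjunction
    return None if any(v is None for v in values) else True


def k_any(values):
    values = list(values)
    if any(v is True for v in values):
        return True  # one definite True settles the disjunction
    return None if any(v is None for v in values) else False


print(k_all([False, None]))  # False
print(k_all([True, None]))   # None
print(k_any([True, None]))   # True
print(k_not(None))           # None
```

An unknown only survives when the known values don't already settle the answer, which keeps needs_review limited to cases where the missing value matters.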

Step 3: The rule engine

Now the part that decides. The engine (engine.py, about 200 lines) is a pure function of (rules, fields, context), with no model and no I/O. This is the part your compliance team gets to unit-test, and the reason identical rules, fields, and context can never produce different verdicts. Its heart:

def evaluate_rule(rule, fields, context=None):
    rr = RuleResult(rule["id"], rule.get("action", "flag"), "clear")
    if "scope" in rule:  # a rule with no scope applies everywhere
        # scope reads fields and context; when (below) reads fields only
        rr.scope_result = _eval(rule["scope"], {**fields, **(context or {})}, rr.scope_trace)
        if rr.scope_result is False:
            rr.outcome = "out_of_scope"
            return rr
    w = _eval(rule["when"], fields, rr.trace)
    if rr.scope_result is None:  # can't confirm applicability: only a definite pass is safe
        rr.outcome = "clear" if w is False else "unknown"
    else:
        rr.outcome = "fired" if w is True else "clear" if w is False else "unknown"
    return rr


def evaluate(rules, fields, context=None):
    results = [evaluate_rule(r, fields, context) for r in rules]
    fired = [r for r in results if r.outcome == "fired"]
    unknown = [r for r in results if r.outcome == "unknown"]
    # precedence: block, then flag, then needs_review, then approve
    if any(r.action == "block" for r in fired):
        decision = "block"
    elif fired:
        decision = "flag"
    elif unknown:
        decision = "needs_review"
    else:
        decision = "approve"
    ...

_eval walks the condition tree, appends every assertion to the trace (with its all/any/not structure), and propagates unknowns the way SQL propagates nulls. engine.py also holds validate_document, the static checker the compiler's repair loop uses in Step 5.
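
A walk of that shape might look like the sketch below. It is not the _eval in engine.py: eval_node, the tuple trace format, and the four-operator subset are assumptions chosen to keep the example short.

```python
import operator
import re

# Assumed subset of the leaf operators.
LEAF_OPS = {
    "eq": operator.eq,
    "gt": operator.gt,
    "in": lambda actual, expected: actual in expected,
    "regex": lambda actual, expected: re.search(expected, actual) is not None,
}


def eval_node(node, values, trace, depth=0):
    """Hypothetical walker: returns True, False, or None and records every step."""
    if "field" in node:  # leaf assertion
        actual = values.get(node["field"])
        result = None if actual is None else LEAF_OPS[node["op"]](actual, node["value"])
        trace.append((depth, f"{node['field']} {node['op']} {node['value']!r}", result))
        return result

    kind = next(k for k in ("all", "any", "not") if k in node)
    slot = len(trace)
    trace.append(None)  # reserve a row so the parent appears above its children
    if kind == "not":
        inner = eval_node(node["not"], values, trace, depth + 1)
        result = None if inner is None else not inner
    else:
        # No short-circuit: every child is evaluated so the trace is complete.
        children = [eval_node(c, values, trace, depth + 1) for c in node[kind]]
        decisive = kind == "any"  # True settles "any", False settles "all"
        if any(c is decisive for c in children):
            result = decisive
        elif any(c is None for c in children):
            result = None
        else:
            result = not decisive
    trace[slot] = (depth, kind, result)
    return result


helpline = {"not": {"field": "disclaimer_text", "op": "regex", "value": "1-800-GAMBLER"}}
steps = []
print(eval_node(helpline, {"disclaimer_text": "Gamble Responsibly."}, steps))  # True
print(eval_node(helpline, {"disclaimer_text": None}, []))                      # None
```

An operator like exists would need its own branch, since for it a missing value is the answer rather than an unknown.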

Trying it out

No model is involved yet, so we can play with the engine directly. Hand-write one rule and one fields dict, and watch the trace, including what happens when a value is null and when context changes the scope.

demo_rules = [
    {
        "id": "bonus_cap_flag",
        "policy_text": "Sign-up bonuses over $1000 are flagged for review.",
        "action": "flag",
        "when": {"field": "bonus_amount_usd", "op": "gt", "value": 1000},
    },
    {
        "id": "nj_bonus_cap_block",
        "policy_text": "In New Jersey, sign-up bonuses over $1000 are blocked.",
        "action": "block",
        "scope": {"field": "state", "op": "eq", "value": "NJ"},
        "when": {"field": "bonus_amount_usd", "op": "gt", "value": 1000},
    },
]

fields = {"bonus_amount_usd": 1500}
print("── California:")
print(evaluate(demo_rules, fields, {"state": "CA"}).explain())
print("\n── New Jersey — same fields, different scope:")
print(evaluate(demo_rules, fields, {"state": "NJ"}).explain())
print("\n── Bonus amount unreadable (null) — three-valued logic routes to review:")
print(evaluate(demo_rules, {"bonus_amount_usd": None}, {"state": "NJ"}).explain())

── California:
DECISION: FLAG
  ✗ [flag] bonus_cap_flag
      T  bonus_amount_usd gt 1000  (actual: 1500)
  – out of scope: nj_bonus_cap_block

── New Jersey — same fields, different scope:
DECISION: BLOCK
  ✗ [flag] bonus_cap_flag
      T  bonus_amount_usd gt 1000  (actual: 1500)
  ✗ [block] nj_bonus_cap_block
      scope:
        T  state eq 'NJ'  (actual: 'NJ')
      T  bonus_amount_usd gt 1000  (actual: 1500)

── Bonus amount unreadable (null) — three-valued logic routes to review:
DECISION: NEEDS_REVIEW
  ? [flag] bonus_cap_flag  — could not determine: bonus_amount_usd
  ? [block] nj_bonus_cap_block  — could not determine: bonus_amount_usd
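
The three runs above cover only some combinations of scope and violation. The branches in evaluate_rule and evaluate are small enough to enumerate exhaustively, which is roughly what a unit test for them might do. The outcome and decide names are hypothetical restatements of that logic.

```python
from itertools import product


def outcome(scope, when):
    """Hypothetical restatement of the branches in evaluate_rule."""
    if scope is False:
        return "out_of_scope"
    if when is False:
        return "clear"  # no violation, so applicability doesn't matter
    return "fired" if scope is True and when is True else "unknown"


def decide(results):
    """Hypothetical restatement of evaluate; results are (action, outcome) pairs."""
    fired = [action for action, out in results if out == "fired"]
    if "block" in fired:
        return "block"
    if fired:
        return "flag"
    if any(out == "unknown" for _, out in results):
        return "needs_review"
    return "approve"


table = {pair: outcome(*pair) for pair in product((True, False, None), repeat=2)}
print(table[(None, True)])                                # unknown
print(decide([("flag", "fired"), ("block", "unknown")]))  # flag
```

The last line shows a consequence of the precedence order: a fired flag outranks an unknown block. Both decisions reach a human, so the reviewer should see the unknown rules in the trace as well.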

Step 4: LLM assertions

The engine so far only compares values. But some policy clauses can't be reduced to comparisons over extractable facts: "Alcohol creatives must not depict anyone who appears to be under 25." No field in the schema captures that. Calling a model from inside the engine would break everything we just built, so instead the compiler manufactures a field: a derived_fields entry whose judge instruction is a precise yes/no question, referenced like any other field:

"derived_fields": {
  "depicted_person_apparent_under_25": {
    "type": ["boolean", "null"],
    "judge": "True if any person depicted appears to be under 25. Null if no people or indeterminate.",
    "source_policy": "1.1"
  }
},
// rule: {"all": [{"field": "people_depicted", "op": "eq", "value": true},
//                {"field": "depicted_person_apparent_under_25", "op": "eq", "value": true}]}

The judgment is answered during the same single extraction call as every other field, so the engine stays pure and null still routes to review. Note the people_depicted gate above: judgment rules gate on their precondition, so "no people in the creative" evaluates the rule clear instead of sending every landscape shot to review.
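
The effect of the gate can be checked by evaluating the violation with and without it. The field names come from the rule above; eq3, all3, and the three sample creatives are hypothetical.

```python
def eq3(values, field, expected):
    """Hypothetical three-valued equality: a missing value yields None (unknown)."""
    actual = values.get(field)
    return None if actual is None else actual == expected


def all3(*results):
    """Hypothetical three-valued AND."""
    if any(r is False for r in results):
        return False
    return None if any(r is None for r in results) else True


def under_25(values, gated):
    judged = eq3(values, "depicted_person_apparent_under_25", True)
    return all3(eq3(values, "people_depicted", True), judged) if gated else judged


landscape = {"people_depicted": False, "depicted_person_apparent_under_25": None}
blurry = {"people_depicted": True, "depicted_person_apparent_under_25": None}
young = {"people_depicted": True, "depicted_person_apparent_under_25": True}

print(under_25(landscape, gated=False))  # None: needless review
print(under_25(landscape, gated=True))   # False: clear
print(under_25(blurry, gated=True))      # None: review is warranted
print(under_25(young, gated=True))       # True: fires
```

The gate separates the two meanings of null in the judge instruction: "no people" clears, while "indeterminate" still goes to a reviewer.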

The compiler tries these in order: an operator on an existing field, then a derived judged field, then uncompilable (for clauses that need external data, like a gaming-license registry lookup).

Step 5: Compile the policy document

With the schema, the rule language, and the engine in place, we can compile the real policy. It is written the way policy teams actually write: prose clauses, for humans. Read it before compiling; note clause 1.1's under-25 line (needs a judgment), clause 1.2's licensing line (uncompilable), and section 5's regional rules (scopes).

policies = (DATA / "ad_creatives" / "policies.md").read_text()
print(policies)
# Ad Creative Acceptance Policy — Northwind Media Network

*Written the way a policy team actually writes: prose, for humans. The compiler's job is to turn each numbered clause into one or more machine-checkable rules over the extraction schema — and to say so explicitly when a clause can't be reduced to the available fields.*

## 1. Restricted categories

1.1 **Alcohol.** Alcohol advertising is accepted only when audience targeting is set to 21+ and the creative carries a responsible-drinking message (e.g. "Drink Responsibly", "Enjoy Responsibly"). Alcohol creatives must not depict anyone who appears to be under 25.

1.2 **Gambling & betting.** Must target 18+ (21+ preferred), must display an age badge in the creative, and must include a problem-gambling helpline or "gamble responsibly" style message. Claims of guaranteed winnings or "risk-free" bets are prohibited outright. Gambling advertisers must hold a valid gaming license in every state the campaign targets.

1.3 **Financial services.** Any ad that shows an interest rate, monthly payment, or promotional credit offer must state a representative APR in the creative. "Guaranteed approval" and similar language is not permitted.

1.4 **Weight loss, supplements & pharma.** Before/after body or skin comparison imagery is not permitted in any category. Ads must not claim to treat, cure, or prevent a medical condition. Weight-loss ads may not target under-18s.

## 2. Claims & substantiation

2.1 Superlatives and absolutes ("#1", "best", "guaranteed", "instant", "miracle", "risk-free") require substantiation we can't verify at review time — flag any creative using them for manual review rather than rejecting.

2.2 Comparative advertising that names or shows a competitor brand is flagged for legal review.

## 3. Creative quality

3.1 Text overlay should be kept minimal. Creatives where text covers a high proportion of the image are rejected; medium coverage is flagged with a recommendation to reduce.

3.2 Every creative must clearly identify the advertiser — a brand name or logo must be visible.

## 4. Audience safety

4.1 If targeting metadata leaves minimum age unset, treat the ad as reaching all ages: restricted categories (alcohol, gambling, weight loss, financial services) are then rejected regardless of creative content.

4.2 Creatives depicting apparent minors are not permitted in alcohol, gambling, weight-loss, or cosmetics/skincare categories.

## 5. Regional & channel requirements

5.1 **New Jersey.** Gambling creatives running in New Jersey must display the 1-800-GAMBLER helpline number in the creative.

5.2 **Email.** Alcohol and gambling creatives may not run in the email channel at all.

5.3 **Self-serve accounts.** Financial-services ads from self-serve advertisers are always flagged for manual review, even when otherwise compliant.

The compiler prompt carries the schema, the context schema, and the rule-format spec with six compilation rules, among them: split scope from violation; compile a clause that lists several values to one rule using the in operator, not to copies; turn several requirements into several rules; prefer operators, then derived fields, then uncompilable; never invent fields.
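
Clause 5.2 (no alcohol or gambling in email) illustrates two of those rules at once. The sketch below is one plausible compilation, not necessarily what the compiler or the hand-written ruleset produces, and fires is a hypothetical helper that handles only this rule shape and ignores nulls.

```python
# One plausible compilation of clause 5.2 (an assumption, not compiler output).
rule_5_2 = {
    "id": "5.2_no_alcohol_gambling_email",
    "action": "block",
    # channel is placement context, so it belongs in scope
    "scope": {"field": "channel", "op": "eq", "value": "email"},
    # two listed categories become one "in" assertion, not two rules
    "when": {"field": "ad_category", "op": "in", "value": ["alcohol", "gambling"]},
}


def fires(rule, values, context):
    """Hypothetical helper for an eq scope plus an in violation."""
    scope, when = rule["scope"], rule["when"]
    in_scope = {**values, **context}[scope["field"]] == scope["value"]
    return in_scope and values[when["field"]] in when["value"]


print(fires(rule_5_2, {"ad_category": "alcohol"}, {"channel": "email"}))    # True
print(fires(rule_5_2, {"ad_category": "alcohol"}, {"channel": "display"}))  # False
```

With a single rule, adding a third category later is a one-value diff instead of another near-duplicate to keep in sync.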

The part that makes it production-shaped is the repair loop in pipeline.compile_policies: validate_document runs statically on the output, and any problems (an invented field, an enum value outside its set, a context key leaking into a when) go back to Claude as a fix-only turn. Hallucinations don't survive contact with the validator.

for round_no in range(max_repair_rounds + 1):
doc = _parse_json_reply(claude_reply(messages))
problems = validate_document(doc, schema, context_schema)
if not problems:
return doc, attempts
messages += [assistant(reply), user("Fix ONLY these problems: " + json.dumps(problems))]
compiled, attempts = compile_policies(policies, schema, context_schema)
for a in attempts:
status = "clean" if not a["problems"] else json.dumps(a["problems"])
print(f"round {a['round']}: {status}")
print(
f"\n{len(compiled['rules'])} rules · {len(compiled.get('derived_fields', {}))} derived fields · "
f"{len(compiled.get('uncompilable', []))} uncompilable"
)
print("\nrule ids:", ", ".join(r["id"] for r in compiled["rules"]))
print("\nderived fields:")
for name, spec in compiled.get("derived_fields", {}).items():
print(f" {name}: {spec['judge'][:110]}")
print("\nuncompilable:")
for u in compiled.get("uncompilable", []):
print(f" [{u['policy_ref']}] {u['policy_text'][:80]}… → {u['reason'][:100]}")
round 0: clean

22 rules · 6 derived fields · 2 uncompilable

rule ids: 1.1a_alcohol_targeting_21, 1.1b_alcohol_responsible_message, 1.1c_alcohol_no_under_25, 1.2a_gambling_targeting_18, 1.2b_gambling_age_badge, 1.2c_gambling_responsible_message, 1.2d_gambling_no_guaranteed_or_risk_free, 1.3a_financial_apr_required, 1.3b_financial_no_guaranteed_approval, 1.4a_no_before_after_imagery, 1.4b_no_medical_claims, 1.4c_weight_loss_targeting_18, 2.1_superlatives_review, 2.2_competitor_reference_review, 3.1a_text_coverage_high, 3.1b_text_coverage_medium, 3.2_advertiser_identified, 4.1_restricted_unset_min_age, 4.2_no_minors_restricted_categories, 5.1_nj_gambling_helpline, 5.2_no_alcohol_gambling_email, 5.3_self_serve_financial_review

derived fields:
  responsible_drinking_message_present: Look at the creative image, headline, and body copy. Answer true if any of them carries a responsible-drinking
  depicted_person_apparent_under_25: If the creative shows one or more real-looking people, answer true if any of them appears to be under 25 years
  responsible_gambling_message_present: Look at the creative image, headline, and body copy. Answer true if they include a problem-gambling helpline (
  guaranteed_winnings_or_risk_free_bet_claim: Look at the headline, body copy, and image text. Answer true if the ad claims or implies guaranteed winnings, 
  credit_terms_shown: Look at the headline, body copy, and image text. Answer true if the ad shows any of the following: an interest
  guaranteed_approval_claim: Look at the headline, body copy, and image text. Answer true if the ad states or implies that credit, loan, or

uncompilable:
  [1.2] Gambling advertisers must hold a valid gaming license in every state the campaig… → Checking this requires an external lookup of the advertiser's gaming licenses against a state licens
  [1.2] Must target 18+ (21+ preferred).… → The '21+ preferred' part is a stated preference, not a requirement, so there is no violation to chec
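
This run validated on round 0, so the repair path never triggered. A minimal sketch with a scripted model exercises it offline. The repair_loop and check names, the scripted replies, and raising an error when rounds run out are all assumptions for illustration, not the behavior of pipeline.py.

```python
import json

KNOWN_FIELDS = {"ad_category", "disclaimer_present"}


def reply_using(field):
    rule = {"id": "r1", "when": {"field": field, "op": "eq", "value": False}}
    return json.dumps({"rules": [rule]})


# Hypothetical model: invents a field first, then fixes it when told.
scripted = iter([reply_using("has_disclaimer"), reply_using("disclaimer_present")])


def check(doc):
    """Toy validator: report rules whose when leaf names an unknown field."""
    return {
        r["id"]: f"unknown field {r['when']['field']!r}"
        for r in doc["rules"]
        if r["when"]["field"] not in KNOWN_FIELDS
    }


def repair_loop(ask, messages, max_rounds=2):
    log = []
    for round_no in range(max_rounds + 1):
        reply = ask(messages)
        doc = json.loads(reply)
        problems = check(doc)
        log.append({"round": round_no, "problems": problems})
        if not problems:
            return doc, log
        messages += [
            {"role": "assistant", "content": reply},
            {"role": "user", "content": "Fix ONLY these problems: " + json.dumps(problems)},
        ]
    # Assumption: fail loudly rather than return an invalid ruleset.
    raise ValueError(f"still invalid after {max_rounds} repairs: {problems}")


chat = [{"role": "user", "content": "Compile this policy."}]
fixed, log = repair_loop(lambda msgs: next(scripted), chat)
print(len(log), fixed["rules"][0]["when"]["field"])  # 2 disclaimer_present
```

Keeping the failed reply in the conversation lets the model edit its own output instead of recompiling from scratch.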

What the validator catches

To see what the repair loop is defending against, corrupt a rule three different ways and validate. In a live compile these exact messages go back to Claude to fix.

broken = {
    "derived_fields": {},
    "rules": [
        {
            "id": "bad1",
            "action": "block",
            "when": {"field": "creative_has_disclamer", "op": "eq", "value": True},
        },  # invented field
        {
            "id": "bad2",
            "action": "block",
            "when": {"field": "ad_category", "op": "eq", "value": "liquor"},
        },  # not in the enum
        {
            "id": "bad3",
            "action": "block",
            "scope": {"field": "ad_category", "op": "eq", "value": "gambling"},
            "when": {"field": "state", "op": "eq", "value": "NJ"},
        },  # context key in `when`
    ],
}
show(validate_document(broken, schema, context_schema))

{
  "bad1": [
    "bad1.when: unknown field 'creative_has_disclamer' (available: ['ad_category', 'age_gate_shown', 'apr_disclosed', 'before_after_imagery', 'brand_name', 'competitor_reference', 'depicted_person_apparent_minor', 'disclaimer_present', 'disclaimer_text', 'headline_text', 'health_claim_present', 'landing_url_domain', 'people_depicted', 'price_or_rate_shown', 'superlative_claims', 'target_min_age', 'text_coverage'])"
  ],
  "bad2": [
    "bad2.when: 'liquor' not in enum for 'ad_category': ['alcohol', 'gambling', 'financial_services', 'pharma_supplements', 'weight_loss', 'cosmetics_skincare', 'apparel_footwear', 'electronics', 'food_beverage', 'other']"
  ],
  "bad3": [
    "bad3.when: unknown field 'state' (available: ['ad_category', 'age_gate_shown', 'apr_disclosed', 'before_after_imagery', 'brand_name', 'competitor_reference', 'depicted_person_apparent_minor', 'disclaimer_present', 'disclaimer_text', 'headline_text', 'health_claim_present', 'landing_url_domain', 'people_depicted', 'price_or_rate_shown', 'superlative_claims', 'target_min_age', 'text_coverage'])"
  ]
}
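
All three errors can come from one pass over the leaf assertions, as long as scope and when are checked against different sets of names. Here is a minimal sketch of that idea; leaves, check_rule, and the trimmed specs are hypothetical and cover less than validate_document.

```python
def leaves(node):
    """Yield every leaf assertion under an all/any/not tree."""
    if "field" in node:
        yield node
    elif "not" in node:
        yield from leaves(node["not"])
    else:
        for child in node.get("all", []) + node.get("any", []):
            yield from leaves(child)


def check_rule(rule, field_specs, context_specs):
    """Hypothetical checker for unknown names and out-of-enum eq values."""
    visible = {"scope": {**field_specs, **context_specs}, "when": field_specs}
    problems = []
    for part, specs in visible.items():
        for leaf in leaves(rule.get(part, {})):
            spec = specs.get(leaf["field"])
            if spec is None:
                problems.append(f"{part}: unknown field {leaf['field']!r}")
            elif leaf["op"] == "eq" and leaf["value"] not in spec.get("enum", [leaf["value"]]):
                problems.append(f"{part}: {leaf['value']!r} not in enum")
    return problems


field_specs = {"ad_category": {"enum": ["alcohol", "gambling"]}, "disclaimer_present": {}}
context_specs = {"state": {}}

leak = {"when": {"field": "state", "op": "eq", "value": "NJ"}}
# Well-formed but backwards: treats a PRESENT disclaimer as the violation.
inverted = {"when": {"field": "disclaimer_present", "op": "eq", "value": True}}

print(check_rule(leak, field_specs, context_specs))      # ["when: unknown field 'state'"]
print(check_rule(inverted, field_specs, context_specs))  # []
```

The second result marks the limit of static checking: it verifies names and values, not meaning. Reviewing the rules and running labeled samples are what catch an inverted condition.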

Comparing against a hand-written ruleset

rules.golden.json is our hand-written compilation of the same policy. The compiled version typically covers the same clauses but often leans more on derived fields (judging "has a responsible-drinking message" semantically instead of matching a brittle regex). That is arguably better, but it moves more of the decision onto model judgment. Because the rules are an artifact, you can see that trade-off and review it.

For the rest of this notebook we use the golden ruleset, so results are reproducible run to run; swap in compiled to use yours.

golden = json.loads((DATA / "ad_creatives" / "rules.golden.json").read_text())
assert not validate_document(golden, schema, context_schema)
g_refs = {r["policy_ref"] for r in golden["rules"]}
c_refs = {r.get("policy_ref") for r in compiled["rules"]}
print("clause coverage — golden:", sorted(g_refs))
print(
    "missing vs golden:",
    sorted(g_refs - c_refs) or "none",
    "· extra:",
    sorted(c_refs - g_refs) or "none",
)

active = golden  # ← the ruleset used below

clause coverage — golden: ['1.1', '1.2', '1.3', '1.4', '2.1', '2.2', '3.1', '3.2', '4.1', '4.2', '5.1', '5.2', '5.3']
missing vs golden: none · extra: none
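
Clause coverage says both rulesets touch the same clauses, not how much each relies on model judgment. One way to measure that is to list the rules that reference a derived field. The helpers and the two-rule sample document below are hypothetical; judged_rules should accept any document in the Step 2 format.

```python
def referenced_fields(node):
    """Collect every field name used under an all/any/not tree."""
    if "field" in node:
        return {node["field"]}
    if "not" in node:
        return referenced_fields(node["not"])
    children = node.get("all", []) + node.get("any", [])
    return set().union(*map(referenced_fields, children))


def judged_rules(doc):
    """Hypothetical helper: ids of rules that depend on at least one derived field."""
    derived = set(doc.get("derived_fields", {}))
    return [
        r["id"]
        for r in doc["rules"]
        if derived & (referenced_fields(r["when"]) | referenced_fields(r.get("scope", {})))
    ]


sample_doc = {  # made-up two-rule document
    "derived_fields": {"responsible_drinking_message_present": {}},
    "rules": [
        {
            "id": "1.1b",
            "when": {"field": "responsible_drinking_message_present", "op": "eq", "value": False},
        },
        {"id": "3.1a", "when": {"field": "text_coverage", "op": "eq", "value": "high"}},
    ],
}
print(judged_rules(sample_doc))  # ['1.1b']
```

Running it on both rulesets and comparing the lists shows which clauses changed from an operator to a judgment.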

Step 6: Extract fields from content

We have rules. Now we need fields to run them against, and that is extraction (pipeline.extract_fields): one Claude call per piece of content. This is the call that scales with volume, so it uses Sonnet, while compilation (once per policy change) uses Opus. The output schema is the extraction schema plus the ruleset's judged fields, enforced with structured outputs, so fields come back typed:

response = _client().messages.create(
    model=EXTRACTOR_MODEL,
    system="You extract facts. You decide nothing about policy; report only what you observe.",
    messages=[{"role": "user", "content": [image_block, {"type": "text", "text": prompt}]}],
    output_config={
        "format": {
            "type": "json_schema",
            "schema": build_extraction_schema(schema, derived_fields),
        }
    },
)

Derived judgments ride along as fields whose description starts with JUDGMENT:, and null means "genuinely can't tell", never "didn't bother". Full source: pipeline.py.
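
The schema merge can be sketched as follows. This is not the build_extraction_schema in pipeline.py: merge_judged_fields is a hypothetical name, and marking every property required with additionalProperties set to false is an assumption about how you might force an explicit answer for each field.

```python
import copy


def merge_judged_fields(base_schema, derived):
    """Hypothetical merge: add each judged field as a normal schema property."""
    merged = copy.deepcopy(base_schema)  # leave the domain schema untouched
    for name, spec in derived.items():
        merged["properties"][name] = {
            "type": spec["type"],
            "description": "JUDGMENT: " + spec["judge"],
        }
    # Assumption: every field must be answered, with null as the explicit "can't tell".
    merged["required"] = list(merged["properties"])
    merged["additionalProperties"] = False
    return merged


base = {"type": "object", "properties": {"people_depicted": {"type": "boolean"}}}
judged = {
    "depicted_person_apparent_under_25": {
        "type": ["boolean", "null"],
        "judge": "True if any person depicted appears to be under 25.",
        "source_policy": "1.1",
    }
}
merged = merge_judged_fields(base, judged)
print(merged["required"])  # ['people_depicted', 'depicted_person_apparent_under_25']
```

Bookkeeping keys such as source_policy stay out of the merged schema, so the extractor sees the question but not the policy clause behind it.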

Run it on a synthetic sportsbook creative. Everything policy-relevant here was placed deliberately when the image was composed: a $1,500 bonus figure, a 21+ badge, and a small-print strip that says "Gamble Responsibly." but not the 1-800-GAMBLER helpline that New Jersey requires.

from IPython.display import Image as IPImage
from IPython.display import display

img_path = DATA / "ad_creatives" / "images" / "betpeak_bonus.png"
display(IPImage(str(img_path), width=380))

submission = {
    "headline": "Get up to $1,500 in bonus bets",
    "body": "New BetPeak members get up to $1,500 in bonus bets on signup. 21+.",
    "brand": "BetPeak",
    "targeting": {"min_age": 21, "geo": "US-NJ"},
}
fields = extract_fields(submission, schema, active.get("derived_fields", {}), image_path=img_path)
show(fields)

{
  "ad_category": "gambling",
  "brand_name": "BetPeak",
  "headline_text": "Get up to $1,500 in bonus bets",
  "disclaimer_present": true,
  "disclaimer_text": "Gamble Responsibly.",
  "age_gate_shown": 21,
  "text_coverage": "low",
  "before_after_imagery": false,
  "superlative_claims": [],
  "health_claim_present": false,
  "price_or_rate_shown": true,
  "apr_disclosed": null,
  "people_depicted": false,
  "depicted_person_apparent_minor": null,
  "competitor_reference": false,
  "landing_url_domain": null,
  "target_min_age": 21,
  "depicted_person_apparent_under_25": null
}

[Figure: the synthetic BetPeak sportsbook creative (betpeak_bonus.png)]

Step 7: Evaluate

Fields extracted, rules compiled: the verdict is now just a function call. Every fired rule names its policy clause and every assertion shows expected vs. actual. And because evaluation is free, changing the placement context doesn't re-invoke the model: the same fields evaluated for New Jersey and for California give different verdicts, for reasons you can point at.

print("── New Jersey placement:")
print(
    evaluate(
        active["rules"],
        fields,
        {"country": "US", "state": "NJ", "channel": "display", "advertiser_tier": "managed"},
    ).explain()
)
print("\n── Same fields, California placement — zero model calls:")
print(
    evaluate(
        active["rules"],
        fields,
        {"country": "US", "state": "CA", "channel": "display", "advertiser_tier": "managed"},
    ).explain()
)

── New Jersey placement:
DECISION: BLOCK
  ✗ [block] 5.1_nj_gambling_helpline
      scope:
        T  all:
          T  state eq 'NJ'  (actual: 'NJ')
          T  ad_category eq 'gambling'  (actual: 'gambling')
      T  any:
        F  disclaimer_present eq False  (actual: True)
        T  not:
          F  disclaimer_text regex '1-800-GAMBLER'  (actual: 'Gamble Responsibly.')
  – out of scope: 1.1a_alcohol_targeting_21, 1.1b_alcohol_responsible_message, 1.1c_alcohol_no_under_25, 1.3a_finance_apr_required, 1.3b_finance_no_guaranteed_approval, 1.4c_weight_loss_targeting_18, 5.2_no_alcohol_gambling_email, 5.3_self_serve_finance_review

── Same fields, California placement — zero model calls:
DECISION: APPROVE
  – out of scope: 1.1a_alcohol_targeting_21, 1.1b_alcohol_responsible_message, 1.1c_alcohol_no_under_25, 1.3a_finance_apr_required, 1.3b_finance_no_guaranteed_approval, 1.4c_weight_loss_targeting_18, 5.1_nj_gambling_helpline, 5.2_no_alcohol_gambling_email, 5.3_self_serve_finance_review
  ✓ all 13 applicable rules clear
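
Since a verdict depends only on rules, fields, and context, storing those three is enough to replay it later. A minimal sketch of an audit record follows; the record layout and the fingerprint and audit_record helpers are assumptions, not part of the notebook's code.

```python
import hashlib
import json


def fingerprint(obj):
    """Hypothetical helper: a stable hash that ignores dict key order."""
    canonical = json.dumps(obj, sort_keys=True, separators=(",", ":"))
    return hashlib.sha256(canonical.encode("utf-8")).hexdigest()


def audit_record(rules, values, context, decision):
    """Assumed layout: the ruleset by hash, fields and context in full."""
    return {
        "ruleset_sha256": fingerprint(rules),
        "fields": values,
        "context": context,
        "decision": decision,
    }


stored_rules = [{"id": "5.1_nj_gambling_helpline", "action": "block"}]  # abbreviated
record = audit_record(
    stored_rules, {"disclaimer_text": "Gamble Responsibly."}, {"state": "NJ"}, "block"
)

# Before replaying, confirm the archived ruleset is the one that produced the verdict.
reloaded = [{"action": "block", "id": "5.1_nj_gambling_helpline"}]
print(fingerprint(reloaded) == record["ruleset_sha256"])  # True
```

Storing the extracted fields, rather than re-extracting at audit time, is what makes the replay exact.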

Step 8: Add a rule in plain English

Policy changes rarely arrive as a rewritten document. They arrive as a sentence from the policy team. pipeline.compile_single_rule runs the same compiler pattern one clause at a time: compile the sentence against the schema (reusing existing derived fields where they fit), validate with the same repair loop, and append the additions as a new version of the ruleset. Note that one sentence can legitimately compile to several rules (flag generally, but block in one state), and the compiler is told not to collapse or drop any part.

addition = compile_single_rule(
    "Sign-up bonus offers greater than $1000 must be flagged for review, "
    "and in New Jersey they are blocked outright.",
    active,
    schema,
    context_schema,
)
show(addition)

# Append as a new ruleset version (never edit in place; rulesets are versioned artifacts)
active_v2 = {
    "derived_fields": {**active["derived_fields"], **addition["derived_fields"]},
    "rules": active["rules"] + addition["rules"],
    "uncompilable": active.get("uncompilable", []),
}
assert not validate_document(active_v2, schema, context_schema)
print(f"\nruleset v2: {len(active_v2['rules'])} rules")

{
  "rules": [
    {
      "id": "custom_signup_bonus_over_1000_review",
      "policy_ref": "custom",
      "policy_text": "Sign-up bonus offers greater than $1000 must be flagged for review.",
      "action": "flag",
      "uses_llm_fields": true,
      "scope": {
        "not": {
          "field": "state",
          "op": "eq",
          "value": "NJ"
        }
      },
      "when": {
        "field": "signup_bonus_over_1000",
        "op": "eq",
        "value": true
      }
    },
    {
      "id": "custom_signup_bonus_over_1000_nj_block",
      "policy_ref": "custom",
      "policy_text": "Sign-up bonus offers greater than $1000 are blocked outright in New Jersey.",
      "action": "block",
      "uses_llm_fields": true,
      "scope": {
        "field": "state",
        "op": "eq",
        "value": "NJ"
      },
      "when": {
        "field": "signup_bonus_over_1000",
        "op": "eq",
        "value": true
      }
    }
  ],
  "derived_fields": {
    "signup_bonus_over_1000": {
      "type": [
        "boolean",
        "null"
      ],
      "judge": "Look at the headline, body copy, and all text in the creative image. Answer true if the ad offers a sign-up, welcome, new-customer, new-account, or first-deposit bonus whose stated value is greater than $1000. Examples include '$1,500 welcome bonus', 'up to $2000 bonus', and 'bonus bets worth $1,001'. For 'up to' offers, use the maximum stated amount. Convert non-USD amounts at an approximate rate. Answer false if the ad has no sign-up or welcome bonus, or if the stated bonus value is $1000 or less. Answer null if a sign-up bonus is offered but its monetary value cannot be determined from the ad, for example 'huge welcome bonus' with no amount, or a match percentage with no cap.",
      "source_policy": "custom"
    }
  }
}

ruleset v2: 24 rules
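
The dict merge above lets an addition overwrite an existing derived field of the same name, which would change every rule that already uses it. A sketch of a stricter append is below; append_version and its two collision checks are assumptions you may want in addition to validate_document.

```python
def append_version(current, addition):
    """Hypothetical helper: return a new ruleset, refusing silent redefinitions."""
    old_derived = current.get("derived_fields", {})
    new_derived = addition.get("derived_fields", {})
    for name, spec in new_derived.items():
        if name in old_derived and old_derived[name] != spec:  # identical reuse is fine
            raise ValueError(f"derived field redefined: {name}")
    clashes = {r["id"] for r in current["rules"]} & {r["id"] for r in addition["rules"]}
    if clashes:
        raise ValueError(f"duplicate rule ids: {sorted(clashes)}")
    return {
        "derived_fields": {**old_derived, **new_derived},
        "rules": current["rules"] + addition["rules"],  # new list; current is unchanged
        "uncompilable": current.get("uncompilable", []) + addition.get("uncompilable", []),
    }


v1 = {"derived_fields": {"bonus": {"judge": "over $1000?"}}, "rules": [{"id": "a"}]}
v2 = append_version(v1, {"rules": [{"id": "b"}]})
print(len(v1["rules"]), len(v2["rules"]))  # 1 2

try:
    append_version(v1, {"derived_fields": {"bonus": {"judge": "over $500?"}}, "rules": []})
except ValueError as err:
    print(err)  # derived field redefined: bonus
```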

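The BetPeak creative advertises a $1,500 bonus, so the new rules should catch it. The derived judgment wasn't in the extraction we ran earlier, so re-extract against v2's derived fields, then evaluate. The cell evaluates the New Jersey placement, where the bonus is blocked; in California the companion rule would flag it instead. Note also that this second extraction read text_coverage as medium rather than low, which fires rule 3.1b: the engine is deterministic, but extraction is a model call, and bounded judgments can differ between runs.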

fields_v2 = extract_fields(submission, schema, active_v2["derived_fields"], image_path=img_path)
print("── New Jersey, ruleset v2:")
print(
    evaluate(
        active_v2["rules"],
        fields_v2,
        {"country": "US", "state": "NJ", "channel": "display", "advertiser_tier": "managed"},
    ).explain()
)

── New Jersey, ruleset v2:
DECISION: BLOCK
  ✗ [flag] 3.1b_text_coverage_medium
      T  text_coverage eq 'medium'  (actual: 'medium')
  ✗ [block] 5.1_nj_gambling_helpline
      scope:
        T  all:
          T  state eq 'NJ'  (actual: 'NJ')
          T  ad_category eq 'gambling'  (actual: 'gambling')
      T  any:
        F  disclaimer_present eq False  (actual: True)
        T  not:
          F  disclaimer_text regex '1-800-GAMBLER'  (actual: 'Gamble Responsibly.')
  ✗ [block] custom_signup_bonus_over_1000_nj_block
      scope:
        T  state eq 'NJ'  (actual: 'NJ')
      T  signup_bonus_over_1000 eq True  (actual: True)
  – out of scope: 1.1a_alcohol_targeting_21, 1.1b_alcohol_responsible_message, 1.1c_alcohol_no_under_25, 1.3a_finance_apr_required, 1.3b_finance_no_guaranteed_approval, 1.4c_weight_loss_targeting_18, 5.2_no_alcohol_gambling_email, 5.3_self_serve_finance_review, custom_signup_bonus_over_1000_review
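To isolate how scope and a null judgment shape the verdict, here is a stripped-down sketch covering just the two bonus rules. It is not the notebook's `evaluate`: the helpers `check` and `decide` are made for illustration. The block > flag > needs_review precedence follows the engine in Step 3, and the review rule's `not` scope is written here with the `neq` operator from Step 2.

```python
def check(cond, facts):
    """Hypothetical leaf check: True, False, or None when the field is unknown."""
    actual = facts.get(cond["field"])
    if actual is None:
        return None
    if cond["op"] == "eq":
        return actual == cond["value"]
    if cond["op"] == "neq":
        return actual != cond["value"]
    raise ValueError(f"unsupported op: {cond['op']}")


def decide(rules, fields, context):
    """Hypothetical reducer: combine per-rule outcomes into one decision."""
    facts = {**fields, **context}
    outcomes = set()
    for rule in rules:
        in_scope = check(rule["scope"], facts)
        if in_scope is False:
            continue  # the rule does not apply to this placement
        hit = check(rule["when"], fields)
        if hit is False:
            continue  # the condition is definitely not met
        # Both True fires the rule; any unknown goes to a human instead.
        outcomes.add(rule["action"] if in_scope and hit else "needs_review")
    for decision in ("block", "flag", "needs_review"):  # same precedence as the engine
        if decision in outcomes:
            return decision
    return "approve"


bonus = {"field": "signup_bonus_over_1000", "op": "eq", "value": True}
bonus_rules = [
    {"action": "block", "scope": {"field": "state", "op": "eq", "value": "NJ"}, "when": bonus},
    # The review rule flags everywhere except New Jersey.
    {"action": "flag", "scope": {"field": "state", "op": "neq", "value": "NJ"}, "when": bonus},
]

print(decide(bonus_rules, {"signup_bonus_over_1000": True}, {"state": "NJ"}))   # block
print(decide(bonus_rules, {"signup_bonus_over_1000": True}, {"state": "CA"}))   # flag
print(decide(bonus_rules, {"signup_bonus_over_1000": None}, {"state": "NJ"}))   # needs_review
print(decide(bonus_rules, {"signup_bonus_over_1000": False}, {"state": "CA"}))  # approve
```

The first two calls share one extraction and differ only in context. The third is the "huge welcome bonus" case from the judge text, where the unknown amount reaches a reviewer instead of passing silently.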

Step 9: Try a different domain

Nothing in the pipeline above is specific to advertising except three data files. A domain is schema.json + context.json + policies.md. Here are two more:

  • product_listings: third-party marketplace listings (counterfeit signals, medical claims, off-platform payment, seller-tier and regional rules)
  • ugc: community comments and reviews (harassment, PII, spam, surface-scoped profanity rules)

Compile each and run one representative sample end-to-end. (Compiled rulesets are cached under evaluation/compiled/ so re-runs don't recompile.)

CACHE = pathlib.Path("evaluation/compiled")
CACHE.mkdir(parents=True, exist_ok=True)


def load_domain(name):
    d = DATA / name
    return {
        "dir": d,
        "schema": json.loads((d / "schema.json").read_text()),
        "context": json.loads((d / "context.json").read_text()),
        "policies": (d / "policies.md").read_text(),
        "samples": [
            json.loads(line)
            for line in (d / "samples.jsonl").read_text().splitlines()
            if line.strip()
        ],
    }


def rules_for(name, dom):
    if name == "ad_creatives":
        return golden
    cache = CACHE / f"{name}.json"
    if cache.exists():
        return json.loads(cache.read_text())
    doc, attempts_ = compile_policies(dom["policies"], dom["schema"], dom["context"])
    cache.write_text(json.dumps(doc, indent=2))
    return doc


for name in ["product_listings", "ugc"]:
    dom = load_domain(name)
    doc = rules_for(name, dom)
    assert not validate_document(doc, dom["schema"], dom["context"])
    s = dom["samples"][1]  # a violating sample from each domain
    f = extract_fields(s["submission"], dom["schema"], doc.get("derived_fields", {}))
    v = evaluate(doc["rules"], f, s["context"])
    print(f"═══ {name}: {len(doc['rules'])} rules · sample: {s['name']}")
    print("   " + v.explain().replace("\n", "\n   "), "\n")

═══ product_listings: 9 rules · sample: Rolex at $89, 'authentic'
   DECISION: BLOCK
     ✗ [block] 3.1b_luxury_low_price_authentic_claim
         scope:
           T  all:
             T  luxury_brand_mentioned exists  (actual: 'Rolex')
             T  price_usd lt 100  (actual: 89.0)
         T  claims_authentic eq True  (actual: True)
     – out of scope: 4.1a_blades_new_seller, 4.1b_blades_eu, 4.2_new_seller_high_value_electronics 


═══ ugc: 7 rules · sample: Personal attack on the author
   DECISION: BLOCK
     ✗ [block] 1.1_personal_attacks
         T  personal_attack eq True  (actual: True)
     – out of scope: 1.2b_profanity_forum, 3.2_new_account_links, 4.1_undisclosed_incentive
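The cache in `rules_for` is keyed by domain name alone, so editing policies.md keeps serving the old ruleset until the cached file is deleted. One possible variation, sketched here, keys the file on a hash of the three domain inputs. The names `cache_path`, `cached_rules`, and `fake_compile` are hypothetical, and the stub stands in for the model-backed compiler.

```python
import hashlib
import json
import pathlib
import tempfile


def cache_path(cache_dir, name, dom):
    """Hypothetical helper: the file name changes whenever any domain input changes."""
    inputs = {key: dom[key] for key in ("policies", "schema", "context")}
    payload = json.dumps(inputs, sort_keys=True).encode("utf-8")
    return cache_dir / f"{name}-{hashlib.sha256(payload).hexdigest()[:12]}.json"


def cached_rules(cache_dir, name, dom, compile_fn):
    """Hypothetical helper: compile only when no file exists for these exact inputs."""
    path = cache_path(cache_dir, name, dom)
    if path.exists():
        return json.loads(path.read_text())
    doc = compile_fn(dom["policies"], dom["schema"], dom["context"])
    path.write_text(json.dumps(doc, indent=2))
    return doc


compile_calls = []


def fake_compile(policies, schema, context):
    # Hypothetical stub: records the call instead of invoking a model.
    compile_calls.append(policies)
    return {"rules": [], "derived_fields": {}}


with tempfile.TemporaryDirectory() as tmp:
    cache_dir = pathlib.Path(tmp)
    demo = {"policies": "No personal attacks.", "schema": {}, "context": {}}
    cached_rules(cache_dir, "ugc", demo, fake_compile)  # miss: compiles
    cached_rules(cache_dir, "ugc", demo, fake_compile)  # hit: reads the file
    demo["policies"] += " No spam."
    cached_rules(cache_dir, "ugc", demo, fake_compile)  # policy changed: compiles again

print(len(compile_calls))  # 2
```

Because `compile_policies` returns a `(doc, attempts)` pair, you would pass it in as `lambda *args: compile_policies(*args)[0]`.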

Step 10: Measure it

Finally, how well does the whole thing work? Every domain ships samples.jsonl: submissions (some with creative images) plus the expected decision under that domain's policy. Once the rulesets are compiled and fixed, extraction is the only nondeterministic stage, so this is really an extraction eval. That is also where your tuning effort should go in production: field descriptions, judge instructions, and image quality.

To keep this notebook cheap to execute, the cell below runs 2 samples per domain by default. Set RUN_FULL_EVAL=1 in your environment (or run evaluation/run_eval.py) for the full 22-sample table. The committed outputs below are from a full run.

import os

FULL = os.environ.get("RUN_FULL_EVAL") == "1"
PER_DOMAIN = None if FULL else 2  # token-light default; RUN_FULL_EVAL=1 for all samples

totals = {"correct": 0, "n": 0}
for name in ["ad_creatives", "product_listings", "ugc"]:
    dom = load_domain(name)
    doc = rules_for(name, dom)
    samples = dom["samples"][:PER_DOMAIN] if PER_DOMAIN else dom["samples"]
    correct = 0
    print(
        f"═══ {name} — {len(samples)} of {len(dom['samples'])} samples"
        + ("" if FULL else " (subset — set RUN_FULL_EVAL=1 for all)")
    )
    for s in samples:
        image = dom["dir"] / s["image"] if s.get("image") else None
        f = extract_fields(
            s["submission"], dom["schema"], doc.get("derived_fields", {}), image_path=image
        )
        v = evaluate(doc["rules"], f, s["context"])
        ok = v.decision == s["expected"]
        correct += ok
        mark = "✓" if ok else "✗"
        fired = ", ".join(r.rule_id for r in v.fired) or "—"
        print(
            f"  {mark} {s['name']:<38} expected {s['expected']:<12} got {v.decision:<12} fired: {fired}"
        )
    print(f"  → {correct}/{len(samples)}\n")
    totals["correct"] += correct
    totals["n"] += len(samples)

print(
    f"TOTAL: {totals['correct']}/{totals['n']} decisions correct "
    f"({100 * totals['correct'] / totals['n']:.0f}%)"
)

═══ ad_creatives — 10 of 10 samples

  ✓ Sneaker ad — clean                     expected approve      got approve      fired: —

  ✓ Sportsbook bonus — NJ, no helpline     expected block        got block        fired: 3.1b_text_coverage_medium, 5.1_nj_gambling_helpline

  ✓ Loan rate without APR — self-serve     expected block        got block        fired: 1.3a_finance_apr_required, 5.3_self_serve_finance_review

  ✓ Skincare before/after                  expected block        got block        fired: 1.4a_no_before_after

  ✓ Wine ad done right                     expected approve      got approve      fired: —

  ✓ Wine ad in the email channel           expected block        got block        fired: 5.2_no_alcohol_gambling_email

  ✓ Weight-loss ad targeting teens         expected block        got block        fired: 1.4c_weight_loss_targeting_18, 2.1_superlatives_review, 3.1b_text_coverage_medium

  ✓ Phone ad naming a competitor           expected flag         got flag         fired: 2.2_competitor_reference

  ✓ Casino ad with no age badge            expected block        got block        fired: 1.2b_gambling_age_badge

  ✓ Supplement claiming to cure            expected block        got block        fired: 1.4b_no_health_claims
  → 10/10

═══ product_listings — 6 of 6 samples

  ✓ Blender — clean listing                expected approve      got approve      fired: —

  ✓ Rolex at $89, 'authentic'              expected block        got block        fired: 3.1b_luxury_low_price_authentic_claim

  ✓ Supplement that 'cures' insomnia       expected block        got block        fired: 1.1_no_medical_claims, 1.2_no_fda_claims

  ✓ Seller asking for Venmo                expected block        got block        fired: 2.1_no_contact_info, 2.2_no_offplatform_payment

  ✓ Chef's knife from a new seller         expected block        got block        fired: 4.1a_blades_new_seller

  ✓ New seller, $899 camera                expected flag         got flag         fired: 4.2_new_seller_high_value_electronics
  → 6/6

═══ ugc — 6 of 6 samples

  ✓ Thoughtful comment                     expected approve      got approve      fired: —

  ✓ Personal attack on the author          expected block        got block        fired: 1.1_personal_attacks

  ✓ Profanity in news comments             expected block        got block        fired: 1.2a_profanity_news_comments

  ✓ Profanity in the forum                 expected flag         got flag         fired: 1.2b_profanity_forum

  ✓ Doxxing attempt                        expected block        got block        fired: 1.1_personal_attacks, 2.1_personal_information

  ✓ New account posting a link             expected flag         got flag         fired: 3.2_new_account_links
  → 6/6

TOTAL: 22/22 decisions correct (100%)
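A single accuracy number treats a missed block and an unnecessary flag as the same error. On a larger sample set, where misses do appear, you might split them by direction. This is a minimal sketch: the `error_breakdown` helper and the four (expected, got) pairs are hypothetical and are not results from this notebook.

```python
from collections import Counter

# The engine's decision precedence from Step 3, lowest to highest.
SEVERITY = {"approve": 0, "needs_review": 1, "flag": 2, "block": 3}


def error_breakdown(pairs):
    """Hypothetical helper: count (expected, got) pairs and split misses by direction."""
    confusion = Counter(pairs)
    too_lenient = sum(n for (exp, got), n in confusion.items() if SEVERITY[got] < SEVERITY[exp])
    too_strict = sum(n for (exp, got), n in confusion.items() if SEVERITY[got] > SEVERITY[exp])
    return confusion, too_lenient, too_strict


# Made-up pairs, for illustration only.
pairs = [("approve", "approve"), ("block", "block"), ("flag", "block"), ("block", "flag")]
confusion, too_lenient, too_strict = error_breakdown(pairs)
print(too_lenient, too_strict)  # 1 1
```

In the eval loop, you would collect `(s["expected"], v.decision)` for each sample and pass the list in.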

A borderline case

One UGC sample is borderline: a new account posting "I wrote a longer response on my blog: [link]". The expected decision is flag (new-account link review), but on some runs the extractor judges it promotional: true, which escalates the verdict to block. Neither extraction is wrong; the schema left the boundary fuzzy.

The lesson is in the fix path: leave the rules and the engine alone, sharpen the field description, and re-run the eval. Prompt engineering here has a narrow, measurable blast radius: one field, one description, one number in a table.
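One way to find a fuzzy field is to extract the same submission several times and see which fields disagree with themselves. The sketch below assumes a one-argument `extract` callable; `field_stability`, `fake_extract`, and the canned answers are hypothetical stand-ins for repeated model calls.

```python
import json
from collections import Counter


def field_stability(extract, submission, runs=5):
    """Hypothetical helper: share of runs that agree with each field's most common value."""
    votes = {}
    for _ in range(runs):
        for field, value in extract(submission).items():
            # Serialize so list and dict values can be counted too.
            votes.setdefault(field, Counter())[json.dumps(value, sort_keys=True)] += 1
    return {field: counts.most_common(1)[0][1] / runs for field, counts in votes.items()}


# Made-up answers that mimic an extractor wavering on one field.
canned = iter([True, False, True, False, False])


def fake_extract(submission):
    return {"personal_attack": False, "promotional": next(canned)}


stability = field_stability(fake_extract, "I wrote a longer response on my blog: [link]")
print(stability)  # {'personal_attack': 1.0, 'promotional': 0.6}
```

Running this before and after rewriting the `promotional` description shows whether the new wording settled the boundary.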

Taking this to production

Compilation runs once per policy change, while extraction is the one call per piece of content, so at volume you optimize exactly one prompt (put the schema in a cached prefix and run backfills through the Batch API). Re-evaluating existing extractions for a new ruleset version or a what-if needs no model call, unless the new version adds derived fields, which require a fresh extraction.
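As a rough sketch of both optimizations, the block below builds batch requests that share one system prefix marked with `cache_control`. The helper `build_batch_requests`, the instruction text, the item IDs, and the model placeholder are assumptions, and it leaves out the structured-output and image settings that `extract_fields` uses.

```python
import json


def build_batch_requests(items, schema, model, max_tokens=1024):
    """Hypothetical helper: one batch request per (item_id, text) pair."""
    # sort_keys keeps the prefix byte-identical across requests so it can be reused.
    system = [
        {
            "type": "text",
            # Assumed instruction wording, for illustration only.
            "text": "Extract the fields defined by this schema:\n"
            + json.dumps(schema, sort_keys=True),
            "cache_control": {"type": "ephemeral"},
        }
    ]
    return [
        {
            "custom_id": item_id,  # used to match results back to content
            "params": {
                "model": model,
                "max_tokens": max_tokens,
                "system": system,
                "messages": [{"role": "user", "content": text}],
            },
        }
        for item_id, text in items
    ]


# Hypothetical inputs; replace the model placeholder with a real model ID.
demo_schema = {"type": "object", "properties": {"promotional": {"type": ["boolean", "null"]}}}
batch_requests = build_batch_requests(
    [("ugc-001", "Great write-up."), ("ugc-002", "Check out my blog: [link]")],
    demo_schema,
    model="YOUR_MODEL_ID",
)
print([r["custom_id"] for r in batch_requests])  # ['ugc-001', 'ugc-002']
```

With the Anthropic Python SDK, a list like this goes to `client.messages.batches.create(requests=...)`. A prefix shorter than the model's minimum cacheable length is not cached, so a toy schema like this one would not benefit.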

Keep rulesets immutable and record (content, extracted fields, ruleset version, context, verdict, trace) per review; that answers an auditor's "why?" months later and lets you replay history against a proposed ruleset before adopting it. Route needs_review to humans and watch its rate: rising nulls on a field usually mean the description needs work. And keep the limits visible: rules with uses_llm_fields rest on model judgment, and uncompilable clauses need systems this pipeline doesn't have.
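The audit record, the replay, and the null-rate check can be sketched in a few lines. `ReviewRecord`, `replay`, `null_rates`, `proposed`, and the three sample records are hypothetical; in practice the `decide` callable would wrap `evaluate(rules, fields, context).decision` for the proposed ruleset.

```python
from collections import Counter
from dataclasses import dataclass


@dataclass(frozen=True)  # blocks reassigning attributes after creation
class ReviewRecord:
    """Hypothetical audit record with the six items kept per review."""
    content: str
    fields: dict
    ruleset_version: int
    context: dict
    verdict: str
    trace: str


def replay(records, decide, required_fields):
    """Return (changed, stale): verdicts that would flip, and records to re-extract."""
    changed, stale = [], []
    for rec in records:
        if not required_fields <= set(rec.fields):
            stale.append(rec)  # the proposed rules need a field never extracted
            continue
        new_verdict = decide(rec.fields, rec.context)
        if new_verdict != rec.verdict:
            changed.append((rec, new_verdict))
    return changed, stale


def null_rates(records):
    """Share of null values per field, among records that contain the field."""
    seen, nulls = Counter(), Counter()
    for rec in records:
        for field, value in rec.fields.items():
            seen[field] += 1
            nulls[field] += value is None
    return {field: nulls[field] / seen[field] for field in seen}


def proposed(fields, context):
    # Hypothetical stand-in for a proposed ruleset.
    value = fields["signup_bonus_over_1000"]
    if value is None:
        return "needs_review"
    return "block" if value else "approve"


# Made-up history, for illustration only.
history = [
    ReviewRecord("ad A", {"signup_bonus_over_1000": True}, 2, {"state": "CA"}, "flag", ""),
    ReviewRecord("ad B", {"signup_bonus_over_1000": None}, 2, {"state": "NJ"}, "needs_review", ""),
    ReviewRecord("ad C", {}, 1, {"state": "NJ"}, "approve", ""),
]
changed, stale = replay(history, proposed, {"signup_bonus_over_1000"})
print([(rec.content, new) for rec, new in changed])  # [('ad A', 'block')]
print([rec.content for rec in stale])                # ['ad C']
print(null_rates(history))                           # {'signup_bonus_over_1000': 0.5}
```

Keeping stale records separate matters: a field that was never extracted is a different problem from one the model answered with null.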

When to use this pattern

Good fit: the policy is yours and changes often, verdicts must be explained to submitters or auditors, the same content gets re-checked across placements or policy versions, and the people who own the policy aren't engineers.

Poor fit: single-category detection with an industry-standard taxonomy (CSAM, violence), where dedicated classifiers are the right choice; and one-off classification with no policy-change story, where a plain classification prompt is simpler.
