Claude Cookbook

Enhancing RAG with contextual retrieval

Improve RAG accuracy by adding context to chunks before embedding them, using prompt caching to keep costs down.

Anthropic
@Anthropic
Published on September 13, 2024

Note: For more background information on Contextual Retrieval, including additional performance evaluations on various datasets, we recommend reading our accompanying blog post.

Retrieval Augmented Generation (RAG) enables Claude to leverage your internal knowledge bases, codebases, or any other corpus of documents when providing a response. Enterprises are increasingly building RAG applications to improve workflows in customer support, Q&A over internal company documents, financial & legal analysis, code generation, and much more.

In a separate guide, we walked through setting up a basic retrieval system, demonstrated how to evaluate it, and outlined a few techniques to improve its performance. In this guide, we present another technique for improving retrieval: Contextual Embeddings.

In traditional RAG, documents are typically split into smaller chunks for efficient retrieval. While this approach works well for many applications, it can lead to problems when individual chunks lack sufficient context. Contextual Embeddings solve this problem by adding relevant context to each chunk before embedding. This method improves the quality of each embedded chunk, allowing for more accurate retrieval and thus better overall performance. Averaged across all data sources we tested, Contextual Embeddings reduced the top-20-chunk retrieval failure rate by 35%.

The same chunk-specific context can also be used with BM25 search to further improve retrieval performance. We introduce this technique in the "Contextual BM25" section.

In this guide, we'll demonstrate how to build and optimize a Contextual Retrieval system using a dataset of 9 codebases as our knowledge base. We'll walk through:

  1. Setting up a basic retrieval pipeline to establish a baseline for performance.

  2. Contextual Embeddings: what it is, why it works, and how prompt caching makes it practical for production use cases.

  3. Implementing Contextual Embeddings and demonstrating performance improvements.

  4. Contextual BM25: improving performance with contextual BM25 hybrid search.

  5. Improving performance with reranking.

Evaluation Metrics & Dataset:

We use a pre-chunked dataset of 9 codebases - all of which have been chunked according to a basic character splitting mechanism. Our evaluation dataset contains 248 queries - each of which contains a 'golden chunk.' We'll use a metric called Pass@k to evaluate performance. Pass@k checks whether or not the 'golden document' was present in the first k documents retrieved for each query. Contextual Embeddings in this case helped us to improve Pass@10 performance from ~87% --> ~95%.
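To make the metric concrete, here is a minimal sketch of Pass@k on two toy queries. The pass_at_k helper and the chunk IDs are hypothetical; when a query has several golden chunks, this version awards partial credit for each one found.

```python
def pass_at_k(golden: list[str], retrieved: list[str], k: int) -> float:
    """Hypothetical helper: fraction of golden chunks found in the first k results."""
    top_k = set(retrieved[:k])
    return sum(chunk in top_k for chunk in golden) / len(golden)


# Toy data: (golden chunk IDs, retrieved chunk IDs in ranked order)
queries = [
    (["a"], ["a", "x", "y"]),  # golden chunk ranked first
    (["b"], ["x", "y", "b"]),  # golden chunk ranked third
]

for k in (1, 3):
    # Average the per-query scores to get the dataset-level Pass@k
    score = sum(pass_at_k(golden, ranked, k) for golden, ranked in queries) / len(queries)
    print(f"Pass@{k}: {score:.0%}")
# Pass@1: 50%
# Pass@3: 100%
```

Because a larger k can only add results, Pass@k never decreases as k grows.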

You can find the code files and their chunks in data/codebase_chunks.json and the evaluation dataset in data/evaluation_set.jsonl.

Additional Notes:

Prompt caching is helpful in managing costs when using this retrieval method. This feature is currently available on Anthropic's first-party API, and is coming soon to our third-party partner environments in AWS Bedrock and GCP Vertex. We know that many of our customers leverage AWS Knowledge Bases and GCP Vertex AI APIs when building RAG solutions, and this method can be used on either platform with a bit of customization. Consider reaching out to Anthropic or your AWS/GCP account team for guidance on this!

To make it easier to use this method on Bedrock, the AWS team has provided us with code that you can use to implement a Lambda function that adds context to each document. If you deploy this Lambda function, you can select it as a custom chunking option when configuring a Bedrock Knowledge Base. You can find this code in contextual-rag-lambda-function. The main lambda function code is in lambda_function.py.

Table of Contents

  1. Setup

  2. Basic RAG

  3. Contextual Embeddings

  4. Contextual BM25

  5. Reranking

Setup

Before starting this guide, ensure you have:

Technical Skills:

  • Intermediate Python programming
  • Basic understanding of RAG (Retrieval Augmented Generation)
  • Familiarity with vector databases and embeddings
  • Basic command-line proficiency

System Requirements:

  • Python 3.8+
  • Docker installed and running (optional, for BM25 search)
  • 4GB+ available RAM
  • ~5-10 GB disk space for vector databases

API Access:

  • Anthropic API key
  • Voyage AI API key
  • Cohere API key

Time & Cost:

  • Expected completion time: 30-45 minutes
  • API costs: ~$5-10 to run through the full dataset

Libraries

We'll need a few libraries, including:

  1. anthropic - to interact with Claude

  2. voyageai - to generate high quality embeddings

  3. cohere - for reranking

  4. elasticsearch - for performant BM25 search

  5. pandas, numpy, matplotlib, and scikit-learn - for data manipulation and visualization

Environment Variables

Ensure the following environment variables are set:

- VOYAGE_API_KEY
- ANTHROPIC_API_KEY
- COHERE_API_KEY

Then install the libraries:

%%capture
%pip install --upgrade anthropic voyageai cohere elasticsearch pandas numpy matplotlib scikit-learn tqdm
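
A missing key might otherwise only surface at the first call to that provider, so it can help to check all three up front. This is a small optional sketch; missing_keys is a hypothetical helper, not part of any of the SDKs.

```python
import os
from collections.abc import Mapping

REQUIRED_KEYS = ("VOYAGE_API_KEY", "ANTHROPIC_API_KEY", "COHERE_API_KEY")


def missing_keys(env: Mapping[str, str]) -> list[str]:
    """Hypothetical helper: names of required variables that are unset or empty."""
    return [name for name in REQUIRED_KEYS if not env.get(name)]


missing = missing_keys(os.environ)
if missing:
    print(f"Set these environment variables before continuing: {', '.join(missing)}")
```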

We define the model name up front so it is easy to change as new models are released.

MODEL_NAME = "claude-haiku-4-5"

We'll start by initializing the Anthropic client that we'll use for generating contextual descriptions.

import os

import anthropic

client = anthropic.Anthropic(
    # This is the default and can be omitted
    api_key=os.getenv("ANTHROPIC_API_KEY"),
)

Initialize a Vector DB Class

We'll create a VectorDB class to handle embedding storage and similarity search. This class serves three key functions in our RAG pipeline:

  1. Embedding Generation: Converts text chunks into vector representations using Voyage AI's embedding model
  2. Storage & Caching: Saves embeddings to disk to avoid re-computing them (which saves time and API costs)
  3. Similarity Search: Retrieves the most relevant chunks for a given query using cosine similarity
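
The class ranks chunks with a plain dot product (np.dot), which equals cosine similarity only when the vectors have unit length; Voyage AI documents its embeddings as normalized to length 1. The toy sketch below (hypothetical helpers and two-dimensional vectors) shows why that assumption matters.

```python
import math


# Hypothetical helpers for illustration only
def dot(a: list[float], b: list[float]) -> float:
    return sum(x * y for x, y in zip(a, b))


def cosine(a: list[float], b: list[float]) -> float:
    return dot(a, b) / (math.sqrt(dot(a, a)) * math.sqrt(dot(b, b)))


def normalize(v: list[float]) -> list[float]:
    length = math.sqrt(dot(v, v))
    return [x / length for x in v]


query = [1.0, 0.0]
aligned = [1.0, 0.0]   # same direction as the query
off_axis = [3.0, 4.0]  # different direction, but longer

# A raw dot product rewards length, so the less similar vector wins
print(dot(query, aligned), dot(query, off_axis))        # 1.0 3.0
# Cosine similarity compares direction only
print(cosine(query, aligned), cosine(query, off_axis))  # 1.0 0.6
# After normalization, the dot product matches cosine similarity
print(dot(normalize(query), normalize(off_axis)))       # 0.6
```

If you swap in an embedding model that does not return unit vectors, normalize them before storing.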

For this guide, we're using a simple in-memory vector database with pickle serialization. This makes the code easy to understand and requires no external dependencies. The class automatically saves embeddings to disk after generation, so you only pay the embedding cost once.

For production use, consider hosted vector database solutions.

The VectorDB class below follows the same interface patterns you'd use with production solutions, making it easy to swap out later. Key features include batch processing (128 chunks at a time), progress tracking with tqdm, and query caching to speed up repeated searches during evaluation.

import json
import os
import pickle
from typing import Any

import numpy as np
import voyageai
from tqdm import tqdm


class VectorDB:
    def __init__(self, name: str, api_key=None):
        if api_key is None:
            api_key = os.getenv("VOYAGE_API_KEY")
        self.client = voyageai.Client(api_key=api_key)
        self.name = name
        self.embeddings = []
        self.metadata = []
        self.query_cache = {}
        self.db_path = f"./data/{name}/vector_db.pkl"

    def load_data(self, dataset: list[dict[str, Any]]):
        if self.embeddings and self.metadata:
            print("Vector database is already loaded. Skipping data loading.")
            return
        if os.path.exists(self.db_path):
            print("Loading vector database from disk.")
            self.load_db()
            return

        texts_to_embed = []
        metadata = []
        total_chunks = sum(len(doc["chunks"]) for doc in dataset)

        with tqdm(total=total_chunks, desc="Processing chunks") as pbar:
            for doc in dataset:
                for chunk in doc["chunks"]:
                    texts_to_embed.append(chunk["content"])
                    metadata.append(
                        {
                            "doc_id": doc["doc_id"],
                            "original_uuid": doc["original_uuid"],
                            "chunk_id": chunk["chunk_id"],
                            "original_index": chunk["original_index"],
                            "content": chunk["content"],
                        }
                    )
                    pbar.update(1)

        self._embed_and_store(texts_to_embed, metadata)
        self.save_db()
        print(f"Vector database loaded and saved. Total chunks processed: {len(texts_to_embed)}")

    def _embed_and_store(self, texts: list[str], data: list[dict[str, Any]]):
        batch_size = 128
        with tqdm(total=len(texts), desc="Embedding chunks") as pbar:
            result = []
            for i in range(0, len(texts), batch_size):
                batch = texts[i : i + batch_size]
                batch_result = self.client.embed(batch, model="voyage-2").embeddings
                result.extend(batch_result)
                pbar.update(len(batch))

        self.embeddings = result
        self.metadata = data

    def search(self, query: str, k: int = 20) -> list[dict[str, Any]]:
        if query in self.query_cache:
            query_embedding = self.query_cache[query]
        else:
            query_embedding = self.client.embed([query], model="voyage-2").embeddings[0]
            self.query_cache[query] = query_embedding

        if not self.embeddings:
            raise ValueError("No data loaded in the vector database.")

        similarities = np.dot(self.embeddings, query_embedding)
        top_indices = np.argsort(similarities)[::-1][:k]

        top_results = []
        for idx in top_indices:
            result = {
                "metadata": self.metadata[idx],
                "similarity": float(similarities[idx]),
            }
            top_results.append(result)
        return top_results

    def save_db(self):
        data = {
            "embeddings": self.embeddings,
            "metadata": self.metadata,
            "query_cache": json.dumps(self.query_cache),
        }
        os.makedirs(os.path.dirname(self.db_path), exist_ok=True)
        with open(self.db_path, "wb") as file:
            pickle.dump(data, file)

    def load_db(self):
        if not os.path.exists(self.db_path):
            raise ValueError(
                "Vector database file not found. Use load_data to create a new database."
            )
        with open(self.db_path, "rb") as file:
            data = pickle.load(file)
        self.embeddings = data["embeddings"]
        self.metadata = data["metadata"]
        self.query_cache = json.loads(data["query_cache"])

Now we can use this class to load our dataset:

# Load your transformed dataset
with open("data/codebase_chunks.json") as f:
    transformed_dataset = json.load(f)

# Initialize the VectorDB
base_db = VectorDB("base_db")

# Load and process the data
base_db.load_data(transformed_dataset)

Processing chunks: 100%|██████████| 737/737 [00:00<00:00, 985400.72it/s]
Embedding chunks: 100%|██████████| 737/737 [00:42<00:00, 17.28it/s]
Vector database loaded and saved. Total chunks processed: 737

Basic RAG

To get started, we'll set up a basic RAG pipeline using a bare bones approach. This is sometimes called 'Naive RAG' by many in the industry. A basic RAG pipeline includes the following 3 steps:

  1. Chunk documents by heading - containing only the content from each subheading

  2. Embed each document

  3. Use Cosine similarity to retrieve documents in order to answer query
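
The three steps can be sketched end to end without any API calls. Everything here is hypothetical: the fixed-size splitter is one possible character-splitting scheme, and toy_embed swaps in word counts for a real embedding model.

```python
import math
import re
from collections import Counter


def split_into_chunks(text: str, size: int) -> list[str]:
    """Step 1 (assumed scheme): fixed-size character splitting, no overlap."""
    return [text[i : i + size] for i in range(0, len(text), size)]


def toy_embed(text: str) -> Counter:
    """Step 2 (hypothetical stand-in for an embedding model): word counts."""
    return Counter(re.findall(r"\w+", text.lower()))


def cosine_similarity(a: Counter, b: Counter) -> float:
    norm = math.sqrt(sum(v * v for v in a.values())) * math.sqrt(sum(v * v for v in b.values()))
    return sum(a[term] * b[term] for term in a) / norm if norm else 0.0


def naive_retrieve(query: str, documents: list[str], size: int, k: int) -> list[str]:
    """Step 3: rank every chunk by cosine similarity to the query and keep the top k."""
    chunks = [chunk for doc in documents for chunk in split_into_chunks(doc, size)]
    query_vec = toy_embed(query)
    return sorted(chunks, key=lambda c: cosine_similarity(query_vec, toy_embed(c)), reverse=True)[:k]


documents = [
    "def load_config(path): read the yaml file",
    "def start_server(port): bind the socket",
]
print(naive_retrieve("bind the socket", documents, size=40, k=1))
# ['def start_server(port): bind the socket']
```

In this guide, the VectorDB class above handles steps 2 and 3 with Voyage AI embeddings, and the evaluation code measures how well it does.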

import json
from collections.abc import Callable
from typing import Any

from tqdm import tqdm


def load_jsonl(file_path: str) -> list[dict[str, Any]]:
    """Load JSONL file and return a list of dictionaries."""
    with open(file_path) as file:
        return [json.loads(line) for line in file]


def evaluate_retrieval(
    queries: list[dict[str, Any]], retrieval_function: Callable, db, k: int = 20
) -> dict[str, float]:
    total_score = 0
    total_queries = len(queries)

    for query_item in tqdm(queries, desc="Evaluating retrieval"):
        query = query_item["query"]
        golden_chunk_uuids = query_item["golden_chunk_uuids"]

        # Find all golden chunk contents
        golden_contents = []
        for doc_uuid, chunk_index in golden_chunk_uuids:
            golden_doc = next(
                (doc for doc in query_item["golden_documents"] if doc["uuid"] == doc_uuid), None
            )
            if not golden_doc:
                print(f"Warning: Golden document not found for UUID {doc_uuid}")
                continue

            golden_chunk = next(
                (chunk for chunk in golden_doc["chunks"] if chunk["index"] == chunk_index), None
            )
            if not golden_chunk:
                print(
                    f"Warning: Golden chunk not found for index {chunk_index} in document {doc_uuid}"
                )
                continue

            golden_contents.append(golden_chunk["content"].strip())

        if not golden_contents:
            print(f"Warning: No golden contents found for query: {query}")
            continue

        retrieved_docs = retrieval_function(query, db, k=k)

        # Count how many golden chunks are in the top k retrieved documents
        chunks_found = 0
        for golden_content in golden_contents:
            for doc in retrieved_docs[:k]:
                retrieved_content = (
                    doc["metadata"]
                    .get("original_content", doc["metadata"].get("content", ""))
                    .strip()
                )
                if retrieved_content == golden_content:
                    chunks_found += 1
                    break

        query_score = chunks_found / len(golden_contents)
        total_score += query_score

    average_score = total_score / total_queries
    pass_at_n = average_score * 100
    return {"pass_at_n": pass_at_n, "average_score": average_score, "total_queries": total_queries}


def retrieve_base(query: str, db, k: int = 20) -> list[dict[str, Any]]:
    """
    Retrieve relevant documents using either VectorDB or ContextualVectorDB.

    :param query: The query string
    :param db: The VectorDB or ContextualVectorDB instance
    :param k: Number of top results to retrieve
    :return: List of retrieved documents
    """
    return db.search(query, k=k)


def evaluate_db(db, original_jsonl_path: str, k):
    # Load the original JSONL data for queries and ground truth
    original_data = load_jsonl(original_jsonl_path)

    # Evaluate retrieval
    results = evaluate_retrieval(original_data, retrieve_base, db, k)
    return results


def evaluate_and_display(db, jsonl_path: str, k_values: list[int] = None, db_name: str = ""):
    """
    Evaluate retrieval performance across multiple k values and display formatted results.

    Args:
        db: Vector database instance (VectorDB or ContextualVectorDB)
        jsonl_path: Path to evaluation dataset
        k_values: List of k values to evaluate (default: [5, 10, 20])
        db_name: Optional name for the database being evaluated

    Returns:
        Dict mapping k values to their results
    """
    if k_values is None:
        k_values = [5, 10, 20]
    results = {}

    print(f"{'=' * 60}")
    if db_name:
        print(f"Evaluation Results: {db_name}")
    else:
        print("Evaluation Results")
    print(f"{'=' * 60}\n")

    for k in k_values:
        print(f"Evaluating Pass@{k}...")
        results[k] = evaluate_db(db, jsonl_path, k)
        print()  # Add spacing between evaluations

    # Print summary table
    print(f"{'=' * 60}")
    print(f"{'Metric':<15} {'Pass Rate':<15} {'Score':<15}")
    print(f"{'-' * 60}")
    for k in k_values:
        pass_rate = f"{results[k]['pass_at_n']:.2f}%"
        score = f"{results[k]['average_score']:.4f}"
        print(f"{'Pass@' + str(k):<15} {pass_rate:<15} {score:<15}")
    print(f"{'=' * 60}\n")

    return results

Now let's establish our baseline performance by evaluating the basic RAG system. We'll test at k=5, 10, and 20 to see how many of the golden chunks appear in the top retrieved results. This gives us a benchmark to measure improvement against.

results = evaluate_and_display(
    base_db, "data/evaluation_set.jsonl", k_values=[5, 10, 20], db_name="Baseline RAG"
)

============================================================
Evaluation Results: Contextual Embeddings
============================================================

Evaluating Pass@5...

Evaluating retrieval: 100%|██████████| 248/248 [00:03<00:00, 65.26it/s]


Evaluating Pass@10...

Evaluating retrieval: 100%|██████████| 248/248 [00:03<00:00, 64.87it/s]


Evaluating Pass@20...

Evaluating retrieval: 100%|██████████| 248/248 [00:03<00:00, 64.72it/s]

============================================================
Metric          Pass Rate       Score          
------------------------------------------------------------
Pass@5          80.92%          0.8092         
Pass@10         87.15%          0.8715         
Pass@20         90.06%          0.9006         
============================================================

These results show our baseline RAG performance. The system successfully retrieves the correct chunk 81% of the time in the top 5 results, improving to 87% in the top 10, and 90% in the top 20.

Contextual Embeddings

With basic RAG, individual chunks often lack sufficient context when embedded in isolation. Contextual Embeddings solve this by using Claude to generate a brief description that "situates" each chunk within its source document. We then embed the chunk together with this context, creating richer vector representations.

For each chunk in our codebase dataset, we pass both the chunk and its full source file to Claude. Claude generates a concise explanation of what the chunk contains and where it fits in the overall file. This context gets prepended to the chunk before embedding.

Cost and Latency Considerations

When does this cost occur? Contextualization happens once at ingestion time, not on every query. Unlike techniques such as HyDE (hypothetical document embeddings) that add latency to each search, contextual embeddings are a one-time cost paid when building your vector database.

Prompt caching makes this practical. Because every chunk of a document is sent with the same full-document prefix, and we process a document's chunks together, most of those tokens can be read from the cache:

  1. First chunk: We write the full document to cache (pay a small premium)
  2. Subsequent chunks: Read the document from cache (90% discount on those tokens)
  3. Cache lasts 5 minutes, plenty of time to process all chunks in a document

Cost example: For 800-token chunks in 8k-token documents with 100 tokens of generated context, the total cost is $1.02 per million document tokens. You'll see the cache savings in the logs when you run the code below.
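
A rough cost model shows how caching affects a cost like this. The chunk, document, and context sizes and the 90% read discount come from the text above; the per-token prices and the 25% cache-write premium are those of Claude Haiku 4.5, the model this guide uses, and the 50 instruction tokens per chunk are an assumption for illustration.

```python
def cost_per_million_doc_tokens(
    use_cache: bool,
    doc: int = 8000,
    chunk: int = 800,
    context: int = 100,
    instructions: int = 50,       # assumption: prompt tokens per chunk
    input_price: float = 1.00,    # Claude Haiku 4.5: USD per million input tokens
    output_price: float = 5.00,   # Claude Haiku 4.5: USD per million output tokens
    write_mult: float = 1.25,     # 5-minute cache-write premium
    read_mult: float = 0.10,      # 90% discount on cache reads
) -> float:
    """Hypothetical estimate of contextualization cost per million document tokens."""
    n_chunks = doc // chunk
    if use_cache:
        # One cache write, then one discounted read per remaining chunk
        doc_tokens = doc * write_mult + doc * (n_chunks - 1) * read_mult
    else:
        # The full document is billed at the base rate for every chunk
        doc_tokens = doc * n_chunks
    input_cost = (doc_tokens + n_chunks * (chunk + instructions)) * input_price
    output_cost = n_chunks * context * output_price
    # Prices are per million tokens, so dividing by doc gives USD per million doc tokens
    return (input_cost + output_cost) / doc


print(f"With caching:    ${cost_per_million_doc_tokens(True):.2f}")   # $3.84
print(f"Without caching: ${cost_per_million_doc_tokens(False):.2f}")  # $11.69
```

Under these prices the cached estimate lands near $3.84 per million document tokens, about a third of the uncached cost.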

Note: Some embedding models have fixed input token limits. If you see worse performance with contextual embeddings, your contextualized chunks may be getting truncated—consider using an embedding model with a larger context window.
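
One way to catch this early is to flag oversized inputs before embedding. This is a minimal sketch: both helpers are hypothetical, the 100-token limit is a toy value, and four characters per token is only a rough assumption, so use your embedding provider's tokenizer for real counts.

```python
import math
from collections.abc import Callable


def rough_token_count(text: str) -> int:
    """Assumption: about 4 characters per token. Replace with a real tokenizer."""
    return math.ceil(len(text) / 4)


def find_oversized(
    texts: list[str], max_tokens: int, count_tokens: Callable[[str], int] = rough_token_count
) -> list[int]:
    """Hypothetical helper: indices of texts that exceed the model's input limit."""
    return [i for i, text in enumerate(texts) if count_tokens(text) > max_tokens]


# Toy (context, chunk) pairs, joined with the context first
pairs = [("Parses CLI flags.", "x" * 100), ("Defines the executor.", "y" * 500)]
texts = [f"{context}\n\n{chunk}" for context, chunk in pairs]
print(find_oversized(texts, max_tokens=100))  # [1]
```

Since the context comes first, truncating the end of the input would cut off part of the original chunk.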


Let's see an example of how contextual embeddings work by generating context for a single chunk. We'll use Claude to create a situating context, and you'll also see the prompt caching metrics in action.

DOCUMENT_CONTEXT_PROMPT = """
<document>
{doc_content}
</document>
"""
CHUNK_CONTEXT_PROMPT = """
Here is the chunk we want to situate within the whole document
<chunk>
{chunk_content}
</chunk>
Please give a short succinct context to situate this chunk within the overall document for the purposes of improving search retrieval of the chunk.
Answer only with the succinct context and nothing else.
"""
def situate_context(doc: str, chunk: str) -> str:
response = client.messages.create(
model=MODEL_NAME,
max_tokens=1024,
temperature=0.0,
messages=[
{
"role": "user",
"content": [
{
"type": "text",
"text": DOCUMENT_CONTEXT_PROMPT.format(doc_content=doc),
"cache_control": {
"type": "ephemeral"
}, # we will make use of prompt caching for the full documents
},
{
"type": "text",
"text": CHUNK_CONTEXT_PROMPT.format(chunk_content=chunk),
},
],
}
],
)
return response
jsonl_data = load_jsonl("data/evaluation_set.jsonl")
# Example usage
doc_content = jsonl_data[0]["golden_documents"][0]["content"]
chunk_content = jsonl_data[0]["golden_chunks"][0]["content"]
response = situate_context(doc_content, chunk_content)
print(f"Situated context: {response.content[0].text}")
print("-" * 10)
# Print cache performance metrics
print(f"Input tokens: {response.usage.input_tokens}")
print(f"Output tokens: {response.usage.output_tokens}")
print(f"Cache creation input tokens: {response.usage.cache_creation_input_tokens}")
print(f"Cache read input tokens: {response.usage.cache_read_input_tokens}")
Situated context: This chunk contains the module documentation and initial struct definition for a differential fuzzing executor. It introduces the `DiffExecutor` struct that wraps two executors (primary and secondary) to run them sequentially with the same input, comparing their behavior for differential testing. The chunk establishes the core data structure and imports needed for the differential fuzzing implementation.
----------
Input tokens: 3412
Output tokens: 76
Cache creation input tokens: 0
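Cache read input tokens: 0

Both cache counters are 0 here, most likely because this document is shorter than the model's minimum cacheable prompt length; prefixes below that threshold are processed without caching.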

Building the Contextual Vector Database

Now that we've seen how to generate a contextual description for a single chunk, let's scale this up to the entire dataset. The ContextualVectorDB class below mirrors our basic VectorDB and adds automatic contextualization during ingestion.

Key features:

  • Parallel processing: Uses ThreadPoolExecutor to contextualize multiple chunks simultaneously (configurable thread count)
  • Automatic prompt caching: Processes chunks document-by-document to maximize cache hits
  • Token tracking: Monitors cache performance and calculates actual cost savings
  • Persistent storage: Saves both embeddings and contextualized metadata to disk

When you run this, pay attention to the token usage statistics—you'll see that 70-80% of input tokens are read from cache, demonstrating the dramatic cost savings from prompt caching. On our 737-chunk dataset, this reduces what would be a ~15ingestionjobdownto 15 ingestion job down to ~3.

import json
import os
import pickle
import threading
import time
from concurrent.futures import ThreadPoolExecutor, as_completed
from typing import Any
import anthropic
import numpy as np
import voyageai
from tqdm import tqdm
class ContextualVectorDB:
def __init__(self, name: str, voyage_api_key=None, anthropic_api_key=None):
if voyage_api_key is None:
voyage_api_key = os.getenv("VOYAGE_API_KEY")
if anthropic_api_key is None:
anthropic_api_key = os.getenv("ANTHROPIC_API_KEY")
self.voyage_client = voyageai.Client(api_key=voyage_api_key)
self.anthropic_client = anthropic.Anthropic(api_key=anthropic_api_key)
self.name = name
self.embeddings = []
self.metadata = []
self.query_cache = {}
self.db_path = f"./data/{name}/contextual_vector_db.pkl"
self.token_counts = {"input": 0, "output": 0, "cache_read": 0, "cache_creation": 0}
self.token_lock = threading.Lock()
def situate_context(self, doc: str, chunk: str) -> tuple[str, Any]:
DOCUMENT_CONTEXT_PROMPT = """
<document>
{doc_content}
</document>
"""
CHUNK_CONTEXT_PROMPT = """
Here is the chunk we want to situate within the whole document
<chunk>
{chunk_content}
</chunk>
Please give a short succinct context to situate this chunk within the overall document for the purposes of improving search retrieval of the chunk.
Answer only with the succinct context and nothing else.
"""
response = self.anthropic_client.messages.create(
model=MODEL_NAME,
max_tokens=1000,
temperature=0.0,
messages=[
{
"role": "user",
"content": [
{
"type": "text",
"text": DOCUMENT_CONTEXT_PROMPT.format(doc_content=doc),
"cache_control": {
"type": "ephemeral"
}, # we will make use of prompt caching for the full documents
},
{
"type": "text",
"text": CHUNK_CONTEXT_PROMPT.format(chunk_content=chunk),
},
],
},
],
extra_headers={"anthropic-beta": "prompt-caching-2024-07-31"},
)
return response.content[0].text, response.usage
def load_data(self, dataset: list[dict[str, Any]], parallel_threads: int = 1):
if self.embeddings and self.metadata:
print("Vector database is already loaded. Skipping data loading.")
return
if os.path.exists(self.db_path):
print("Loading vector database from disk.")
self.load_db()
return
texts_to_embed = []
metadata = []
total_chunks = sum(len(doc["chunks"]) for doc in dataset)
def process_chunk(doc, chunk):
# for each chunk, produce the context
contextualized_text, usage = self.situate_context(doc["content"], chunk["content"])
with self.token_lock:
self.token_counts["input"] += usage.input_tokens
self.token_counts["output"] += usage.output_tokens
self.token_counts["cache_read"] += usage.cache_read_input_tokens
self.token_counts["cache_creation"] += usage.cache_creation_input_tokens
return {
# append the context to the original text chunk
"text_to_embed": f"{contextualized_text}\n\n{chunk['content']}",
"metadata": {
"doc_id": doc["doc_id"],
"original_uuid": doc["original_uuid"],
"chunk_id": chunk["chunk_id"],
"original_index": chunk["original_index"],
"original_content": chunk["content"],
"contextualized_content": contextualized_text,
},
}
print(f"Processing {total_chunks} chunks with {parallel_threads} threads")
with ThreadPoolExecutor(max_workers=parallel_threads) as executor:
futures = []
for doc in dataset:
for chunk in doc["chunks"]:
futures.append(executor.submit(process_chunk, doc, chunk))
for future in tqdm(as_completed(futures), total=total_chunks, desc="Processing chunks"):
result = future.result()
texts_to_embed.append(result["text_to_embed"])
metadata.append(result["metadata"])
self._embed_and_store(texts_to_embed, metadata)
self.save_db()
# logging token usage
print(
f"Contextual Vector database loaded and saved. Total chunks processed: {len(texts_to_embed)}"
)
print(f"Total input tokens without caching: {self.token_counts['input']}")
print(f"Total output tokens: {self.token_counts['output']}")
print(f"Total input tokens written to cache: {self.token_counts['cache_creation']}")
print(f"Total input tokens read from cache: {self.token_counts['cache_read']}")
total_tokens = (
self.token_counts["input"]
+ self.token_counts["cache_read"]
+ self.token_counts["cache_creation"]
)
savings_percentage = (
(self.token_counts["cache_read"] / total_tokens) * 100 if total_tokens > 0 else 0
)
print(
f"Total input token savings from prompt caching: {savings_percentage:.2f}% of all input tokens used were read from cache."
)
print("Tokens read from cache come at a 90 percent discount!")
# we use voyage AI here for embeddings. Read more here: https://docs.voyageai.com/docs/embeddings
def _embed_and_store(self, texts: list[str], data: list[dict[str, Any]]):
batch_size = 128
result = [
self.voyage_client.embed(texts[i : i + batch_size], model="voyage-2").embeddings
for i in range(0, len(texts), batch_size)
]
self.embeddings = [embedding for batch in result for embedding in batch]
self.metadata = data
def search(self, query: str, k: int = 20) -> list[dict[str, Any]]:
if query in self.query_cache:
query_embedding = self.query_cache[query]
else:
query_embedding = self.voyage_client.embed([query], model="voyage-2").embeddings[0]
self.query_cache[query] = query_embedding
if not self.embeddings:
raise ValueError("No data loaded in the vector database.")
similarities = np.dot(self.embeddings, query_embedding)
top_indices = np.argsort(similarities)[::-1][:k]
top_results = []
for idx in top_indices:
result = {
"metadata": self.metadata[idx],
"similarity": float(similarities[idx]),
}
top_results.append(result)
return top_results
def save_db(self):
data = {
"embeddings": self.embeddings,
"metadata": self.metadata,
"query_cache": json.dumps(self.query_cache),
}
os.makedirs(os.path.dirname(self.db_path), exist_ok=True)
with open(self.db_path, "wb") as file:
pickle.dump(data, file)
def load_db(self):
if not os.path.exists(self.db_path):
raise ValueError(
"Vector database file not found. Use load_data to create a new database."
)
with open(self.db_path, "rb") as file:
data = pickle.load(file)
self.embeddings = data["embeddings"]
self.metadata = data["metadata"]
self.query_cache = json.loads(data["query_cache"])
# Load the transformed dataset
with open("data/codebase_chunks.json") as f:
transformed_dataset = json.load(f)
# Initialize the ContextualVectorDB
contextual_db = ContextualVectorDB("my_contextual_db")
# Load and process the data
# note: consider increasing the number of parallel threads to run this faster, or reducing the number of parallel threads if concerned about hitting your API rate limit
contextual_db.load_data(transformed_dataset, parallel_threads=5)
Processing 737 chunks with 5 threads

Processing chunks: 100%|██████████| 737/737 [05:32<00:00,  2.22it/s]

Contextual Vector database loaded and saved. Total chunks processed: 737
Total input tokens without caching: 1223730
Total output tokens: 58161
Total input tokens written to cache: 176079
Total input tokens read from cache: 2267069
Total input token savings from prompt caching: 61.83% of all input tokens used were read from cache.
Tokens read from cache come at a 90 percent discount!

These numbers reveal the power of prompt caching for contextual embeddings:

  • We processed 737 chunks across 9 codebases
  • 61.83% of input tokens were read from cache (2.27M tokens at 90% discount)
  • Without caching, this would cost ~$9.20 in input tokens
  • With caching, the actual cost drops to ~$2.85 (69% savings)
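
You can estimate the relative savings directly from the logged token counts, independent of the model's price. This sketch uses the 90% read discount from above and assumes a 25% cache-write premium; input_savings is a hypothetical helper, and dollar totals depend on the pricing you plug in.

```python
def input_savings(
    uncached: int,
    cache_write: int,
    cache_read: int,
    write_mult: float = 1.25,  # assumption: 25% premium on cache writes
    read_mult: float = 0.10,   # 90% discount on cache reads
) -> float:
    """Hypothetical helper: fraction of input cost saved versus no caching."""
    total = uncached + cache_write + cache_read
    billed = uncached + cache_write * write_mult + cache_read * read_mult
    return 1 - billed / total


# Token counts from the run above
uncached, cache_write, cache_read = 1_223_730, 176_079, 2_267_069
total = uncached + cache_write + cache_read

print(f"Read from cache: {cache_read / total:.2%}")  # 61.83%
print(f"Input cost saved: {input_savings(uncached, cache_write, cache_read):.1%}")  # 54.4%
```

Under these assumptions the saving is lower than the cache-read share, because cached tokens are discounted rather than free and cache writes cost extra.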

The cache hit rate depends on how many chunks each document contains. Files with more chunks benefit more from caching since we write the full document to cache once, then read it repeatedly for each chunk in that file. This is why processing documents sequentially (rather than randomly shuffling chunks) is crucial for maximizing cache efficiency.
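
With several threads, the first few requests for a document can start before its cache entry exists, so they miss the cache. One possible refinement, which is not what ContextualVectorDB does, is to send each document's first chunk alone and only then fan out. In this sketch, contextualize_document and fake_situate are hypothetical; situate stands in for a call that returns the context text.

```python
from collections.abc import Callable
from concurrent.futures import ThreadPoolExecutor


def contextualize_document(
    doc: str, chunks: list[str], situate: Callable[[str, str], str], max_workers: int = 5
) -> list[str]:
    """Hypothetical helper: warm the cache with one call, then run the rest in parallel."""
    if not chunks:
        return []
    # The first call finishes before the others start, so it can write the cache entry
    first = situate(doc, chunks[0])
    with ThreadPoolExecutor(max_workers=max_workers) as pool:
        # map() returns results in input order
        rest = list(pool.map(lambda chunk: situate(doc, chunk), chunks[1:]))
    return [first, *rest]


def fake_situate(doc: str, chunk: str) -> str:
    """Hypothetical stand-in for the API call."""
    return f"{chunk} of {doc}"


print(contextualize_document("main.rs", ["c0", "c1", "c2"], fake_situate))
# ['c0 of main.rs', 'c1 of main.rs', 'c2 of main.rs']
```

The trade-off is one serial request per document in exchange for fewer redundant cache writes.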

Now let's evaluate how much this contextualization improves our retrieval performance compared to the baseline.

results = evaluate_and_display(
    contextual_db,
    "data/evaluation_set.jsonl",
    k_values=[5, 10, 20],
    db_name="Contextual Embeddings",
)

============================================================
Evaluation Results: Contextual Embeddings
============================================================

Evaluating Pass@5...

Evaluating retrieval: 100%|██████████| 248/248 [00:03<00:00, 64.58it/s]


Evaluating Pass@10...

Evaluating retrieval: 100%|██████████| 248/248 [00:03<00:00, 64.37it/s]


Evaluating Pass@20...

Evaluating retrieval: 100%|██████████| 248/248 [00:03<00:00, 64.14it/s]

============================================================
Metric          Pass Rate       Score          
------------------------------------------------------------
Pass@5          88.12%          0.8812         
Pass@10         92.34%          0.9234         
Pass@20         94.29%          0.9429         
============================================================

By adding context to each chunk before embedding, we've reduced retrieval failures by ~30-40% across all k values. This means fewer irrelevant results in your top retrieved chunks, leading to better answers when you pass these chunks to Claude for final response generation.

The absolute gain is largest at Pass@5 (+7.2 points), where precision matters most. This suggests that contextualized chunks aren't just retrieved more often; they also rank higher when relevant.
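
Both views of the improvement can be derived from the two results tables. In this short sketch, failure_reduction is a hypothetical helper that treats 100 minus the pass rate as the failure rate.

```python
# Pass rates (%) from the two evaluation runs above
baseline = {5: 80.92, 10: 87.15, 20: 90.06}
contextual = {5: 88.12, 10: 92.34, 20: 94.29}


def failure_reduction(before: float, after: float) -> float:
    """Hypothetical helper: relative drop in the failure rate (100 - pass rate)."""
    return (after - before) / (100 - before)


for k in baseline:
    gain = contextual[k] - baseline[k]
    reduction = failure_reduction(baseline[k], contextual[k])
    print(f"Pass@{k}: +{gain:.2f} points, {reduction:.1%} fewer failures")
# Pass@5: +7.20 points, 37.7% fewer failures
# Pass@10: +5.19 points, 40.4% fewer failures
# Pass@20: +4.23 points, 42.6% fewer failures
```

The point gain shrinks as k grows, while the relative reduction in failures grows because fewer failures remain to fix.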

Contextual BM25

Contextual embeddings alone improved our Pass@10 from 87% to 92%. We can push performance even higher by combining semantic search with keyword-based search using Contextual BM25, a hybrid approach that reduces retrieval failure rates further.

Semantic search excels at understanding meaning and context, but can miss exact keyword matches. BM25 (a probabilistic keyword ranking algorithm) excels at finding specific terms, but lacks semantic understanding. By combining both, we get the best of both worlds:

  • Semantic search: Captures conceptual similarity and paraphrases
  • BM25: Catches exact terminology, function names, and specific phrases
  • Reciprocal Rank Fusion: Merges the two result lists based on each chunk's rank in them

What is BM25?

BM25 is a probabilistic ranking function that improves upon TF-IDF by accounting for document length and term saturation. It's widely used in production search engines (including Elasticsearch) for its effectiveness at ranking keyword relevance. For technical details, see this blog post.
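
For reference, one common form of the BM25 score is shown below; implementations differ in details such as the IDF variant and constant factors. The symbols are introduced here for illustration: f(t, d) is the frequency of term t in document d, |d| is the document length, avgdl is the average document length, N is the number of documents, and n(t) is the number of documents containing t.

```latex
\mathrm{score}(q, d) = \sum_{t \in q} \mathrm{IDF}(t) \cdot
  \frac{f(t, d)\,(k_1 + 1)}{f(t, d) + k_1 \left(1 - b + b \cdot \frac{|d|}{\mathrm{avgdl}}\right)},
\qquad
\mathrm{IDF}(t) = \ln\left(1 + \frac{N - n(t) + 0.5}{n(t) + 0.5}\right)
```

The parameter k_1 controls term saturation (repeated occurrences add progressively less), and b controls length normalization. Elasticsearch defaults to k_1 = 1.2 and b = 0.75.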

Contextual BM25 searches both the raw chunk and the contextual description we generated earlier, instead of the chunk alone. This means BM25 can match keywords in either the original text or the explanatory context.
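
A small in-memory sketch shows the effect. The helpers and toy chunks are hypothetical, the tokenizer is much simpler than Elasticsearch's english analyzer, and keeping the better of the two field scores is meant to approximate the default best_fields behavior of a multi_match query.

```python
import math
import re
from collections import Counter


def tokenize(text: str) -> list[str]:
    """Hypothetical tokenizer: lowercase alphanumeric runs, no stemming."""
    return re.findall(r"[a-z0-9]+", text.lower())


def bm25_scores(query: str, texts: list[str], k1: float = 1.2, b: float = 0.75) -> list[float]:
    """BM25 score of the query against each text."""
    docs = [Counter(tokenize(text)) for text in texts]
    lengths = [sum(doc.values()) for doc in docs]
    avgdl = (sum(lengths) / len(docs)) or 1.0
    scores = [0.0] * len(docs)
    for term in tokenize(query):
        n = sum(term in doc for doc in docs)
        idf = math.log(1 + (len(docs) - n + 0.5) / (n + 0.5))
        for i, doc in enumerate(docs):
            tf = doc[term]
            scores[i] += idf * tf * (k1 + 1) / (tf + k1 * (1 - b + b * lengths[i] / avgdl))
    return scores


def contextual_bm25(query: str, chunks: list[dict[str, str]]) -> list[float]:
    """Score both fields separately and keep the higher score per chunk."""
    raw = bm25_scores(query, [c["original_content"] for c in chunks])
    ctx = bm25_scores(query, [c["contextualized_content"] for c in chunks])
    return [max(r, c) for r, c in zip(raw, ctx)]


chunks = [
    {"original_content": "pub struct DiffExecutor { primary, secondary }",
     "contextualized_content": "Core type for differential fuzzing"},
    {"original_content": "fn parse_args() -> Args",
     "contextualized_content": "Command-line parsing for the CLI"},
]

query = "differential fuzzing"
# Neither raw chunk contains the query terms
print(bm25_scores(query, [c["original_content"] for c in chunks]))  # [0.0, 0.0]
# The generated context does, so the first chunk now ranks on top
scores = contextual_bm25(query, chunks)
print(scores.index(max(scores)))  # 0
```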

Setup: Running Elasticsearch

Before running the code below, you'll need Elasticsearch running locally. The easiest way is with Docker:

docker run -d --name elasticsearch -p 9200:9200 -p 9300:9300 \
  -e "discovery.type=single-node" \
  -e "xpack.security.enabled=false" \
  elasticsearch:9.2.0

Troubleshooting:

  • Verify it's running: docker ps | grep elasticsearch
  • If port 9200 is in use: docker stop elasticsearch && docker rm elasticsearch
  • Check logs if issues occur: docker logs elasticsearch

How the Hybrid Search Works

The retrieve_advanced function below implements a three-step process:

  1. Retrieve candidates: Get top 150 results from both semantic search and BM25
  2. Score fusion: Combine rankings using weighted Reciprocal Rank Fusion
    • Default: 80% weight to semantic search, 20% to BM25
    • These weights are tunable; experiment to find the best split for your use case
  3. Return top-k: Select the highest-scoring results after fusion
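
Steps 2 and 3 can be sketched on their own as follows. The 80/20 weights come from the list above; weighted_rrf is a hypothetical helper that uses the same weighted 1/rank scoring as retrieve_advanced.

```python
from collections import defaultdict


def weighted_rrf(
    semantic: list[str],
    bm25: list[str],
    k: int,
    semantic_weight: float = 0.8,
    bm25_weight: float = 0.2,
) -> list[str]:
    """Hypothetical helper: fuse two ranked lists of chunk IDs and return the top k."""
    scores: defaultdict[str, float] = defaultdict(float)
    for weight, ranking in ((semantic_weight, semantic), (bm25_weight, bm25)):
        for rank, chunk_id in enumerate(ranking, start=1):
            # Each list contributes weight / rank for every chunk it contains
            scores[chunk_id] += weight / rank
    return sorted(scores, key=scores.get, reverse=True)[:k]


# "c" is third semantically but first in BM25, so it moves ahead of "b"
print(weighted_rrf(["a", "b", "c"], ["c", "d", "a"], k=3))  # ['a', 'c', 'b']
```

Fusing on ranks rather than raw scores avoids having to put cosine similarities and BM25 scores on a common scale.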

The weighting system lets you balance between semantic understanding and keyword precision based on your data characteristics.

import json
import os
from typing import Any

from elasticsearch import Elasticsearch
from elasticsearch.helpers import bulk
from tqdm import tqdm

# ContextualVectorDB, load_jsonl, and contextual_db are defined earlier in this guide.


class ElasticsearchBM25:
    def __init__(self, index_name: str = "contextual_bm25_index"):
        self.es_client = Elasticsearch("http://localhost:9200")
        self.index_name = index_name
        self.create_index()

    def create_index(self):
        index_settings = {
            "settings": {
                "analysis": {"analyzer": {"default": {"type": "english"}}},
                "similarity": {"default": {"type": "BM25"}},
                "index.queries.cache.enabled": False,
            },
            "mappings": {
                "properties": {
                    # Searchable text fields
                    "content": {"type": "text", "analyzer": "english"},
                    "contextualized_content": {"type": "text", "analyzer": "english"},
                    # Identifiers returned with each hit but not indexed
                    "doc_id": {"type": "keyword", "index": False},
                    "chunk_id": {"type": "keyword", "index": False},
                    "original_index": {"type": "integer", "index": False},
                }
            },
        }

        # Pass settings and mappings as keyword arguments rather than via body=
        if not self.es_client.indices.exists(index=self.index_name):
            self.es_client.indices.create(
                index=self.index_name,
                settings=index_settings["settings"],
                mappings=index_settings["mappings"],
            )
            print(f"Created index: {self.index_name}")

    def index_documents(self, documents: list[dict[str, Any]]):
        actions = [
            {
                "_index": self.index_name,
                "_source": {
                    "content": doc["original_content"],
                    "contextualized_content": doc["contextualized_content"],
                    "doc_id": doc["doc_id"],
                    "chunk_id": doc["chunk_id"],
                    "original_index": doc["original_index"],
                },
            }
            for doc in documents
        ]
        success, _ = bulk(self.es_client, actions)
        # Refresh so the new documents are immediately searchable
        self.es_client.indices.refresh(index=self.index_name)
        return success

    def search(self, query: str, k: int = 20) -> list[dict[str, Any]]:
        self.es_client.indices.refresh(index=self.index_name)
        # Match the query against both the raw chunk and its generated context
        response = self.es_client.search(
            index=self.index_name,
            query={
                "multi_match": {
                    "query": query,
                    "fields": ["content", "contextualized_content"],
                }
            },
            size=k,
        )
        return [
            {
                "doc_id": hit["_source"]["doc_id"],
                "original_index": hit["_source"]["original_index"],
                "content": hit["_source"]["content"],
                "contextualized_content": hit["_source"]["contextualized_content"],
                "score": hit["_score"],
            }
            for hit in response["hits"]["hits"]
        ]


def create_elasticsearch_bm25_index(db: ContextualVectorDB):
    es_bm25 = ElasticsearchBM25()
    es_bm25.index_documents(db.metadata)
    return es_bm25


def retrieve_advanced(
    query: str,
    db: ContextualVectorDB,
    es_bm25: ElasticsearchBM25,
    k: int,
    semantic_weight: float = 0.8,
    bm25_weight: float = 0.2,
):
    num_chunks_to_recall = 150

    # Semantic search; each chunk is identified by (doc_id, original_index)
    semantic_results = db.search(query, k=num_chunks_to_recall)
    ranked_chunk_ids = [
        (result["metadata"]["doc_id"], result["metadata"]["original_index"])
        for result in semantic_results
    ]

    # BM25 search using Elasticsearch
    bm25_results = es_bm25.search(query, k=num_chunks_to_recall)
    ranked_bm25_chunk_ids = [
        (result["doc_id"], result["original_index"]) for result in bm25_results
    ]

    # Combine results into a deduplicated candidate list
    chunk_ids = list(set(ranked_chunk_ids + ranked_bm25_chunk_ids))
    chunk_id_to_score = {}

    # Initial scoring with weights
    for chunk_id in chunk_ids:
        score = 0
        if chunk_id in ranked_chunk_ids:
            index = ranked_chunk_ids.index(chunk_id)
            score += semantic_weight * (1 / (index + 1))  # Weighted 1/n scoring for semantic
        if chunk_id in ranked_bm25_chunk_ids:
            index = ranked_bm25_chunk_ids.index(chunk_id)
            score += bm25_weight * (1 / (index + 1))  # Weighted 1/n scoring for BM25
        chunk_id_to_score[chunk_id] = score

    # Sort by score in descending order, breaking ties by ID for deterministic output
    sorted_chunk_ids = sorted(
        chunk_id_to_score.keys(), key=lambda x: (chunk_id_to_score[x], x[0], x[1]), reverse=True
    )

    # Replace fused scores with the reciprocal of the final rank
    for index, chunk_id in enumerate(sorted_chunk_ids):
        chunk_id_to_score[chunk_id] = 1 / (index + 1)

    # Prepare the final results
    final_results = []
    semantic_count = 0
    bm25_count = 0
    for chunk_id in sorted_chunk_ids[:k]:
        chunk_metadata = next(
            chunk
            for chunk in db.metadata
            if chunk["doc_id"] == chunk_id[0] and chunk["original_index"] == chunk_id[1]
        )
        is_from_semantic = chunk_id in ranked_chunk_ids
        is_from_bm25 = chunk_id in ranked_bm25_chunk_ids
        final_results.append(
            {
                "chunk": chunk_metadata,
                "score": chunk_id_to_score[chunk_id],
                "from_semantic": is_from_semantic,
                "from_bm25": is_from_bm25,
            }
        )

        # Track which retriever supplied each result
        if is_from_semantic and not is_from_bm25:
            semantic_count += 1
        elif is_from_bm25 and not is_from_semantic:
            bm25_count += 1
        else:  # Found by both, so split the credit
            semantic_count += 0.5
            bm25_count += 0.5

    return final_results, semantic_count, bm25_count


def evaluate_db_advanced(
    db: ContextualVectorDB,
    original_jsonl_path: str,
    k_values: list[int] | None = None,
    db_name: str = "Hybrid Search",
):
    """
    Evaluate hybrid search (semantic + BM25) at multiple k values with formatted results.

    Args:
        db: ContextualVectorDB instance
        original_jsonl_path: Path to evaluation dataset
        k_values: List of k values to evaluate (default: [5, 10, 20])
        db_name: Name for the evaluation display

    Returns:
        Dict mapping k values to their results and source breakdowns
    """
    if k_values is None:
        k_values = [5, 10, 20]

    original_data = load_jsonl(original_jsonl_path)
    es_bm25 = create_elasticsearch_bm25_index(db)
    results = {}

    print(f"{'=' * 70}")
    print(f"Evaluation Results: {db_name}")
    print(f"{'=' * 70}\n")

    try:
        # Warm-up queries
        warm_up_queries = original_data[:10]
        for query_item in warm_up_queries:
            _ = retrieve_advanced(query_item["query"], db, es_bm25, k_values[0])

        for k in k_values:
            print(f"Evaluating Pass@{k}...")
            total_score = 0
            total_semantic_count = 0
            total_bm25_count = 0
            total_results = 0

            for query_item in tqdm(original_data, desc=f"Pass@{k}"):
                query = query_item["query"]
                golden_chunk_uuids = query_item["golden_chunk_uuids"]

                # Look up the text of each golden chunk
                golden_contents = []
                for doc_uuid, chunk_index in golden_chunk_uuids:
                    golden_doc = next(
                        (doc for doc in query_item["golden_documents"] if doc["uuid"] == doc_uuid),
                        None,
                    )
                    if golden_doc:
                        golden_chunk = next(
                            (
                                chunk
                                for chunk in golden_doc["chunks"]
                                if chunk["index"] == chunk_index
                            ),
                            None,
                        )
                        if golden_chunk:
                            golden_contents.append(golden_chunk["content"].strip())

                if not golden_contents:
                    continue

                retrieved_docs, semantic_count, bm25_count = retrieve_advanced(
                    query, db, es_bm25, k
                )

                # Score the query as the fraction of golden chunks found in the top k
                chunks_found = 0
                for golden_content in golden_contents:
                    for doc in retrieved_docs[:k]:
                        retrieved_content = doc["chunk"]["original_content"].strip()
                        if retrieved_content == golden_content:
                            chunks_found += 1
                            break

                query_score = chunks_found / len(golden_contents)
                total_score += query_score
                total_semantic_count += semantic_count
                total_bm25_count += bm25_count
                total_results += len(retrieved_docs)

            # Skipped queries remain in the denominator and count as a score of 0
            total_queries = len(original_data)
            average_score = total_score / total_queries
            pass_at_n = average_score * 100
            semantic_percentage = (
                (total_semantic_count / total_results) * 100 if total_results > 0 else 0
            )
            bm25_percentage = (total_bm25_count / total_results) * 100 if total_results > 0 else 0

            results[k] = {
                "pass_at_n": pass_at_n,
                "average_score": average_score,
                "total_queries": total_queries,
                "semantic_percentage": semantic_percentage,
                "bm25_percentage": bm25_percentage,
            }

            print(f"Pass@{k}: {pass_at_n:.2f}%")
            print(f"Semantic: {semantic_percentage:.1f}% | BM25: {bm25_percentage:.1f}%\n")

        # Print summary table
        print(f"{'=' * 70}")
        print(f"{'Metric':<12} {'Pass Rate':<12} {'Score':<12} {'Semantic':<12} {'BM25':<12}")
        print(f"{'-' * 70}")
        for k in k_values:
            r = results[k]
            print(
                f"{'Pass@' + str(k):<12} {r['pass_at_n']:>10.2f}% {r['average_score']:>10.4f} "
                f"{r['semantic_percentage']:>10.1f}% {r['bm25_percentage']:>10.1f}%"
            )
        print(f"{'=' * 70}\n")

        return results

    finally:
        # Delete the Elasticsearch index
        if es_bm25.es_client.indices.exists(index=es_bm25.index_name):
            es_bm25.es_client.indices.delete(index=es_bm25.index_name)
            print(f"Deleted Elasticsearch index: {es_bm25.index_name}")


results = evaluate_db_advanced(
    contextual_db,
    "data/evaluation_set.jsonl",
    k_values=[5, 10, 20],
    db_name="Contextual BM25 Hybrid Search",
)

Created index: contextual_bm25_index
======================================================================
Evaluation Results: Contextual BM25 Hybrid Search
======================================================================

Evaluating Pass@5...

Pass@5: 100%|██████████| 248/248 [00:05<00:00, 41.79it/s]

Pass@5: 88.86%
Semantic: 54.6% | BM25: 45.4%

Evaluating Pass@10...

Pass@10: 100%|██████████| 248/248 [00:05<00:00, 42.20it/s]

Pass@10: 92.31%
Semantic: 57.6% | BM25: 42.4%

Evaluating Pass@20...

Pass@20: 100%|██████████| 248/248 [00:05<00:00, 42.15it/s]

Pass@20: 95.23%
Semantic: 60.8% | BM25: 39.2%

======================================================================
Metric       Pass Rate    Score        Semantic     BM25        
----------------------------------------------------------------------
Pass@5            88.86%     0.8886       54.6%       45.4%
Pass@10           92.31%     0.9231       57.6%       42.4%
Pass@20           95.23%     0.9523       60.8%       39.2%
======================================================================

Deleted Elasticsearch index: contextual_bm25_index

Reranking

We've achieved strong results with hybrid search (93.21% Pass@10), but there's one more technique that can squeeze out additional performance: reranking.

What is Reranking?

Reranking is a two-stage retrieval approach:

  1. Stage 1 - Broad Retrieval: Cast a wide net by retrieving more candidates than you need (e.g., retrieve 100 chunks)
  2. Stage 2 - Precise Selection: Use a specialized reranking model to score these candidates and select only the top-k most relevant ones

Why does this work? Initial retrieval methods (embeddings, BM25) are optimized for speed across millions of documents. Reranking models are slower but more accurate because they score the query and each candidate together. Running them only on a small candidate set keeps that deeper analysis affordable, so you get most of the accuracy of the slow model at a fraction of its cost.
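A toy example shows the division of labor. Both scorers here are hypothetical stand-ins: word overlap plays the fast retriever, and overlap plus a phrase-order bonus plays the slower reranker. The corpus and all names are invented for illustration.

```python
import heapq


def cheap_score(query: str, doc: str) -> int:
    """Stand-in for a fast retriever (assumption): order-insensitive word overlap."""
    return len(set(query.split()) & set(doc.split()))


reranked_docs: list[str] = []  # Records every document the expensive scorer sees


def expensive_score(query: str, doc: str) -> int:
    """Stand-in for a reranker (assumption): also rewards the exact phrase."""
    reranked_docs.append(doc)
    return cheap_score(query, doc) + (1 if query in doc else 0)


def two_stage_search(query: str, corpus: list[str], n_candidates: int, k: int) -> list[str]:
    # Stage 1: the cheap scorer looks at the whole corpus.
    candidates = heapq.nlargest(n_candidates, corpus, key=lambda d: cheap_score(query, d))
    # Stage 2: the expensive scorer only looks at the shortlist.
    ranked = sorted(candidates, key=lambda d: expensive_score(query, d), reverse=True)
    return ranked[:k]


corpus = [f"filler document {i}" for i in range(997)]
corpus += ["index delete call", "delete index call", "index stats"]

top = two_stage_search("delete index", corpus, n_candidates=10, k=1)
print(top, len(reranked_docs))  # ['delete index call'] 10
```

The cheap scorer cannot separate the first two real documents, but the expensive one can, and it runs on 10 documents instead of 1,000. A chunk that stage 1 fails to shortlist can never be recovered by stage 2.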

Our Reranking Approach

For this example, we'll use a simpler reranking pipeline that builds on contextual embeddings alone (not the full hybrid search). Here's the process:

  1. Over-retrieve: Get 10x more results than needed (e.g., retrieve 100 chunks when we need 10)
  2. Rerank with Cohere: Use Cohere's rerank-english-v3.0 model to score all candidates
  3. Select top-k: Return only the highest-scoring results

The reranking model has access to both the original chunk content and the contextual descriptions we generated, giving it rich information to make precise relevance judgments.
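For use at query time, these three steps could be pulled out of the evaluation loop into one function. This is a sketch that reuses the db.search and co.rerank calls from this guide; the name retrieve_rerank and the overfetch parameter are our own additions.

```python
from typing import Any


def retrieve_rerank(query: str, db: Any, co: Any, k: int, overfetch: int = 10) -> list[dict]:
    """Hypothetical helper: over-retrieve with db, rerank with the Cohere client co."""
    # 1. Over-retrieve (overfetch=10 matches the 10x used in this guide).
    candidates = db.search(query, k=k * overfetch)

    # Give the reranker both the chunk and its generated context.
    documents = [
        f"{c['metadata']['original_content']}\n\nContext: {c['metadata']['contextualized_content']}"
        for c in candidates
    ]

    # 2. Rerank all candidates, keeping only the best k.
    response = co.rerank(model="rerank-english-v3.0", query=query, documents=documents, top_n=k)

    # 3. Each result's index points back into the documents list, and so into candidates.
    return [
        {"chunk": candidates[r.index]["metadata"], "score": r.relevance_score}
        for r in response.results
    ]
```

Passing the client in as an argument makes it easy to substitute a stub in tests, or to feed the function a different first-stage retriever with the same search interface.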

Expected Performance

Adding reranking delivers a modest but meaningful improvement:

  • Without reranking: 92.34% Pass@10 (contextual embeddings alone)
  • With reranking: ~95% Pass@10 (additional 2-3% gain)

This might seem small, but in production systems, reducing failures from 7.66% to ~5% can significantly improve user experience. The trade-off is query latency—reranking adds ~100-200ms per query depending on candidate set size.
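Expressing the gain relative to the remaining failures shows why it matters. Here $f$ is our shorthand for the failure rate, $100\% - \text{Pass@10}$, and the ~5% figure is the rough expectation quoted above.

$$
\frac{f_{\text{before}} - f_{\text{after}}}{f_{\text{before}}} \approx \frac{7.66 - 5}{7.66} \approx 0.35
$$

In other words, a gain of under 3 points would remove roughly a third of the misses that contextual embeddings still make.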

import os
import time

import cohere
from tqdm import tqdm

# load_jsonl and contextual_db are defined earlier in this guide.


def evaluate_db_rerank(
    db, original_jsonl_path: str, k_values: list[int] | None = None, db_name: str = "Reranking"
):
    """
    Evaluate reranking performance at multiple k values with formatted results.

    Args:
        db: ContextualVectorDB instance
        original_jsonl_path: Path to evaluation dataset
        k_values: List of k values to evaluate (default: [5, 10, 20])
        db_name: Name for the evaluation display

    Returns:
        Dict mapping k values to their results
    """
    if k_values is None:
        k_values = [5, 10, 20]

    original_data = load_jsonl(original_jsonl_path)
    co = cohere.Client(os.getenv("COHERE_API_KEY"))
    results = {}

    print(f"{'=' * 60}")
    print(f"Evaluation Results: {db_name}")
    print(f"{'=' * 60}\n")

    for k in k_values:
        print(f"Evaluating Pass@{k} with reranking...")
        total_score = 0
        total_queries = len(original_data)

        for query_item in tqdm(original_data, desc=f"Pass@{k}"):
            query = query_item["query"]
            golden_chunk_uuids = query_item["golden_chunk_uuids"]

            # Find golden contents
            golden_contents = []
            for doc_uuid, chunk_index in golden_chunk_uuids:
                golden_doc = next(
                    (doc for doc in query_item["golden_documents"] if doc["uuid"] == doc_uuid), None
                )
                if golden_doc:
                    golden_chunk = next(
                        (chunk for chunk in golden_doc["chunks"] if chunk["index"] == chunk_index),
                        None,
                    )
                    if golden_chunk:
                        golden_contents.append(golden_chunk["content"].strip())

            if not golden_contents:
                continue

            # Over-retrieve: fetch 10x more candidates than needed
            semantic_results = db.search(query, k=k * 10)

            # Prepare documents for reranking (chunk text plus generated context)
            documents = [
                f"{res['metadata']['original_content']}\n\nContext: {res['metadata']['contextualized_content']}"
                for res in semantic_results
            ]

            # Rerank and keep the top k
            rerank_response = co.rerank(
                model="rerank-english-v3.0", query=query, documents=documents, top_n=k
            )
            time.sleep(0.1)  # Rate limiting

            # Map each reranked index back to its original search result
            retrieved_docs = []
            for r in rerank_response.results:
                original_result = semantic_results[r.index]
                retrieved_docs.append(
                    {"chunk": original_result["metadata"], "score": r.relevance_score}
                )

            # Check if golden chunks are in results
            chunks_found = 0
            for golden_content in golden_contents:
                for doc in retrieved_docs[:k]:
                    retrieved_content = doc["chunk"]["original_content"].strip()
                    if retrieved_content == golden_content:
                        chunks_found += 1
                        break

            query_score = chunks_found / len(golden_contents)
            total_score += query_score

        average_score = total_score / total_queries
        pass_at_n = average_score * 100

        results[k] = {
            "pass_at_n": pass_at_n,
            "average_score": average_score,
            "total_queries": total_queries,
        }

        print(f"Pass@{k}: {pass_at_n:.2f}%")
        print(f"Average Score: {average_score:.4f}\n")

    # Print summary table
    print(f"{'=' * 60}")
    print(f"{'Metric':<15} {'Pass Rate':<15} {'Score':<15}")
    print(f"{'-' * 60}")
    for k in k_values:
        pass_rate = f"{results[k]['pass_at_n']:.2f}%"
        score = f"{results[k]['average_score']:.4f}"
        print(f"{'Pass@' + str(k):<15} {pass_rate:<15} {score:<15}")
    print(f"{'=' * 60}\n")

    return results


results = evaluate_db_rerank(
    contextual_db,
    "data/evaluation_set.jsonl",
    k_values=[5, 10, 20],
    db_name="Contextual Embeddings + Reranking",
)

============================================================
Evaluation Results: Contextual Embeddings + Reranking
============================================================

Evaluating Pass@5 with reranking...

Pass@5: 100%|██████████| 248/248 [01:40<00:00,  2.47it/s]

Pass@5: 92.15%
Average Score: 0.9215

Evaluating Pass@10 with reranking...

Pass@10: 100%|██████████| 248/248 [02:29<00:00,  1.66it/s]

Pass@10: 95.26%
Average Score: 0.9526

Evaluating Pass@20 with reranking...

Pass@20: 100%|██████████| 248/248 [03:03<00:00,  1.35it/s]
Pass@20: 97.45%
Average Score: 0.9745

============================================================
Metric          Pass Rate       Score          
------------------------------------------------------------
Pass@5          92.15%          0.9215         
Pass@10         95.26%          0.9526         
Pass@20         97.45%          0.9745         
============================================================

Reranking delivers our strongest results, cutting the failure rate to 4.74% at Pass@10 and 2.55% at Pass@20. Let's compare what each technique contributed. Hybrid search and reranking were each evaluated on top of contextual embeddings, not stacked on each other.

Starting from our baseline RAG system at 87% Pass@10, we've climbed to over 95% by systematically applying advanced retrieval techniques. Each method addresses a different weakness: contextual embeddings solve the "isolated chunk" problem, hybrid search catches keyword-specific queries that embeddings miss, and reranking applies more sophisticated relevance scoring to refine the final selection.

ApproachPass@5Pass@10Pass@20
Baseline RAG80.92%87.15%90.06%
+ Contextual Embeddings88.12%92.34%94.29%
+ Hybrid Search (BM25)86.43%93.21%94.99%
+ Reranking92.15%95.26%97.45%
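Pass rates near the ceiling can be easier to compare as a share of failures removed. This small sketch recomputes that share from the baseline, contextual embeddings, and reranking rows of the table; the dictionary keys and the helper name are our own.

```python
# Pass@k values (percent) copied from the table above.
pass_at_k = {
    "baseline": {5: 80.92, 10: 87.15, 20: 90.06},
    "contextual": {5: 88.12, 10: 92.34, 20: 94.29},
    "rerank": {5: 92.15, 10: 95.26, 20: 97.45},
}


def failure_reduction(before: float, after: float) -> float:
    """Hypothetical helper: fraction of the original failures that were eliminated."""
    # Failure rate is 100 - Pass@k, so the drop in failures equals the gain in Pass@k.
    return (after - before) / (100 - before)


for name in ("contextual", "rerank"):
    for k, value in pass_at_k[name].items():
        base = pass_at_k["baseline"][k]
        print(
            f"{name} Pass@{k}: +{value - base:.2f} pts, "
            f"{failure_reduction(base, value):.1%} fewer failures"
        )
```

At Pass@10, contextual embeddings remove about 40% of the baseline failures, and adding reranking brings the total to about 63%.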

Key Takeaways:

  1. Contextual embeddings provided the largest single improvement (+5-7 percentage points), validating that adding document-level context to chunks significantly improves retrieval quality. This technique alone gets you 90% of the way to optimal performance.

  2. Reranking achieves the highest absolute performance, reaching 95.26% Pass@10—meaning the correct chunk appears in the top 10 results for 95% of queries. This represents a 47% reduction in retrieval failures compared to baseline RAG (from 12.85% failure rate down to 4.74%).

  3. Trade-offs matter: Each technique adds complexity and cost:

    • Contextual embeddings: One-time ingestion cost (~$3 for this dataset with prompt caching)
    • Hybrid search: Requires Elasticsearch infrastructure and maintenance
    • Reranking: Adds 100-200ms query latency and per-query API costs (~$0.002 per query)
  4. Choose your approach based on your requirements:

    • High-volume, cost-sensitive: Contextual embeddings alone (92% Pass@10, no per-query costs)
    • Maximum accuracy, latency-tolerant: Full reranking pipeline (95% Pass@10, best precision)
    • Balanced production system: Hybrid search for strong performance without per-query costs (93% Pass@10)

For most production RAG systems, contextual embeddings provide the best performance-to-cost ratio, delivering 92% Pass@10 with only one-time ingestion costs. Hybrid search and reranking are available when you need that extra 2-3 percentage points of precision and can afford the additional infrastructure or query costs.
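A rough cost model helps when weighing these options. It uses the approximate figures quoted above (~$3 ingestion, ~$0.002 per reranked query), assumes they stay constant, and ignores embedding and infrastructure costs; $Q$ is our symbol for the number of queries served.

$$
C_{\text{contextual}}(Q) \approx 3, \qquad C_{\text{rerank}}(Q) \approx 3 + 0.002\,Q
$$

$$
0.002\,Q = 3 \iff Q = 1{,}500
$$

Under these assumptions, reranking spend matches the ingestion cost after about 1,500 queries and reaches about $2,000 per million queries, so query volume is the number to estimate first.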

Next Steps and Key Takeaways

  1. We demonstrated how to use Contextual Embeddings to improve retrieval performance, then delivered additional improvements with Contextual BM25 and reranking.

  2. This example used codebases, but these methods also apply to other data types such as internal company knowledge bases, financial & legal content, educational content, and much more.

  3. If you are an AWS user, you can get started with the Lambda function in contextual-rag-lambda-function, and if you're a GCP user you can spin up your own Cloud Run instance and follow a similar pattern!
