Claude Cookbook

Knowledge graph construction with Claude

Build knowledge graphs from unstructured text using Claude for entity extraction, relation mining, deduplication, and multi-hop graph querying.

Anthropic
@Anthropic
Published on March 23, 2026

You have a pile of unstructured documents and need to answer questions that span them: "who works with people who worked on project X", "which vendors are connected to this incident". No single document contains the answer. Retrieval-augmented generation (RAG) returns passages that resemble the question, but it won't chain facts across those passages for you. You need a knowledge graph: entities as nodes, typed relations as edges, so that multi-hop reasoning becomes graph traversal.
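
To make "multi-hop reasoning becomes graph traversal" concrete, here is a minimal sketch of the project X question as two edge lookups. The people, projects, and the helper name colleagues_of_members are all hypothetical, and we assume each fact came from a different document.

```python
from collections import defaultdict

# Hypothetical facts; assume each one was found in a different document.
demo_triples = [
    ("Ana", "worked on", "Project X"),
    ("Ben", "works with", "Ana"),
    ("Chen", "works with", "Ana"),
    ("Dara", "worked on", "Project Y"),
    ("Eli", "works with", "Dara"),
]

# Index sources by (predicate, target) so each hop is a single lookup.
incoming = defaultdict(set)
for source, predicate, target in demo_triples:
    incoming[(predicate, target)].add(source)


def colleagues_of_members(project: str) -> set[str]:
    """Hypothetical helper: people who work with someone on the project."""
    members = incoming[("worked on", project)]  # hop 1: project -> people
    return {p for m in members for p in incoming[("works with", m)]}  # hop 2


print(sorted(colleagues_of_members("Project X")))  # ['Ben', 'Chen']
```

No single fact mentions both Ben and Project X; the answer only appears once the edges share the node "Ana".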

Building one used to mean training a named-entity recognizer on your domain, training a relation classifier, writing entity-resolution heuristics, and maintaining all three as your data shifted. With Claude, each of those stages becomes a prompt.

What you'll learn

By the end of this guide you will be able to:

  • Use structured outputs to extract typed entities and subject–predicate–object triples from arbitrary text with no training data
  • Apply Claude-driven entity resolution to collapse surface-form variants into canonical nodes, replacing brittle string-similarity heuristics
  • Assemble and query an in-memory graph, and run multi-hop questions by serializing subgraphs back to Claude
  • Measure extraction quality with precision/recall against a gold set and reason about the cost/quality tradeoff between Haiku and Sonnet

Everything runs in memory with no database. The techniques transfer directly to Neo4j, Neptune, or a Postgres adjacency table when you need to scale.

Prerequisites

Setup

%%capture
%pip install anthropic requests networkx matplotlib python-dotenv pydantic

import json
from collections import defaultdict
from pathlib import Path
from typing import Literal
from urllib.parse import quote

import anthropic
import matplotlib.pyplot as plt
import networkx as nx
import requests
from dotenv import load_dotenv
from pydantic import BaseModel

load_dotenv()  # load variables from a local .env file into the environment
client = anthropic.Anthropic()  # reads ANTHROPIC_API_KEY from the environment

EXTRACTION_MODEL = "claude-haiku-5-5"
SYNTHESIS_MODEL = "claude-sonnet-5-5"

We use two models. Haiku handles the high-volume, schema-constrained extraction work, where speed and cost matter more than nuance. Sonnet handles entity resolution, summarization, and graph querying, where the model needs to weigh evidence across documents.

Building a corpus

We need a handful of documents that talk about overlapping entities, so that entity resolution has real work to do. The Apollo program is a good test bed: six short Wikipedia summaries that keep returning to NASA, the Moon, several astronauts, and a launch vehicle, but don't always name them the same way.

We fetch summaries from the Wikipedia REST API rather than full articles to keep token costs low. For a production pipeline you would chunk full documents; the extraction logic is identical.
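
One way to chunk a full document is a sliding window with overlap, so that a fact straddling a boundary has a better chance of landing whole in some chunk. This is a minimal sketch that counts words as a rough stand-in for tokens; the helper name chunk_text and the default sizes are assumptions to tune for your corpus.

```python
def chunk_text(text: str, max_words: int = 300, overlap: int = 50) -> list[str]:
    """Hypothetical helper: split text into overlapping word windows.

    The default sizes are assumptions, not recommended values.
    """
    if not 0 <= overlap < max_words:
        raise ValueError("overlap must be non-negative and smaller than max_words")
    words = text.split()
    step = max_words - overlap
    chunks = []
    for start in range(0, len(words), step):
        chunks.append(" ".join(words[start : start + max_words]))
        if start + max_words >= len(words):
            break  # this window already reached the end of the text
    return chunks


print(chunk_text("a b c d e f g", max_words=4, overlap=1))  # ['a b c d', 'd e f g']
```

Each chunk would then go through extraction as its own input while keeping the parent document's title as its source. Overlap produces duplicate mentions, which entity resolution merges later.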

ARTICLE_TITLES = [
    "Apollo program",
    "Apollo 11",
    "Neil Armstrong",
    "Saturn V",
    "Buzz Aldrin",
    "Kennedy Space Center",
]

WIKI_API = "https://en.wikipedia.org/api/rest_v1/page/summary/"
HEADERS = {"User-Agent": "claude-cookbooks/1.0 (https://github.com/anthropics/claude-cookbooks)"}


def fetch_summary(title: str) -> str:
    slug = quote(title.replace(" ", "_"), safe="")
    r = requests.get(WIKI_API + slug, headers=HEADERS, timeout=10)
    r.raise_for_status()
    return r.json()["extract"]


documents = []
for i, title in enumerate(ARTICLE_TITLES):
    try:
        documents.append({"id": i, "title": title, "text": fetch_summary(title)})
    except requests.RequestException as e:
        print(f"Skipping {title}: {e}")

if not documents:
    raise RuntimeError("No documents loaded; check network and Wikipedia API availability")
print(f"Loaded {len(documents)} documents\n")
print(f"Sample — {documents[0]['title']}:\n{documents[0]['text'][:300]}...")
Loaded 6 documents

Sample — Apollo program:
The Apollo program, also known as Project Apollo, was the United States human spaceflight program led by NASA, which landed the first humans on the Moon in 1969. The Apollo program was conceived in 1960 in the Dwight D. Eisenhower presidency during Project Mercury and executed after Project Gemini. ...

Entity and relation extraction

Classical NER tags spans of text with labels (PERSON, ORG, LOC). Classical relation extraction then classifies pairs of spans into relation types. Both traditionally require labeled training data per domain.

We collapse both stages into a single Claude call per document. The key is structured outputs: we define the output shape as a Pydantic model and pass it to client.messages.parse(). Claude's response is guaranteed to validate against that schema and comes back as a typed Python object — no regex parsing, no JSON decode errors, no defensive isinstance checks.

EntityType = Literal["PERSON", "ORGANIZATION", "LOCATION", "EVENT", "ARTIFACT"]
ENTITY_TYPES = ["PERSON", "ORGANIZATION", "LOCATION", "EVENT", "ARTIFACT"]


class Entity(BaseModel):
    name: str
    type: EntityType
    description: str


class Relation(BaseModel):
    source: str
    predicate: str
    target: str


class ExtractedGraph(BaseModel):
    entities: list[Entity]
    relations: list[Relation]


EXTRACTION_PROMPT = """Extract a knowledge graph from the document below.
<document>
{text}
</document>
Guidelines:
- Extract only entities that are central to what this document is about — skip incidental mentions.
- For each entity, write a one-sentence description grounded in this document. These descriptions are used later to disambiguate entities with similar names.
- Predicates should be short verb phrases ("commanded", "launched from", "part of").
- Every relation must connect two entities you extracted."""


def extract(text: str) -> ExtractedGraph:
    response = client.messages.parse(
        model=EXTRACTION_MODEL,
        max_tokens=4096,
        messages=[{"role": "user", "content": EXTRACTION_PROMPT.format(text=text)}],
        output_format=ExtractedGraph,
    )
    return response.parsed_output


raw_entities = []
raw_relations = []
for doc in documents:
    try:
        result = extract(doc["text"])
    except anthropic.APIError as e:
        print(f"Skipping {doc['title']}: {e}")
        continue
    # Tag every entity and relation with the document it came from.
    for ent in result.entities:
        raw_entities.append({**ent.model_dump(), "source_doc": doc["title"]})
    for rel in result.relations:
        raw_relations.append({**rel.model_dump(), "source_doc": doc["title"]})
    print(
        f"{doc['title']:<25} {len(result.entities):>3} entities  {len(result.relations):>3} relations"
    )

print(f"\nTotal: {len(raw_entities)} raw entities, {len(raw_relations)} raw relations")

Apollo program              7 entities    6 relations
Apollo 11                   7 entities    6 relations
Neil Armstrong              3 entities    3 relations
Saturn V                    6 entities    6 relations
Buzz Aldrin                 8 entities   10 relations
Kennedy Space Center        9 entities   13 relations

Total: 40 raw entities, 44 raw relations
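
The schema types source and target as plain strings, so the rule that every relation connects two extracted entities lives only in the prompt. A minimal sketch of a per-document check follows; the helper name split_relations and the sample data are assumptions for illustration.

```python
def split_relations(
    entity_names: list[str], relations: list[dict]
) -> tuple[list[dict], list[dict]]:
    """Hypothetical helper: separate valid relations from dangling ones."""
    known = set(entity_names)
    valid, dangling = [], []
    for rel in relations:
        # A relation is valid only if both endpoints were extracted as entities.
        ok = rel["source"] in known and rel["target"] in known
        (valid if ok else dangling).append(rel)
    return valid, dangling


# Illustrative sample, not real extractor output.
sample_names = ["Neil Armstrong", "Apollo 11"]
sample_relations = [
    {"source": "Neil Armstrong", "predicate": "commanded", "target": "Apollo 11"},
    {"source": "Apollo 11", "predicate": "landed on", "target": "Moon"},
]
valid, dangling = split_relations(sample_names, sample_relations)
print(len(valid), len(dangling))  # 1 1
```

Logging the dangling list is useful because the graph-assembly step drops any relation whose endpoint is unknown without reporting it.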

Let's look at what was extracted. Notice how the same real-world entity appears under different surface forms across documents ("Apollo" and "Apollo program", "Buzz Aldrin" and "Edwin Aldrin"). This is the entity resolution problem we solve next.

by_type = defaultdict(list)
for e in raw_entities:
    by_type[e["type"]].append(e["name"])

for etype, names in sorted(by_type.items()):
    # The count is total mentions; the list below it shows unique names only.
    print(f"{etype} ({len(names)}):")
    for name in sorted(set(names)):
        print(f"  {name}")
    print()

ARTIFACT (3):
  Lunar Module Eagle
  Saturn V
  Skylab

EVENT (13):
  Apollo
  Apollo 11
  Apollo program
  Artemis
  Gemini 12
  Project Gemini
  Project Mercury
  Skylab
  Space Shuttle

LOCATION (9):
  Cape Canaveral Space Force Station
  Kennedy Space Center Launch Complex 39
  Merritt Island
  Moon

ORGANIZATION (6):
  John F. Kennedy Space Center
  NASA

PERSON (9):
  Buzz Aldrin
  Dwight D. Eisenhower
  Edwin Aldrin
  John F. Kennedy
  Michael Collins
  Neil Armstrong

Entity resolution

The raw extraction gives us overlapping mentions. In this run they are "Apollo" and "Apollo program", and "Buzz Aldrin" and "Edwin Aldrin"; other runs may produce pairs like "NASA" and "National Aeronautics and Space Administration", "Neil Armstrong" and "Armstrong", or "the Moon" and "Moon". If we build a graph directly from these names, each concept is split across several nodes and the edges attached to them never meet.

Traditional approaches use string similarity (edit distance, Jaccard on tokens) plus blocking rules. That works for typos but fails on "Edwin Aldrin" vs "Buzz Aldrin" — two names with zero character overlap that refer to the same person.
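
A quick sketch shows the problem using names from the extraction output. The helper name token_jaccard and the choice of lowercased whitespace tokens are assumptions; real matchers add more normalization.

```python
def token_jaccard(a: str, b: str) -> float:
    """Hypothetical helper: shared tokens divided by all distinct tokens."""
    tokens_a, tokens_b = set(a.lower().split()), set(b.lower().split())
    return len(tokens_a & tokens_b) / len(tokens_a | tokens_b)


same_entity = token_jaccard("Edwin Aldrin", "Buzz Aldrin")  # should merge
different_entities = token_jaccard("Project Gemini", "Project Mercury")  # should not

print(round(same_entity, 2), round(different_entities, 2))  # 0.33 0.33
```

Both pairs score 1/3, so no single threshold on this measure can merge the first pair while keeping the second apart.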

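We instead ask Claude to cluster entities of each type, using the one-line descriptions from extraction as disambiguation context. The descriptions matter: an "Armstrong" described as the first person to walk on the Moon and an "Armstrong" described as a jazz trumpeter share a name but should not merge. Note that resolve() below keeps only the first description for each distinct name, so it can separate similar names but not identical ones; a corpus with true homonyms needs one entry per mention.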

class Cluster(BaseModel):
    canonical: str
    aliases: list[str]


class ResolvedClusters(BaseModel):
    clusters: list[Cluster]


RESOLVE_PROMPT = """Below are {entity_type} entities extracted from several documents. Some are different surface forms of the same real-world entity.
<entities>
{entity_list}
</entities>
Cluster them. Each input name must appear in exactly one cluster's aliases list. Entities that are genuinely distinct get their own single-element cluster. Use the descriptions to avoid merging entities that merely share a name. The canonical name should be the most complete, unambiguous form."""


def resolve(entity_type: str, entities: list[dict]) -> list[Cluster]:
    # One line per distinct name; the first description seen wins.
    unique = {}
    for e in entities:
        unique.setdefault(e["name"], e["description"])
    entity_list = "\n".join(f"- {name}: {desc}" for name, desc in unique.items())

    response = client.messages.parse(
        model=SYNTHESIS_MODEL,
        max_tokens=4096,
        messages=[
            {
                "role": "user",
                "content": RESOLVE_PROMPT.format(entity_type=entity_type, entity_list=entity_list),
            }
        ],
        output_format=ResolvedClusters,
    )
    return response.parsed_output.clusters

Watch for two failure modes. First, any raw name Claude leaves out of every cluster silently disappears from the graph, because the alias_to_canonical map built below has no entry for it. A production resolver should fall back to a single-element cluster for unmatched names so nothing is lost. Second, the resolver can over-merge: a specific mission like "Gemini 12" may get folded into the broader "Project Gemini" because the descriptions overlap. The first failure loses nodes; the second loses precision. Both are worth spot-checking in the output below.
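
The fallback for unmatched names could look like this minimal sketch. It uses plain dicts in place of the Cluster model so it runs on its own; the helper name add_missing_singletons and the sample clusters are assumptions.

```python
def add_missing_singletons(names: list[str], clusters: list[dict]) -> list[dict]:
    """Hypothetical helper: make sure every input name appears in some cluster."""
    by_canonical = {c["canonical"]: list(c["aliases"]) for c in clusters}
    covered = {alias for aliases in by_canonical.values() for alias in aliases}
    for name in sorted(set(names) - covered):
        # Joins an existing cluster if the name is already a canonical form;
        # otherwise starts a new single-element cluster.
        by_canonical.setdefault(name, []).append(name)
    return [{"canonical": k, "aliases": v} for k, v in by_canonical.items()]


# Illustrative resolver response that left out "Michael Collins".
sample_people = ["Buzz Aldrin", "Edwin Aldrin", "Michael Collins"]
sample_clusters = [{"canonical": "Buzz Aldrin", "aliases": ["Buzz Aldrin", "Edwin Aldrin"]}]

completed = add_missing_singletons(sample_people, sample_clusters)
print([c["canonical"] for c in completed])  # ['Buzz Aldrin', 'Michael Collins']
```

Patching the cluster list rather than the alias map means both alias_to_canonical and canonical_info pick up the recovered names.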

alias_to_canonical = {}  # surface form -> canonical name
canonical_info = {}  # canonical name -> type and aliases

for etype in ENTITY_TYPES:
    entities_of_type = [e for e in raw_entities if e["type"] == etype]
    if not entities_of_type:
        continue
    try:
        clusters = resolve(etype, entities_of_type)
    except anthropic.APIError as e:
        print(f"Resolve failed for {etype}: {e}; treating each name as its own cluster")
        clusters = [
            Cluster(canonical=n, aliases=[n]) for n in {x["name"] for x in entities_of_type}
        ]
    for cluster in clusters:
        canonical_info[cluster.canonical] = {"type": etype, "aliases": cluster.aliases}
        for alias in cluster.aliases:
            alias_to_canonical[alias] = cluster.canonical

before = len({e["name"] for e in raw_entities})
after = len(canonical_info)
print(f"Entity resolution: {before} unique names → {after} canonical entities\n")

for canonical, info in sorted(canonical_info.items()):
    aliases = [a for a in info["aliases"] if a != canonical]
    alias_str = f"  (also: {', '.join(aliases)})" if aliases else ""
    print(f"{info['type']:<14} {canonical}{alias_str}")

Entity resolution: 23 unique names → 21 canonical entities

EVENT          Apollo 11
EVENT          Apollo program  (also: Apollo)
EVENT          Artemis
PERSON         Buzz Aldrin  (also: Edwin Aldrin)
LOCATION       Cape Canaveral Space Force Station
PERSON         Dwight D. Eisenhower
EVENT          Gemini 12
PERSON         John F. Kennedy
ORGANIZATION   John F. Kennedy Space Center
LOCATION       Kennedy Space Center Launch Complex 39
ARTIFACT       Lunar Module Eagle
LOCATION       Merritt Island
PERSON         Michael Collins
LOCATION       Moon
ORGANIZATION   NASA
PERSON         Neil Armstrong
EVENT          Project Gemini
EVENT          Project Mercury
ARTIFACT       Saturn V
ARTIFACT       Skylab
EVENT          Space Shuttle
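
One more thing to spot-check: "Skylab" was extracted as both an EVENT and an ARTIFACT, but both maps are keyed by name alone, so the type processed last (ARTIFACT) overwrote the other. A minimal sketch for surfacing such collisions follows; the helper name cross_type_names and the sample rows are assumptions.

```python
from collections import defaultdict


def cross_type_names(entities: list[dict]) -> dict[str, list[str]]:
    """Hypothetical helper: names that were assigned more than one type."""
    types_by_name = defaultdict(set)
    for entity in entities:
        types_by_name[entity["name"]].add(entity["type"])
    return {n: sorted(t) for n, t in types_by_name.items() if len(t) > 1}


# Small illustrative subset shaped like raw_entities.
sample_entities = [
    {"name": "Skylab", "type": "EVENT"},
    {"name": "Skylab", "type": "ARTIFACT"},
    {"name": "NASA", "type": "ORGANIZATION"},
    {"name": "NASA", "type": "ORGANIZATION"},
]
print(cross_type_names(sample_entities))  # {'Skylab': ['ARTIFACT', 'EVENT']}
```

Whether to merge or split depends on the domain. If the Skylab program and the Skylab station should be separate nodes, keying the maps by (name, type) is one option.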

Assembling the graph

With a clean alias map, we rewrite every relation endpoint to its canonical form and load the result into NetworkX. We use a MultiDiGraph because two entities can be connected by several distinct predicates ("launched from" and "operated by"), and direction matters ("Armstrong commanded Apollo 11" is not the same edge as "Apollo 11 commanded Armstrong").

Each node carries its type, the first description extracted for it, the set of documents that mention it, and a mention count. Each edge carries its predicate and source document.
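
To see why parallel edges matter, this minimal sketch models both storage choices with plain dicts rather than NetworkX: one slot per node pair (roughly what a DiGraph does with edge attributes) versus a list per pair (roughly what a MultiDiGraph does). The variable names are assumptions.

```python
from collections import defaultdict

# Two distinct predicates between the same ordered pair of nodes.
sample_edges = [
    ("Michael Collins", "crewed", "Apollo 11"),
    ("Michael Collins", "part of", "Apollo 11"),
]

one_per_pair = {}  # stand-in for a simple directed graph
many_per_pair = defaultdict(list)  # stand-in for a directed multigraph
for source, predicate, target in sample_edges:
    one_per_pair[(source, target)] = predicate  # overwrites the earlier predicate
    many_per_pair[(source, target)].append(predicate)  # keeps every predicate

pair = ("Michael Collins", "Apollo 11")
print(one_per_pair[pair])  # part of
print(many_per_pair[pair])  # ['crewed', 'part of']
```

The keys are ordered tuples, so the reversed pair is a different key and direction is preserved.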

G = nx.MultiDiGraph()

# Nodes: one per canonical entity; names the resolver omitted are skipped.
for e in raw_entities:
    canonical = alias_to_canonical.get(e["name"])
    if canonical is None:
        continue
    if canonical not in G:
        G.add_node(
            canonical,
            type=canonical_info[canonical]["type"],
            description=e["description"],
            source_docs=[],
            mentions=0,
        )
    G.nodes[canonical]["source_docs"].append(e["source_doc"])
    G.nodes[canonical]["mentions"] += 1

# Edges: drop unknown endpoints and self-loops.
for r in raw_relations:
    src = alias_to_canonical.get(r["source"])
    tgt = alias_to_canonical.get(r["target"])
    if src and tgt and src != tgt:
        G.add_edge(src, tgt, predicate=r["predicate"], source_doc=r["source_doc"])

# Deduplicate each node's document list.
for n in G.nodes:
    G.nodes[n]["source_docs"] = sorted(set(G.nodes[n]["source_docs"]))

print(f"Graph: {G.number_of_nodes()} nodes, {G.number_of_edges()} edges")
print(f"Connected components: {nx.number_weakly_connected_components(G)}")
print("\nMost connected entities:")
for node, deg in sorted(G.degree(), key=lambda x: -x[1])[:5]:
    print(f"  {node:<35} degree {deg:>2}  ({G.nodes[node]['type']})")

Graph: 21 nodes, 44 edges
Connected components: 1

Most connected entities:
  Apollo 11                           degree 12  (EVENT)
  Apollo program                      degree 11  (EVENT)
  John F. Kennedy Space Center        degree  9  (ORGANIZATION)
  Moon                                degree  7  (LOCATION)
  NASA                                degree  6  (ORGANIZATION)

COLOR = {
    "PERSON": "#4e79a7",
    "ORGANIZATION": "#f28e2c",
    "LOCATION": "#76b7b2",
    "EVENT": "#e15759",
    "ARTIFACT": "#af7aa1",
}

plt.figure(figsize=(14, 10))
pos = nx.spring_layout(G, k=1.5, seed=42)
node_colors = [COLOR[G.nodes[n]["type"]] for n in G.nodes]
node_sizes = [300 + 200 * G.degree(n) for n in G.nodes]

nx.draw_networkx_nodes(G, pos, node_color=node_colors, node_size=node_sizes, alpha=0.9)
nx.draw_networkx_labels(G, pos, font_size=8)
nx.draw_networkx_edges(G, pos, alpha=0.3, arrows=True, arrowsize=10)

handles = [
    plt.Line2D([0], [0], marker="o", color="w", markerfacecolor=c, markersize=10, label=t)
    for t, c in COLOR.items()
    if any(G.nodes[n]["type"] == t for n in G.nodes)
]
plt.legend(handles=handles, loc="upper left")
plt.title("Apollo Program Knowledge Graph")
plt.axis("off")
plt.tight_layout()
plt.show()

[Figure: Apollo Program Knowledge Graph]

Node size scales with degree — the hubs are the entities that tie the corpus together. Color encodes type: if your graph is mostly one color, your corpus is narrow; a good mix means the extractor is finding the full cast of people, places, and things. A single connected component means entity resolution did its job — fragmented islands would indicate variants that should have merged but didn't.
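
A minimal sketch of how the component count reacts to resolution, using a small union-find instead of NetworkX. The helper name count_components, the two edges, and the alias maps are assumptions for illustration.

```python
def count_components(edges: list[tuple[str, str]], alias: dict[str, str]) -> int:
    """Hypothetical helper: weakly connected components after alias rewriting."""
    parent: dict[str, str] = {}

    def find(x: str) -> str:
        parent.setdefault(x, x)
        while parent[x] != x:
            x = parent[x]
        return x

    for source, target in edges:
        # Direction is ignored: union the roots of both canonical endpoints.
        root_s = find(alias.get(source, source))
        root_t = find(alias.get(target, target))
        parent[root_s] = root_t
    return len({find(x) for x in list(parent)})


demo_edges = [("NASA", "Apollo program"), ("Launch Complex 39", "Apollo")]

print(count_components(demo_edges, {}))  # 2: unresolved
print(count_components(demo_edges, {"Apollo": "Apollo program"}))  # 1: correct merge
print(count_components(demo_edges, {"Apollo": "NASA"}))  # 1: wrong merge
```

The correct merge and the wrong merge both yield one component, so the count helps catch under-merging but says nothing about over-merging.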

Entity summarization

Each node currently carries only the one-line description from whichever document mentioned it first. For the hub nodes — the ones that show up in many documents — we can do much better: pool every mention, add the graph neighborhood as context, and have Claude synthesize a proper profile.

This is the step that turns a graph of labels into a graph of knowledge. The summaries become the node content you surface in search results or feed to downstream QA.

class TimeRange(BaseModel):
    start: str  # YYYY or YYYY-MM, or "unknown"
    end: str  # YYYY or YYYY-MM, "ongoing", or "unknown"


class EntityProfile(BaseModel):
    summary: str
    key_facts: list[str]
    time_range: TimeRange


SUMMARIZE_PROMPT = """Generate a knowledge-graph profile for this entity.
Entity: {name} ({etype})
Source excerpts mentioning this entity:
{excerpts}
Known relations in the graph:
{relations}
Write a 2-3 paragraph factual summary synthesized from the excerpts, resolving any contradictions by preferring the most specific claim. Include 3-5 atomic key facts, each traceable to the sources. For the time range, use YYYY or YYYY-MM format, or "unknown"/"ongoing" where appropriate. Do not invent facts not supported by the excerpts."""


def summarize_entity(name: str) -> EntityProfile:
    # Reads module-level G and documents built earlier in the notebook.
    docs_with_entity = G.nodes[name]["source_docs"]
    excerpts = "\n\n".join(
        f"[{d['title']}]\n{d['text']}" for d in documents if d["title"] in docs_with_entity
    )
    # Outgoing edges first, then incoming edges.
    relations = (
        "\n".join(
            f"- {name} --{d['predicate']}--> {tgt}" for _, tgt, d in G.out_edges(name, data=True)
        )
        + "\n"
        + "\n".join(
            f"- {src} --{d['predicate']}--> {name}" for src, _, d in G.in_edges(name, data=True)
        )
    )
    response = client.messages.parse(
        model=SYNTHESIS_MODEL,
        max_tokens=4096,
        messages=[
            {
                "role": "user",
                "content": SUMMARIZE_PROMPT.format(
                    name=name, etype=G.nodes[name]["type"], excerpts=excerpts, relations=relations
                ),
            }
        ],
        output_format=EntityProfile,
    )
    return response.parsed_output


# Profile the three highest-degree nodes.
hub_nodes = [n for n, _ in sorted(G.degree(), key=lambda x: -x[1])[:3]]
for node in hub_nodes:
    profile = summarize_entity(node)
    G.nodes[node]["profile"] = profile.model_dump()
    print(f"═══ {node} ═══")
    print(profile.summary)
    print(f"\nTime range: {profile.time_range.start} – {profile.time_range.end}")
    print("Key facts:")
    for fact in profile.key_facts:
        print(f"  • {fact}")
    print()

═══ Apollo 11 ═══
Apollo 11 was the American spaceflight that first landed humans on the Moon. It was the fifth crewed mission of NASA's Apollo program, conducted by NASA, and took place in 1969. The Lunar Module Eagle was part of the mission. The crew was Commander Neil Armstrong, Command Module Pilot Michael Collins, and Lunar Module Pilot Edwin Buzz Aldrin. All three were on their second and final spaceflight. Armstrong became the first person to walk on the Moon, and Aldrin was the second. Aldrin had earlier made three spacewalks on NASA's 1966 Gemini 12 mission. Armstrong died in 2012 and Collins in 2021, which leaves Aldrin as the last surviving Apollo 11 crew member and the oldest living astronaut.

Time range: 1969 – 1969
Key facts:
  • Apollo 11 was the first spaceflight to land humans on the Moon.
  • Apollo 11 was the fifth crewed mission of NASA's Apollo program.
  • The crew was Neil Armstrong (Commander), Michael Collins (Command Module Pilot) and Buzz Aldrin (Lunar Module Pilot), each on their second and final spaceflight.
  • Neil Armstrong, commander of Apollo 11, became the first person to walk on the Moon, followed by Buzz Aldrin as the second.
  • Aldrin is the last surviving Apollo 11 crew member following the deaths of Armstrong in 2012 and Collins in 2021.

═══ Apollo program ═══
The Apollo program, also known as Project Apollo, was the United States human spaceflight program led by NASA. It landed the first humans on the Moon in 1969. It was conceived in 1960 during the Eisenhower presidency, while Project Mercury was under way, and was executed after Project Gemini. It was later dedicated to President John F. Kennedy's goal, stated in his May 25, 1961 address to Congress, of landing a man on the Moon and returning him safely to the Earth before the decade was out.

Apollo 11 was the first mission to land humans on the Moon and the fifth crewed mission of the program. Its crew was Neil Armstrong, Michael Collins and Edwin "Buzz" Aldrin. The Saturn V, a three-stage, liquid-fueled, human-rated super heavy-lift rocket, was developed under the program for lunar exploration. Nine of the thirteen Saturn V launches sent 24 astronauts toward the Moon, from Apollo 8 to Apollo 17.

Launch operations for Apollo were carried out from Kennedy Space Center Launch Complex 39 and managed by the Kennedy Space Center on Merritt Island, Florida. The sources do not state an exact end date for the program.

Time range: 1960 – unknown
Key facts:
  • The Apollo program was the U.S. human spaceflight program led by NASA, and it landed the first humans on the Moon in 1969.
  • The program was conceived in 1960 during the Eisenhower presidency and executed after Project Gemini.
  • Apollo 11, crewed by Neil Armstrong, Michael Collins and Buzz Aldrin, was the fifth crewed Apollo mission and the first to land humans on the Moon.
  • The Saturn V rocket was developed under the Apollo program, and nine of its thirteen launches carried 24 astronauts toward the Moon from Apollo 8 to Apollo 17.
  • Apollo launch operations were carried out from Kennedy Space Center Launch Complex 39 and managed by the Kennedy Space Center.

═══ John F. Kennedy Space Center ═══
The John F. Kennedy Space Center (KSC) is one of the ten field centers of NASA. It is located on Merritt Island, on the east coast of Florida. Since 1968, KSC has served as NASA's primary launch center for American spaceflight, research, and technology.

Launch operations for the Apollo, Skylab, Space Shuttle, and Artemis programs were carried out from Kennedy Space Center Launch Complex 39 and managed by KSC. Launch Complex 39 is part of the center.

KSC is adjacent to Cape Canaveral Space Force Station (CCSFS). The management of the two entities works closely together, shares resources, and operates facilities on each other's property.

Time range: 1968 – ongoing
Key facts:
  • The John F. Kennedy Space Center is one of the ten field centers of NASA.
  • KSC is located on Merritt Island, Florida, on the east coast of the state.
  • Since 1968, KSC has been NASA's primary launch center of American spaceflight, research, and technology.
  • Launch operations for the Apollo, Skylab, Space Shuttle, and Artemis programs were carried out from Launch Complex 39 and managed by KSC.
  • KSC is adjacent to Cape Canaveral Space Force Station; the two share resources and operate facilities on each other's property.

Querying the graph

The payoff of building a knowledge graph is multi-hop reasoning: answering questions that require chaining facts that never co-occur in a single document. "Which locations are connected to people who flew on Apollo 11?" needs the extractor to have found person→mission edges in one document and person→location edges in another, then the resolver to have unified the person nodes so those edges actually meet.
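
The dependency on resolution can be sketched with two triples. We assume, for illustration, that the mission edge and the location edge came from different documents and used different names for the same person; the helper name crew_locations is hypothetical.

```python
def crew_locations(
    triples: list[tuple[str, str, str]],
    types: dict[str, str],
    mission: str,
    alias: dict[str, str],
) -> set[tuple[str, str, str]]:
    """Hypothetical helper: person -> location edges for people tied to a mission."""
    resolved = [(alias.get(s, s), p, alias.get(t, t)) for s, p, t in triples]
    crew = {s for s, _, t in resolved if t == mission and types.get(s) == "PERSON"}
    return {(s, p, t) for s, p, t in resolved if s in crew and types.get(t) == "LOCATION"}


demo_facts = [
    ("Edwin Aldrin", "crewed", "Apollo 11"),  # assumed: document A
    ("Buzz Aldrin", "walked on", "Moon"),  # assumed: document B
]
demo_types = {
    "Edwin Aldrin": "PERSON",
    "Buzz Aldrin": "PERSON",
    "Apollo 11": "EVENT",
    "Moon": "LOCATION",
}

unresolved = crew_locations(demo_facts, demo_types, "Apollo 11", {})
unified = crew_locations(demo_facts, demo_types, "Apollo 11", {"Edwin Aldrin": "Buzz Aldrin"})
print(unresolved)  # set()
print(unified)  # {('Buzz Aldrin', 'walked on', 'Moon')}
```

Both facts were extracted correctly in each case; only the unified node lets the two hops connect.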

We serialize a relevant subgraph as triples and let Claude reason over it. For comparison, we first ask the same question with no graph context.

def serialize_subgraph(center: str, hops: int = 2) -> str:
    # Breadth-first expansion that follows edges in both directions.
    nodes = {center}
    frontier = {center}
    for _ in range(hops):
        nxt = set()
        for n in frontier:
            nxt |= set(G.successors(n)) | set(G.predecessors(n))
        frontier = nxt - nodes
        nodes |= frontier
    sub = G.subgraph(nodes)
    lines = [f"({s}) --[{d['predicate']}]--> ({t})" for s, t, d in sub.edges(data=True)]
    return "\n".join(sorted(set(lines)))


def ask(question: str, graph_context: str | None = None) -> str:
    if graph_context is not None:
        prompt = f"""Answer using only the knowledge graph below. Cite the specific edges that support your answer.
<graph>
{graph_context}
</graph>
Question: {question}"""
    else:
        prompt = question
    response = client.messages.create(
        model=SYNTHESIS_MODEL,
        max_tokens=4096,  # leaves room for adaptive thinking before the answer
        messages=[{"role": "user", "content": prompt}],
    )
    text_block = next((b for b in response.content if b.type == "text"), None)
    if text_block is None:
        raise ValueError(f"No text block in response (stop_reason={response.stop_reason})")
    return text_block.text


# First node whose name contains "Apollo", falling back to the top hub.
center = next((n for n in G.nodes if "Apollo" in n), hub_nodes[0])
print(f"Querying 2-hop neighborhood of: {center}\n")
subgraph = serialize_subgraph(center, hops=2)

question = "Which locations are connected to people who were part of Apollo 11, and how?"
print("WITHOUT graph context:")
print(ask(question))
print("\n" + "─" * 60 + "\n")
print("WITH graph context:")
print(ask(question, subgraph))

Querying 2-hop neighborhood of: Apollo program

WITHOUT graph context:
# Locations linked to Apollo 11 people

I've grouped these by connection type, focusing mainly on the three crew members, with a few others at the end.

## Birthplaces and hometowns
- **Wapakoneta, Ohio**: Neil Armstrong's hometown, now home to the Armstrong Air & Space Museum.
- **Glen Ridge and Montclair, New Jersey**: Buzz Aldrin was born in Glen Ridge and attended Montclair High School.
- **Rome, Italy**: Michael Collins was born here, where his father was a U.S. Army officer.

## Education and military training
- **Purdue University (Indiana)**: Armstrong studied aeronautical engineering here.
- **U.S. Military Academy, West Point (New York)**: Both Aldrin and Collins graduated from here.
- **MIT (Massachusetts)**: Aldrin earned his doctorate in astronautics, with a thesis on orbital rendezvous.
- **Korea**: Armstrong flew Navy combat missions, and Aldrin flew Air Force combat missions.

## Careers before and after Apollo
- **Edwards Air Force Base / NASA Flight Research Center (California)**: Armstrong was a research test pilot here, and Collins attended the test pilot school.
- **Lewis Research Center (Cleveland, Ohio)**: Armstrong's early NASA work.
- **Washington, D.C.**: Collins became the director of the National Air and Space Museum.
- **University of Cincinnati**: Armstrong taught aerospace engineering here after leaving NASA.

## Mission sites
- **Kennedy Space Center, Launch Complex 39A (Florida)**: The launch site on July 16, 1969.
- **Tranquility Base (Sea of Tranquility, Moon)**: Armstrong and Aldrin's landing site.
- **Johnson Space Center / Mission Control (Houston)**: The flight controllers' base, including Flight Director Gene Kranz and capsule communicator Charlie Duke.
- **Tracking stations**: Goldstone (California), Honeysuckle Creek and Parkes Observatory (Australia). Parkes and Honeysuckle Creek were crucial for relaying the moonwalk TV broadcast.
- **Pacific Ocean, southwest of Hawaii**: The splashdown site, where the USS *Hornet* recovered the crew.
- **Honolulu and Houston**: The crew was quarantined, first in a mobile unit aboard the *Hornet* and then at the Lunar Receiving Laboratory.

## Later life and death
- **Armstrong** lived near Lebanon, Ohio, and died in Cincinnati in 2012. He was buried at sea in the Philippine Sea.
- **Collins** retired in Florida (Naples and Marco Island area), died in 2021, and is buried at Arlington National Cemetery.
- **Aldrin** has lived in California and Florida, and remains an advocate for Mars exploration.

If you're interested in a particular person or type of place (for example mission control staff, or a travel itinerary of museums and sites), I can go deeper.

────────────────────────────────────────────────────────────

WITH graph context:
**The Moon is the only location directly linked to Apollo 11 people in the graph.**

**Direct connections**
- Buzz Aldrin: `(Buzz Aldrin) --[walked on]--> (Moon)`. He is tied to Apollo 11 by `(Buzz Aldrin) --[crewed]--> (Apollo 11)` and `--[part of]--> (Apollo 11)`.
- Neil Armstrong: `(Neil Armstrong) --[walked on]--> (Moon)`. He is tied to Apollo 11 by `(Neil Armstrong) --[commanded]--> (Apollo 11)`. The graph has no explicit "part of" edge for him, but commanding the mission implies he was part of it.

**Indirect connections**
- Michael Collins: `(Michael Collins) --[crewed]--> (Apollo 11)` and `--[part of]--> (Apollo 11)`. The graph has no edge linking him directly to a location. He connects to the Moon only through the mission: `(Apollo 11) --[landed on]--> (Moon)`.
- Through the Apollo program, the crew is also loosely connected to Kennedy Space Center and its site. The chain is `(Apollo 11) --[part of]--> (Apollo program)`, then `(John F. Kennedy Space Center) --[managed launch operations for]--> (Apollo program)` and `(Kennedy Space Center Launch Complex 39) --[launched]--> (Apollo program)`. From there, `(John F. Kennedy Space Center) --[located on]--> (Merritt Island)` and `--[adjacent to]--> (Cape Canaveral Space Force Station)`. These links run through the program, not through the people themselves.

**Not locations:** Aldrin also `--[piloted]--> (Lunar Module Eagle)`, which is `--[part of]--> (Apollo 11)`, and `--[piloted]--> (Gemini 12)`. These are spacecraft and missions, not places.

The ungrounded answer draws on Claude's pretraining and may be correct — Apollo 11 is famous. But the grounded answer is traceable: every claim cites an edge we extracted from a specific document. On a private corpus where Claude has no prior knowledge, only the grounded answer works at all.
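
Because citations reuse the serialization format, they can be checked mechanically. This minimal sketch flags cited edges that are not in the context; the helper name unsupported_citations and the sample answer are assumptions, and the pattern assumes entity names contain no parentheses.

```python
import re

# Matches "(source) --[predicate]--> (target)"; assumes no parentheses in names.
EDGE_PATTERN = re.compile(r"\(([^()]+)\) --\[([^\]]+)\]--> \(([^()]+)\)")


def unsupported_citations(answer: str, graph_context: str) -> list[tuple[str, str, str]]:
    """Hypothetical helper: cited edges that do not appear in the graph context."""
    known = set(EDGE_PATTERN.findall(graph_context))
    return [edge for edge in EDGE_PATTERN.findall(answer) if edge not in known]


demo_context = "(Buzz Aldrin) --[walked on]--> (Moon)\n(Apollo 11) --[landed on]--> (Moon)"
# Invented answer with one real citation and one unsupported citation.
demo_answer = (
    "See `(Buzz Aldrin) --[walked on]--> (Moon)` and "
    "`(Michael Collins) --[walked on]--> (Moon)`."
)
print(unsupported_citations(demo_answer, demo_context))
# [('Michael Collins', 'walked on', 'Moon')]
```

Abbreviated citations that omit the source node, such as `--[part of]--> (Apollo 11)` in the answer above, are not matched; asking for full triples in the prompt would close that gap.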

Evaluation

We measure knowledge graph quality with precision and recall against a gold set. We ship a small hand-labeled set in data/sample_triples.json covering two of the articles, plus data/alias_map.json, which normalizes surface-form variants to the gold names so that "the Moon" and "Moon" count as the same hit.
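
As a reference for reading the scores, here are the standard definitions, writing $\hat{E}$ for the normalized predicted names and $E$ for the normalized gold names (symbols chosen for this sketch). The worked line uses the Apollo 11 article and infers its counts from this run's output: 7 extracted entities, all correct, and 4 gold entities missed, which implies $|E| = 11$.

$$
P = \frac{|\hat{E} \cap E|}{|\hat{E}|}, \qquad
R = \frac{|\hat{E} \cap E|}{|E|}, \qquad
F_1 = \frac{2PR}{P + R}
$$

$$
P = \frac{7}{7} = 1.00, \qquad
R = \frac{7}{11} \approx 0.64, \qquad
F_1 = \frac{2 \cdot 1 \cdot \frac{7}{11}}{1 + \frac{7}{11}} = \frac{14}{18} \approx 0.78
$$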

The check below scores two things side by side: the raw extractor output, and the same entities after passing through alias_to_canonical from the resolution step. When the resolver maps a variant to a canonical form that the alias map knows (or that matches gold verbatim), resolved recall can climb. When it picks a verbose form the alias map doesn't cover, say "Neil Alden Armstrong", resolved recall can drop, because a name that matched gold before resolution no longer matches afterward. That's a scoring artifact, not a resolver bug. The fix is to extend alias_map.json whenever you see a canonical form the scorer doesn't recognize.
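
The artifact is easy to reproduce in isolation. In this minimal sketch the two-name gold list, the alias entry, and the helper name entity_recall are assumptions, not the contents of the shipped data files.

```python
def entity_recall(predicted: list[str], gold_names: list[str], aliases: dict[str, str]) -> float:
    """Hypothetical helper: recall after lowercasing and alias lookup."""

    def normalize(name: str) -> str:
        lower = name.lower().strip()
        return aliases.get(lower, lower)

    predicted_set = {normalize(n) for n in predicted}
    gold_set = {normalize(n) for n in gold_names}
    return len(predicted_set & gold_set) / len(gold_set)


demo_gold = ["Neil Armstrong", "NASA"]  # assumed gold names
demo_raw = ["Neil Armstrong", "NASA"]
demo_resolved = ["Neil Alden Armstrong", "NASA"]  # verbose canonical form
extended = {"neil alden armstrong": "neil armstrong"}  # assumed alias entry

print(entity_recall(demo_raw, demo_gold, {}))  # 1.0
print(entity_recall(demo_resolved, demo_gold, {}))  # 0.5
print(entity_recall(demo_resolved, demo_gold, extended))  # 1.0
```

The graph is equally correct in all three cases; only the scorer's vocabulary changed.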

The notebook cell below scores entities only. The standalone script also scores relations, matching on (source, target) pairs and ignoring predicate wording, so its relation recall is an upper bound: a wrong predicate between the right two entities still counts as a hit. Run the script from the repo root:

uv run python capabilities/knowledge_graph/evaluation/eval_extraction.py

# Expects the kernel launched from this notebook's directory
# (capabilities/knowledge_graph/). Falls back to repo root.
data_dir = Path("data")
if not data_dir.exists():
    data_dir = Path("capabilities/knowledge_graph/data")

with open(data_dir / "sample_triples.json", encoding="utf-8") as f:
    gold = json.load(f)
with open(data_dir / "alias_map.json", encoding="utf-8") as f:
    ALIASES = json.load(f)


def norm(name: str) -> str:
    lower = name.lower().strip()
    return ALIASES.get(lower, lower)


def prf(predicted: set, gold: set) -> tuple[float, float, float]:
    tp = len(predicted & gold)
    p = tp / len(predicted) if predicted else 0.0
    r = tp / len(gold) if gold else 0.0
    f1 = 2 * p * r / (p + r) if (p + r) else 0.0
    return p, r, f1


print("Raw extraction vs resolved-graph recall against gold:\n")
for doc_title, labels in gold.items():
    gold_names = {norm(e["name"]) for e in labels["entities"]}
    raw = {norm(e["name"]) for e in raw_entities if e["source_doc"] == doc_title}
    rp, rr, rf = prf(raw, gold_names)
    resolved = {
        norm(alias_to_canonical.get(e["name"], e["name"]))
        for e in raw_entities
        if e["source_doc"] == doc_title
    }
    _, resolved_r, _ = prf(resolved, gold_names)
    print(f"{doc_title:<20}  raw F1={rf:.2f} (P={rp:.2f} R={rr:.2f})  resolved R={resolved_r:.2f}")
    missed = gold_names - resolved
    if missed:
        print(f"  still missed after resolution: {', '.join(sorted(missed))}")

Raw extraction vs resolved-graph recall against gold:

Apollo 11             raw F1=0.78 (P=1.00 R=0.64)  resolved R=0.64
  still missed after resolution: columbia, kennedy space center, lunar module eagle, saturn v
Neil Armstrong        raw F1=0.55 (P=1.00 R=0.38)  resolved R=0.38
  still missed after resolution: gemini 8, korean war, nasa, purdue university, united states navy
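
To see why ignoring predicates gives an upper bound on relation recall, this minimal sketch scores the same predictions both ways. It is not the code in eval_extraction.py; the helper name relation_recall and the triples are assumptions.

```python
Triple = tuple[str, str, str]


def relation_recall(predicted: list[Triple], gold_triples: list[Triple], strict: bool) -> float:
    """Hypothetical helper: fraction of gold triples matched by some prediction."""

    def key(triple: Triple) -> tuple[str, ...]:
        source, predicate, target = triple
        return (source, predicate, target) if strict else (source, target)

    predicted_keys = {key(t) for t in predicted}
    return sum(key(t) in predicted_keys for t in gold_triples) / len(gold_triples)


demo_gold_triples = [
    ("neil armstrong", "commanded", "apollo 11"),
    ("apollo 11", "landed on", "moon"),
]
demo_predicted = [
    ("neil armstrong", "trained for", "apollo 11"),  # right pair, different relation
    ("apollo 11", "landed on", "moon"),
]

print(relation_recall(demo_predicted, demo_gold_triples, strict=False))  # 1.0
print(relation_recall(demo_predicted, demo_gold_triples, strict=True))  # 0.5
```

Strict matching errs in the other direction, since a synonym such as "led" for "commanded" counts as a miss, so the two numbers roughly bracket the true recall.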

Scaling up

This notebook processed six documents in memory. Production knowledge graphs are built from thousands. A few notes on scaling:

Extraction cost. Haiku is cheap enough to run on large corpora, but prompt caching cuts costs further when your extraction schema and instructions stay fixed — cache the system prompt and schema, pay full price only for the document text. The Message Batches API gives 50% off for jobs that can wait up to 24 hours.
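
A minimal sketch of request parameters laid out for caching and batching, built as plain dicts without calling the API. The helper name build_params, the instruction text, and the custom_id scheme are assumptions, and the structured-output setting is left out; check the current API documentation for how to pass a schema in batch requests.

```python
def build_params(instructions: str, doc_text: str, model: str) -> dict:
    """Hypothetical helper: fixed, cacheable prefix first, variable text last."""
    return {
        "model": model,
        "max_tokens": 4096,
        "system": [
            {
                "type": "text",
                "text": instructions,
                "cache_control": {"type": "ephemeral"},  # end of the cached prefix
            }
        ],
        "messages": [{"role": "user", "content": f"<document>\n{doc_text}\n</document>"}],
    }


# Placeholder instructions; a real prefix must be long enough to be cached.
INSTRUCTIONS = "Extract a knowledge graph from the document the user provides."
demo_docs = ["First document text.", "Second document text."]

batch_requests = [
    {"custom_id": f"doc-{i}", "params": build_params(INSTRUCTIONS, text, "claude-haiku-5-5")}
    for i, text in enumerate(demo_docs)
]
print([r["custom_id"] for r in batch_requests])  # ['doc-0', 'doc-1']
```

A list in this shape is what client.messages.batches.create(requests=batch_requests) expects. Batch results are not guaranteed to arrive in order, so custom_id is how each result is matched back to its document.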

Entity resolution at scale. Feeding ten thousand PERSON entities to Claude in one prompt doesn't work. Block first: group candidates by cheap signals (same last name, overlapping tokens, embedding similarity) so Claude only arbitrates within small blocks. The resolution prompt above works unchanged on blocks of 50–100.
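
A minimal sketch of blocking on one of those signals, the last name. The helper name block_by_last_token and the sample names are assumptions, and treating the final token as the surname is a simplification that fails for suffixes like "Jr." and for family-name-first conventions.

```python
from collections import defaultdict


def block_by_last_token(names: list[str], max_size: int = 100) -> list[list[str]]:
    """Hypothetical helper: group names by final token, capping block size."""
    groups = defaultdict(list)
    for name in sorted(set(names)):
        groups[name.split()[-1].lower()].append(name)  # assumes last token = surname
    blocks = []
    for members in groups.values():
        # Split oversized groups; matches across the split can be missed.
        for i in range(0, len(members), max_size):
            blocks.append(members[i : i + max_size])
    return blocks


demo_names = ["Buzz Aldrin", "Edwin Aldrin", "Neil Armstrong", "Armstrong", "Michael Collins"]
blocks = block_by_last_token(demo_names)
needs_resolution = [b for b in blocks if len(b) > 1]  # singletons skip the model call
print(needs_resolution)
# [['Armstrong', 'Neil Armstrong'], ['Buzz Aldrin', 'Edwin Aldrin']]
```

Names that land in different blocks are never compared, so combining several signals trades more model calls for fewer missed merges.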

Incremental updates. When a new document arrives, extract its entities, resolve them against the existing canonical set (not against each other), and add only the new edges. Re-summarize an entity only when its source-document set changes materially.
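
The update flow can be sketched as follows. The function ingest, the state layout, and the match callback are hypothetical; match stands in for a Claude call that returns an existing canonical name or None, and edge provenance is omitted for brevity.

```python
from typing import Callable, Optional


def ingest(
    doc_id: str,
    names: list[str],
    triples: list[tuple[str, str, str]],
    state: dict,
    match: Callable[[str, set[str]], Optional[str]],
) -> set[str]:
    """Hypothetical helper: add one document, return nodes whose sources changed."""
    alias, node_docs, edges = state["alias"], state["node_docs"], state["edges"]
    existing = set(node_docs)  # resolve against the existing canonical set only
    for name in names:
        if name not in alias:
            alias[name] = match(name, existing) or name  # no match -> new node

    changed = set()
    for name in names:
        docs = node_docs.setdefault(alias[name], set())
        if doc_id not in docs:
            docs.add(doc_id)
            changed.add(alias[name])

    for source, predicate, target in triples:
        if source in alias and target in alias:
            edges.add((alias[source], predicate, alias[target]))  # set skips repeats
    return changed


def stub_match(name: str, existing: set[str]) -> Optional[str]:
    # Stand-in for the model's decision.
    candidate = {"Edwin Aldrin": "Buzz Aldrin"}.get(name)
    return candidate if candidate in existing else None


state = {
    "alias": {"Buzz Aldrin": "Buzz Aldrin"},
    "node_docs": {"Buzz Aldrin": {"doc-1"}},
    "edges": set(),
}
new_names = ["Edwin Aldrin", "Gemini 12"]
new_triples = [("Edwin Aldrin", "piloted", "Gemini 12")]
changed = ingest("doc-2", new_names, new_triples, state, stub_match)
print(sorted(changed))  # ['Buzz Aldrin', 'Gemini 12']
```

The returned set lists candidates for re-summarization; deciding what counts as a material change is a separate policy.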

Storage. NetworkX is fine to a few hundred thousand edges. Beyond that, the schema maps directly onto a property graph (Neo4j, Neptune) or three Postgres tables: entities(id, name, type, summary), relations(source_id, target_id, predicate), aliases(entity_id, alias). The extraction and resolution code doesn't change — only the persistence layer does.
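
A minimal sketch of the three-table layout and a two-hop query, using in-memory SQLite as a stand-in for Postgres so it runs anywhere. The column types, constraints, indexes, and the extra source_doc column (added to keep edge provenance) are assumptions.

```python
import sqlite3

conn = sqlite3.connect(":memory:")  # SQLite stands in for Postgres here
conn.executescript("""
CREATE TABLE entities (
    id INTEGER PRIMARY KEY, name TEXT NOT NULL, type TEXT NOT NULL, summary TEXT
);
CREATE TABLE relations (
    source_id INTEGER NOT NULL REFERENCES entities(id),
    target_id INTEGER NOT NULL REFERENCES entities(id),
    predicate TEXT NOT NULL,
    source_doc TEXT  -- assumed extra column for provenance
);
CREATE TABLE aliases (
    entity_id INTEGER NOT NULL REFERENCES entities(id), alias TEXT NOT NULL
);
CREATE INDEX idx_rel_source ON relations(source_id);
CREATE INDEX idx_rel_target ON relations(target_id);
""")

conn.executemany(
    "INSERT INTO entities (id, name, type) VALUES (?, ?, ?)",
    [(1, "Buzz Aldrin", "PERSON"), (2, "Apollo 11", "EVENT"), (3, "Moon", "LOCATION")],
)
conn.executemany(
    "INSERT INTO relations (source_id, target_id, predicate) VALUES (?, ?, ?)",
    [(1, 2, "crewed"), (1, 3, "walked on")],
)

# Each hop is one join through relations: mission <- person -> location.
rows = conn.execute(
    """
    SELECT DISTINCT person.name, r2.predicate, loc.name
    FROM entities AS mission
    JOIN relations AS r1 ON r1.target_id = mission.id
    JOIN entities AS person ON person.id = r1.source_id AND person.type = 'PERSON'
    JOIN relations AS r2 ON r2.source_id = person.id
    JOIN entities AS loc ON loc.id = r2.target_id AND loc.type = 'LOCATION'
    WHERE mission.name = ?
    """,
    ("Apollo 11",),
).fetchall()
print(rows)  # [('Buzz Aldrin', 'walked on', 'Moon')]
```

Fixed-depth questions map to joins like this one; variable-depth traversal needs a recursive common table expression or a graph database.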

Summary

You've built a complete knowledge graph pipeline with prompts in place of trained models:

  • Extraction: a single structured-output call per document replaced what used to be a trained NER model plus a trained relation classifier. A Pydantic schema and a short prompt stand in for labeled training data.
  • Resolution: Claude clustered surface forms using the extraction descriptions as context, catching cases like "Edwin Aldrin" → "Buzz Aldrin" that string similarity can't reliably distinguish from non-matches.
  • Summarization: hub nodes got rich profiles synthesized across every document that mentioned them, with structured time ranges and traceable key facts.
  • Querying: serialized subgraphs let Claude answer multi-hop questions with edge-level citations, grounding answers in the graph you built rather than in pretraining.

The evaluation harness in evaluation/ gives you a feedback loop: change the extraction prompt, rerun the scorer, and watch the F1 score move. Measuring each change this way is how you move from a demo toward a production system.
