Claude Cookbook

Retrieval augmented generation

Build and optimize RAG systems with Claude using summary indexing and reranking techniques.

Anthropic
@Anthropic
Published on July 2, 2024

Retrieval Augmented Generation

Claude excels at a wide range of tasks, but it may struggle with queries specific to your business context. Retrieval Augmented Generation (RAG) addresses this gap: it retrieves relevant passages from your internal knowledge bases or customer support documents and supplies them to Claude as context, which improves its ability to answer domain-specific questions. Enterprises are increasingly building RAG applications to improve workflows in customer support, Q&A over internal company documents, financial & legal analysis, and more.

In this guide, we'll demonstrate how to build and optimize a RAG system using the Claude Documentation as our knowledge base. We'll walk you through:

  1. Setting up a basic RAG system using an in-memory vector database and embeddings from Voyage AI.

  2. Building a robust evaluation suite. We'll go beyond 'vibes'-based evals and show you how to measure retrieval pipeline performance and end-to-end performance independently.

  3. Implementing advanced techniques to improve RAG, including summary indexing and re-ranking with Claude.

Through a series of targeted changes, we improved each of the following metrics over a basic RAG pipeline, with the largest gains in MRR and end-to-end accuracy (we'll explain what these metrics mean in a bit). These numbers come from the recorded run, which used Claude 3 Haiku for generation and Claude 3.5 Sonnet as the judge, so expect different absolute values when you re-run on current models.

  • Avg Precision: 0.43 --> 0.44
  • Avg Recall: 0.66 --> 0.69
  • Avg F1 Score: 0.52 --> 0.54
  • Avg Mean Reciprocal Rank (MRR): 0.74 --> 0.87
  • End-to-End Accuracy: 71% --> 81%

Note:

The evaluations in this cookbook are meant to mirror a production evaluation system, so they can take a while to run. Running them in full may also hit rate limits, depending on your usage tier. Consider skipping the full end-to-end eval if you're trying to conserve tokens.

Table of Contents

  1. Setup

  2. Level 1 - Basic RAG

  3. Building an Evaluation System

  4. Level 2 - Summary Indexing

  5. Level 3 - Summary Indexing and Re-Ranking

Setup

We'll need a few libraries, including:

  1. anthropic - to interact with Claude

  2. voyageai - to generate high-quality embeddings

  3. pandas, numpy, matplotlib, seaborn, and scikit-learn - for data manipulation and visualization

You'll also need API keys from Anthropic and Voyage AI.

## setup
%pip install anthropic
%pip install voyageai
%pip install pandas
%pip install numpy
%pip install matplotlib
%pip install seaborn
%pip install -U scikit-learn
%pip install tqdm

import os

os.environ["VOYAGE_API_KEY"] = "VOYAGE KEY HERE"
os.environ["ANTHROPIC_API_KEY"] = "ANTHROPIC KEY HERE"

import os

import anthropic

client = anthropic.Anthropic(
    # This is the default and can be omitted
    api_key=os.getenv("ANTHROPIC_API_KEY"),
)


def get_text(response):
    """Concatenate the text blocks of a response.

    Current models may return a leading thinking block, so don't index content[0].
    """
    return "".join(block.text for block in response.content if block.type == "text")
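
To see why get_text filters on block type, here is a minimal sketch that needs no API key. The fake_response object is a hypothetical stand-in that mimics only the content, type, and text attributes the helper reads; it is not the SDK's real response class.

```python
from types import SimpleNamespace


def get_text(response):
    # Keep only text blocks, in order, and join them.
    return "".join(block.text for block in response.content if block.type == "text")


# Hypothetical stand-in for an API response (assumption: not the real SDK type).
fake_response = SimpleNamespace(
    content=[
        SimpleNamespace(type="thinking", thinking="Let me work through this."),
        SimpleNamespace(type="text", text="Hello, "),
        SimpleNamespace(type="text", text="world."),
    ]
)

print(get_text(fake_response))  # Hello, world.
```

Here content[0] has no text attribute at all, so indexing the first block would raise an AttributeError.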

Initialize a Vector DB Class

In this example, we're using an in-memory vector DB, but for a production application, you may want to use a hosted solution.

import json
import os
import pickle

import numpy as np
import voyageai


class VectorDB:
    def __init__(self, name, api_key=None):
        if api_key is None:
            api_key = os.getenv("VOYAGE_API_KEY")
        self.client = voyageai.Client(api_key=api_key)
        self.name = name
        self.embeddings = []
        self.metadata = []
        self.query_cache = {}  # maps query text -> query embedding
        self.db_path = f"./data/{name}/vector_db.pkl"

    def load_data(self, data):
        if self.embeddings and self.metadata:
            print("Vector database is already loaded. Skipping data loading.")
            return
        if os.path.exists(self.db_path):
            print("Loading vector database from disk.")
            self.load_db()
            return

        # Embed each chunk together with its heading
        texts = [f"Heading: {item['chunk_heading']}\n\n Chunk Text:{item['text']}" for item in data]
        self._embed_and_store(texts, data)
        self.save_db()
        print("Vector database loaded and saved.")

    def _embed_and_store(self, texts, data):
        # Embed in batches, then flatten the batches into one list aligned with `data`
        batch_size = 128
        result = [
            self.client.embed(texts[i : i + batch_size], model="voyage-2").embeddings
            for i in range(0, len(texts), batch_size)
        ]
        self.embeddings = [embedding for batch in result for embedding in batch]
        self.metadata = data

    def search(self, query, k=5, similarity_threshold=0.75):
        if query in self.query_cache:
            query_embedding = self.query_cache[query]
        else:
            query_embedding = self.client.embed([query], model="voyage-2").embeddings[0]
            self.query_cache[query] = query_embedding

        if not self.embeddings:
            raise ValueError("No data loaded in the vector database.")

        # The dot product equals cosine similarity when embeddings are unit length
        similarities = np.dot(self.embeddings, query_embedding)
        top_indices = np.argsort(similarities)[::-1]

        # Keep at most k chunks that clear the similarity threshold
        top_examples = []
        for idx in top_indices:
            if similarities[idx] >= similarity_threshold:
                example = {
                    "metadata": self.metadata[idx],
                    "similarity": similarities[idx],
                }
                top_examples.append(example)
                if len(top_examples) >= k:
                    break

        # Persist the updated query cache
        self.save_db()
        return top_examples

    def save_db(self):
        data = {
            "embeddings": self.embeddings,
            "metadata": self.metadata,
            "query_cache": json.dumps(self.query_cache),
        }
        os.makedirs(os.path.dirname(self.db_path), exist_ok=True)
        with open(self.db_path, "wb") as file:
            pickle.dump(data, file)

    def load_db(self):
        if not os.path.exists(self.db_path):
            raise ValueError(
                "Vector database file not found. Use load_data to create a new database."
            )
        with open(self.db_path, "rb") as file:
            data = pickle.load(file)
        self.embeddings = data["embeddings"]
        self.metadata = data["metadata"]
        self.query_cache = json.loads(data["query_cache"])
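
The search method scores chunks with a raw dot product, which matches cosine similarity only if the vectors have unit length. The sketch below shows what changes when that assumption doesn't hold. The two-dimensional vectors and the helper names (dot, normalize, top_k) are hypothetical, for illustration only.

```python
import math


def dot(a, b):
    return sum(x * y for x, y in zip(a, b))


def normalize(v):
    # Scale the vector to unit length.
    norm = math.sqrt(dot(v, v))
    return [x / norm for x in v]


def top_k(query, docs, k, threshold):
    # Rank by dot product, drop scores below the threshold, keep at most k indices.
    scores = [dot(query, doc) for doc in docs]
    ranked = sorted(range(len(docs)), key=lambda i: scores[i], reverse=True)
    return [i for i in ranked if scores[i] >= threshold][:k]


# Hypothetical toy vectors, not real embeddings.
query = [1.0, 0.0]
docs = [[1.0, 0.0], [3.0, 4.0], [0.0, 2.0]]

raw = top_k(query, docs, k=3, threshold=0.75)
unit = top_k(normalize(query), [normalize(d) for d in docs], k=3, threshold=0.75)

print(raw)   # [1, 0]: the long vector wins on magnitude alone
print(unit)  # [0]: cosine scores are 1.0, 0.6, and 0.0
```

If you swap in a different embedding model, check whether it returns normalized vectors. Note too that the threshold can leave you with fewer than k results.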

Level 1 - Basic RAG

To get started, we'll set up a basic RAG pipeline using a bare-bones approach, often called 'Naive RAG'. A basic RAG pipeline includes the following 3 steps:

  1. Chunk documents by heading, so that each chunk contains only the content under one subheading

  2. Embed each chunk

  3. Use cosine similarity to retrieve the chunks most relevant to the query, and use them as context to answer it
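
The file data/anthropic_docs.json is loaded already chunked, so the chunking step isn't shown in this notebook. Below is a minimal sketch of one way to do it, assuming Markdown input. The output fields (chunk_heading, text, chunk_link) match what the rest of this notebook reads; the function name, the slug rule, and the example URL are hypothetical and may differ from how the dataset was actually built.

```python
import re

HEADING = re.compile(r"^#{1,6}\s+(.*\S)\s*$")


def chunk_by_heading(markdown, page_url):
    """Hypothetical helper: emit one chunk per Markdown heading."""
    chunks = []
    heading, lines = None, []

    def flush():
        # Skip text before the first heading and headings with no body.
        text = "\n".join(lines).strip()
        if heading is not None and text:
            # Assumed slug rule: lowercase, runs of other characters become hyphens.
            slug = re.sub(r"[^a-z0-9]+", "-", heading.lower()).strip("-")
            chunks.append(
                {"chunk_heading": heading, "text": text, "chunk_link": f"{page_url}#{slug}"}
            )

    for line in markdown.splitlines():
        match = HEADING.match(line)
        if match:
            flush()
            heading, lines = match.group(1), []
        else:
            lines.append(line)
    flush()
    return chunks


page = "# Setup\nInstall the SDK.\n## API keys\nExport your key."
chunks = chunk_by_heading(page, "https://example.com/page")  # placeholder URL
print([c["chunk_heading"] for c in chunks])  # ['Setup', 'API keys']
```

This sketch treats any line starting with '#' and a space as a heading, including comments inside code samples, so real documentation would likely need a proper Markdown parser.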

import json
import logging
import re
from collections.abc import Callable
from typing import Any

import matplotlib.pyplot as plt
from tqdm import tqdm

# Load the evaluation dataset
with open("evaluation/docs_evaluation_dataset.json") as f:
    eval_data = json.load(f)

# Load the Claude Documentation
with open("data/anthropic_docs.json") as f:
    anthropic_docs = json.load(f)

# Initialize the VectorDB
db = VectorDB("anthropic_docs")
db.load_data(anthropic_docs)


def retrieve_base(query, db):
    results = db.search(query, k=3)
    context = ""
    for result in results:
        chunk = result["metadata"]
        context += f"\n{chunk['text']}\n"
    return results, context


def answer_query_base(query, db):
    documents, context = retrieve_base(query, db)
    prompt = f"""
    You have been tasked with helping us to answer the following query:
    <query>
    {query}
    </query>
    You have access to the following documents which are meant to provide context as you answer the query:
    <documents>
    {context}
    </documents>
    Please remain faithful to the underlying context, and only deviate from it if you are 100% sure that you know the answer already.
    Answer the question now, and avoid providing preamble such as 'Here is the answer', etc
    """
    response = client.messages.create(
        model="claude-haiku-5-5",
        max_tokens=2500,
        messages=[{"role": "user", "content": prompt}],
    )
    return get_text(response)

Eval Setup

When evaluating RAG applications, it's critical to measure the retrieval system and the end-to-end system separately, so that you can tell whether a wrong answer came from poor retrieval or poor generation.

We synthetically generated an evaluation dataset of 100 samples, each of which includes the following:

  • A question.
  • Chunks from our docs that are relevant to that question. These are what we expect our retrieval system to return when the question is asked.
  • A correct answer to the question.

This is a relatively challenging dataset. Some questions can only be answered correctly by combining information from more than one chunk, so it's important that our system can retrieve more than one chunk at a time. You can inspect the dataset by opening evaluation/docs_evaluation_dataset.json.

Run the next cell to see a preview of the dataset.

# previewing our eval dataset
import json


def preview_json(file_path, num_items=3):
    try:
        with open(file_path) as file:
            data = json.load(file)

        if isinstance(data, list):
            preview_data = data[:num_items]
        elif isinstance(data, dict):
            preview_data = dict(list(data.items())[:num_items])
        else:
            print(f"Unexpected data type: {type(data)}. Cannot preview.")
            return

        print(f"Preview of the first {num_items} items from {file_path}:")
        print(json.dumps(preview_data, indent=2))
        print(f"\nTotal number of items: {len(data)}")
    except FileNotFoundError:
        print(f"File not found: {file_path}")
    except json.JSONDecodeError:
        print(f"Invalid JSON in file: {file_path}")
    except Exception as e:
        print(f"An error occurred: {str(e)}")


preview_json("evaluation/docs_evaluation_dataset.json")

Preview of the first 3 items from evaluation/docs_evaluation_dataset.json:
[
  {
    "id": "efc09699",
    "question": "How can you create multiple test cases for an evaluation in the Anthropic Evaluation tool?",
    "correct_chunks": [
      "https://docs.claude.com/en/docs/test-and-evaluate/eval-tool#creating-test-cases",
      "https://docs.claude.com/en/docs/build-with-claude/develop-tests#building-evals-and-test-cases"
    ],
    "correct_answer": "To create multiple test cases in the Anthropic Evaluation tool, click the 'Add Test Case' button, fill in values for each variable in your prompt, and repeat the process to create additional test case scenarios."
  },
  {
    "id": "1305ea00",
    "question": "What embeddings provider does Anthropic recommend for customized domain-specific models, and what capabilities does this provider offer?",
    "correct_chunks": [
      "https://docs.claude.com/en/docs/build-with-claude/embeddings#before-implementing-embeddings",
      "https://docs.claude.com/en/docs/build-with-claude/embeddings#how-to-get-embeddings-with-anthropic"
    ],
    "correct_answer": "Anthropic recommends Voyage AI for embedding models. Voyage AI offers customized models for specific industry domains like finance and healthcare, as well as bespoke fine-tuned models for individual customers. They have a wide variety of options and capabilities."
  },
  {
    "id": "1811c10d",
    "question": "What are some key success metrics to consider when evaluating Claude's performance on a classification task, and how do they relate to choosing the right model to reduce latency?",
    "correct_chunks": [
      "https://docs.claude.com/en/docs/about-claude/use-cases/classification#evaluation-metrics",
      "https://docs.claude.com/en/docs/test-and-evaluate/strengthen-guardrails/reduce-latency#1-choose-the-right-model"
    ],
    "correct_answer": "When evaluating Claude's performance on a classification task, some key success metrics to consider include accuracy, F1 score, consistency, structure, speed, bias and fairness. Choosing the right model that fits your specific requirements in terms of speed and output quality is a straightforward way to reduce latency and meet the acceptable response time for your use case."
  }
]

Total number of items: 100
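
It can help to know how many questions depend on more than one chunk before choosing k. This small sketch counts correct chunks per question. The correct_chunks field comes from the dataset; the helper name and the toy items are hypothetical and don't reflect the real distribution.

```python
from collections import Counter


def chunk_count_histogram(items):
    """Hypothetical helper: map 'number of correct chunks' to 'number of questions'."""
    counts = Counter(len(set(item["correct_chunks"])) for item in items)
    return dict(sorted(counts.items()))


# Toy items (assumption: placeholder links, not the real dataset).
toy_items = [
    {"correct_chunks": ["a"]},
    {"correct_chunks": ["b", "c"]},
    {"correct_chunks": ["d", "e"]},
]

print(chunk_count_histogram(toy_items))  # {1: 1, 2: 2}
```

Passing eval_data instead of toy_items should give the distribution for the real dataset.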

Metric Definitions

We'll evaluate our system based on 5 key metrics: Precision, Recall, F1 Score, Mean Reciprocal Rank (MRR), and End-to-End Accuracy.

Retrieval Metrics:

Precision

Precision represents the proportion of retrieved chunks that are actually relevant. It answers the question: "Of the chunks we retrieved, how many were correct?"

Key points:

  • High precision indicates an efficient system with few false positives.
  • Low precision suggests many irrelevant chunks are being retrieved.
  • Our system retrieves a minimum of 3 chunks per query, which may affect precision scores.

Formula:

$$\text{Precision} = \frac{\text{True Positives}}{\text{Total Retrieved}} = \frac{|\text{Retrieved} \cap \text{Correct}|}{|\text{Retrieved}|}$$
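
As a quick sanity check on the formula, here is a minimal sketch with hypothetical chunk IDs. It shows that a query with two correct chunks can't score perfect precision when three chunks are returned.

```python
def precision(retrieved, correct):
    # Fraction of retrieved chunks that are in the correct set.
    if not retrieved:
        return 0.0
    return len(set(retrieved) & set(correct)) / len(retrieved)


# Hypothetical chunk IDs: both correct chunks are found, plus one extra.
retrieved = ["a", "b", "x"]
correct = {"a", "b"}

print(f"{precision(retrieved, correct):.2f}")  # 0.67
```

Retrieval found everything it needed here, yet precision tops out at 2/3, which is worth keeping in mind when reading the averages.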

Recall

Recall measures the completeness of our retrieval system. It answers the question: "Of all the correct chunks that exist, how many did we manage to retrieve?"

Key points:

  • High recall indicates comprehensive coverage of necessary information.
  • Low recall suggests important chunks are being missed.
  • Recall is crucial for ensuring the LLM has access to all needed information.

Formula:

$$\text{Recall} = \frac{\text{True Positives}}{\text{Total Correct}} = \frac{|\text{Retrieved} \cap \text{Correct}|}{|\text{Correct}|}$$
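
A minimal sketch of the recall formula, using hypothetical chunk IDs. The numerator is the same as for precision; only the denominator changes.

```python
def recall(retrieved, correct):
    # Fraction of correct chunks that were retrieved.
    if not correct:
        return 0.0
    return len(set(retrieved) & set(correct)) / len(set(correct))


# Hypothetical chunk IDs: "b" is needed but never retrieved.
retrieved = ["a", "x", "y"]
correct = {"a", "b"}

print(recall(retrieved, correct))  # 0.5
```

For a question that needs both chunks, a recall of 0.5 means the model is answering with part of the evidence missing.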

F1 Score

The F1 score provides a balanced measure between precision and recall. It's particularly useful when you need a single metric to evaluate system performance, especially with uneven class distributions.

Key points:

  • F1 score ranges from 0 to 1, with 1 representing perfect precision and recall.
  • It's the harmonic mean of precision and recall, tending towards the lower of the two values.
  • Useful in scenarios where both false positives and false negatives are important.

Formula:

$$\text{F1 Score} = 2 \times \frac{\text{Precision} \times \text{Recall}}{\text{Precision} + \text{Recall}}$$

Interpreting F1 score:

  • An F1 score of 1.0 indicates perfect precision and recall.
  • An F1 score of 0.0 indicates the worst performance.
  • Generally, the higher the F1 score, the better the overall performance.
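
One detail to watch: evaluate_retrieval computes F1 from the average precision and average recall, rather than averaging a per-query F1. The sketch below first applies the formula to the rounded averages reported at the top of this guide, then uses two hypothetical queries to show that the two approaches can disagree.

```python
def f1_score(p, r):
    # Harmonic mean of precision and recall.
    return 2 * p * r / (p + r) if (p + r) > 0 else 0.0


# Rounded averages reported in this guide (basic vs. improved pipeline).
print(f"{f1_score(0.43, 0.66):.2f}")  # 0.52
print(f"{f1_score(0.44, 0.69):.2f}")  # 0.54

# Hypothetical (precision, recall) pairs for two queries.
per_query = [(1.0, 0.2), (0.2, 1.0)]
n = len(per_query)

avg_p = sum(p for p, _ in per_query) / n
avg_r = sum(r for _, r in per_query) / n
f1_of_averages = f1_score(avg_p, avg_r)
average_of_f1 = sum(f1_score(p, r) for p, r in per_query) / n

print(f"{f1_of_averages:.2f}")  # 0.60
print(f"{average_of_f1:.2f}")   # 0.33
```

Either convention can be reasonable, as long as you use the same one for every pipeline you compare.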

Balancing Precision, Recall, and F1 Score:

  • There's often a trade-off between precision and recall.
  • Our system's minimum chunk retrieval favors recall over precision.
  • The optimal balance depends on the specific use case.
  • In many RAG systems, high recall is often prioritized, as LLMs can filter out less relevant information during generation.
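
The trade-off is easiest to see by varying k over a single ranked list. This is a toy sketch with a hypothetical ranking and helper name, not a result from our dataset.

```python
def precision_recall_at_k(ranked, correct, k):
    # Score only the top k results.
    top = ranked[:k]
    hits = len(set(top) & correct)
    return hits / len(top), hits / len(correct)


# Hypothetical ranking: correct chunks sit at positions 1 and 3.
ranked = ["a", "x", "b", "y", "z"]
correct = {"a", "b"}

for k in (1, 3, 5):
    p, r = precision_recall_at_k(ranked, correct, k)
    print(f"k={k} precision={p:.2f} recall={r:.2f}")
# k=1 precision=1.00 recall=0.50
# k=3 precision=0.67 recall=1.00
# k=5 precision=0.40 recall=1.00
```

Recall never decreases as k grows, but once every correct chunk is in the list, extra results only lower precision and add tokens to the prompt.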

Mean Reciprocal Rank (MRR) @k

MRR measures how well our system ranks relevant information. It helps us understand how quickly a user would find what they're looking for if they started from the top of our retrieved results.

Key points:

  • MRR ranges from 0 to 1, where 1 is perfect (a correct chunk is always ranked first).
  • It only considers the rank of the first correct result for each query.
  • Higher MRR indicates better ranking of relevant information.

Formula:

MRR=1∣Q∣∑i=1∣Q∣1ranki\text{MRR} = \frac{1}{|Q|} \sum_{i=1}^{|Q|} \frac{1}{\text{rank}_i}

Where:

  • |Q| is the total number of queries
  • rank_i is the position of the first relevant item for the i-th query (if no relevant item appears in the top k results, that query contributes 0)
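
A short worked sketch of the formula over three hypothetical queries: one hit at rank 1, one at rank 2, and one miss. The function names and chunk IDs are illustrative.

```python
def reciprocal_rank(retrieved, correct):
    # 1 / position of the first correct chunk, or 0 if none was retrieved.
    for rank, link in enumerate(retrieved, start=1):
        if link in correct:
            return 1 / rank
    return 0.0


def mean_reciprocal_rank(queries):
    return sum(reciprocal_rank(r, c) for r, c in queries) / len(queries)


# Hypothetical (retrieved, correct) pairs.
queries = [
    (["a", "x", "y"], {"a"}),  # rank 1 -> 1.0
    (["x", "b", "c"], {"b", "c"}),  # rank 2 -> 0.5; the second hit is ignored
    (["x", "y", "z"], {"d"}),  # miss -> 0.0
]

print(mean_reciprocal_rank(queries))  # 0.5
```

Reordering the same retrieved chunks changes MRR but leaves precision and recall untouched, which makes MRR a natural metric to watch for ranking changes.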

End-to-End Metrics:

End-to-End Accuracy

We use an LLM-as-judge (Claude Sonnet 5.5) to evaluate whether the generated answer is correct based on the question and ground truth answer.

Formula:

$$\text{End-to-End Accuracy} = \frac{\text{Number of Correct Answers}}{\text{Total Number of Questions}}$$

This metric evaluates the entire pipeline, from retrieval to answer generation.
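
Here is a minimal offline sketch of turning judge replies into an accuracy score. The <is_correct> tag is the one our judge prompt asks for; the replies are made up, and counting an unparseable reply as incorrect is a simplifying assumption of this sketch.

```python
import re


def parse_verdict(reply):
    # Assumption: a reply without the tag counts as incorrect.
    match = re.search(r"<is_correct>(.*?)</is_correct>", reply, re.DOTALL)
    return match is not None and match.group(1).strip().lower() == "true"


# Hypothetical judge replies.
replies = [
    "<explanation>Same substance.</explanation><is_correct>true</is_correct>",
    "<explanation>Key step missing.</explanation><is_correct>false</is_correct>",
    "Sure.\n<is_correct> True </is_correct>",
    "no tag at all",
]

verdicts = [parse_verdict(reply) for reply in replies]
accuracy = sum(verdicts) / len(verdicts)
print(verdicts, accuracy)  # [True, False, True, False] 0.5
```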

Defining Our Metric Calculation Functions

def calculate_mrr(retrieved_links: list[str], correct_links: set[str]) -> float:
for i, link in enumerate(retrieved_links, 1):
if link in correct_links:
return 1 / i
return 0
def evaluate_retrieval(
retrieval_function: Callable, evaluation_data: list[dict[str, Any]], db: Any
) -> tuple[float, float, float, float, list[float], list[float], list[float]]:
precisions = []
recalls = []
mrrs = []
for i, item in enumerate(tqdm(evaluation_data, desc="Evaluating Retrieval")):
try:
retrieved_chunks, _ = retrieval_function(item["question"], db)
retrieved_links = [
chunk["metadata"].get("chunk_link", chunk["metadata"].get("url", ""))
for chunk in retrieved_chunks
]
except Exception as e:
logging.error(f"Error in retrieval function: {e}")
continue
correct_links = set(item["correct_chunks"])
true_positives = len(set(retrieved_links) & correct_links)
precision = true_positives / len(retrieved_links) if retrieved_links else 0
recall = true_positives / len(correct_links) if correct_links else 0
mrr = calculate_mrr(retrieved_links, correct_links)
precisions.append(precision)
recalls.append(recall)
mrrs.append(mrr)
if (i + 1) % 10 == 0:
print(
f"Processed {i + 1}/{len(evaluation_data)} items. Current Avg Precision: {sum(precisions) / len(precisions):.4f}, Avg Recall: {sum(recalls) / len(recalls):.4f}, Avg MRR: {sum(mrrs) / len(mrrs):.4f}"
)
avg_precision = sum(precisions) / len(precisions) if precisions else 0
avg_recall = sum(recalls) / len(recalls) if recalls else 0
avg_mrr = sum(mrrs) / len(mrrs) if mrrs else 0
f1 = (
2 * (avg_precision * avg_recall) / (avg_precision + avg_recall)
if (avg_precision + avg_recall) > 0
else 0
)
return avg_precision, avg_recall, avg_mrr, f1, precisions, recalls, mrrs
def evaluate_end_to_end(answer_query_function, db, eval_data):
correct_answers = 0
results = []
total_questions = len(eval_data)
for i, item in enumerate(tqdm(eval_data, desc="Evaluating End-to-End")):
query = item["question"]
correct_answer = item["correct_answer"]
generated_answer = answer_query_function(query, db)
prompt = f"""
You are an AI assistant tasked with evaluating the correctness of answers to questions about Anthropic's documentation.
Question: {query}
Correct Answer: {correct_answer}
Generated Answer: {generated_answer}
Is the Generated Answer correct based on the Correct Answer? You should pay attention to the substance of the answer, and ignore minute details that may differ.
Small differences or changes in wording don't matter. If the generated answer and correct answer are saying essentially the same thing then that generated answer should be marked correct.
However, if there is any critical piece of information which is missing from the generated answer in comparison to the correct answer, then we should mark this as incorrect.
Finally, if there are any direct contradictions between the correect answer and generated answer, we should deem the generated answer to be incorrect.
Respond in the following XML format:
<evaluation>
<content>
<explanation>Your explanation here</explanation>
<is_correct>true/false</is_correct>
</content>
</evaluation>
"""
try:
response = client.messages.create(
model="claude-sonnet-5-5",
max_tokens=1500,
messages=[{"role": "user", "content": prompt}],
stop_sequences=["</evaluation>"],
)
response_text = get_text(response)
print(response_text)
# Pull <is_correct> out directly; the reply may include the opening
# <evaluation> tag or a short preamble, so don't rely on a fixed root element.
match = re.search(r"<is_correct>(.*?)</is_correct>", response_text, re.DOTALL)
if match is None:
raise ValueError("no <is_correct> tag in judge response")
is_correct = match.group(1).strip().lower() == "true"
if is_correct:
correct_answers += 1
results.append(is_correct)
logging.info(f"Question {i + 1}/{total_questions}: {query}")
logging.info(f"Correct: {is_correct}")
logging.info("---")
except ValueError as e:
logging.error(f"Response parsing error: {e}")
is_correct = "true" in response_text.lower()
results.append(is_correct)
except Exception as e:
logging.error(f"Unexpected error: {e}")
results.append(False)
if (i + 1) % 10 == 0:
current_accuracy = correct_answers / (i + 1)
print(
f"Processed {i + 1}/{total_questions} questions. Current Accuracy: {current_accuracy:.4f}"
)
# time.sleep(2)
accuracy = correct_answers / total_questions
return accuracy, results
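
Each question in the end-to-end eval makes at least two Claude calls: one to generate the answer and one to judge it. If you want a cheaper smoke test first, one option is to evaluate a reproducible random subset. The helper name, subset size, and seed below are hypothetical choices.

```python
import random


def sample_eval(items, n=10, seed=0):
    """Hypothetical helper: return a reproducible random subset of items."""
    rng = random.Random(seed)  # a fixed seed gives the same subset on every run
    return rng.sample(items, min(n, len(items)))


# Placeholder items standing in for eval_data.
toy_eval = [{"id": i} for i in range(100)]
subset = sample_eval(toy_eval)

print(len(subset))  # 10
```

Pass the same subset to both evaluation functions so the per-question lists line up. With only 10 questions, each one moves accuracy by 10 percentage points, so treat the result as a wiring check rather than a benchmark.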

Helper Function to Plot Performance

import json
import os
import matplotlib.pyplot as plt
import seaborn as sns
def plot_performance(results_folder="evaluation/json_results", include_methods=None, colors=None):
# Set default colors
default_colors = ["skyblue", "lightgreen", "salmon"]
if colors is None:
colors = default_colors
# Load JSON files
results = []
for filename in os.listdir(results_folder):
if filename.endswith(".json"):
file_path = os.path.join(results_folder, filename)
with open(file_path) as f:
try:
data = json.load(f)
if "name" not in data:
print(f"Warning: {filename} does not contain a 'name' field. Skipping.")
continue
if include_methods is None or data["name"] in include_methods:
results.append(data)
except json.JSONDecodeError:
print(f"Warning: {filename} is not a valid JSON file. Skipping.")
if not results:
print("No JSON files found with matching 'name' fields.")
return
# Validate data
required_metrics = [
"average_precision",
"average_recall",
"average_f1",
"average_mrr",
"end_to_end_accuracy",
]
for result in results.copy():
if not all(metric in result for metric in required_metrics):
print(f"Warning: {result['name']} is missing some required metrics. Skipping.")
results.remove(result)
if not results:
print("No valid results remaining after validation.")
return
# Sort results based on end-to-end accuracy
results.sort(key=lambda x: x["end_to_end_accuracy"])
# Prepare data for plotting
methods = [result["name"] for result in results]
metrics = required_metrics
# Set up the plot
plt.figure(figsize=(14, 6))
sns.set_style("whitegrid")
x = range(len(metrics))
width = 0.8 / len(results)
# Create color palette
num_methods = len(methods)
color_palette = colors[:num_methods] + sns.color_palette("husl", num_methods - len(colors))
# Plot bars for each method
for i, (result, color) in enumerate(zip(results, color_palette, strict=False)):
values = [result[metric] for metric in metrics]
offset = (i - len(results) / 2 + 0.5) * width
bars = plt.bar([xi + offset for xi in x], values, width, label=result["name"], color=color)
# Add value labels on the bars
for bar in bars:
height = bar.get_height()
plt.text(
bar.get_x() + bar.get_width() / 2.0,
height,
f"{height:.2f}",
ha="center",
va="bottom",
fontsize=8,
)
# Customize the plot
plt.xlabel("Metrics", fontsize=12)
plt.ylabel("Values", fontsize=12)
plt.title("RAG Performance Metrics (Sorted by End-to-End Accuracy)", fontsize=16)
plt.xticks(x, metrics, rotation=45, ha="right")
plt.legend(title="Methods", bbox_to_anchor=(1.05, 1), loc="upper left")
plt.ylim(0, 1)
plt.tight_layout()
plt.show()
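
The offset line is what keeps each group of bars centered on its metric's tick, however many methods are plotted. The small sketch below isolates that arithmetic; bar_offsets is a hypothetical name, and 0.8 is the group width used in plot_performance.

```python
def bar_offsets(num_methods, group_width=0.8):
    """Hypothetical helper: x-offset of each method's bar center from the tick."""
    width = group_width / num_methods  # each method gets an equal share of the group
    # Subtracting num_methods / 2 shifts the group left by half its width;
    # adding 0.5 moves from a bar's left edge to its center
    return [(i - num_methods / 2 + 0.5) * width for i in range(num_methods)]


for n in (1, 2, 3):
    print(n, [round(offset, 4) for offset in bar_offsets(n)])
# 1 [0.0]
# 2 [-0.2, 0.2]
# 3 [-0.2667, 0.0, 0.2667]
```

Because ticks are 1.0 apart and each group spans 0.8, a gap of 0.2 always separates neighboring metrics.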

Evaluating Our Base Case

import pandas as pd
avg_precision, avg_recall, avg_mrr, f1, precisions, recalls, mrrs = evaluate_retrieval(
retrieve_base, eval_data, db
)
e2e_accuracy, e2e_results = evaluate_end_to_end(answer_query_base, db, eval_data)
# Create a DataFrame
df = pd.DataFrame(
{
"question": [item["question"] for item in eval_data],
"retrieval_precision": precisions,
"retrieval_recall": recalls,
"retrieval_mrr": mrrs,
"e2e_correct": e2e_results,
}
)
# Save to CSV
df.to_csv("evaluation/csvs/evaluation_results_detailed.csv", index=False)
print("Detailed results saved to evaluation/csvs/evaluation_results_one.csv")
# Print the results
print(f"Average Precision: {avg_precision:.4f}")
print(f"Average Recall: {avg_recall:.4f}")
print(f"Average MRR: {avg_mrr:.4f}")
print(f"Average F1: {f1:.4f}")
print(f"End-to-End Accuracy: {e2e_accuracy:.4f}")
# Save the results to a file
with open("evaluation/json_results/evaluation_results_one.json", "w") as f:
json.dump(
{
"name": "Basic RAG",
"average_precision": avg_precision,
"average_recall": avg_recall,
"average_f1": f1,
"average_mrr": avg_mrr,
"end_to_end_accuracy": e2e_accuracy,
},
f,
indent=2,
)
print(
"Evaluation complete. Results saved to evaluation_results_one.json, evaluation_results_one.csv"
)
Evaluating Retrieval:  13%|█▎        | 13/100 [00:00<00:04, 17.92it/s]
Processed 10/100 items. Current Avg Precision: 0.5000, Avg Recall: 0.8000, Avg MRR: 0.8333

Evaluating Retrieval:  23%|██▎       | 23/100 [00:01<00:04, 15.81it/s]
Processed 20/100 items. Current Avg Precision: 0.3833, Avg Recall: 0.6500, Avg MRR: 0.6333

Evaluating Retrieval:  33%|███▎      | 33/100 [00:01<00:04, 16.36it/s]
Processed 30/100 items. Current Avg Precision: 0.4000, Avg Recall: 0.6556, Avg MRR: 0.6667

Evaluating Retrieval:  43%|████▎     | 43/100 [00:02<00:03, 16.35it/s]
Processed 40/100 items. Current Avg Precision: 0.4500, Avg Recall: 0.6917, Avg MRR: 0.7250

Evaluating Retrieval:  53%|█████▎    | 53/100 [00:03<00:02, 16.13it/s]
Processed 50/100 items. Current Avg Precision: 0.4333, Avg Recall: 0.6733, Avg MRR: 0.7200

Evaluating Retrieval:  63%|██████▎   | 63/100 [00:03<00:02, 16.34it/s]
Processed 60/100 items. Current Avg Precision: 0.4278, Avg Recall: 0.6722, Avg MRR: 0.7333

Evaluating Retrieval:  73%|███████▎  | 73/100 [00:04<00:01, 16.44it/s]
Processed 70/100 items. Current Avg Precision: 0.4167, Avg Recall: 0.6440, Avg MRR: 0.7048

Evaluating Retrieval:  83%|████████▎ | 83/100 [00:05<00:01, 16.29it/s]
Processed 80/100 items. Current Avg Precision: 0.4396, Avg Recall: 0.6823, Avg MRR: 0.7354

Evaluating Retrieval:  93%|█████████▎| 93/100 [00:05<00:00, 16.72it/s]
Processed 90/100 items. Current Avg Precision: 0.4352, Avg Recall: 0.6750, Avg MRR: 0.7333

Evaluating Retrieval: 100%|██████████| 100/100 [00:06<00:00, 16.47it/s]

Processed 100/100 items. Current Avg Precision: 0.4283, Avg Recall: 0.6592, Avg MRR: 0.7367
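
The progress lines report precision, recall, and MRR but not F1. As a rough check, assuming F1 is taken as the harmonic mean of the average precision and average recall, the final values above reproduce the 0.52 baseline quoted in the introduction. The f1_score helper and the two-query example are hypothetical.

```python
def f1_score(precision, recall):
    """Hypothetical helper: harmonic mean of precision and recall."""
    if precision + recall == 0:
        return 0.0
    return 2 * precision * recall / (precision + recall)


# Final averages from the recorded retrieval run
baseline_f1 = f1_score(0.4283, 0.6592)
print(f"{baseline_f1:.4f}")  # 0.5192

# Made-up (precision, recall) pairs: F1 of the averages vs. the average of per-query F1s
pairs = [(1.0, 0.2), (0.2, 1.0)]
avg_p = sum(p for p, _ in pairs) / len(pairs)
avg_r = sum(r for _, r in pairs) / len(pairs)
f1_of_averages = f1_score(avg_p, avg_r)
average_of_f1s = sum(f1_score(p, r) for p, r in pairs) / len(pairs)
print(f"{f1_of_averages:.4f} {average_of_f1s:.4f}")  # 0.6000 0.3333
```

The two aggregations can differ noticeably, so use the same one for every method you compare.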

Evaluating End-to-End:   1%|          | 1/100 [00:05<08:35,  5.21s/it]

<content>
<explanation>The generated answer is incorrect. While it provides general guidance about test case creation, it misses the specific, critical information about HOW to actually create multiple test cases in the Anthropic Evaluation tool. The correct answer clearly states that you need to click the 'Add Test Case' button and fill in values for variables in your prompt. The generated answer instead talks about theoretical steps like organizing test cases in spreadsheets or JSON files, which isn't mentioned in the correct answer and may not be accurate. The generated answer seems to be providing general testing best practices rather than the specific mechanics of creating multiple test cases in the Anthropic Evaluation tool.</explanation>
<is_correct>false</is_correct>
</content>


Evaluating End-to-End:   2%|▏         | 2/100 [00:10<08:21,  5.12s/it]

<content>
<explanation>The Generated Answer is correct in substance compared to the Correct Answer. Both answers identify Voyage AI as Anthropic's recommended embeddings provider and both mention that Voyage AI offers customized/fine-tuned models for specific domains and individual customers. While the Generated Answer provides more specific details about Voyage AI's model offerings that aren't mentioned in the Correct Answer, this additional information doesn't contradict the Correct Answer - it merely elaborates on it. The core claims about Voyage AI's capabilities for domain-specific customization and bespoke fine-tuning are consistent between both answers.</explanation>
<is_correct>true</is_correct>
</content>


Evaluating End-to-End:   3%|▎         | 3/100 [00:16<08:45,  5.41s/it]

<content>
<explanation>The Generated Answer is correct as it covers all the key points mentioned in the Correct Answer and even provides additional helpful details. Both answers mention the same key success metrics: accuracy, F1 score, consistency, structure, speed, and bias/fairness. Both answers also discuss how choosing the right model affects latency and performance. While the Generated Answer goes into more specific detail about model choices (mentioning claude-3-haiku and Sonnet specifically), this additional information doesn't contradict the Correct Answer - it simply elaborates on it. The core message about balancing speed and output quality is consistent between both answers.</explanation>
<is_correct>true</is_correct>
</content>


Evaluating End-to-End:   4%|▍         | 4/100 [00:20<08:18,  5.19s/it]

<content>
<explanation>The Generated Answer is correct as it captures the same two key benefits of Claude for Sheets mentioned in the Correct Answer:

1. Both answers mention the ability to test prompts across evaluation suites in parallel (with the Correct Answer adding that this is faster than sequential chained prompts)

2. Both answers mention that Claude for Sheets is better at office tasks like survey analysis and data processing

While the Correct Answer explicitly mentions that parallel testing is "faster than running chained prompts sequentially," this additional detail doesn't change the core point being made. The Generated Answer captures the essential substance of both key benefits, just with slightly different wording.</explanation>
<is_correct>true</is_correct>
</content>


Evaluating End-to-End:   5%|▌         | 5/100 [00:25<07:44,  4.89s/it]

<content>
<explanation>The Generated Answer is correct. Both answers convey the same core information - that missing the "\n\nHuman:" and "\n\nAssistant:" turns in the prompt will result in an API error. The Generated Answer actually provides slightly more context by explaining that these turns are expected to indicate the start of human input and assistant response, but this additional detail doesn't change the fundamental correctness of the answer. There are no contradictions between the two answers, and no critical information is missing from the Generated Answer.</explanation>
<is_correct>true</is_correct>
</content>


Evaluating End-to-End:   6%|▌         | 6/100 [00:31<08:33,  5.46s/it]

<content>
<explanation>The Generated Answer is correct. It captures all the key points from the Correct Answer:

1. It correctly states that tool use requests are priced the same way as regular API requests
2. It accurately lists all the additional token sources that contribute to the total cost:
   - Tools parameter
   - Tool use content blocks
   - Tool result content blocks
   - Special system prompt
3. It explains that these additional tokens are added to the normal input/output tokens to calculate the total cost

The Generated Answer actually provides slightly more detail than the Correct Answer, but doesn't contradict it in any way. The core message that tool use requests follow the same pricing structure but include additional tokens that affect the total cost is preserved in both answers.</explanation>
<is_correct>true</is_correct>
</content>


Evaluating End-to-End:   7%|▋         | 7/100 [00:35<07:37,  4.91s/it]

<content>
<explanation>The Generated Answer is correct. It contains all the essential information from the Correct Answer - specifically the June 27th, 2024 release date and mentions all the key features (API usage, billing details, and rate limits). While the Correct Answer provides slightly more detail by mentioning the specific tabs (Usage, Cost, and Rate Limits), this is a minor difference that doesn't affect the core meaning. Both answers communicate the same fundamental information about what features are coming and when they will be available.</explanation>
<is_correct>true</is_correct>
</content>


Evaluating End-to-End:   8%|▊         | 8/100 [00:40<07:43,  5.03s/it]

<content>
<explanation>The Generated Answer is incorrect because it misses a critical component from the Correct Answer. While both answers discuss latency implications of CoT, the Generated Answer fails to mention one of the key decision factors - whether the task requires in-depth thinking that a human would need to work through. The Generated Answer focuses heavily on performance and latency considerations, essentially repeating the same point twice, but doesn't address the fundamental question of whether the task's complexity actually warrants using CoT in the first place. This is a significant omission since it's one of the two key factors mentioned in the Correct Answer for determining when CoT is appropriate.</explanation>
<is_correct>false</is_correct>
</content>


Evaluating End-to-End:   9%|▉         | 9/100 [00:46<07:51,  5.18s/it]

<content>
<explanation>The Generated Answer is correct. While it provides more detailed steps and additional capabilities compared to the Correct Answer, the core functionality described is the same - being able to upload PDFs and have Claude summarize their content to make it easier to understand long documents without reading everything. The Generated Answer expands on this basic concept with additional features like question-answering and data extraction, but it doesn't contradict or miss any critical information from the Correct Answer. The extra detail simply provides more context and possibilities for how to use Claude with PDFs.</explanation>
<is_correct>true</is_correct>
</content>


Evaluating End-to-End:  10%|█         | 10/100 [00:49<06:57,  4.64s/it]

<content>
<explanation>The Generated Answer is incorrect. According to the Correct Answer, rate limits can be viewed in the "Rate Limits tab" of the Developer Console. However, the Generated Answer states they can be found in the "Plans and Billing section." These are two different locations, representing a direct contradiction. The Generated Answer provides incorrect information about where to find this specific information in the Claude Console.</explanation>
<is_correct>false</is_correct>
</content>

Processed 10/100 questions. Current Accuracy: 0.7000

Evaluating End-to-End:  11%|█         | 11/100 [00:56<07:54,  5.33s/it]

<content>
<explanation>The generated answer is incorrect when compared to the correct answer. While the generated answer provides several valid metrics for evaluating a classification system (F1 score, consistency, structure, speed, bias/fairness), it misses the specific metrics mentioned in the correct answer. The correct answer specifically mentions two key metrics: 95th percentile response time and average cost per classification. While the generated answer does mention "speed" in general terms, it doesn't mention cost at all, which is a critical metric specified in the correct answer. The generated answer provides different metrics that, while potentially useful, are not the specific metrics outlined in what appears to be Anthropic's documentation.</explanation>
<is_correct>false</is_correct>
</content>


Evaluating End-to-End:  12%|█▏        | 12/100 [01:02<08:05,  5.52s/it]

<content>
<explanation>The Generated Answer is correct. It accurately describes both methods of specifying system prompts:

1. For Text Completions API: Both answers indicate that the system prompt goes before the first "\n\nHuman:" turn in the prompt text.

2. For Messages API: Both answers specify that the system prompt is provided using the "system" parameter in the API request.

The Generated Answer actually provides helpful concrete code examples to illustrate these concepts, which goes beyond but doesn't contradict the Correct Answer. The substance and core information about how to specify system prompts in both APIs is consistent between the two answers.</explanation>
<is_correct>true</is_correct>
</content>


ERROR:root:XML parsing error: mismatched tag: line 9, column 2
Evaluating End-to-End:  13%|█▎        | 13/100 [01:10<09:09,  6.32s/it]

<content>
<explanation>
The generated answer, while detailed and structured, misses a key element from the correct answer. The correct answer specifically mentions using tags like <thinking> and <answer> in combination with chain of thought reasoning where Claude explains its step-by-step thinking process. While the generated answer does discuss using XML tags and breaking down tasks into steps, it doesn't explicitly mention the core concept of using <thinking> tags to prompt Claude to show its reasoning process.

The generated answer focuses more on a general methodology of breaking down tasks and using XML tags for structure, rather than the specific combination of XML tags with chain of thought reasoning that the correct answer describes. The correct answer provides a more focused and specific approach about using tags to explicitly prompt Claude's reasoning process.

Additionally, the correct answer provides a specific example of how to prompt Claude ("Before answering, explain your reasoning step-by-step in <thinking> tags"), which is a crucial piece of information missing from the generated answer.
</explanation>
<is_correct>false</is_correct>
</content>
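
The "mismatched tag" error on this question most likely comes from the judge quoting <thinking> and <answer> in its explanation without closing them. A minimal reproduction, assuming a strict parser such as Python's xml.etree.ElementTree; the shortened response and the escape_explanation helper are hypothetical.

```python
import xml.etree.ElementTree as ET
from xml.sax.saxutils import escape

# Made-up judge response that quotes a tag without closing it
response = (
    "<content>\n"
    "<explanation>Use <thinking> tags to show reasoning.</explanation>\n"
    "<is_correct>false</is_correct>\n"
    "</content>"
)

try:
    ET.fromstring(response)
    strict_parse_ok = True
except ET.ParseError as e:
    # <thinking> is still open when </explanation> arrives
    strict_parse_ok = False
    print(f"XML parsing error: {e}")


def escape_explanation(text):
    """Hypothetical helper: treat the explanation body as plain text, not markup."""
    start = text.index("<explanation>") + len("<explanation>")
    end = text.rindex("</explanation>")
    return text[:start] + escape(text[start:end]) + text[end:]


root = ET.fromstring(escape_explanation(response))
print(root.findtext("is_correct"))  # false
```

ET.ParseError derives from SyntaxError, so if you parse with ElementTree, an except ValueError clause will not catch this failure.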


Evaluating End-to-End:  14%|█▍        | 14/100 [01:16<08:59,  6.27s/it]

<content>
<explanation>The generated answer is incorrect for several reasons:

1. While it correctly identifies the three general types of metrics (accuracy, cost, and speed), the specific numerical results provided are significantly different from the correct answer:
- Generated answer claims 92% accuracy vs correct 89.01%
- Generated answer claims $0.03 cost vs correct $0.0004 per request
- Generated answer claims 50ms speed vs correct 1.61 seconds (95th percentile)

2. The speed metric is described differently - the correct answer specifically mentions "95th percentile response time" while the generated answer just refers to "average latency"

3. The cost metric is described differently - the correct answer specifies "cost per request routing" while the generated answer refers to total cost

These differences represent material discrepancies in the actual performance metrics, making the generated answer incorrect despite correctly identifying the three general categories of metrics being measured.</explanation>
<is_correct>false</is_correct>
</content>


Evaluating End-to-End:  15%|█▌        | 15/100 [01:22<08:40,  6.12s/it]

<content>
<explanation>The generated answer is incorrect. While it provides detailed steps for implementing Claude more broadly, it does not match the specific pre-prompt engineering requirements mentioned in the correct answer. The correct answer focuses on three key elements that should be in place before starting prompt engineering:
1. Clear definition of success criteria
2. Ways to empirically test against those criteria
3. A first draft prompt to improve

The generated answer instead discusses broader implementation steps like scoping use cases, designing integrations, and preparing data. While these may be useful steps generally, they are not the specific prerequisites for prompt engineering that Anthropic recommends according to the correct answer. The answers are fundamentally discussing different things.</explanation>
<is_correct>false</is_correct>
</content>


Evaluating End-to-End:  16%|█▌        | 16/100 [01:28<08:12,  5.87s/it]

<content>
<explanation>The generated answer is correct. The core information about how mid-response prompting works in both APIs matches the correct answer - specifically that the Messages API uses the assistant role in the last message to continue a response, while the Text Completions API allows pre-filling in the prompt string directly. While the generated answer includes additional details about streaming formats and response generation that aren't in the correct answer, these don't contradict the core information and are just supplementary details. The essential mechanism for handling mid-response prompting is accurately described in both answers.</explanation>
<is_correct>true</is_correct>
</content>


Evaluating End-to-End:  17%|█▋        | 17/100 [01:34<08:27,  6.11s/it]

<content>
<explanation>The Generated Answer is correct as it captures the essential point made in the Correct Answer - that Claude's response with a role-based system prompt produces a more detailed, structured, and actionable financial analysis compared to not having a specific role. In fact, the Generated Answer goes into even more specific detail about how the analysis differs, breaking down concrete examples of the improvements (like flagging CAC concerns and providing strategic recommendations). While it provides more granular details than the Correct Answer, it does not contradict anything in the Correct Answer and maintains the same core message about the role-based prompt leading to more insightful and structured analysis. The key comparison point about the quality difference between role-based and non-role-based responses is preserved in both answers.</explanation>
<is_correct>true</is_correct>
</content>


Evaluating End-to-End:  18%|█▊        | 18/100 [01:42<08:56,  6.55s/it]

<content>
<explanation>
The Generated Answer is correct as it covers the key aspects mentioned in the Correct Answer and expands on them appropriately:

1. It mentions key quantitative metrics, including F1 score, accuracy, and other relevant metrics, which aligns with the Correct Answer's mention of "F1 score, accuracy, precision, and recall."

2. It discusses how targets should be determined, mentioning industry benchmarks and prior experiments, which directly matches the Correct Answer's statement about basing targets on "industry benchmarks, prior experiments, AI research, or expert knowledge."

While the Generated Answer provides more specific examples and additional metrics (like response time and toxicity), this additional detail doesn't contradict the Correct Answer - it merely expands upon it. The core substance of both answers is aligned: they both emphasize the importance of quantitative metrics and describe how targets should be determined based on industry standards and prior work.

There are no critical omissions or contradictions between the two answers.
</explanation>
<is_correct>true</is_correct>
</content>


ERROR:root:XML parsing error: mismatched tag: line 9, column 182
Evaluating End-to-End:  19%|█▉        | 19/100 [01:46<07:49,  5.80s/it]

<content>
<explanation>The Generated Answer is correct. It captures the key elements from the Correct Answer:
1. The core concept of combining XML tags with other prompt engineering techniques
2. Specifically mentions multishot prompting using <examples> tags
3. Mentions chain of thought using <thinking> and <answer> tags
4. Notes that this creates "super-structured, high-performance prompts"

While the wording is slightly different, the substance and meaning are identical. There are no missing critical pieces of information and no contradictions between the two answers.</explanation>
<is_correct>true</is_correct>
</content>


Evaluating End-to-End:  20%|██        | 20/100 [01:53<08:16,  6.20s/it]

<content>
<explanation>The Generated Answer is correct. It captures the key elements from the Correct Answer:

1. It explains that you need to provide both the output to grade and a detailed rubric to Claude
2. It indicates that the LLM should evaluate based on the rubric criteria
3. It mentions that the output should be a simple correct/incorrect judgment

While the Generated Answer goes into more detail and provides additional implementation steps, it doesn't contradict anything in the Correct Answer. The core concept - using Claude to evaluate outputs against a rubric and provide a correct/incorrect judgment - is preserved. The additional detail simply elaborates on how to implement this approach practically.

There are no critical pieces of information from the Correct Answer that are missing from the Generated Answer, and there are no contradictions between the two.</explanation>
<is_correct>true</is_correct>
</content>

Processed 20/100 questions. Current Accuracy: 0.6000
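
The judge marked 13 of these first 20 answers correct, yet the log reports 0.6000. One plausible explanation, sketched below, is that in the recorded run answers that hit a parsing error were never added to the running counter. The verdicts are transcribed from the output above, and the variable names are illustrative.

```python
T, F = True, False

# Judge verdicts for questions 1-20, as printed in the recorded run
verdicts = [
    F, T, T, T, T, T, T, F, T, F,
    F, T, F, F, F, T, T, T, T, T,
]
# Questions preceded by an "XML parsing error" line in the log
parse_errors = {13, 19}

# Accuracy if every verdict is counted
all_counted = sum(verdicts) / len(verdicts)

# Assumption: verdicts with a parsing error did not increment the counter
counted = sum(v for q, v in enumerate(verdicts, start=1) if q not in parse_errors)
errors_skipped = counted / len(verdicts)

print(f"{all_counted:.4f}")  # 0.6500
print(f"{errors_skipped:.4f}")  # 0.6000
```

Deriving accuracy as sum(results) / len(results) would keep the summary number consistent with the per-question e2e_correct column.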

Evaluating End-to-End:  21%|██        | 21/100 [01:58<07:52,  5.99s/it]

<content>
<explanation>The Generated Answer is correct as it contains all the essential steps and information present in the Correct Answer. Both answers outline the same key process:
1. Accessing/subscribing to the model on AWS Marketplace
2. Selecting the model and agreeing to terms
3. Getting the Product ARN for the region
4. Using JupyterLab in SageMaker Studio
5. Following notebook instructions to deploy using the ARN

The Generated Answer actually provides slightly more detail in its step-by-step breakdown, but the core information and process remains the same. There are no contradictions between the two answers, and no critical information is missing from the Generated Answer.</explanation>
<is_correct>true</is_correct>
</content>


Evaluating End-to-End:  22%|██▏       | 22/100 [02:04<07:43,  5.94s/it]

<content>
<explanation>The generated answer is incorrect because it misses some key points from the correct answer and provides different guidance. The correct answer emphasizes three critical elements:
1. Using a single tool
2. Setting tool_choice explicitly
3. Ensuring tool names/descriptions are from the model's perspective

The generated answer instead focuses on schema definition, error handling, and testing, which, while potentially useful, are not the key points emphasized in the correct answer about tool setup and prompting. The generated answer does not mention the important aspect of tool_choice configuration or the perspective from which tools should be defined. While both answers discuss using tools to generate JSON, the specific guidance and key implementation details differ substantially.</explanation>
<is_correct>false</is_correct>
</content>


Evaluating End-to-End:  23%|██▎       | 23/100 [02:12<08:17,  6.46s/it]

<content>
<explanation>The generated answer is incorrect for two key reasons:

1. It directly contradicts the correct answer regarding speed. The correct answer states that Claude 3 Haiku is "faster" than Claude Instant 1.2, while the generated answer incorrectly states that "Claude Instant 1.2 model is described as a 'fast and efficient' predecessor" and implies it's faster than Claude 3 Haiku.

2. It includes potentially incorrect or unverified information about costs and context windows that isn't mentioned in the correct answer, which could be misleading.

While the generated answer correctly identifies some aspects like vision capabilities and improved performance of Claude 3 Haiku, the contradiction regarding speed is a significant error that makes the answer incorrect overall. The correct answer is simpler and clearly states that Claude 3 Haiku is faster, more performant, and more intelligent, with vision capabilities and more up-to-date training data.</explanation>
<is_correct>false</is_correct>
</content>


Evaluating End-to-End:  24%|██▍       | 24/100 [02:16<07:10,  5.67s/it]

<content>
<explanation>The Generated Answer is correct. Both answers emphasize the same key point - that using examples helps reduce misinterpretation of instructions and leads to more accurate outputs from Claude. While the Generated Answer includes some additional details about improving consistency and handling complex tasks, the core benefit about reducing misinterpretation is present in both answers. There are no contradictions between the answers, and the Generated Answer includes all critical information from the Correct Answer, just with additional elaboration.</explanation>
<is_correct>true</is_correct>
</content>


Evaluating End-to-End:  25%|██▌       | 25/100 [02:21<06:45,  5.40s/it]

<content>
<explanation>The Generated Answer focuses on different advantages (resource efficiency, cost, and speed) compared to the Correct Answer, which emphasizes the ability to adapt models through context in prompts without retraining. While both answers discuss advantages of prompt engineering over fine-tuning, they highlight completely different benefits. The Generated Answer misses the key point about providing domain-specific context in prompts being the main advantage, and instead discusses technical implementation benefits. Since the Generated Answer does not capture the core advantage specified in the Correct Answer about easy domain adaptation through contextual prompts, it should be marked as incorrect.</explanation>
<is_correct>false</is_correct>
</content>


Evaluating End-to-End:  26%|██▌       | 26/100 [02:24<06:03,  4.91s/it]

<content>
<explanation>The Generated Answer is correct as it conveys the same core information as the Correct Answer - that users can get started quickly by making a copy of a provided Claude for Sheets template workbook. While the Generated Answer breaks this down into more detailed steps, the fundamental message is identical. There are no contradictions between the answers, and no critical information is missing from the Generated Answer compared to the Correct Answer. The additional detail in the Generated Answer doesn't change the essential correctness of the response.</explanation>
<is_correct>true</is_correct>
</content>


Evaluating End-to-End:  27%|██▋       | 27/100 [02:30<06:15,  5.15s/it]

<content>
<explanation>The Generated Answer is correct as it captures the essential meaning of the Correct Answer. Both answers explain that:

1. The "index" field identifies which specific content block the text delta applies to
2. The field is used to track/update content for specific blocks in the response
3. Both imply the relationship between the index and the streaming of text content

While they use slightly different wording and structure, the fundamental explanation of how the index field relates to text streaming and content blocks is consistent between both answers. The Generated Answer may be more technical in its explanation about "cumulative results" and "Message content array," but it doesn't contradict or miss any critical information from the Correct Answer.</explanation>
<is_correct>true</is_correct>
</content>


Evaluating End-to-End:  28%|██▊       | 28/100 [02:36<06:32,  5.46s/it]

<content>
<explanation>The Generated Answer is incorrect because it contains a critical error in how images are included in API requests. The Correct Answer specifies that images must be provided as base64-encoded content blocks within the messages array, while the Generated Answer incorrectly states that image files can be uploaded directly to the API. This is a fundamental technical difference in how images should be formatted and included in the request.

While the Generated Answer correctly lists the supported image formats (JPEG, PNG, GIF, and WebP) and provides additional useful information about file size limits and usage restrictions, it misses the crucial technical requirement of base64 encoding. This encoding requirement is essential for proper API implementation, making this a significant omission that affects the accuracy of the answer.</explanation>
<is_correct>false</is_correct>
</content>


Evaluating End-to-End:  29%|██▉       | 29/100 [02:42<06:37,  5.60s/it]

<content>
<explanation>The Generated Answer is correct. Both answers convey the same core concept that TTFT is a specific component/measure of overall latency, specifically measuring the time to generate the first token of a response. The Generated Answer actually provides additional relevant context about factors affecting TTFT and latency, but this extra information doesn't contradict the Correct Answer. The key relationship between TTFT and latency is accurately captured in both answers - that TTFT is a subset/component of overall latency that specifically focuses on time to first token generation. The Generated Answer also maintains the emphasis on this being important for model performance evaluation, which aligns with the Correct Answer.</explanation>
<is_correct>true</is_correct>
</content>


Evaluating End-to-End:  30%|███       | 30/100 [02:49<07:01,  6.03s/it]

<content>
<explanation>The Generated Answer is correct as it conveys the same core message as the Correct Answer. Both answers emphasize that providing examples of edge cases to Claude can improve its performance in routing support tickets. The Generated Answer actually goes into more detail by breaking down specific types of edge cases (implicit requests, emotional prioritization, intent vs. routing, and issue prioritization) and explaining how each type of example can help improve Claude's performance. While it provides more detail than the Correct Answer, it doesn't contradict it and maintains the same fundamental point about examples improving Claude's ability to handle edge cases in ticket routing. The substance and main message are aligned between both answers.</explanation>
<is_correct>true</is_correct>
</content>

Processed 30/100 questions. Current Accuracy: 0.6000
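
The judge's explanations say what an answer got wrong, but not whether retrieval or generation was at fault. One rough way to separate the two is to cross-reference the columns of the per-question CSV. In this sketch the rows are made up, classify is a hypothetical helper, and treating full recall as "retrieval succeeded" is an assumption.

```python
import csv
import io
from collections import Counter

# Made-up rows using the same columns as the detailed results CSV
sample_csv = """question,retrieval_precision,retrieval_recall,retrieval_mrr,e2e_correct
q1,0.0,0.0,0.0,False
q2,0.3333,1.0,1.0,True
q3,0.6667,1.0,1.0,False
q4,0.3333,0.5,0.5,False
"""


def classify(row):
    """Hypothetical helper: guess which stage caused an incorrect answer."""
    if row["e2e_correct"] == "True":  # booleans are stored as text in the CSV
        return "correct"
    # Assumption: if every relevant chunk was retrieved, generation is the likelier culprit
    if float(row["retrieval_recall"]) >= 1.0:
        return "likely generation miss"
    return "likely retrieval miss"


counts = Counter(classify(row) for row in csv.DictReader(io.StringIO(sample_csv)))
for label, count in sorted(counts.items()):
    print(label, count)
# correct 1
# likely generation miss 1
# likely retrieval miss 2
```

To run this on real results, pass an open handle to evaluation/csvs/evaluation_results_detailed.csv in place of the StringIO object.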

Evaluating End-to-End:  31%|███       | 31/100 [02:55<07:00,  6.10s/it]

<content>
<explanation>The Generated Answer is correct as it captures all the essential elements from the Correct Answer. Both answers explain that:

1. The "tool_use" stop_reason indicates Claude has determined a tool is needed for the query
2. This occurs when Claude constructs a tool use request
3. The client needs to extract the tool input from Claude's request
4. The tool code needs to be executed client-side
5. The results need to be sent back to Claude

While the Generated Answer uses slightly different wording and adds some additional context about this being the "second step" in the workflow, it maintains all the critical information and doesn't contradict anything in the Correct Answer. The core workflow and meaning are preserved between both answers.</explanation>
<is_correct>true</is_correct>
</content>


Evaluating End-to-End:  32%|███▏      | 32/100 [03:00<06:29,  5.72s/it]

<content>
<explanation>The Generated Answer is correct. It contains all the key elements from the Correct Answer:
1. It correctly identifies the error event as "overloaded_error"
2. It specifies that this occurs during periods of high usage
3. It correctly states that this corresponds to HTTP 529 error code in non-streaming contexts
4. It properly contextualizes this within streaming responses

The Generated Answer simply rephrases the same information in a slightly different way, but maintains all the critical substance and technical details. There are no contradictions or missing pieces of information between the two answers.</explanation>
<is_correct>true</is_correct>
</content>
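
Once a stream has started, the HTTP status is already sent, so an overload arrives as an `error` event instead of a 529. The sketch below shows one way a client might detect it and retry. The exception classes, helper names, and exponential backoff policy are assumptions for illustration, not part of the SDK.

```python
import json
import time


class StreamError(Exception):
    """Hypothetical: any error event received mid-stream."""


class OverloadedError(StreamError):
    """Hypothetical: the streaming counterpart of HTTP 529."""


def check_event(data):
    """Parse one event payload and raise if it reports an error."""
    event = json.loads(data)
    if event["type"] == "error":
        kind = event["error"]["type"]
        if kind == "overloaded_error":
            raise OverloadedError(kind)
        raise StreamError(kind)
    return event


def read_with_retry(open_stream, attempts=3, base_delay=1.0, sleep=time.sleep):
    """Reopen the stream on overload, doubling the wait each time (assumed policy)."""
    for attempt in range(attempts):
        try:
            return [check_event(data) for data in open_stream()]
        except OverloadedError:
            if attempt == attempts - 1:
                raise
            sleep(base_delay * 2 ** attempt)


# Simulated streams: the first is overloaded, the second succeeds.
streams = iter([
    ['{"type": "error", "error": {"type": "overloaded_error", "message": "Overloaded"}}'],
    ['{"type": "message_stop"}'],
])
waits = []
events = read_with_retry(lambda: next(streams), sleep=waits.append)
print(events, waits)
```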


Evaluating End-to-End:  33%|███▎      | 33/100 [03:04<05:51,  5.24s/it]

<content>
<explanation>The Generated Answer is correct. It identifies both types of deltas that can be contained in a content_block_delta event: text_delta and input_json_delta. While the formatting and presentation are slightly different (using a numbered list instead of prose), the substance and key information are exactly the same as the Correct Answer. Both answers convey the same two specific delta types without any omissions or contradictions.</explanation>
<is_correct>true</is_correct>
</content>


Evaluating End-to-End:  34%|███▍      | 34/100 [03:09<05:25,  4.94s/it]

<content>
<explanation>The Generated Answer is incorrect. According to the Correct Answer, Claude 3.5 Sonnet and tool use became generally available on different dates:
- Claude 3.5 Sonnet: June 20th, 2024
- Tool use: May 30th, 2024

The Generated Answer incorrectly states that both became available on the same date (June 20th, 2024). This is a critical factual error as it misses the key distinction that these were separate releases with different availability dates. The difference in timing between these releases is an important piece of information that is missing from the Generated Answer.</explanation>
<is_correct>false</is_correct>
</content>


Evaluating End-to-End:  35%|███▌      | 35/100 [03:13<05:08,  4.75s/it]

<content>
<explanation>The Generated Answer is correct. Both answers convey the same essential information: that Anthropic launched Claude.ai and the Claude iOS app in Europe first (in May 2024) and then in Canada (in June 2024). The Generated Answer provides specific dates (May 13th and June 5th) while the Correct Answer uses more general timing (May and June), but this level of detail doesn't change the fundamental accuracy of the sequence of events. The core substance - the order of launches and the months they occurred in - is consistent between both answers.</explanation>
<is_correct>true</is_correct>
</content>


Evaluating End-to-End:  36%|███▌      | 36/100 [03:18<05:14,  4.91s/it]

<content>
<explanation>The Generated Answer is correct. It captures all the essential elements from the Correct Answer:

1. It correctly identifies that "tool_use" indicates Claude has decided to use a tool
2. It outlines the same key steps that need to be taken:
   - Extracting the tool name and input
   - Executing the tool code on the client side
   - Sending back a new message with a tool_result content block

While the wording is slightly different, the substance and technical accuracy are completely aligned with the Correct Answer. There are no missing critical pieces of information and no contradictions between the two answers.</explanation>
<is_correct>true</is_correct>
</content>


Evaluating End-to-End:  37%|███▋      | 37/100 [03:22<04:52,  4.64s/it]

<content>
<explanation>The Generated Answer is correct as it conveys the same essential information as the Correct Answer. Both answers indicate that the anthropic library is used to interact with Claude/Anthropic's AI capabilities. While the Generated Answer provides slightly more detail by explaining what the anthropic library does, the core substance - that the anthropic library is the Python library used in the example - is consistent between both answers. There are no contradictions or missing critical pieces of information.</explanation>
<is_correct>true</is_correct>
</content>


Evaluating End-to-End:  38%|███▊      | 38/100 [03:27<04:49,  4.67s/it]

<content>
<explanation>The Generated Answer is correct. It captures both main authentication methods described in the Correct Answer:

1. Direct credential provision (AWS access key and secret key)
2. Using default AWS credential providers (including ~/.aws/credentials file and environment variables)

While the Correct Answer mentions the optional aws_session_token and has slightly different wording, these are minor details that don't change the core substance of the answer. The Generated Answer accurately conveys the two primary authentication methods and provides the same essential information about credential providers and environment variables.</explanation>
<is_correct>true</is_correct>
</content>
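
The two authentication paths differ only in which arguments reach the client. This minimal sketch builds those arguments, assuming the `aws_*` keyword names accepted by the SDK's `AnthropicBedrock` client; the `bedrock_kwargs` helper and the placeholder keys are hypothetical.

```python
def bedrock_kwargs(region, access_key=None, secret_key=None, session_token=None):
    """Hypothetical helper: build keyword arguments for a Bedrock client."""
    kwargs = {"aws_region": region}
    if access_key and secret_key:
        # Method 1: pass credentials directly.
        kwargs["aws_access_key"] = access_key
        kwargs["aws_secret_key"] = secret_key
        if session_token:  # optional, used with temporary credentials
            kwargs["aws_session_token"] = session_token
    # Method 2: omit the keys so the default AWS providers are used
    # (~/.aws/credentials or environment variables).
    return kwargs


explicit = bedrock_kwargs("us-west-2", "PLACEHOLDER_KEY", "PLACEHOLDER_SECRET")
default_chain = bedrock_kwargs("us-west-2")
print(sorted(explicit), sorted(default_chain))
```

Either dict could then be unpacked into the client constructor, as in `AnthropicBedrock(**default_chain)`.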


Evaluating End-to-End:  39%|███▉      | 39/100 [03:33<05:03,  4.98s/it]

<content>
<explanation>The Generated Answer is correct. It captures the same two key factors mentioned in the Correct Answer:

1. The risk/potential of prompt leaks (protecting sensitive information)
2. The impact on model performance due to added complexity

While the Generated Answer elaborates more on each factor with additional examples and details, the core substance and trade-off described is identical to the Correct Answer. Both answers emphasize the need to balance protecting against leaks with maintaining model performance. There are no contradictions between the two answers, and no critical information from the Correct Answer is missing from the Generated Answer.</explanation>
<is_correct>true</is_correct>
</content>


Evaluating End-to-End:  40%|████      | 40/100 [03:39<05:25,  5.42s/it]

<content>
<explanation>The Generated Answer is correct as it conveys the same core message as the Correct Answer. Both answers emphasize that:

1. Anthropic offers different Claude models with varying capabilities and performance characteristics
2. Selecting the right model allows you to optimize for your specific needs
3. The choice helps balance speed, intelligence, and cost

While the Generated Answer provides more specific details about different models (like Haiku, Sonnet, and Opus) and includes additional information about evaluations and enterprise use cases, these details don't contradict the Correct Answer - they merely expand upon it. The fundamental point about choosing the appropriate model to reduce latency remains consistent between both answers.</explanation>
<is_correct>true</is_correct>
</content>

Processed 40/100 questions. Current Accuracy: 0.6750
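
The running figure can be checked by hand, since the code computes accuracy as `correct_answers` divided by the number of questions processed. An accuracy of 0.6000 at question 30 means 18 counted as correct, and questions 31 to 40 add 9 more (only question 34 is marked `false`):

$$
\text{Accuracy}_{40} = \frac{0.6000 \times 30 + 9}{40} = \frac{18 + 9}{40} = \frac{27}{40} = 0.6750
$$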

Evaluating End-to-End:  41%|████      | 41/100 [03:44<05:18,  5.40s/it]

<content>
<explanation>The Generated Answer is correct. It contains all the essential information from the Correct Answer and even provides more detailed implementation examples. Both answers highlight the key points that:

1. You use the client.messages.stream() method
2. You iterate over the stream.text_stream attribute

The Generated Answer expands on this with a practical code example and additional context, but the core information matches the Correct Answer completely. There are no contradictions or missing critical pieces between the two answers.</explanation>
<is_correct>true</is_correct>
</content>
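
The two points above (call `client.messages.stream()`, then iterate over `stream.text_stream`) fit together roughly as follows. This is a sketch: `collect_text`, the fake client, the model string, and the `max_tokens` value are hypothetical stand-ins so the block runs offline.

```python
from contextlib import contextmanager
from types import SimpleNamespace


def collect_text(client, model, prompt):
    """Hypothetical helper: print text as it streams and return the full reply."""
    chunks = []
    with client.messages.stream(
        model=model,
        max_tokens=1024,  # assumed limit
        messages=[{"role": "user", "content": prompt}],
    ) as stream:
        for text in stream.text_stream:
            print(text, end="", flush=True)
            chunks.append(text)
    return "".join(chunks)


@contextmanager
def fake_stream(**kwargs):
    # Stand-in for the SDK stream: yields three canned text fragments.
    yield SimpleNamespace(text_stream=iter(["Hello", ", ", "world"]))


fake_client = SimpleNamespace(messages=SimpleNamespace(stream=fake_stream))
reply = collect_text(fake_client, "placeholder-model", "Say hello")
```

Passing a real `anthropic.Anthropic()` client and a valid model name in place of the fakes should exercise the same loop.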


Evaluating End-to-End:  42%|████▏     | 42/100 [03:50<05:15,  5.44s/it]

<content>
<explanation>The Generated Answer is correct as it captures the two key points from the Correct Answer:

1. It explains that you can guide/shape Claude's response by pre-filling content (though it describes this slightly differently as including text in the "content" field of the "assistant" message)

2. It correctly identifies that the "max_tokens" parameter is used to generate short responses by limiting the length of the output

While the exact wording differs, the substance and core concepts are the same. There are no critical missing pieces of information or contradictions between the two answers. Both answers effectively communicate how to pre-fill responses and use max_tokens to control response length.</explanation>
<is_correct>true</is_correct>
</content>
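
Combining a pre-filled assistant turn with a small `max_tokens` yields a request body along these lines. This is a minimal sketch; the helper name, the question, and the model string are hypothetical, and pre-fill support depends on the model, so check the current docs before relying on it.

```python
def prefilled_request(model, question, prefill, max_tokens=1):
    """Hypothetical helper: build a request whose last message is the pre-fill."""
    return {
        "model": model,
        # A tiny budget leaves room for little more than the option letter.
        "max_tokens": max_tokens,
        "messages": [
            {"role": "user", "content": question},
            # The pre-fill goes last, with the assistant role, so Claude continues it.
            # Trailing whitespace is stripped from the pre-fill.
            {"role": "assistant", "content": prefill.rstrip()},
        ],
    }


request = prefilled_request(
    "placeholder-model",
    "Which is a prime number? (A) 4 (B) 6 (C) 7",
    "The answer is (",
)
print(request["messages"][-1])
```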


Evaluating End-to-End:  43%|████▎     | 43/100 [03:55<04:56,  5.20s/it]

<content>
<explanation>The Generated Answer is correct. Both answers convey the same core message: that when building an eval set, it's better to have a larger number of test cases with automated grading rather than fewer test cases with high-quality human grading. The Generated Answer expands on this with additional details about automated grading methods, but the fundamental point matches exactly with the Correct Answer. There are no contradictions between the two answers, and the Generated Answer includes all critical information from the Correct Answer. While the Generated Answer provides more detail, this additional context doesn't change or contradict the main point.</explanation>
<is_correct>true</is_correct>
</content>


Evaluating End-to-End:  44%|████▍     | 44/100 [03:59<04:36,  4.94s/it]

<content>
<explanation>The Generated Answer is incorrect. According to the Correct Answer, the two required fields are "index" and "delta" (where "delta" contains the type and text), but the Generated Answer incorrectly states that the required fields are "type" and "text". This is a substantive difference in the structure of the content_block_delta event, not just a minor wording variation. The Generated Answer misses the critical "index" field requirement and incorrectly elevates "type" and "text" (which are actually nested within the "delta" field) to top-level required fields.</explanation>
<is_correct>false</is_correct>
</content>
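
The nesting the judge describes is easier to see on a concrete event. This sketch uses hand-written sample events and a hypothetical `join_text` helper to show that `index` and `delta` sit on the event while the delta's `type` and `text` sit one level down.

```python
import json
from collections import defaultdict

# Hand-written sample payloads (assumption: not captured from the API).
raw_events = [
    '{"type": "content_block_delta", "index": 0, "delta": {"type": "text_delta", "text": "Hel"}}',
    '{"type": "content_block_delta", "index": 0, "delta": {"type": "text_delta", "text": "lo"}}',
]


def join_text(raw):
    """Hypothetical helper: group text fragments by content block index."""
    blocks = defaultdict(str)
    for line in raw:
        event = json.loads(line)
        delta = event["delta"]  # nested object holding its own type and text
        if delta["type"] == "text_delta":
            blocks[event["index"]] += delta["text"]
    return dict(blocks)


blocks = join_text(raw_events)
print(blocks)  # {0: 'Hello'}
```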


Evaluating End-to-End:  45%|████▌     | 45/100 [04:03<04:23,  4.79s/it]

<content>
<explanation>The Generated Answer is incorrect. While it correctly mentions the Claude Cookbooks as one interactive learning resource, it fails to mention the Developer Console and its prompt generator tool, which is a key component mentioned in the Correct Answer. Instead, it references the "More Resources" section and documentation, which weren't identified in the Correct Answer as interactive learning methods. The Generated Answer therefore misses one of the two main interactive learning tools specified in the Correct Answer.</explanation>
<is_correct>false</is_correct>
</content>


Evaluating End-to-End:  46%|████▌     | 46/100 [04:08<04:20,  4.82s/it]

<content>
<explanation>The Generated Answer is correct. The core concept from the Correct Answer - that breaking tasks into subtasks improves accuracy because each subtask gets Claude's full attention and reduces errors compared to handling everything at once - is fully captured in the Generated Answer's first point about accuracy. While the Generated Answer goes on to provide additional points about clarity and traceability, these are supplementary details that don't contradict the core concept. The essential reasoning about improved accuracy through focused attention on subtasks is present and aligned between both answers.</explanation>
<is_correct>true</is_correct>
</content>


Evaluating End-to-End:  47%|████▋     | 47/100 [04:13<04:17,  4.85s/it]

<content>
<explanation>The Generated Answer is correct. It captures the key distinction mentioned in the Correct Answer - that Messages streaming responses can contain multiple content blocks of varying types, making them more complex than Text Completions streaming. While the Generated Answer provides additional details about the specific implementation differences, its core message aligns with the Correct Answer's main point about the fundamental difference in complexity and structure between the two streaming formats. There are no contradictions between the answers, and the Generated Answer includes all critical information from the Correct Answer.</explanation>
<is_correct>true</is_correct>
</content>


Evaluating End-to-End:  48%|████▊     | 48/100 [04:17<04:00,  4.62s/it]

<content>
<explanation>The Generated Answer is incorrect. The Correct Answer states that users can experiment with Claude through claude.ai and Anthropic's web Console, while the Generated Answer mentions completely different methods - using the API Quickstart and Workbench. These are substantively different approaches and do not align with what's stated in the Correct Answer. The Generated Answer misses both key methods mentioned in the Correct Answer (claude.ai and web Console) and instead provides different information. This represents a material difference in the substance of the answers, not just minor wording variations.</explanation>
<is_correct>false</is_correct>
</content>


Evaluating End-to-End:  49%|████▉     | 49/100 [04:23<04:12,  4.96s/it]

<content>
<explanation>The Generated Answer is correct. Both answers convey the same core concept that chain prompts help reduce errors and inconsistencies by breaking complex tasks into smaller, more manageable subtasks that Claude can focus on individually. While the Generated Answer provides more detailed explanations and additional benefits (like traceability and debugging), it doesn't contradict the Correct Answer. The fundamental principle - that breaking tasks into smaller pieces helps reduce errors and maintain consistency - is preserved in both answers. The additional details in the Generated Answer simply elaborate on the basic concept without changing its essential meaning.</explanation>
<is_correct>true</is_correct>
</content>
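
A prompt chain of the kind described here can be sketched as a loop that feeds each subtask's output into the next prompt. The `run_chain` helper, the templates, and the fake model are all hypothetical; a real version would call Claude where `fake_model` is used.

```python
def run_chain(call_model, templates, initial_input):
    """Hypothetical helper: run subtasks in order and keep every intermediate output."""
    trace = []
    current = initial_input
    for template in templates:
        # Each prompt covers one subtask and receives only the previous output.
        current = call_model(template.format(input=current))
        trace.append(current)
    return current, trace


def fake_model(prompt):
    # Stand-in for a model call: echoes the prompt in brackets.
    return f"[{prompt}]"


templates = ["Summarize: {input}", "Critique: {input}"]  # assumed subtasks
final, trace = run_chain(fake_model, templates, "draft")
print(final)  # [Critique: [Summarize: draft]]
```

Keeping `trace` provides the traceability benefit: a bad final answer can be tracked back to the step that produced it.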


Evaluating End-to-End:  50%|█████     | 50/100 [04:27<03:47,  4.54s/it]

<content>
<explanation>The Generated Answer is correct. Both answers state that an overloaded_error event corresponds to HTTP status code 529 in a non-streaming context for the Claude API. While the Correct Answer uses slightly more formal language ("would normally correspond to"), the core information - the 529 status code - is identical in both answers. The difference in phrasing does not change the fundamental meaning or accuracy of the response.</explanation>
<is_correct>true</is_correct>
</content>

Processed 50/100 questions. Current Accuracy: 0.6800

Evaluating End-to-End:  51%|█████     | 51/100 [04:31<03:36,  4.42s/it]

<content>
<explanation>The Generated Answer is correct. It captures the exact same two ways to specify the embedding format as mentioned in the Correct Answer:

1. Both answers indicate that leaving the format unspecified will return embeddings as lists of floating-point numbers
2. Both answers state that setting the format to "base64" will return the embeddings as Base64 encodings

The Generated Answer simply presents the information in a more structured bullet-point format, but conveys the same essential information as the Correct Answer. There are no missing critical details or contradictions between the two answers.</explanation>
<is_correct>true</is_correct>
</content>
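
A client that accepts both formats needs to decode the Base64 case back into floats. This is a minimal sketch, assuming the encoded bytes are little-endian 32-bit floats; that layout and the `to_floats` helper are assumptions to verify against the Voyage AI docs.

```python
import base64
import struct


def to_floats(embedding):
    """Hypothetical helper: accept either format and return a list of floats."""
    if isinstance(embedding, str):
        raw = base64.b64decode(embedding)
        count = len(raw) // 4  # assumption: 4 bytes per float32 value
        return list(struct.unpack(f"<{count}f", raw))  # assumption: little-endian
    return list(embedding)  # format unspecified: already a list of floats


# Round trip with values that float32 represents exactly.
vector = [0.5, -0.25, 1.0]
encoded = base64.b64encode(struct.pack("<3f", *vector)).decode("ascii")
print(to_floats(encoded))  # [0.5, -0.25, 1.0]
```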


Evaluating End-to-End:  52%|█████▏    | 52/100 [04:37<03:57,  4.96s/it]

<content>
<explanation>The Generated Answer is correct as it conveys the same essential information as the Correct Answer. Both answers explain that:

1. Tool use content blocks are sent as partial JSON strings in content_block_delta events
2. The client needs to accumulate these partial JSON strings
3. The complete JSON can be parsed once a content_block_stop event is received
4. Parsing can be done using Pydantic or SDK helpers

The Generated Answer actually provides additional helpful detail by showing an example of the delta structure, but this doesn't contradict anything in the Correct Answer. The core concepts and process are described accurately and consistently between both answers.</explanation>
<is_correct>true</is_correct>
</content>
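
The accumulate-then-parse process above can be sketched with the standard `json` module in place of Pydantic or the SDK helpers. The sample events and the `collect_tool_inputs` name are hypothetical.

```python
import json


def collect_tool_inputs(events):
    """Hypothetical helper: return parsed tool inputs keyed by block index."""
    buffers, parsed = {}, {}
    for event in events:
        if event["type"] == "content_block_delta":
            delta = event["delta"]
            if delta["type"] == "input_json_delta":
                # Fragments are usually not valid JSON alone, so only append here.
                index = event["index"]
                buffers[index] = buffers.get(index, "") + delta["partial_json"]
        elif event["type"] == "content_block_stop" and event["index"] in buffers:
            # The block is complete; an empty buffer is treated as an empty input.
            parsed[event["index"]] = json.loads(buffers.pop(event["index"]) or "{}")
    return parsed


def json_delta(fragment):
    # Builds a hand-written sample event for block index 1.
    return {"type": "content_block_delta", "index": 1,
            "delta": {"type": "input_json_delta", "partial_json": fragment}}


events = [json_delta('{"loca'), json_delta('tion": "Pa'), json_delta('ris"}'),
          {"type": "content_block_stop", "index": 1}]
inputs = collect_tool_inputs(events)
print(inputs)  # {1: {'location': 'Paris'}}
```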


Evaluating End-to-End:  53%|█████▎    | 53/100 [04:41<03:42,  4.73s/it]

<content>
<explanation>The Generated Answer is correct. It accurately identifies both tutorials (GitHub and Google Sheets) and correctly characterizes their key differences. The GitHub tutorial is described as more in-depth with examples, while the Google Sheets version is described as "lighter weight," which aligns with the Correct Answer. The Generated Answer captures all the essential information from the Correct Answer, just with slightly different wording. There are no contradictions or missing critical pieces of information between the two answers.</explanation>
<is_correct>true</is_correct>
</content>


Evaluating End-to-End:  54%|█████▍    | 54/100 [04:50<04:35,  5.98s/it]

<content>
<explanation>The Generated Answer is correct and actually provides more comprehensive detail than the Correct Answer. It covers all the key points mentioned in the Correct Answer:

1. The 200K token context window
2. Tool use capabilities for integration with specialized applications
3. Multimodal input capabilities
4. Enterprise-grade security and data handling for sensitive information

The Generated Answer expands on these points and provides additional relevant details about Claude's enterprise capabilities, but does not contradict any information in the Correct Answer. While it is more detailed, the core capabilities mentioned in the Correct Answer are all present and accurately represented in the Generated Answer.</explanation>
<is_correct>true</is_correct>
</content>


Evaluating End-to-End:  55%|█████▌    | 55/100 [04:53<03:53,  5.19s/it]

<content>
<explanation>The Generated Answer is incorrect because it omits a key region where Claude.ai API and iOS app are available - the United States. While the Generated Answer correctly mentions Canada and Europe, leaving out the United States represents a significant omission of information. The availability in the United States is a critical piece of information present in the Correct Answer but missing from the Generated Answer. Therefore, despite getting some regions correct, the Generated Answer is incomplete and thus incorrect.</explanation>
<is_correct>false</is_correct>
</content>


Evaluating End-to-End:  56%|█████▌    | 56/100 [04:59<03:56,  5.37s/it]

<content>
<explanation>The Generated Answer is correct. It captures all the key points from the Correct Answer:

1. It correctly identifies the two main approaches (push-based with webhooks and pull-based)
2. It accurately describes that the push-based approach is more scalable
3. It mentions the security implications of exposing a public endpoint for the push-based approach
4. It correctly states that the pull-based approach is easier to implement but has efficiency drawbacks due to unnecessary system calls

The Generated Answer actually provides more detail and context than the Correct Answer, but all the core information matches. There are no contradictions between the two answers, and no critical pieces of information are missing from the Generated Answer.</explanation>
<is_correct>true</is_correct>
</content>
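
The trade-off between the two approaches can be sketched side by side. All names here are hypothetical, and the HMAC signature check is one common way to guard a public webhook endpoint, swapped in for illustration rather than taken from the docs.

```python
import hashlib
import hmac
import json


def pull(fetch_new, handle, polls):
    """Pull-based: poll repeatedly and count the calls that found nothing."""
    wasted = 0
    for _ in range(polls):
        items = fetch_new()
        if not items:
            wasted += 1
        for item in items:
            handle(item)
    return wasted


def push(body, signature, secret, handle):
    """Push-based: runs only when a webhook arrives, but must verify the sender."""
    expected = hmac.new(secret, body, hashlib.sha256).hexdigest()  # assumed scheme
    if not hmac.compare_digest(expected, signature):
        return False
    handle(json.loads(body))
    return True


handled = []
batches = iter([[], [], [{"id": 1}], []])  # simulated polling results
wasted = pull(lambda: next(batches), handled.append, polls=4)

secret, body = b"placeholder-secret", b'{"id": 2}'
signature = hmac.new(secret, body, hashlib.sha256).hexdigest()
accepted = push(body, signature, secret, handled.append)
print(wasted, accepted, handled)  # 3 True [{'id': 1}, {'id': 2}]
```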


Evaluating End-to-End:  57%|█████▋    | 57/100 [05:03<03:29,  4.86s/it]

<content>
<explanation>The Generated Answer is incorrect because it omits a critical piece of information - the release date (May 10th, 2024). While the Generated Answer correctly states that the tool is available through the Developer Console interface, the timing of the release is an important factual detail that was included in the Correct Answer but missing from the Generated Answer. When dealing with product releases and announcements, the timing is typically considered crucial information.</explanation>
<is_correct>false</is_correct>
</content>


Evaluating End-to-End:  58%|█████▊    | 58/100 [05:09<03:36,  5.16s/it]

<content>
<explanation>The Generated Answer is incorrect because it directly contradicts the Correct Answer. The Correct Answer specifically states that Claude 3 Sonnet provides the best balance of intelligence and speed for high-throughput tasks, while the Generated Answer claims that Claude 3 Haiku is the best model for these tasks. This is a fundamental disagreement about which model is most appropriate for these use cases. While both answers discuss balance between speed and intelligence, they reach opposite conclusions about which model achieves the optimal balance for high-throughput tasks like sales forecasting and targeted marketing. The fact that the Generated Answer provides detailed reasoning doesn't make it correct when it contradicts the core claim of the Correct Answer.</explanation>
<is_correct>false</is_correct>
</content>


Evaluating End-to-End:  59%|█████▉    | 59/100 [05:13<03:25,  5.01s/it]

<content>
<explanation>The Generated Answer is correct. Both answers convey the same key information:

1. They both state that you can use either dot product or cosine similarity to calculate the similarity between Voyage embedding vectors
2. They both explain that these methods are equivalent because Voyage embeddings are normalized to length 1

While the Generated Answer presents the information in a slightly different order and with additional explanation, the core substance is identical to the Correct Answer. There are no missing critical pieces of information or contradictions between the two answers.</explanation>
<is_correct>true</is_correct>
</content>
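
The equivalence holds because cosine similarity divides the dot product by the product of the two vector lengths, and that product is 1 for normalized vectors. A minimal sketch with made-up two-dimensional vectors (the helper names are hypothetical):

```python
import math


def dot(u, v):
    return sum(a * b for a, b in zip(u, v))


def norm(u):
    return math.sqrt(dot(u, u))


def cosine(u, v):
    return dot(u, v) / (norm(u) * norm(v))


def normalize(u):
    length = norm(u)
    return [a / length for a in u]


# Toy vectors standing in for embeddings (assumption: not real Voyage output).
raw_u, raw_v = [3.0, 4.0], [4.0, 3.0]
u, v = normalize(raw_u), normalize(raw_v)

print(math.isclose(dot(u, v), cosine(u, v)))                  # True for unit vectors
print(math.isclose(dot(raw_u, raw_v), cosine(raw_u, raw_v)))  # False otherwise
```

With unit-length embeddings, the dot product skips the two norm computations and ranks results the same way.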


Evaluating End-to-End:  60%|██████    | 60/100 [05:19<03:31,  5.28s/it]

<content>
<explanation>The Generated Answer is correct. It captures all the key points from the Correct Answer and even expands on them in a complementary way. Both answers emphasize that examples help:
1. Reduce misinterpretation of instructions
2. Enforce consistent structure and style
3. Guide Claude toward desired output/performance

The Generated Answer provides additional details and examples, but these don't contradict the core message of the Correct Answer - they simply elaborate on it. The substance of both answers is fundamentally the same, even though they're worded differently. There are no critical omissions or contradictions between the two answers.</explanation>
<is_correct>true</is_correct>
</content>

Processed 60/100 questions. Current Accuracy: 0.6833

Evaluating End-to-End:  61%|██████    | 61/100 [05:25<03:29,  5.38s/it]

<content>
<explanation>The Generated Answer is correct. It accurately identifies and describes both types of content block deltas:

1. It correctly identifies "Input JSON delta" and explains that it contains partial JSON strings for tool input, which aligns with the Correct Answer's description of deltas containing a "partial_json" field with parts of the JSON object for tool input.

2. It correctly identifies "Text delta" and explains that it contains text updates, which matches the Correct Answer's description of text deltas containing text strings.

While the exact wording differs between the two answers, the substance and key information about both types of deltas are effectively the same. The Generated Answer even provides some additional context about how the deltas work (like mentioning content_block_stop events), but this extra information doesn't contradict the Correct Answer.</explanation>
<is_correct>true</is_correct>
</content>


Evaluating End-to-End:  62%|██████▏   | 62/100 [05:30<03:20,  5.27s/it]

<content>
<explanation>The Generated Answer is incorrect because it focuses on different capabilities than those mentioned in the Correct Answer. The Correct Answer specifically highlights Claude's question answering and text analysis capabilities (including sentiment analysis and preference understanding) as key enablers for interactive systems and personalization. In contrast, the Generated Answer discusses multimodal input and tool use/function calling capabilities. While these are indeed capabilities of Claude, they are not the specific capabilities highlighted in the Correct Answer for building interactive systems and personalizing user experiences. The Generated Answer, therefore, misses the core capabilities mentioned in the Correct Answer and instead provides different ones.</explanation>
<is_correct>false</is_correct>
</content>


Evaluating End-to-End:  63%|██████▎   | 63/100 [05:35<03:15,  5.28s/it]

<content>
<explanation>The Generated Answer is correct. It captures all the essential elements and the correct sequence of events in a raw HTTP stream response that were mentioned in the Correct Answer:

1. It mentions the message_start event coming first
2. It describes the content block sequence (start, delta, stop)
3. It includes the message_delta events
4. It notes the final message_stop event
5. It mentions that ping events can occur throughout

The Generated Answer actually provides slightly more detail by mentioning that the message_start contains a Message object with empty content, but this additional detail doesn't contradict the Correct Answer. The substance and sequence of events is identical between both answers.</explanation>
<is_correct>true</is_correct>
</content>
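
The event order listed above reads like a small grammar, so it can be sketched as a regular expression over event names. The `valid_order` helper is hypothetical, and allowing a block with zero deltas is a lenient assumption.

```python
import re

# message_start, any number of content blocks, one or more message_delta, message_stop.
ORDER = re.compile(
    r"message_start "
    r"(content_block_start (content_block_delta )*content_block_stop )*"  # assumed: zero deltas allowed
    r"(message_delta )+"
    r"message_stop "
)


def valid_order(event_types):
    """Hypothetical helper: drop ping events, then match the remaining sequence."""
    sequence = "".join(f"{name} " for name in event_types if name != "ping")
    return ORDER.fullmatch(sequence) is not None


good = ["message_start", "content_block_start", "ping", "content_block_delta",
        "content_block_delta", "content_block_stop", "message_delta", "message_stop"]
bad = ["message_start", "content_block_delta", "message_delta", "message_stop"]
print(valid_order(good), valid_order(bad))  # True False
```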


Evaluating End-to-End:  64%|██████▍   | 64/100 [05:39<02:56,  4.91s/it]

<content>
<explanation>The Generated Answer is correct. It conveys the same key information as the Correct Answer - specifically that the Claude API allows up to 20 images per request while the claude.ai interface has a lower limit of 5 images per turn. While the Generated Answer is more concise and uses slightly different wording, it captures the essential numerical limits accurately and maintains the key comparison between the two interfaces. There are no missing critical details or contradictions between the two answers.</explanation>
<is_correct>true</is_correct>
</content>


Evaluating End-to-End:  65%|██████▌   | 65/100 [05:45<03:03,  5.24s/it]

<content>
<explanation>The Generated Answer is incorrect. The two answers provide fundamentally different solutions to the problem:

1. Correct Answer: Simply increase the max_tokens parameter to get the complete response from Claude, including the full tool use block.

2. Generated Answer: Extract partial information from the incomplete tool use, execute the tool client-side, and continue the conversation with the tool results.

These are contradictory approaches. The Correct Answer provides a straightforward solution of just increasing max_tokens, while the Generated Answer suggests a more complex workaround that involves parsing incomplete tool use blocks and executing them client-side, which is not the recommended approach according to the documentation.

The Generated Answer misses the key point that the simple solution is to increase max_tokens, and instead proposes a different and more complicated approach that could potentially lead to errors or unexpected behavior.</explanation>
<is_correct>false</is_correct>
</content>
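
The fix the Correct Answer calls for is to retry with a larger `max_tokens` rather than run a half-written tool call. A minimal sketch, assuming a doubling policy with a ceiling; the helper, the limits, and the fake `create` function are hypothetical.

```python
def create_complete(create, max_tokens=1024, ceiling=8192):
    """Hypothetical helper: retry while the reply is cut off inside a tool_use block."""
    while True:
        response = create(max_tokens)
        content = response["content"]
        cut_off = (
            response["stop_reason"] == "max_tokens"
            and bool(content)
            and content[-1]["type"] == "tool_use"
        )
        if not cut_off:
            return response
        if max_tokens >= ceiling:
            raise RuntimeError("tool_use block still incomplete at the ceiling")
        max_tokens = min(max_tokens * 2, ceiling)  # assumed doubling policy


calls = []


def fake_create(max_tokens):
    # Stand-in for the API: pretends the full reply needs 4096 tokens.
    calls.append(max_tokens)
    reason = "tool_use" if max_tokens >= 4096 else "max_tokens"
    return {"stop_reason": reason, "content": [{"type": "tool_use"}]}


result = create_complete(fake_create)
print(calls)  # [1024, 2048, 4096]
```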


Evaluating End-to-End:  66%|██████▌   | 66/100 [05:50<02:48,  4.95s/it]

<content>
<explanation>The Generated Answer is incorrect. While both answers mention "develop your test cases" as one of the steps, they differ on the second step. The Correct Answer states that you need to "take a look at Anthropic's guide to developing test cases" while the Generated Answer states you need to "build a strong input prompt." These are substantively different steps. The Generated Answer misses the critical piece about consulting Anthropic's guide, which is specifically mentioned in the Correct Answer, and instead introduces a different step that isn't mentioned in the Correct Answer. This represents a meaningful difference in the substance of what needs to be done before running a classification evaluation.</explanation>
<is_correct>false</is_correct>
</content>


Evaluating End-to-End:  67%|██████▋   | 67/100 [05:54<02:38,  4.82s/it]

<content>
<explanation>The Generated Answer is incorrect. While it discusses using the content parameter to influence Claude's responses, it misses the critical specific detail from the Correct Answer about needing to place the content in the last position of the messages list with an "assistant" role. The Generated Answer instead talks more generally about using content to simulate conversations with user and assistant messages, which is not the same specific mechanism described in the Correct Answer. The key technical detail about position and role is missing, which makes this answer incomplete and potentially misleading.</explanation>
<is_correct>false</is_correct>
</content>


Evaluating End-to-End:  68%|██████▊   | 68/100 [06:00<02:40,  5.03s/it]

<content>
<explanation>The Generated Answer is correct. It captures both key advantages mentioned in the Correct Answer:

1. It accurately conveys that prompt engineering is more effective at helping models understand and utilize external content/retrieved documents compared to fine-tuning.

2. It correctly explains that prompt engineering preserves the model's general knowledge/capabilities, while fine-tuning risks catastrophic forgetting.

The Generated Answer even uses very similar phrasing and presents the same core concepts, just structured slightly differently with additional quoted references. There are no missing critical pieces of information and no contradictions between the two answers. They are substantively identical in their key points.</explanation>
<is_correct>true</is_correct>
</content>


Evaluating End-to-End:  69%|██████▉   | 69/100 [06:05<02:34,  4.99s/it]

<content>
<explanation>The Generated Answer is incorrect. While it describes some technical aspects of using the API, it misses one of the key initial setup steps specified in the Correct Answer - installing and configuring the AWS CLI. The Generated Answer jumps straight into authentication and client creation details, but skips over the fundamental prerequisite of having the AWS CLI installed and configured. Additionally, the Correct Answer mentions the need to install an SDK for accessing Bedrock, which is not explicitly mentioned in the Generated Answer. These are important initial setup steps that are materially different from the authentication and client creation steps described in the Generated Answer.</explanation>
<is_correct>false</is_correct>
</content>


ERROR:root:XML parsing error: mismatched tag: line 3, column 601
Evaluating End-to-End:  70%|███████   | 70/100 [06:09<02:27,  4.91s/it]

<content>
<explanation>The Generated Answer is completely correct. It provides the exact same AWS CLI command as the Correct Answer (`aws bedrock list-foundation-models --region=<region> --by-provider anthropic --query "modelSummaries[*].modelId"`), explains that you need to replace `<region>` with your desired region (giving the same example of `us-west-2`), and correctly states that this will list the available Claude models in that region. The substance and technical details are identical between both answers, with only minor differences in phrasing that don't affect the accuracy of the information.</explanation>
<is_correct>true</is_correct>
</content>

Processed 70/100 questions. Current Accuracy: 0.6429
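
The XML parsing error appears to have cost a point. The run stood at 41/60, and five of questions 61 to 70 print `true`, which would give 46/70 = 0.6571, yet the log reports 0.6429 = 45/70. The likely cause is the unescaped `<region>` in the question 70 explanation, which an XML parser reads as an opening tag. The sketch below reproduces that failure and adds a regex fallback; `parse_verdict` and the fallback are assumptions, not the notebook's code.

```python
import re
import xml.etree.ElementTree as ET

# Shortened stand-in for the judge's reply, with the same unescaped <region>.
reply = """<content>
<explanation>Replace <region> with your desired region.</explanation>
<is_correct>true</is_correct>
</content>"""


def parse_verdict(text):
    """Hypothetical helper: try strict XML first, then fall back to a regex."""
    try:
        value = ET.fromstring(text).findtext("is_correct")
    except ET.ParseError:
        # Take the last match, since the verdict follows the explanation.
        matches = re.findall(r"<is_correct>\s*(true|false)\s*</is_correct>", text, re.I)
        value = matches[-1] if matches else None
    if value is None:
        raise ValueError("no verdict found")
    return value.strip().lower() == "true"


print(parse_verdict(reply))  # True
```

Raising on a missing verdict keeps parse failures separate from wrong answers, so they do not silently lower the accuracy.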

Evaluating End-to-End:  71%|███████   | 71/100 [06:14<02:19,  4.80s/it]

<content>
<explanation>The Generated Answer is correct. It contains all the key information from the Correct Answer - specifically that the `input_type` argument can be passed with values of either "query" or "document" to specify the type of input text. In fact, the Generated Answer provides additional helpful context about how this parameter affects the embedding process, but this extra detail doesn't contradict or invalidate the core correct information. The substance of both answers is the same - they both accurately describe the `input_type` argument and its valid values.</explanation>
<is_correct>true</is_correct>
</content>
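
In a RAG pipeline, the two `input_type` values map to indexing and searching. This sketch assumes the `embed(texts, model=..., input_type=...)` call shape of the Voyage AI Python client; the helpers, the fake client, and the model string are hypothetical.

```python
from types import SimpleNamespace


def embed_documents(client, texts, model):
    # Hypothetical helper: knowledge-base chunks are embedded as "document".
    return client.embed(texts, model=model, input_type="document").embeddings


def embed_query(client, text, model):
    # Hypothetical helper: the user's question is embedded as "query".
    return client.embed([text], model=model, input_type="query").embeddings[0]


class FakeClient:
    """Offline stand-in that records input_type and returns dummy vectors."""

    def __init__(self):
        self.seen = []

    def embed(self, texts, model, input_type):
        self.seen.append(input_type)
        return SimpleNamespace(embeddings=[[0.0, 1.0] for _ in texts])


client = FakeClient()
doc_vectors = embed_documents(client, ["chunk one", "chunk two"], "placeholder-model")
query_vector = embed_query(client, "a question", "placeholder-model")
print(client.seen)  # ['document', 'query']
```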


Evaluating End-to-End:  72%|███████▏  | 72/100 [06:19<02:15,  4.86s/it]

<content>
<explanation>The Generated Answer is missing a critical piece of information that is present in the Correct Answer. While it correctly describes the basic difference between tool_use deltas (partial JSON strings for input field) and text deltas (simple text updates), it fails to mention that tool_use deltas may have delays between streaming events as the model emits one complete key-value pair at a time. This timing/delay characteristic is an important distinction mentioned in the Correct Answer that is completely absent from the Generated Answer. Since this represents a meaningful omission of a key technical detail about how the streaming works, the Generated Answer cannot be considered fully correct.</explanation>
<is_correct>false</is_correct>
</content>


Evaluating End-to-End:  73%|███████▎  | 73/100 [06:23<02:07,  4.72s/it]

<content>
<explanation>The Generated Answer is correct. It provides the exact same file size limits as the Correct Answer - 5MB for API uploads and 10MB for claude.ai uploads. The Generated Answer simply presents this information in a slightly different format (bullet points) and adds a minor detail about error messages, but the core information about the file size limits matches perfectly with the Correct Answer. There are no contradictions or missing critical pieces of information.</explanation>
<is_correct>true</is_correct>
</content>


Evaluating End-to-End:  74%|███████▍  | 74/100 [06:28<02:05,  4.81s/it]

<content>
<explanation>The Generated Answer is correct as it conveys the same core concept as the Correct Answer - the need to choose an appropriate model that balances performance requirements (specifically speed/latency) with capabilities. While the Generated Answer provides more specific examples (mentioning Claude 3 Haiku, Sonnet, and Opus), and goes into more detail about model sizes, the fundamental message about selecting a model that meets latency requirements while maintaining necessary performance is consistent with the Correct Answer. The Generated Answer doesn't contradict anything in the Correct Answer, and includes the key consideration of evaluating models based on specific use case requirements.</explanation>
<is_correct>true</is_correct>
</content>


Evaluating End-to-End:  75%|███████▌  | 75/100 [06:33<02:00,  4.83s/it]

<content>
<explanation>The Generated Answer captures the key points from the Correct Answer:
1. It correctly identifies voyage-code-2 as the recommended embedding model
2. It correctly states that according to Voyage AI, the model offers 17% better performance compared to alternatives

The only minor detail missing from the Generated Answer is that the model "achieves state-of-the-art results on general-purpose corpora." However, this is a supplementary detail rather than a critical piece of information about the core recommendation and performance claim. The essential substance about the model choice and its comparative performance advantage is preserved.

There are no contradictions between the answers, and they convey the same fundamental information about the model recommendation and its performance benefits.</explanation>
<is_correct>true</is_correct>
</content>


Evaluating End-to-End:  76%|███████▌  | 76/100 [06:37<01:48,  4.52s/it]

<content>
<explanation>The Generated Answer is correct. While it provides slightly more detail than the Correct Answer by mentioning the integration of external tools and functions, both answers highlight the key point about the Cookbook providing interactive Jupyter notebooks that demonstrate PDF handling and embeddings functionality. The Generated Answer captures the essential elements from the Correct Answer and expands upon them without contradicting the core information. The differences are in elaboration rather than substance.</explanation>
<is_correct>true</is_correct>
</content>


Evaluating End-to-End:  77%|███████▋  | 77/100 [06:43<01:56,  5.08s/it]

<content>
<explanation>The Generated Answer is correct as it captures the key relationship between context window size and RAG effectiveness described in the Correct Answer. Both answers emphasize that:

1. A larger context window enables better utilization of retrieved information
2. The size of the context window directly impacts how much retrieved information can be used
3. This affects the quality and effectiveness of the generated responses

While the Generated Answer uses slightly different wording and provides some additional details about coherence and consistency, it maintains the core concept that context window size determines how much retrieved information can be effectively utilized in RAG. There are no contradictions with the Correct Answer, and no critical pieces of information are missing.</explanation>
<is_correct>true</is_correct>
</content>


Evaluating End-to-End:  78%|███████▊  | 78/100 [06:50<02:00,  5.49s/it]

<content>
<explanation>The Generated Answer is correct as it captures all the key elements from the Correct Answer and even expands on them in a helpful way. Both answers emphasize:

1. The tool's ability to identify edge cases where prompts might not perform well
2. The capability to rate individual results to assess prompt performance
3. The importance of ensuring consistent performance across different inputs
4. The ability to refine prompts based on evaluation results
5. The goal of building more robust AI applications

The Generated Answer actually provides additional helpful detail about the iterative nature of the process, but this doesn't contradict the Correct Answer - it merely elaborates on it. The core substance and main points are aligned between both answers.</explanation>
<is_correct>true</is_correct>
</content>


Evaluating End-to-End:  79%|███████▉  | 79/100 [06:54<01:46,  5.05s/it]

<content>
<explanation>The Generated Answer is correct. Both answers state that Claude 3 Haiku has the fastest comparative latency. The Generated Answer conveys exactly the same information as the Correct Answer, just with slightly different phrasing. There are no missing critical pieces of information or contradictions between the two answers.</explanation>
<is_correct>true</is_correct>
</content>


Evaluating End-to-End:  80%|████████  | 80/100 [07:01<01:51,  5.58s/it]

<content>
<explanation>The Generated Answer is correct. It captures the key concept from the Correct Answer that you need to send the full conversation history with each request to maintain context across multiple turns. The Generated Answer actually provides more detailed implementation guidance with code examples, but the core concept matches the Correct Answer - that the API is stateless and requires sending the complete message history each time. The Generated Answer demonstrates this by showing how to append each new message to the conversation history array and include that full history in subsequent API calls. There are no contradictions between the answers, and no critical information from the Correct Answer is missing from the Generated Answer.</explanation>
<is_correct>true</is_correct>
</content>

Processed 80/100 questions. Current Accuracy: 0.6750

Evaluating End-to-End:  81%|████████  | 81/100 [07:08<01:56,  6.14s/it]

<content>
<explanation>The Generated Answer is correct as it captures the core message of the Correct Answer. Both answers emphasize that using XML tags to provide a specific role context (like General Counsel) helps Claude catch critical legal issues and risks in contract analysis that might otherwise be missed. While the Generated Answer provides more detail and additional benefits (like improved focus and parseability), it doesn't contradict the Correct Answer and includes the key point about helping to identify critical legal issues that could save the company from significant risks. The essence of both answers is the same - role prompting with XML tags improves Claude's ability to analyze legal contracts by providing important context that leads to better identification of crucial legal issues.</explanation>
<is_correct>true</is_correct>
</content>


Evaluating End-to-End:  82%|████████▏ | 82/100 [07:12<01:39,  5.55s/it]

<content>
<explanation>The Generated Answer captures the core distinction between how the two models handle missing information in tool calls, though it uses slightly different wording. Both answers convey that Opus is more likely to ask for clarification/missing information, while Sonnet is more likely to make inferences/assumptions about missing parameters. While the Generated Answer includes some additional context about capabilities that isn't in the Correct Answer, this doesn't contradict or detract from the key point about how they handle missing information differently. The substance of the distinction is preserved.</explanation>
<is_correct>true</is_correct>
</content>


Evaluating End-to-End:  83%|████████▎ | 83/100 [07:20<01:47,  6.30s/it]

<content>
<explanation>The Generated Answer is correct as it covers all the key points mentioned in the Correct Answer and even provides additional helpful detail. Both answers emphasize:

1. Implementing retry logic for error handling
2. Conducting thorough staging/testing
3. Load testing
4. Error handling and logging setup
5. Gradual rollout process
6. Documentation and training
7. Monitoring and alerting

The Generated Answer expands on these points with more specific implementation details, but the core recommendations align perfectly with the Correct Answer. There are no contradictions between the two answers, and no critical pieces of information from the Correct Answer are missing from the Generated Answer.</explanation>
<is_correct>true</is_correct>
</content>


Evaluating End-to-End:  84%|████████▍ | 84/100 [07:26<01:40,  6.26s/it]

<content>
<explanation>The generated answer partially aligns with the correct answer but goes well beyond it. The correct answer specifies three key metrics: accuracy, cost, and speed. The generated answer includes accuracy and speed, but does not explicitly mention cost. While the generated answer includes additional metrics like F1 score, consistency, structure, and bias/fairness considerations, which may be valuable, it misses one of the three core metrics (cost) specified in the correct answer. Though the generated answer does mention "overall cost" briefly at the end, it's not emphasized as one of the main evaluation criteria as indicated in the correct answer. Since we're missing one of the three critical components from the correct answer, this should be marked as incorrect.</explanation>
<is_correct>false</is_correct>
</content>


Evaluating End-to-End:  85%|████████▌ | 85/100 [07:31<01:24,  5.63s/it]

<content>
<explanation>The Generated Answer and Correct Answer are essentially referring to the same two methods, though using slightly different wording. Both mention the interactive tutorial and a Google/Claude for Sheets tutorial/workbench. While the specific terminology differs slightly, the core substance of both answers points to the same two recommended learning methods - an interactive tutorial and a spreadsheet-based tutorial. The minor differences in phrasing don't change the fundamental meaning or recommendations being conveyed.</explanation>
<is_correct>true</is_correct>
</content>


Evaluating End-to-End:  86%|████████▌ | 86/100 [07:37<01:23,  5.94s/it]

<content>
<explanation>The Generated Answer is correct as it captures the key substantive differences outlined in the Correct Answer. Both answers emphasize that:

1. Pretrained LLMs are initially trained on unlabeled text data
2. These base models are not inherently good at following instructions/answering questions
3. Claude has undergone additional training/fine-tuning (including RLHF) to make it more capable at various tasks

While the Generated Answer includes additional details about interpretability and adaptability that aren't mentioned in the Correct Answer, these additions don't contradict the core message. The Generated Answer maintains the essential contrast between basic pretrained models and Claude's enhanced capabilities through additional training.

The substance and main points align between both answers, even though they are worded differently.</explanation>
<is_correct>true</is_correct>
</content>


Evaluating End-to-End:  87%|████████▋ | 87/100 [07:45<01:23,  6.40s/it]

<content>
<explanation>The Generated Answer is correct and actually provides a more detailed expansion of the key points mentioned in the Correct Answer. It covers all the main advantages mentioned in the Correct Answer:

1. Cost and resource efficiency (points 1 and 2)
2. Speed and time efficiency (point 4)
3. Less data requirements (point 5)
4. Flexibility and rapid iteration (point 6)
5. Preservation of general knowledge (point 9)
6. Transparency (point 10)

The Generated Answer not only includes all the core concepts from the Correct Answer but also provides additional relevant details and examples. There are no contradictions between the two answers, and the Generated Answer doesn't miss any critical information from the Correct Answer. While the Generated Answer is more verbose and detailed, the substance and main points align perfectly with the Correct Answer.</explanation>
<is_correct>true</is_correct>
</content>


Evaluating End-to-End:  88%|████████▊ | 88/100 [07:49<01:08,  5.75s/it]

<content>
<explanation>The Generated Answer is correct. Both answers convey the same core information - that you need to run the command `gcloud auth application-default login` to authenticate with GCP before accessing Claude models on Vertex AI. The Generated Answer simply provides slightly more context by explaining that this authenticates your local environment, but the fundamental instruction and key information is identical. There are no contradictions or missing critical pieces of information between the two answers.</explanation>
<is_correct>true</is_correct>
</content>


Evaluating End-to-End:  89%|████████▉ | 89/100 [07:54<00:59,  5.43s/it]

<content>
<explanation>The Generated Answer captures the core information about the Prompt Generator tool being introduced on May 10th, 2024, and its main purpose of helping users create tailored prompts for specific tasks. While the Correct Answer provides additional context about the Claude iOS app and Claude Team plan, these are supplementary details that don't affect the central claim about the Prompt Generator's capabilities. The Generated Answer accurately conveys the key functionality of the tool - helping users create high-quality, customized prompts - which aligns with the essential information in the Correct Answer. There are no contradictions between the two answers, and the Generated Answer includes the critical information about what was introduced and its main purpose.</explanation>
<is_correct>true</is_correct>
</content>


Evaluating End-to-End:  90%|█████████ | 90/100 [07:57<00:49,  4.91s/it]

<content>
<explanation>The Generated Answer is correct. It conveys exactly the same information as the Correct Answer - that both Claude 3.5 Sonnet and the Artifacts feature became available on June 20th, 2024. While the wording is slightly different (omitting "both" and having a slightly different sentence structure), the core information and meaning are identical. There are no missing critical details or contradictions between the two answers.</explanation>
<is_correct>true</is_correct>
</content>

Processed 90/100 questions. Current Accuracy: 0.7000

Evaluating End-to-End:  91%|█████████ | 91/100 [08:02<00:42,  4.71s/it]

<content>
<explanation>The Generated Answer is correct. Both answers convey the same key information - that to limit Claude's response to a single token, you should use "max_tokens": 1 in the request. The Generated Answer uses slightly different wording by referring to it as a "header" rather than just a request parameter, but this minor difference doesn't change the fundamental correctness of the technical information being conveyed. Both answers specify the exact same parameter name ("max_tokens") and the exact same value (1) to achieve the desired result of limiting the response to a single token.</explanation>
<is_correct>true</is_correct>
</content>


Evaluating End-to-End:  92%|█████████▏| 92/100 [08:05<00:35,  4.48s/it]

<content>
<explanation>The Generated Answer is correct. Both answers convey the same core concept that temperature controls randomness in the model's output generation. The Generated Answer simply provides more detail and elaboration about what higher and lower temperatures do specifically, but the fundamental meaning matches the Correct Answer. There are no contradictions between the two answers, and the Generated Answer includes all critical information from the Correct Answer while expanding on it.</explanation>
<is_correct>true</is_correct>
</content>


Evaluating End-to-End:  93%|█████████▎| 93/100 [08:10<00:31,  4.54s/it]

<content>
<explanation>The Generated Answer is incorrect because it misses one of the key ways to specify API parameters mentioned in the Correct Answer. While it correctly identifies that parameters can be added as additional arguments after the prompt and model (like max_tokens), it completely omits the second way mentioned in the Correct Answer - the ability to pass in an API key for a specific cell using "api_key". Instead, the Generated Answer discusses how to make a simple prompt call, which wasn't one of the two parameter specification methods described in the Correct Answer. Since it's missing this critical piece of information about API key specification, the answer cannot be considered fully correct.</explanation>
<is_correct>false</is_correct>
</content>


Evaluating End-to-End:  94%|█████████▍| 94/100 [08:14<00:26,  4.35s/it]

<content>
<explanation>The Generated Answer is correct. Both answers convey the same key points:
1. Prefilling with { makes Claude skip the preamble/explanation
2. It causes Claude to output directly as JSON
3. The result is more concise and easier for programs to parse

The Generated Answer captures all the essential information from the Correct Answer, just using slightly different wording. There are no contradictions or missing critical pieces of information. The substance and meaning are equivalent.</explanation>
<is_correct>true</is_correct>
</content>


Evaluating End-to-End:  95%|█████████▌| 95/100 [08:19<00:22,  4.58s/it]

<content>
<explanation>The generated answer is partially correct but contains extra information that is not verified by the correct answer. The first two points about the multimodal cookbook and API reference documentation match the correct answer's substance. However, the third point about the developer community is not mentioned in the correct answer and cannot be verified as accurate. Since this additional information goes beyond what's confirmed in the correct answer but doesn't contradict the core accurate information, and since all the key elements from the correct answer (cookbook and API documentation) are present in the generated answer, this can still be considered substantially correct.</explanation>
<is_correct>true</is_correct>
</content>


Evaluating End-to-End:  96%|█████████▌| 96/100 [08:26<00:20,  5.11s/it]

<content>
<explanation>The generated answer is incorrect for several reasons:

1. While it correctly shows that you can specify the API key either through environment variables or directly when creating the client, the TypeScript example is completely wrong as it uses OpenAI's SDK syntax instead of Anthropic's.

2. The core substance of how to specify the API key is technically present, but showing incorrect SDK usage could be very misleading for developers.

3. The correct answer provides a simpler, more general explanation that captures the key points without implementation details, while the generated answer includes specific code examples but gets the TypeScript implementation wrong.

Even though the Python portion is accurate and the general concept of specifying API keys is present, providing incorrect SDK information makes this answer problematic enough to be considered incorrect overall.</explanation>
<is_correct>false</is_correct>
</content>


Evaluating End-to-End:  97%|█████████▋| 97/100 [08:30<00:14,  4.97s/it]

<content>
<explanation>The Generated Answer is correct. It captures the same two key benefits mentioned in the Correct Answer:

1. Both answers mention identifying edge cases where prompts might fail/falter
2. Both answers discuss ensuring consistent performance across different inputs/test cases

The Generated Answer breaks these points down in a slightly different format but conveys the same core information. The substance and meaning are equivalent, with both answers focusing on how the tool helps identify problems and ensure reliability across different scenarios. There are no missing critical pieces of information or contradictions between the two answers.</explanation>
<is_correct>true</is_correct>
</content>


Evaluating End-to-End:  98%|█████████▊| 98/100 [08:37<00:10,  5.47s/it]

<content>
<explanation>The Generated Answer is correct in substance. Both answers emphasize the key distinction that the pretrained model lacks inherent capabilities for following instructions and being helpful, while the final Claude model available through the API has been enhanced through fine-tuning and RLHF to be more capable and aligned with human needs. While the Generated Answer goes into more detail about specific aspects like prompt engineering, cost, and latency, these additional points don't contradict the core message of the Correct Answer. The fundamental transformation from a basic language model to a helpful AI assistant through fine-tuning and RLHF is captured in both answers.</explanation>
<is_correct>true</is_correct>
</content>


Evaluating End-to-End:  99%|█████████▉| 99/100 [08:39<00:04,  4.60s/it]

<content>
<explanation>The Generated Answer is exactly identical to the Correct Answer, stating that Anthropic's IPv6 address range is 2607:6bc0::/48. There are no differences in wording or substance, and all critical information is present.</explanation>
<is_correct>true</is_correct>
</content>


Evaluating End-to-End: 100%|██████████| 100/100 [08:45<00:00,  5.25s/it]

<content>
<explanation>The Generated Answer is correct. It describes the same two methods for specifying the API key as mentioned in the Correct Answer:

1. Passing the API key directly when initializing the Anthropic client
2. Setting it as an environment variable named ANTHROPIC_API_KEY

The Generated Answer even provides helpful code examples to illustrate both methods, though these weren't required to match the Correct Answer. The substance and key information is identical between both answers, just expressed in slightly different words.</explanation>
<is_correct>true</is_correct>
</content>

Processed 100/100 questions. Current Accuracy: 0.7100
Detailed results saved to evaluation/csvs/evaluation_results_one.csv
Average Precision: 0.4283
Average Recall: 0.6592
Average MRR: 0.7367
Average F1: 0.5193
End-to-End Accuracy: 0.7100
Evaluation complete. Results saved to evaluation_results_one.json, evaluation_results_one.csv
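
The running accuracy in this log is a tally of the judge's `<is_correct>` verdicts. Here is a minimal sketch of that tally, replayed over questions 71 to 100. The `parse_verdict` helper is hypothetical and may differ from how `evaluate_end_to_end` parses the judge's response. The starting count of 45 is inferred from the logged 0.6429 at question 70 (45/70).

```python
import re

VERDICT = re.compile(r"<is_correct>\s*(true|false)\s*</is_correct>", re.IGNORECASE)


def parse_verdict(judge_output: str) -> bool:
    """Hypothetical helper: read the true/false verdict from a judge response."""
    match = VERDICT.search(judge_output)
    if match is None:
        raise ValueError("Judge output contains no <is_correct> verdict")
    return match.group(1).lower() == "true"


correct = 45  # Assumption: inferred from 0.6429 at question 70
marked_false = {72, 84, 93, 96}  # Questions the judge rejected in the log above
running = {}

for n in range(71, 101):
    # Rebuild just the verdict tag for each logged question
    verdict = "false" if n in marked_false else "true"
    correct += parse_verdict(f"<is_correct>{verdict}</is_correct>")
    if n % 10 == 0:
        running[n] = correct / n
        print(f"Processed {n}/100 questions. Current Accuracy: {running[n]:.4f}")

# Processed 80/100 questions. Current Accuracy: 0.6750
# Processed 90/100 questions. Current Accuracy: 0.7000
# Processed 100/100 questions. Current Accuracy: 0.7100
```

Raising on a missing tag, rather than defaulting to false, keeps a malformed judge response from silently lowering the score.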

# let's visualize our performance
plot_performance("evaluation/json_results", ["Basic RAG"], colors=["skyblue"])

[Figure: performance plot for the Basic RAG pipeline]
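
The reported F1 of 0.5193 is consistent with taking the harmonic mean of the average precision and average recall, rather than averaging per-query F1 scores. The short sketch here checks that reading; `f1_score` is a hypothetical helper, and the two toy queries are made up to show that the two definitions can disagree.

```python
def f1_score(precision: float, recall: float) -> float:
    """Hypothetical helper: harmonic mean of precision and recall."""
    if precision + recall == 0:
        return 0.0
    return 2 * precision * recall / (precision + recall)


# Rounded averages from the Basic RAG run
f1_from_log = f1_score(0.4283, 0.6592)
print(f"{f1_from_log:.4f}")  # 0.5192, within rounding of the reported 0.5193

# Made-up (precision, recall) pairs for two queries
queries = [(1.0, 1.0), (1 / 3, 1.0)]
avg_p = sum(p for p, _ in queries) / len(queries)
avg_r = sum(r for _, r in queries) / len(queries)

f1_of_averages = f1_score(avg_p, avg_r)
average_of_f1s = sum(f1_score(p, r) for p, r in queries) / len(queries)
print(f"{f1_of_averages:.2f} {average_of_f1s:.2f}")  # 0.80 0.75
```

Either definition works for comparing pipelines, as long as you use the same one at every level.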

Level 2: Document Summarization for Enhanced Retrieval

In this section, we'll improve our retrieval system by adding document summaries. Instead of embedding each chunk on its own, we'll generate a concise summary of the chunk and embed that summary together with the original content.

The summary restates the chunk's main points in a few sentences, which may bring its embedding closer to the queries it should answer.

Key steps in this process:

  1. We load the original document chunks.
  2. For each chunk, we generate a 2-3 sentence summary using Claude.
  3. We store both the original content and the summary for each chunk in a new JSON file: data/anthropic_summary_indexed_docs.json

The stored summaries add context at both the embedding and retrieval stages, which should help the system match user queries to the most relevant chunks.
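
To see the shape of a summary-indexed record without spending tokens, the three steps can be sketched offline. The helpers `add_summaries` and `first_sentence` and the sample chunk are hypothetical; `first_sentence` is only a stand-in for the Claude call, not a real summarizer.

```python
import json
from typing import Callable


def add_summaries(docs: list, summarize: Callable[[dict], str]) -> list:
    """Hypothetical helper: copy each chunk and attach a summary field."""
    return [{**doc, "summary": summarize(doc)} for doc in docs]


def first_sentence(doc: dict) -> str:
    """Stand-in for the Claude call: keep only the first sentence."""
    return doc["text"].split(". ")[0].rstrip(".") + "."


# Made-up chunk that uses the same keys as the documentation data
docs = [
    {
        "chunk_link": "https://example.com/docs#rate-limits",
        "chunk_heading": "Rate limits",
        "text": "Requests are limited per minute. Limits depend on your usage tier.",
    }
]

summarized = add_summaries(docs, first_sentence)
print(json.dumps(summarized, indent=2))
```

Each output record keeps `chunk_link`, `chunk_heading`, and `text` unchanged and gains one new `summary` key.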

Generating the Summaries and Storing Them

import json

from tqdm import tqdm


# `client` and `get_text` are defined earlier in the notebook
def generate_summaries(input_file, output_file):
    # Load the original documents
    with open(input_file) as f:
        docs = json.load(f)

    # Prepare the context about the overall knowledge base
    knowledge_base_context = "This is documentation for Anthropic, a frontier AI lab building Claude, an LLM that excels at a variety of general purpose tasks. These docs contain model details and documentation on Anthropic's APIs."

    summarized_docs = []

    # One API call per chunk
    for doc in tqdm(docs, desc="Generating summaries"):
        prompt = f"""
        You are tasked with creating a short summary of the following content from Anthropic's documentation.

        Context about the knowledge base:
        {knowledge_base_context}

        Content to summarize:
        Heading: {doc["chunk_heading"]}
        {doc["text"]}

        Please provide a brief summary of the above content in 2-3 sentences. The summary should capture the key points and be concise. We will be using it as a key part of our search pipeline when answering user queries about this content.

        Avoid using any preamble whatsoever in your response. Statements such as 'here is the summary' or 'the summary is as follows' are prohibited. You should get straight into the summary itself and be concise. Every word matters.
        """

        response = client.messages.create(
            model="claude-haiku-5-5",
            max_tokens=1024,
            messages=[{"role": "user", "content": prompt}],
        )

        summary = get_text(response).strip()

        # Keep the original fields and add the summary alongside them
        summarized_doc = {
            "chunk_link": doc["chunk_link"],
            "chunk_heading": doc["chunk_heading"],
            "text": doc["text"],
            "summary": summary,
        }
        summarized_docs.append(summarized_doc)

    # Save the summarized documents to a new JSON file
    with open(output_file, "w") as f:
        json.dump(summarized_docs, f, indent=2)

    print(f"Summaries generated and saved to {output_file}")


# Uncomment to regenerate the summaries
# generate_summaries('data/anthropic_docs.json', 'data/anthropic_summary_indexed_docs.json')
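
The prompt forbids preamble, and any filler in a summary ends up in the embedded text. If you regenerate the summaries, a quick check before embedding can catch records that slipped through. This is a minimal sketch: `find_problems` and the sample records are hypothetical, and it only looks for the two phrases named in the prompt.

```python
REQUIRED_KEYS = {"chunk_link", "chunk_heading", "text", "summary"}
PREAMBLES = ("here is the summary", "the summary is as follows")


def find_problems(docs: list) -> list:
    """Hypothetical helper: return (index, reason) for each suspect record."""
    problems = []
    for i, doc in enumerate(docs):
        missing = REQUIRED_KEYS - doc.keys()
        if missing:
            problems.append((i, f"missing keys: {sorted(missing)}"))
            continue
        summary = doc["summary"].strip().lower()
        if not summary:
            problems.append((i, "empty summary"))
        elif summary.startswith(PREAMBLES):
            problems.append((i, "starts with preamble"))
    return problems


# Made-up records: one clean, one with preamble, one without a summary
base = {"chunk_link": "link", "chunk_heading": "Heading", "text": "Body"}
sample = [
    {**base, "summary": "Explains rate limits."},
    {**base, "summary": "Here is the summary: rate limits."},
    dict(base),
]

problems = find_problems(sample)
print(problems)  # [(1, 'starts with preamble'), (2, "missing keys: ['summary']")]
```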

Summary-Indexed Vector Database Creation

Here, we create a new vector database for our summary-enhanced chunks. For each chunk, we join the heading, the original text, and the generated summary into a single string and embed that string.

Key features of this process:

  1. We create embeddings for the combined text (heading + original content + summary) using the Voyage AI API.
  2. The embeddings and full metadata (including summaries) are stored in our vector database.
  3. We cache query embeddings, so a repeated query doesn't trigger another API call.
  4. The database is saved to disk, so future sessions can load it without re-embedding.

Because each embedding now reflects both the chunk's details and its main points, retrieval should surface more relevant chunks.
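
Step 1 relies on one invariant: after embedding in batches and flattening, embedding i must still belong to chunk i, since metadata is looked up by position. A minimal sketch of that batching logic follows, where `fake_embed` is a hypothetical stand-in for the Voyage call and the chunks are made up.

```python
batch_sizes = []


def fake_embed(batch: list) -> list:
    """Hypothetical stand-in for the embedding API: one 1-D vector per text."""
    batch_sizes.append(len(batch))
    return [[float(len(text))] for text in batch]


# 300 made-up chunks with the same keys as the summary-indexed data
data = [
    {"chunk_heading": f"Heading {i}", "text": "x" * i, "summary": "Summary."}
    for i in range(300)
]

# Heading + text + summary, joined by blank lines
texts = [f"{d['chunk_heading']}\n\n{d['text']}\n\n{d['summary']}" for d in data]

batch_size = 128
batches = [fake_embed(texts[i : i + batch_size]) for i in range(0, len(texts), batch_size)]

# Flatten in order so embeddings[i] lines up with data[i]
embeddings = [vector for batch in batches for vector in batch]

print(batch_sizes)  # [128, 128, 44]
print(len(embeddings))  # 300
```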

import json
import os
import pickle
import numpy as np
import voyageai
class SummaryIndexedVectorDB:
def __init__(self, name, api_key=None):
if api_key is None:
api_key = os.getenv("VOYAGE_API_KEY")
self.client = voyageai.Client(api_key=api_key)
self.name = name
self.embeddings = []
self.metadata = []
self.query_cache = {}
self.db_path = f"./data/{name}/summary_indexed_vector_db.pkl"
def load_data(self, data_file):
# Check if the vector database is already loaded
if self.embeddings and self.metadata:
print("Vector database is already loaded. Skipping data loading.")
return
# Check if vector_db.pkl exists
if os.path.exists(self.db_path):
print("Loading vector database from disk.")
self.load_db()
return
with open(data_file) as f:
data = json.load(f)
texts = [
f"{item['chunk_heading']}\n\n{item['text']}\n\n{item['summary']}" for item in data
] # Embed Chunk Heading + Text + Summary Together
# Embed more than 128 documents with a for loop
batch_size = 128
result = [
self.client.embed(texts[i : i + batch_size], model="voyage-2").embeddings
for i in range(0, len(texts), batch_size)
]
# Flatten the embeddings
self.embeddings = [embedding for batch in result for embedding in batch]
self.metadata = data # Store the entire item as metadata
self.save_db()
# Save the vector database to disk
print("Vector database loaded and saved.")
def search(self, query, k=3, similarity_threshold=0.75):
query_embedding = None
if query in self.query_cache:
query_embedding = self.query_cache[query]
else:
query_embedding = self.client.embed([query], model="voyage-2").embeddings[0]
self.query_cache[query] = query_embedding
if not self.embeddings:
raise ValueError("No data loaded in the vector database.")
similarities = np.dot(self.embeddings, query_embedding)
top_indices = np.argsort(similarities)[::-1]
top_examples = []
for idx in top_indices:
if similarities[idx] >= similarity_threshold:
example = {
"metadata": self.metadata[idx],
"similarity": similarities[idx],
}
top_examples.append(example)
if len(top_examples) >= k:
break
self.save_db()
return top_examples
def save_db(self):
data = {
"embeddings": self.embeddings,
"metadata": self.metadata,
"query_cache": json.dumps(self.query_cache),
}
# Ensure the directory exists
os.makedirs(os.path.dirname(self.db_path), exist_ok=True)
with open(self.db_path, "wb") as file:
pickle.dump(data, file)
def load_db(self):
if not os.path.exists(self.db_path):
raise ValueError(
"Vector database file not found. Use load_data to create a new database."
)
with open(self.db_path, "rb") as file:
data = pickle.load(file)
self.embeddings = data["embeddings"]
self.metadata = data["metadata"]
self.query_cache = json.loads(data["query_cache"])
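
Two details of `search` are easy to miss: the dot product equals cosine similarity only for unit-length vectors, and the 0.75 threshold can leave you with fewer than k results. A minimal sketch with made-up 2-D vectors shows both; `normalize` and `top_k` are hypothetical helpers that mirror the ranking logic without NumPy.

```python
import math


def normalize(vector: tuple) -> tuple:
    """Hypothetical helper: scale a 2-D vector to unit length."""
    length = math.hypot(*vector)
    return tuple(x / length for x in vector)


def top_k(vectors: dict, query: tuple, k: int = 3, threshold: float = 0.75) -> list:
    """Hypothetical helper: rank by dot product, keep up to k above the threshold."""
    scores = {name: sum(a * b for a, b in zip(v, query)) for name, v in vectors.items()}
    ranked = sorted(scores.items(), key=lambda item: item[1], reverse=True)
    return [(name, round(score, 2)) for name, score in ranked if score >= threshold][:k]


# Made-up chunk vectors of different lengths
raw = {"A": (2, 0), "B": (4, 3), "C": (3, 4), "D": (0, 5)}
query = (1, 0)

# Without normalization, longer vectors outrank the best-aligned one
unnormalized = top_k(raw, query)
print(unnormalized)  # [('B', 4), ('C', 3), ('A', 2)]

# With unit vectors, scores are cosines and only two clear the threshold
normalized = top_k({name: normalize(v) for name, v in raw.items()}, query)
print(normalized)  # [('A', 1.0), ('B', 0.8)]
```

If you swap in a different embedding model, check whether it returns unit-length vectors before reusing the same threshold.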

Enhanced Retrieval Using Summary-Indexed Embeddings

In this section, we implement retrieval on top of our new summary-indexed vector database, whose embeddings cover each chunk's summary as well as its original content.

Key aspects of this updated retrieval process:

  1. We search the vector database with the query embedding and retrieve up to k of the most similar chunks (here, k=3).
  2. For each retrieved chunk, we include the heading, full text, and summary in the context provided to the LLM.
  3. The LLM uses this enriched context to answer the user's query.

With summaries in both the embeddings and the prompt, the LLM sees a concise overview (the summary) and the details (the full text) for each chunk, which may lead to more accurate and relevant answers.
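
It can help to see what step 2 puts in the prompt for a single chunk. This is a minimal sketch, assuming a made-up search result; `format_document` is a hypothetical helper, and its text-only mode is there for comparison rather than as a copy of the basic pipeline's format.

```python
def format_document(chunk: dict, include_summary: bool = True) -> str:
    """Hypothetical helper: wrap one chunk in <document> tags for the prompt."""
    parts = [chunk["chunk_heading"], f"Text:\n{chunk['text']}"]
    if include_summary:
        parts.append(f"Summary:\n{chunk['summary']}")
    body = "\n\n".join(parts)
    return f"<document>\n{body}\n</document>"


# Made-up search result with the same shape that search() returns
results = [
    {
        "metadata": {
            "chunk_heading": "Rate limits",
            "text": "Requests are limited per minute. Limits depend on your usage tier.",
            "summary": "Per-minute limits vary by tier.",
        },
        "similarity": 0.82,
    }
]

enriched = "\n".join(format_document(r["metadata"]) for r in results)
text_only = "\n".join(format_document(r["metadata"], include_summary=False) for r in results)

print(enriched)
print("Extra characters from summaries:", len(enriched) - len(text_only))
```

The summaries lengthen every prompt by a few sentences per chunk, so they trade extra input tokens for extra context.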

def retrieve_level_two(query, db):
results = db.search(query, k=3)
context = ""
for result in results:
chunk = result["metadata"]
context += f"\n <document> \n {chunk['chunk_heading']}\n\nText\n {chunk['text']} \n\nSummary: \n {chunk['summary']} \n </document> \n" # show model all 3 items
return results, context
def answer_query_level_two(query, db):
documents, context = retrieve_base(query, db)
prompt = f"""
You have been tasked with helping us to answer the following query:
<query>
{query}
</query>
You have access to the following documents which are meant to provide context as you answer the query:
<documents>
{context}
</documents>
Please remain faithful to the underlying context, and only deviate from it if you are 100% sure that you know the answer already.
Answer the question now, and avoid providing preamble such as 'Here is the answer', etc
"""
response = client.messages.create(
model="claude-haiku-5-5",
max_tokens=2500,
messages=[{"role": "user", "content": prompt}],
)
return get_text(response)
# Initialize the SummaryIndexedVectorDB
level_two_db = SummaryIndexedVectorDB("anthropic_docs_v2")
level_two_db.load_data("data/anthropic_summary_indexed_docs.json")
import pandas as pd
# Run the evaluations
avg_precision, avg_recall, avg_mrr, f1, precisions, recalls, mrrs = evaluate_retrieval(
retrieve_level_two, eval_data, level_two_db
)
e2e_accuracy, e2e_results = evaluate_end_to_end(answer_query_level_two, level_two_db, eval_data)
# Create a DataFrame
df = pd.DataFrame(
{
"question": [item["question"] for item in eval_data],
"retrieval_precision": precisions,
"retrieval_recall": recalls,
"retrieval_mrr": mrrs,
"e2e_correct": e2e_results,
}
)
# Save to CSV
df.to_csv("evaluation/csvs/evaluation_results_detailed_level_two.csv", index=False)
print("Detailed results saved to evaluation_results_detailed.csv")
# Print the results
print(f"Average Precision: {avg_precision:.4f}")
print(f"Average Recall: {avg_recall:.4f}")
print(f"Average MRR: {avg_mrr:.4f}")
print(f"Average F1: {f1:.4f}")
print(f"End-to-End Accuracy: {e2e_accuracy:.4f}")
# Save the results to a file
with open("evaluation/json_results/evaluation_results_level_two.json", "w") as f:
json.dump(
{
"name": "Summary Indexing",
"average_precision": avg_precision,
"average_recall": avg_recall,
"average_f1": f1,
"average_mrr": avg_mrr,
"end_to_end_accuracy": e2e_accuracy,
},
f,
indent=2,
)
print(
"Evaluation complete. Results saved to evaluation_results_level_two.json, evaluation_results_detailed_level_two.csv"
)
Loading vector database from disk.

Evaluating Retrieval:  12%|█▏        | 12/100 [00:00<00:05, 16.06it/s]
Processed 10/100 items. Current Avg Precision: 0.5000, Avg Recall: 0.8000, Avg MRR: 0.8500

Evaluating Retrieval:  22%|██▏       | 22/100 [00:01<00:04, 15.74it/s]
Processed 20/100 items. Current Avg Precision: 0.4000, Avg Recall: 0.6750, Avg MRR: 0.6667

Evaluating Retrieval:  32%|███▏      | 32/100 [00:01<00:04, 16.51it/s]
Processed 30/100 items. Current Avg Precision: 0.4333, Avg Recall: 0.7000, Avg MRR: 0.7222

Evaluating Retrieval:  42%|████▏     | 42/100 [00:02<00:03, 17.05it/s]
Processed 40/100 items. Current Avg Precision: 0.4667, Avg Recall: 0.7125, Avg MRR: 0.7667

Evaluating Retrieval:  52%|█████▏    | 52/100 [00:03<00:02, 16.18it/s]
Processed 50/100 items. Current Avg Precision: 0.4600, Avg Recall: 0.7200, Avg MRR: 0.7700

Evaluating Retrieval:  62%|██████▏   | 62/100 [00:03<00:02, 17.23it/s]
Processed 60/100 items. Current Avg Precision: 0.4611, Avg Recall: 0.7361, Avg MRR: 0.8000

Evaluating Retrieval:  72%|███████▏  | 72/100 [00:04<00:01, 17.01it/s]
Processed 70/100 items. Current Avg Precision: 0.4429, Avg Recall: 0.7060, Avg MRR: 0.7595

Evaluating Retrieval:  82%|████████▏ | 82/100 [00:05<00:01, 15.70it/s]
Processed 80/100 items. Current Avg Precision: 0.4583, Avg Recall: 0.7302, Avg MRR: 0.7896

Evaluating Retrieval:  92%|█████████▏| 92/100 [00:05<00:00, 15.71it/s]
Processed 90/100 items. Current Avg Precision: 0.4593, Avg Recall: 0.7287, Avg MRR: 0.7889

Evaluating Retrieval: 100%|██████████| 100/100 [00:06<00:00, 16.18it/s]

Processed 100/100 items. Current Avg Precision: 0.4533, Avg Recall: 0.7142, Avg MRR: 0.7733
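
The retrieval log reports precision, recall, and MRR but not F1. The sketch below shows one way to read these numbers. It assumes that each query has a set of correct chunk IDs and that F1 is the harmonic mean of the two averages; `query_metrics`, `f1_from_averages`, and the chunk IDs are hypothetical names, not the internals of `evaluate_retrieval`.

```python
def query_metrics(retrieved, relevant):
    # Hypothetical per-query scoring: retrieved is a ranked list, relevant is a set.
    hits = sum(1 for doc in retrieved if doc in relevant)
    precision = hits / len(retrieved) if retrieved else 0.0
    recall = hits / len(relevant) if relevant else 0.0
    # Reciprocal rank of the first correct chunk, or 0 if none was retrieved.
    reciprocal_rank = next(
        (1 / rank for rank, doc in enumerate(retrieved, start=1) if doc in relevant), 0.0
    )
    return precision, recall, reciprocal_rank


def f1_from_averages(precision, recall):
    # Assumption: F1 is computed once from the averaged precision and recall.
    total = precision + recall
    return 2 * precision * recall / total if total else 0.0


# One correct chunk, found at rank 2 of k=3: precision 1/3, recall 1, reciprocal rank 1/2.
print(query_metrics(["b", "a", "c"], {"a"}))

# Final averages from the log above.
print(f"{f1_from_averages(0.4533, 0.7142):.4f}")  # prints 0.5546
```

With `k=3`, a query that has only one correct chunk can score at most 1/3 on precision even when retrieval finds it, which is one plausible reason average precision sits well below recall.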

Evaluating End-to-End:   1%|          | 1/100 [00:04<07:26,  4.51s/it]

<content>
<explanation>The Generated Answer is correct. It contains all the key information from the Correct Answer about creating multiple test cases - specifically that you need to click the 'Add Test Case' button and fill in values for variables in your prompt for each new test case. While the Generated Answer provides additional details about running the evaluation suite and updating prompts, these extra details don't contradict the core information, they just provide supplementary context. The fundamental process described for creating multiple test cases is the same in both answers.</explanation>
<is_correct>true</is_correct>
</content>


Evaluating End-to-End:   2%|▏         | 2/100 [00:10<08:26,  5.17s/it]

<content>
<explanation>The Generated Answer is correct. It captures the key points from the Correct Answer:
1. It correctly identifies Voyage AI as Anthropic's recommended embeddings provider
2. It mentions that Voyage AI offers customized/domain-specific models
3. It notes that Voyage AI provides bespoke fine-tuned models for individual customers
4. It mentions specific domains like finance and healthcare

While the Generated Answer provides more specific details about Voyage AI's model offerings that aren't mentioned in the Correct Answer, this additional information doesn't contradict anything in the Correct Answer - it simply provides more detail. The core substance of both answers is the same: Voyage AI is recommended and offers both domain-specific and customized models.</explanation>
<is_correct>true</is_correct>
</content>


Evaluating End-to-End:   3%|▎         | 3/100 [00:15<08:43,  5.40s/it]

<content>
<explanation>The Generated Answer is correct as it covers all the key points mentioned in the Correct Answer and even provides additional helpful details. Both answers mention the same key success metrics: accuracy, F1 score, consistency, structure, speed, and bias/fairness. Both answers also address the relationship between model choice and latency. While the Generated Answer provides more specific details about model options (mentioning claude-3-haiku and Sonnet specifically), this additional detail doesn't contradict the Correct Answer but rather expands upon it. The core message about choosing the right model to reduce latency while meeting performance requirements is consistent between both answers.</explanation>
<is_correct>true</is_correct>
</content>


Evaluating End-to-End:   4%|▍         | 4/100 [00:19<07:45,  4.84s/it]

<content>
<explanation>The generated answer is partially correct but misses a key element from the correct answer. While both answers correctly identify parallel evaluation/testing as one advantage, the second point differs significantly. The correct answer specifically mentions Claude for Sheets' excellence at office tasks like survey analysis and online data processing, while the generated answer instead talks about an integrated workflow and centralized environment. This represents a substantial difference in the functionality being described. Since one of the two key advantages is missing from the generated answer, it cannot be considered fully correct.</explanation>
<is_correct>false</is_correct>
</content>


Evaluating End-to-End:   5%|▌         | 5/100 [00:24<07:29,  4.73s/it]

<content>
<explanation>The Generated Answer is correct. Both answers convey the same core information - that missing the "\n\nHuman:" and "\n\nAssistant:" turns in the prompt will result in an API error. The Generated Answer actually provides slightly more context by explaining that these turns are expected to indicate the start of human input and assistant response, but this additional detail doesn't change the fundamental correctness of the answer. There are no contradictions between the two answers, and no critical information from the Correct Answer is missing from the Generated Answer.</explanation>
<is_correct>true</is_correct>
</content>


Evaluating End-to-End:   6%|▌         | 6/100 [00:30<08:16,  5.28s/it]

<content>
<explanation>The Generated Answer is correct. It captures all the key points from the Correct Answer:

1. It correctly states that tool use requests are priced the same way as regular API requests
2. It accurately lists all the additional token sources that contribute to the total cost:
   - Tools parameter
   - Tool use content blocks
   - Tool result content blocks
   - Special system prompt
3. It explains that these additional tokens are added to the normal input/output tokens to calculate the total cost

The Generated Answer actually provides slightly more detail than the Correct Answer, but doesn't contradict it in any way. The core message that tool use requests follow the same pricing structure but include additional tokens that affect the total cost is preserved in both answers.</explanation>
<is_correct>true</is_correct>
</content>


Evaluating End-to-End:   7%|▋         | 7/100 [00:34<07:15,  4.69s/it]

<content>
<explanation>The Generated Answer is correct. It contains all the essential information from the Correct Answer - specifically the release date (June 27th, 2024) and what features will be available (API usage, billing details, and rate limits). While the Correct Answer provides slightly more detail by mentioning the specific tabs (Usage, Cost, and Rate Limits), this is a minor detail that doesn't change the core meaning. Both answers convey the same fundamental information about what will be available and when.</explanation>
<is_correct>true</is_correct>
</content>


Evaluating End-to-End:   8%|▊         | 8/100 [00:39<07:21,  4.80s/it]

<content>
<explanation>The Generated Answer is incorrect because it misses a critical element from the Correct Answer. While both answers discuss latency implications of CoT, the Generated Answer fails to mention one of the key decision factors - whether the task requires in-depth thinking that a human would need to work through. The Generated Answer focuses heavily on performance and latency considerations, essentially repeating the same point twice, but doesn't address the fundamental question of whether the task's complexity actually warrants using CoT in the first place. This is a significant omission since it's one of the two key factors mentioned in the Correct Answer for determining when CoT is appropriate.</explanation>
<is_correct>false</is_correct>
</content>


Evaluating End-to-End:   9%|▉         | 9/100 [00:43<07:10,  4.73s/it]

<content>
<explanation>The Generated Answer is correct as it conveys the same core message as the Correct Answer. Both answers emphasize that Claude can be used to summarize PDF documents, making it easier to understand long documents without reading everything. While the Generated Answer provides additional details about text analysis capabilities and mentions the Claude Cookbooks, these are supplementary details that don't contradict the core message. The essential functionality - uploading PDFs and getting summaries to more easily digest long documents - is accurately captured in both answers.</explanation>
<is_correct>true</is_correct>
</content>


Evaluating End-to-End:  10%|█         | 10/100 [00:47<06:44,  4.49s/it]

<content>
<explanation>The Generated Answer is correct. Both answers indicate that you can view the API rate limits in a "Rate Limits" tab within Anthropic's console interface. While the Correct Answer specifically mentions "Developer Console" and the Generated Answer just says "Claude Console," this is a minor difference in terminology that doesn't change the core substance of the answer. Both answers convey the same essential information - that rate limits can be viewed in a dedicated Rate Limits tab.</explanation>
<is_correct>true</is_correct>
</content>

Processed 10/100 questions. Current Accuracy: 0.8000

Evaluating End-to-End:  11%|█         | 11/100 [00:54<07:41,  5.19s/it]

<content>
<explanation>The generated answer is incorrect when compared to the correct answer. While the generated answer provides several reasonable metrics for evaluating a ticket classification system, it misses the specific key metrics mentioned in the correct answer: the 95th percentile response time and average cost per classification. The generated answer discusses cost and speed in more general terms, but doesn't mention these specific metrics that were identified in the correct answer. While the additional metrics suggested in the generated answer (like robustness, explainability, adaptability, etc.) might be useful, they don't align with the specific metrics outlined in the correct answer. Since the generated answer is missing these critical pieces of information from the correct answer, it should be marked as incorrect.</explanation>
<is_correct>false</is_correct>
</content>


Evaluating End-to-End:  12%|█▏        | 12/100 [00:59<07:39,  5.22s/it]

<content>
<explanation>The Generated Answer is correct. It accurately describes both methods of specifying system prompts:

1. For Text Completions API: Both answers indicate that the system prompt goes before the first "\n\nHuman:" turn in the prompt text.

2. For Messages API: Both answers specify that the system prompt is provided using the "system" parameter in the API request.

The Generated Answer actually provides helpful concrete code examples to illustrate these concepts, which goes beyond but doesn't contradict the Correct Answer. The substance and core information about how to specify system prompts in both APIs is consistent between the two answers.</explanation>
<is_correct>true</is_correct>
</content>


ERROR:root:XML parsing error: mismatched tag: line 9, column 2
Evaluating End-to-End:  13%|█▎        | 13/100 [01:07<08:35,  5.92s/it]

<content>
<explanation>
The generated answer, while detailed and structured, misses a key element from the correct answer. The correct answer specifically mentions using tags like <thinking> and <answer> in combination with chain of thought reasoning where Claude explains its step-by-step thinking process. While the generated answer does discuss using XML tags and breaking down tasks into steps, it doesn't explicitly mention the core concept of using <thinking> tags to prompt Claude to show its reasoning process.

The generated answer focuses more on a general methodology of breaking down tasks and using XML tags for structure, rather than the specific combination of XML tags with chain of thought reasoning that the correct answer describes. The correct answer provides a more focused and specific approach about using tags to explicitly prompt Claude's reasoning process.

Additionally, the correct answer provides a specific example of how to prompt Claude ("Before answering, explain your reasoning step-by-step in <thinking> tags"), which is a crucial piece of information missing from the generated answer.
</explanation>
<is_correct>false</is_correct>
</content>


Evaluating End-to-End:  14%|█▍        | 14/100 [01:13<08:36,  6.01s/it]

<content>
<explanation>The generated answer is incorrect for several reasons:

1. While it correctly identifies that accuracy, cost, and response time are measured, it fails to provide the specific values that were given in the correct answer (89.01% accuracy, 1.61 seconds for 95th percentile response time, $0.0004 per request).

2. The response time metric is described incorrectly - the correct answer specifically mentions "95th percentile response time" while the generated answer refers to "average time."

3. The cost metric is described differently - the correct answer specifies "cost per request routing" while the generated answer refers to "total cost."

4. The generated answer includes placeholder text ([RESULT_ACCURACY], [RESULT_COST], [RESULT_RESPONSE_TIME]) instead of actual values.

These differences and omissions make the generated answer incomplete and partially incorrect compared to the correct answer.</explanation>
<is_correct>false</is_correct>
</content>


Evaluating End-to-End:  15%|█▌        | 15/100 [01:18<07:52,  5.55s/it]

<content>
<explanation>The Generated Answer is correct. It captures all three key elements from the Correct Answer:
1. Having clear success criteria
2. Having ways to empirically test against those criteria
3. Having a first draft prompt to improve

The Generated Answer even presents these points in the same order as the Correct Answer. While it adds an additional detail about using the prompt generator in the Claude Console, this extra information doesn't contradict the core message and doesn't affect the fundamental correctness of the answer. The substance and main requirements are identical between both answers.</explanation>
<is_correct>true</is_correct>
</content>


Evaluating End-to-End:  16%|█▌        | 16/100 [01:22<07:11,  5.14s/it]

<content>
<explanation>The Generated Answer is correct. It captures the key distinction between how mid-response prompting works in both APIs:
1. For the Text Completions API, it mentions that you can pre-fill part of the response in the prompt
2. For the Messages API, it explains that you can continue a response by setting the last message to have the assistant role

The Generated Answer essentially communicates the same information as the Correct Answer, just with slightly more detailed wording. There are no contradictions or missing critical pieces of information between the two answers.</explanation>
<is_correct>true</is_correct>
</content>


Evaluating End-to-End:  17%|█▋        | 17/100 [01:29<07:51,  5.68s/it]

<content>
<explanation>The Generated Answer is correct as it captures the essential point made in the Correct Answer - that Claude's response with a role-based system prompt produces a more detailed, structured, and actionable financial analysis compared to not having a specific role. In fact, the Generated Answer goes into even more specific detail about how the analysis differs, breaking down concrete examples of the improvements (like flagging CAC concerns and providing strategic recommendations). While it provides more granular details than the Correct Answer, it does not contradict anything in the Correct Answer and maintains the same core message about the role-based prompt leading to more insightful and structured analysis. The key comparison point about the quality difference between role-based and non-role-based responses is preserved in both answers.</explanation>
<is_correct>true</is_correct>
</content>


Evaluating End-to-End:  18%|█▊        | 18/100 [01:37<08:42,  6.38s/it]

<content>
<explanation>
The Generated Answer is correct as it captures the key elements from the Correct Answer:

1. It mentions important quantitative metrics (F1 score is explicitly mentioned in both answers)
2. It explains that specific targets should be determined based on industry benchmarks and prior experiments (mentioned in both answers)

While the Generated Answer provides more specific examples and detailed metrics (like response time and percentage of non-toxic outputs) that aren't in the Correct Answer, this additional detail doesn't contradict the core message. It's simply elaborating on the basic framework established in the Correct Answer.

The Generated Answer maintains the essential substance of the Correct Answer - that quantitative metrics should be used to evaluate sentiment analysis models, and that targets should be set based on industry standards and prior experience. There are no critical omissions or contradictions between the two answers.
</explanation>
<is_correct>true</is_correct>
</content>


ERROR:root:XML parsing error: mismatched tag: line 9, column 182
Evaluating End-to-End:  19%|█▉        | 19/100 [01:41<07:41,  5.70s/it]

<content>
<explanation>The Generated Answer is correct. It captures the key elements from the Correct Answer:
1. The core concept of combining XML tags with other prompt engineering techniques
2. Specifically mentions multishot prompting using <examples> tags
3. Mentions chain of thought using <thinking> and <answer> tags
4. Notes that this creates "super-structured, high-performance prompts"

While the wording is slightly different, the substance and meaning are identical. There are no missing critical pieces of information and no contradictions between the two answers.</explanation>
<is_correct>true</is_correct>
</content>


Evaluating End-to-End:  20%|██        | 20/100 [01:48<08:10,  6.13s/it]

<content>
<explanation>The Generated Answer is correct as it captures the essential elements from the Correct Answer. Both answers describe using Claude to grade LLM outputs by:

1. Providing it with the output to be graded
2. Using a detailed rubric as evaluation criteria
3. Having the LLM evaluate the output against the rubric to determine correctness

While the Generated Answer goes into more implementation details (like specific functions and steps), the core concept matches the Correct Answer. There are no contradictions between the two answers, and no critical pieces of information from the Correct Answer are missing from the Generated Answer. The differences are mainly in the level of detail provided, not in the fundamental approach described.</explanation>
<is_correct>true</is_correct>
</content>

Processed 20/100 questions. Current Accuracy: 0.7000
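
The judge printed 15 `true` verdicts for the first 20 questions, yet the running accuracy is 0.7000 (14 of 20). The likely cause is question 19: its explanation contains unclosed tags such as `<thinking>`, the XML parse failed, and an answer that hits a parsing error is not added to the count of correct answers behind the running accuracy. A minimal sketch of a more tolerant parser follows, assuming the judge output has the `<content>` layout shown in this log; `parse_verdict` and the sample string are hypothetical.

```python
import re
import xml.etree.ElementTree as ET


def parse_verdict(judge_output):
    # Hypothetical helper: try strict XML first, then fall back to a regex.
    try:
        verdict = ET.fromstring(judge_output.strip()).findtext("is_correct")
    except ET.ParseError:
        verdict = None

    if verdict is None:
        matches = re.findall(
            r"<is_correct>\s*(true|false)\s*</is_correct>", judge_output, re.IGNORECASE
        )
        if not matches:
            raise ValueError("No is_correct verdict found in judge output")
        # Assumption: the verdict follows the explanation, so take the last match.
        verdict = matches[-1]

    return verdict.strip().lower() == "true"


# The unclosed <thinking> tag makes this string invalid XML.
sample_output = (
    "<content><explanation>Mentions <thinking> tags.</explanation>"
    "<is_correct>true</is_correct></content>"
)
print(parse_verdict(sample_output))  # prints True
```

Raising an error when no verdict is found, rather than returning `False`, keeps parsing failures separate from genuinely incorrect answers.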

Evaluating End-to-End:  21%|██        | 21/100 [01:53<07:43,  5.87s/it]

<content>
<explanation>The Generated Answer is correct as it contains all the essential steps and information present in the Correct Answer. Both answers outline the same key process:
1. Accessing/subscribing to the model on AWS Marketplace
2. Selecting the model and agreeing to terms
3. Obtaining the Product ARN for the region
4. Creating a JupyterLab space in SageMaker Studio
5. Using Voyage's notebook to deploy the model with the ARN

The Generated Answer actually provides slightly more detail in its step-by-step breakdown, but the core substance matches the Correct Answer completely. There are no contradictions or missing critical pieces of information.</explanation>
<is_correct>true</is_correct>
</content>


Evaluating End-to-End:  22%|██▏       | 22/100 [02:00<07:52,  6.06s/it]

<content>
<explanation>The generated answer is incorrect because it misses several key points from the correct answer and provides different guidance. Specifically:

1. The correct answer emphasizes using a SINGLE tool, while the generated answer talks about tools in plural without this key specification.

2. The correct answer mentions explicitly setting tool_choice to instruct the model to use the tool, which is completely missing from the generated answer.

3. The correct answer emphasizes that tool names/descriptions should be from the model's perspective since it will pass the input to the tool - this important perspective consideration is missing from the generated answer.

Instead, the generated answer focuses more on the general process of tool usage and implementation details that weren't part of the core guidance in the correct answer. While some of the implementation details provided might be useful, it misses the specific key points that were identified as critical for getting JSON output using tools.</explanation>
<is_correct>false</is_correct>
</content>


Evaluating End-to-End:  23%|██▎       | 23/100 [02:07<08:11,  6.39s/it]

<content>
<explanation>The Generated Answer is correct and actually provides more detailed information than the Correct Answer while maintaining all the key points. The Generated Answer covers all the essential elements mentioned in the Correct Answer:

1. Vision capabilities of Claude 3 Haiku
2. Faster and more performant nature compared to Claude Instant 1.2
3. Higher intelligence/better capabilities
4. More up-to-date capabilities (implied through the description of advanced features)

The Generated Answer then goes beyond this to provide additional details about context windows, specific pricing, and other technical specifications. While these details aren't in the Correct Answer, they don't contradict it and only serve to provide more context. The core message and key differences between the models are accurately represented in both answers.</explanation>
<is_correct>true</is_correct>
</content>


Evaluating End-to-End:  24%|██▍       | 24/100 [02:10<07:02,  5.56s/it]

<content>
<explanation>The Generated Answer is correct. Both answers emphasize the same key point - that using examples helps reduce misinterpretation of instructions when working with Claude. While the Generated Answer adds some additional detail about enforcing uniform structure and style, this doesn't contradict the core message, and the fundamental benefit of reducing misinterpretation is clearly stated in both answers. The Generated Answer effectively captures the essential concept presented in the Correct Answer, just with slightly different wording and additional context.</explanation>
<is_correct>true</is_correct>
</content>


Evaluating End-to-End:  25%|██▌       | 25/100 [02:16<06:58,  5.58s/it]

<content>
<explanation>The Generated Answer, while providing additional details about resource efficiency and other benefits, does not directly address the key advantage mentioned in the Correct Answer - which is the ability to adapt models to new domains by providing domain-specific context in prompts without retraining. While the Generated Answer isn't wrong in what it states, it misses this critical piece of information about domain adaptation through context provision that is central to the Correct Answer. The Generated Answer focuses more on operational benefits (resource efficiency, speed, etc.) rather than the core functional advantage of domain adaptation through contextual prompting that was specified in the Correct Answer.</explanation>
<is_correct>false</is_correct>
</content>


Evaluating End-to-End:  26%|██▌       | 26/100 [02:20<06:24,  5.20s/it]

<content>
<explanation>The Generated Answer is correct. Both answers convey the same core information - that users can get started quickly by making a copy of Anthropic's provided Claude for Sheets template workbook. While the Generated Answer provides additional details about next steps after copying the template, the fundamental starting point matches the Correct Answer. There are no contradictions between the two answers, and the Generated Answer includes the key piece of information about making a copy of the template.</explanation>
<is_correct>true</is_correct>
</content>


Evaluating End-to-End:  27%|██▋       | 27/100 [02:25<06:15,  5.15s/it]

<content>
<explanation>The Generated Answer is correct as it captures the essential meaning of the Correct Answer. Both answers explain that:

1. The "index" field identifies which specific content block the text delta applies to
2. The field is used to track/update content for specific blocks in the response
3. Both imply the relationship between the index and the streaming of text content

While they use slightly different wording and structure, the fundamental explanation of how the index field relates to text streaming and content blocks is consistent between both answers. The Generated Answer may be more technical in its explanation about "cumulative results" and "Message content array," but it doesn't contradict or miss any critical information from the Correct Answer.</explanation>
<is_correct>true</is_correct>
</content>


Evaluating End-to-End:  28%|██▊       | 28/100 [02:31<06:27,  5.39s/it]

<content>
<explanation>The Generated Answer is correct and actually provides additional helpful details beyond the Correct Answer. Both answers agree on the key points:

1. Images must be base64-encoded
2. The supported formats are JPEG, PNG, GIF, and WebP
3. Images are included as part of the message content

The Generated Answer provides extra information about file size limits and maximum number of images per request, but this additional information doesn't contradict the Correct Answer - it simply provides more detail. The slight differences in how they describe the technical implementation (e.g., "image content block" vs "content field with type set to image") are minor variations in wording that describe the same fundamental concept.</explanation>
<is_correct>true</is_correct>
</content>


Evaluating End-to-End:  29%|██▉       | 29/100 [02:37<06:28,  5.47s/it]

<content>
<explanation>The Generated Answer is correct. Both answers convey the same core concept that TTFT is a specific component of overall latency, measuring specifically the time to generate the first token of a response. The Generated Answer actually provides additional relevant context about factors affecting TTFT and latency, but this extra information doesn't contradict the Correct Answer - it merely elaborates on it. The key relationship between TTFT and latency is accurately captured in both answers, with both emphasizing that TTFT is a component of overall latency that specifically measures the time to first token generation. The Generated Answer maintains the same essential meaning as the Correct Answer, just expressed with slightly different wording.</explanation>
<is_correct>true</is_correct>
</content>


Evaluating End-to-End:  30%|███       | 30/100 [02:44<06:44,  5.78s/it]

<content>
<explanation>The Generated Answer is correct as it conveys the same core message as the Correct Answer. Both answers emphasize that providing examples of edge cases to Claude can improve its performance in routing support tickets. The Generated Answer actually goes into more detail by breaking down specific types of edge cases (implicit requests, emotional prioritization, intent vs. routing, and issue prioritization) and explaining how each type of example can help improve Claude's performance. While it provides more detail than the Correct Answer, it doesn't contradict it and maintains the same fundamental point about examples improving Claude's ability to handle edge cases in ticket routing. The substance and main message are aligned between both answers.</explanation>
<is_correct>true</is_correct>
</content>

Processed 30/100 questions. Current Accuracy: 0.7333

Evaluating End-to-End:  31%|███       | 31/100 [02:50<06:51,  5.96s/it]

<content>
<explanation>The Generated Answer is correct as it captures all the essential elements of the Correct Answer. Both answers describe:

1. That Claude determines when a tool is needed and generates a tool use request
2. That this results in a stop_reason of "tool_use"
3. That the user needs to extract the tool input from Claude's request
4. That the tool execution happens client-side
5. That the results need to be sent back to Claude

The Generated Answer actually provides slightly more detail in some areas, but doesn't contradict anything in the Correct Answer. The core workflow and relationship between the stop_reason="tool_use" and the overall tool integration process is accurately represented in both answers.</explanation>
<is_correct>true</is_correct>
</content>


Evaluating End-to-End:  32%|███▏      | 32/100 [02:54<06:08,  5.43s/it]

<content>
<explanation>The Generated Answer is correct. It contains all the key elements from the Correct Answer:
1. It correctly identifies the error event as "overloaded_error"
2. It specifies that this occurs during periods of high usage
3. It correctly states that this corresponds to HTTP 529 error code in non-streaming contexts
4. It properly contextualizes this within streaming responses

The Generated Answer simply rephrases the same information in a slightly different way, but maintains all the critical substance and technical details. There are no contradictions or missing pieces of information between the two answers.</explanation>
<is_correct>true</is_correct>
</content>


Evaluating End-to-End:  33%|███▎      | 33/100 [02:58<05:34,  5.00s/it]

<content>
<explanation>The Generated Answer is correct. It identifies both types of deltas that can be contained in a content_block_delta event: text_delta and input_json_delta. While the formatting and presentation are slightly different (using a numbered list instead of prose), the substance and key information are exactly the same as the Correct Answer. Both answers convey the same two specific delta types without any omissions or contradictions.</explanation>
<is_correct>true</is_correct>
</content>


Evaluating End-to-End:  34%|███▍      | 34/100 [03:03<05:20,  4.86s/it]

<content>
<explanation>The Generated Answer is incorrect. According to the Correct Answer, Claude 3.5 Sonnet and tool use became generally available on different dates:
- Claude 3.5 Sonnet: June 20th, 2024
- Tool use: May 30th, 2024

The Generated Answer incorrectly states that both became available on the same date (June 20th, 2024). This is a critical factual error as it misses the key distinction that these were separate releases with different availability dates. The difference in timing between these releases is an important piece of information that is missing from the Generated Answer.</explanation>
<is_correct>false</is_correct>
</content>


Evaluating End-to-End:  35%|███▌      | 35/100 [03:06<04:44,  4.38s/it]

<content>
<explanation>The Generated Answer is correct in substance. While it doesn't include the specific timing (May 2024 for Europe and June 2024 for Canada), it accurately captures the key information about the order of launches - that Anthropic launched Claude.ai and the Claude iOS app in Europe first, followed by Canada. The omission of specific months doesn't change the fundamental accuracy of the sequence of events described.</explanation>
<is_correct>true</is_correct>
</content>


Evaluating End-to-End:  36%|███▌      | 36/100 [03:11<04:56,  4.64s/it]

<content>
<explanation>The Generated Answer is correct. It captures all the essential elements from the Correct Answer:

1. It correctly identifies that "tool_use" indicates Claude has decided to use a tool
2. It outlines the same key steps that need to be taken:
   - Extracting the tool name and input
   - Executing the tool code client-side
   - Sending back results in a tool_result content block

While the wording is slightly different, the substance and technical accuracy are completely aligned with the Correct Answer. There are no missing critical pieces of information and no contradictions between the two answers.</explanation>
<is_correct>true</is_correct>
</content>
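
The three steps in this verdict (extract the tool name and input, run the tool client-side, send back a `tool_result` block) can be sketched as follows. This is a minimal sketch over plain dictionaries shaped like a Messages API response; the `get_weather` tool, the `TOOLS` registry, the helper name, and the sample values are hypothetical.

```python
import json
from typing import Optional


def get_weather(location: str) -> dict:
    # Hypothetical tool: returns a fixed value instead of calling a service.
    return {"location": location, "forecast": "sunny"}


TOOLS = {"get_weather": get_weather}  # hypothetical name -> function registry


def build_tool_result_message(response: dict) -> Optional[dict]:
    """Run each requested tool and return the follow-up user message."""
    if response["stop_reason"] != "tool_use":
        return None  # Claude did not ask for a tool
    results = []
    for block in response["content"]:
        if block["type"] != "tool_use":
            continue  # skip text blocks
        output = TOOLS[block["name"]](**block["input"])
        results.append({
            "type": "tool_result",
            "tool_use_id": block["id"],  # links the result to the request
            "content": json.dumps(output),
        })
    return {"role": "user", "content": results}


# Hypothetical response, for illustration only.
sample_response = {
    "stop_reason": "tool_use",
    "content": [
        {"type": "text", "text": "Let me check."},
        {"type": "tool_use", "id": "example_id", "name": "get_weather",
         "input": {"location": "Paris"}},
    ],
}
follow_up = build_tool_result_message(sample_response)
```

In a real conversation you would append Claude's response as an assistant turn, append `follow_up` after it, and send the next request.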


Evaluating End-to-End:  37%|███▋      | 37/100 [03:15<04:42,  4.49s/it]

<content>
<explanation>The Generated Answer is correct as it conveys the same essential information as the Correct Answer. Both answers indicate that the anthropic library is used to interact with Claude/Anthropic's AI capabilities. While the Generated Answer provides slightly more detail by explaining what the anthropic library does, the core substance - that the anthropic library is the Python library used in the example - is consistent between both answers. There are no contradictions or missing critical pieces of information.</explanation>
<is_correct>true</is_correct>
</content>


Evaluating End-to-End:  38%|███▊      | 38/100 [03:20<04:48,  4.66s/it]

<content>
<explanation>The Generated Answer is correct. It captures both main authentication methods described in the Correct Answer:

1. Direct provision of AWS credentials (access key, secret key, and optional session token)
2. Using default AWS credential providers (including both the ~/.aws/credentials file and environment variables)

The Generated Answer conveys the same essential information as the Correct Answer, just with slightly different wording. There are no missing critical pieces of information and no contradictions between the two answers. The substance and meaning are equivalent.</explanation>
<is_correct>true</is_correct>
</content>


Evaluating End-to-End:  39%|███▉      | 39/100 [03:25<04:51,  4.78s/it]

<content>
<explanation>The Generated Answer is correct. It captures the same two key factors mentioned in the Correct Answer:

1. The risk/potential of prompt leaks (protecting sensitive information)
2. The impact on model performance due to added complexity

While the Generated Answer elaborates more on each factor with additional examples and details, the core substance and trade-off described is identical to the Correct Answer. Both answers emphasize the need to balance protecting against leaks with maintaining model performance. There are no contradictions between the two answers, and no critical information from the Correct Answer is missing from the Generated Answer.</explanation>
<is_correct>true</is_correct>
</content>


Evaluating End-to-End:  40%|████      | 40/100 [03:31<04:57,  4.96s/it]

<content>
<explanation>The Generated Answer is correct as it conveys the same core message as the Correct Answer. Both answers emphasize that:

1. Anthropic offers different Claude models with varying capabilities and performance characteristics
2. Selecting the right model that matches your specific needs helps optimize for speed and performance
3. The choice of model affects the balance of performance and output quality

While the Generated Answer provides additional details about model families and the model overview page, these don't contradict the Correct Answer but rather expand upon it. The fundamental point about choosing the appropriate model to reduce latency is preserved in both answers. There are no critical omissions or contradictions between the two answers.</explanation>
<is_correct>true</is_correct>
</content>

Processed 40/100 questions. Current Accuracy: 0.7750
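
The running accuracy is the share of questions counted as correct so far: 0.7750 after 40 questions means 31 were counted correct (the judge printed 32 `true` verdicts, and question 19 logged an XML parsing error). Here is a minimal sketch of how a line like this can be derived from the judge's output, assuming each response contains one `is_correct` tag. The helper names are hypothetical, and this is not necessarily how the evaluation code in this guide parses verdicts.

```python
import re

# Assumption: each judge response holds one is_correct tag with true/false.
VERDICT = re.compile(r"<is_correct>\s*(true|false)\s*</is_correct>", re.IGNORECASE)


def parse_verdict(judge_output: str) -> bool:
    """Hypothetical helper: return True if the judge marked the answer correct."""
    match = VERDICT.search(judge_output)
    if match is None:
        raise ValueError("no verdict found in judge output")
    return match.group(1).lower() == "true"


def progress_line(verdicts: list, total: int) -> str:
    """Hypothetical helper: format cumulative accuracy over the verdicts so far."""
    accuracy = sum(verdicts) / len(verdicts)
    return (f"Processed {len(verdicts)}/{total} questions. "
            f"Current Accuracy: {accuracy:.4f}")


print(progress_line([True] * 31 + [False] * 9, total=100))
# Processed 40/100 questions. Current Accuracy: 0.7750
```

Raising on a missing tag, rather than counting it as `false`, keeps judge formatting failures from being mistaken for wrong answers.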

Evaluating End-to-End:  41%|████      | 41/100 [03:36<05:02,  5.13s/it]

<content>
<explanation>The Generated Answer is correct. It contains all the essential information from the Correct Answer and even provides more detailed implementation examples. Both answers highlight the key points that:

1. You use the client.messages.stream() method
2. You iterate over the stream.text_stream attribute in a for loop

The Generated Answer expands on this with a practical code example and additional context, but the core information matches perfectly with the Correct Answer. There are no contradictions or missing critical pieces between the two answers.</explanation>
<is_correct>true</is_correct>
</content>
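
The two points the judge checks here fit together in a few lines. This is a minimal sketch, assuming `client` is an `anthropic.Anthropic()` instance; the `stream_reply` helper and its default `max_tokens` are hypothetical, and the model name is left to the caller.

```python
def stream_reply(client, model: str, prompt: str, max_tokens: int = 1024) -> str:
    """Hypothetical helper: print text as it streams and return the full reply."""
    parts = []
    # The context manager closes the underlying connection on exit.
    with client.messages.stream(
        model=model,
        max_tokens=max_tokens,  # assumed default, adjust to your use case
        messages=[{"role": "user", "content": prompt}],
    ) as stream:
        for text in stream.text_stream:  # yields text fragments in order
            print(text, end="", flush=True)
            parts.append(text)
    return "".join(parts)
```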


Evaluating End-to-End:  42%|████▏     | 42/100 [03:42<04:59,  5.16s/it]

<content>
<explanation>The Generated Answer is correct. It captures both key points from the Correct Answer:

1. It explains that you can guide Claude's response by pre-filling part of it in the messages list (though it specifically mentions the "assistant" message, which is just a more detailed explanation of the same concept)

2. It correctly identifies that the "max_tokens" parameter is used to generate short responses by limiting the length of the output

The substance and main concepts are the same between both answers, even though the exact wording differs slightly. There are no missing critical pieces of information or contradictions between the two answers.</explanation>
<is_correct>true</is_correct>
</content>


Evaluating End-to-End:  43%|████▎     | 43/100 [03:46<04:50,  5.09s/it]

<content>
<explanation>The Generated Answer is correct. Both answers convey the same core message: that when building an eval set, it's better to have a larger number of test cases with automated grading rather than fewer test cases with high-quality human grading. The Generated Answer expands on this with additional details about automated grading methods, but the fundamental point matches exactly with the Correct Answer. There are no contradictions between the two answers, and the Generated Answer includes all critical information from the Correct Answer. While the Generated Answer provides more detail, this additional context doesn't change or contradict the main point.</explanation>
<is_correct>true</is_correct>
</content>


Evaluating End-to-End:  44%|████▍     | 44/100 [03:51<04:28,  4.79s/it]

<content>
<explanation>The Generated Answer is incorrect because it misses a critical required field mentioned in the Correct Answer. According to the Correct Answer, the required fields are "index" and "delta" (where "delta" contains the type and text). The Generated Answer instead lists "type" and "text" as the required fields, which is not accurate according to the Correct Answer. While the Generated Answer correctly identifies that there needs to be text content and a type specification, it fails to mention the required "index" field and misunderstands the structure where "type" and "text" are nested within a "delta" field.</explanation>
<is_correct>false</is_correct>
</content>
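
This verdict turns on nesting: `index` and `delta` sit at the top level of the event, while the delta's own `type` and `text` sit inside `delta`. A minimal sketch of reading that shape, using a hypothetical `read_delta` helper and a made-up event; it handles only the two delta types discussed in this run, and current models may emit others.

```python
def read_delta(event: dict) -> tuple:
    """Hypothetical helper: return (block index, payload) for a delta event."""
    if event["type"] != "content_block_delta":
        raise ValueError("not a content_block_delta event")
    index, delta = event["index"], event["delta"]  # top-level fields
    if delta["type"] == "text_delta":
        return index, delta["text"]  # text is nested inside delta
    if delta["type"] == "input_json_delta":
        return index, delta["partial_json"]  # fragment of a tool input
    raise ValueError(f"unhandled delta type: {delta['type']}")


# Made-up event, for illustration only.
event = {
    "type": "content_block_delta",
    "index": 0,
    "delta": {"type": "text_delta", "text": "Hello"},
}
print(read_delta(event))  # (0, 'Hello')
```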


Evaluating End-to-End:  45%|████▌     | 45/100 [03:55<04:21,  4.76s/it]

<content>
<explanation>The Generated Answer is incorrect because it misses a critical piece of information from the Correct Answer. While it correctly mentions the Claude Cookbooks as one interactive way to learn Claude's capabilities, it completely fails to mention the Developer Console and its prompt generator tool, which is the second key interactive learning method specified in the Correct Answer. Instead, it incorrectly references "Claude for Sheets usage examples" as the second method, which wasn't mentioned in the Correct Answer at all. The omission of the Developer Console and the inclusion of incorrect information makes this answer incomplete and partially inaccurate.</explanation>
<is_correct>false</is_correct>
</content>


Evaluating End-to-End:  46%|████▌     | 46/100 [04:00<04:19,  4.81s/it]

<content>
<explanation>The Generated Answer is correct. The core concept from the Correct Answer - that breaking tasks into subtasks improves accuracy because each subtask gets Claude's full attention and reduces errors compared to handling everything at once - is fully captured in the Generated Answer's first point about accuracy. While the Generated Answer goes on to provide additional points about clarity and traceability, these are supplementary details that don't contradict the core concept. The essential reasoning about improved accuracy through focused attention on subtasks is present and aligned between both answers.</explanation>
<is_correct>true</is_correct>
</content>


Evaluating End-to-End:  47%|████▋     | 47/100 [04:06<04:28,  5.06s/it]

<content>
<explanation>The Generated Answer is correct. It captures the key distinction mentioned in the Correct Answer - that Messages streaming responses can contain multiple content blocks of varying types, making them more complex than Text Completions streaming. While the Generated Answer provides additional details about the specific implementation differences, its core message aligns with the Correct Answer's main point about the fundamental difference in complexity and structure between the two streaming formats. There are no contradictions between the answers, and the Generated Answer includes all critical information from the Correct Answer.</explanation>
<is_correct>true</is_correct>
</content>


Evaluating End-to-End:  48%|████▊     | 48/100 [04:10<04:12,  4.86s/it]

<content>
<explanation>The Generated Answer is partially incorrect. While it correctly mentions claude.ai (the web Console) as one way to experiment with Claude, it incorrectly lists the Quickstart guide/API call as the second method instead of just the web Console. The Correct Answer specifically states that the two ways are claude.ai and Anthropic's web Console, which are essentially referring to the same interface. The Generated Answer introduces a different method (API calls) that wasn't mentioned in the Correct Answer. This represents a substantive difference in the information provided, not just a difference in wording.</explanation>
<is_correct>false</is_correct>
</content>


Evaluating End-to-End:  49%|████▉     | 49/100 [04:16<04:20,  5.11s/it]

<content>
<explanation>The Generated Answer is correct. Both answers convey the same core concept that chain prompts help reduce errors and inconsistencies by breaking complex tasks into smaller, more manageable subtasks that Claude can focus on individually. While the Generated Answer provides more detailed explanations and additional benefits (like traceability and debugging), it doesn't contradict the Correct Answer. The fundamental principle - that breaking tasks into smaller pieces helps reduce errors and maintain consistency - is preserved in both answers. The additional details in the Generated Answer simply elaborate on the basic concept without changing its essential meaning.</explanation>
<is_correct>true</is_correct>
</content>


Evaluating End-to-End:  50%|█████     | 50/100 [04:21<04:10,  5.01s/it]

<content>
<explanation>The Generated Answer is correct. Both answers state that an overloaded_error event corresponds to HTTP status code 529 in a non-streaming context for the Claude API. While the Correct Answer uses slightly more formal language ("would normally correspond to"), the core information - the 529 status code - is identical in both answers. The difference in phrasing does not change the fundamental meaning or accuracy of the response.</explanation>
<is_correct>true</is_correct>
</content>

Processed 50/100 questions. Current Accuracy: 0.7600

Evaluating End-to-End:  51%|█████     | 51/100 [04:25<03:53,  4.77s/it]

<content>
<explanation>The Generated Answer is correct. It captures the exact same two ways to specify the embedding format as mentioned in the Correct Answer:

1. Both answers indicate that leaving the format unspecified will return embeddings as lists of floating-point numbers
2. Both answers state that setting the format to "base64" will return the embeddings as Base64 encodings

The Generated Answer simply presents the information in a more structured bullet-point format, but conveys the same essential information as the Correct Answer. There are no missing critical details or contradictions between the two answers.</explanation>
<is_correct>true</is_correct>
</content>


Evaluating End-to-End:  52%|█████▏    | 52/100 [04:31<04:08,  5.18s/it]

<content>
<explanation>The Generated Answer is correct as it conveys the same essential information as the Correct Answer. Both answers explain that:

1. Tool use content blocks are sent as partial JSON strings in content_block_delta events
2. The client needs to accumulate these partial JSON strings
3. The complete JSON can be parsed once a content_block_stop event is received
4. Parsing can be done using Pydantic or SDK helpers

The Generated Answer actually provides additional helpful detail by showing an example of the delta structure, but this doesn't contradict anything in the Correct Answer. The core concepts and process are described accurately and consistently between both answers.</explanation>
<is_correct>true</is_correct>
</content>
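
The accumulate-then-parse process in this verdict can be sketched with the standard library alone, using `json.loads` in place of Pydantic or the SDK helpers. The `collect_tool_inputs` helper and the sample events are hypothetical.

```python
import json
from collections import defaultdict


def collect_tool_inputs(events) -> dict:
    """Hypothetical helper: map block index -> parsed tool input."""
    buffers = defaultdict(list)  # partial JSON strings, per content block
    inputs = {}
    for event in events:
        if (event["type"] == "content_block_delta"
                and event["delta"]["type"] == "input_json_delta"):
            buffers[event["index"]].append(event["delta"]["partial_json"])
        elif event["type"] == "content_block_stop" and event["index"] in buffers:
            # The block is complete, so the joined string can now be parsed.
            raw = "".join(buffers.pop(event["index"]))
            inputs[event["index"]] = json.loads(raw) if raw else {}
    return inputs


# Made-up events: neither fragment is valid JSON on its own.
events = [
    {"type": "content_block_delta", "index": 1,
     "delta": {"type": "input_json_delta", "partial_json": '{"location": "San Fra'}},
    {"type": "content_block_delta", "index": 1,
     "delta": {"type": "input_json_delta", "partial_json": 'ncisco"}'}},
    {"type": "content_block_stop", "index": 1},
]
print(collect_tool_inputs(events))  # {1: {'location': 'San Francisco'}}
```

Buffering by `index` keeps the fragments of separate tool calls in one response from being joined together.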


Evaluating End-to-End:  53%|█████▎    | 53/100 [04:35<03:45,  4.79s/it]

<content>
<explanation>The Generated Answer is correct. It accurately identifies and describes both tutorials that Anthropic offers:
1. The GitHub tutorial which covers prompt engineering concepts with examples
2. The Google Sheets tutorial which is described as a lighter-weight version

The Generated Answer captures the key distinctions between the two tutorials and matches the substance of the Correct Answer. While the exact wording differs slightly, the essential information about both tutorials and their differences is preserved. There are no missing critical pieces of information or contradictions between the two answers.</explanation>
<is_correct>true</is_correct>
</content>


Evaluating End-to-End:  54%|█████▍    | 54/100 [04:44<04:38,  6.05s/it]

<content>
<explanation>The Generated Answer is correct and actually provides more comprehensive detail than the Correct Answer. It covers all the key points mentioned in the Correct Answer:

1. The 200K token context window
2. Tool use capabilities for integration with specialized applications
3. Multimodal input capabilities
4. Enterprise-grade security and data handling for sensitive information

The Generated Answer then goes beyond these points to provide additional relevant details about enterprise capabilities, such as HIPAA compliance, SOC II certification, reliability features, and global language support. While it contains more information than the Correct Answer, it doesn't contradict any points and includes all the critical elements specified in the Correct Answer. The additional information simply provides more context and depth to the core capabilities mentioned in the Correct Answer.</explanation>
<is_correct>true</is_correct>
</content>


Evaluating End-to-End:  55%|█████▌    | 55/100 [04:47<03:50,  5.12s/it]

<content>
<explanation>The Generated Answer is incorrect because it omits a key region where Claude.ai API and iOS app are available - the United States. While the Generated Answer correctly mentions Canada and Europe, leaving out the United States represents a significant omission of information. The availability in all three regions (United States, Canada, and Europe) is a critical part of the complete and accurate answer.</explanation>
<is_correct>false</is_correct>
</content>


Evaluating End-to-End:  56%|█████▌    | 56/100 [04:54<04:06,  5.60s/it]

<content>
<explanation>The Generated Answer is correct. It captures all the key points from the Correct Answer and even provides additional helpful detail while maintaining the same core information:

1. It correctly identifies the two main approaches (push-based with webhooks and pull-based)
2. It accurately describes that push-based is more scalable but has security implications due to requiring a public endpoint
3. It correctly states that pull-based is easier to implement but has the drawback of making unnecessary calls to the support ticket system

The Generated Answer expands on these points with more detail, but does not contradict or omit any critical information from the Correct Answer. The substance and main distinctions between the two approaches are preserved.</explanation>
<is_correct>true</is_correct>
</content>


Evaluating End-to-End:  57%|█████▋    | 57/100 [04:58<03:39,  5.11s/it]

<content>
<explanation>The Generated Answer is completely correct. It contains all the key information from the Correct Answer: the release date (May 10th, 2024), what was released (a prompt generator tool), and where it's available (through the Developer Console). The wording is slightly different but conveys exactly the same information and meaning. There are no missing critical pieces of information or contradictions between the two answers.</explanation>
<is_correct>true</is_correct>
</content>


Evaluating End-to-End:  58%|█████▊    | 58/100 [05:03<03:34,  5.10s/it]

<content>
<explanation>The Generated Answer is correct. Both answers identify the Claude 3 Sonnet model as providing the best balance of intelligence and speed for high-throughput tasks like sales forecasting and targeted marketing. While the Generated Answer provides additional details and comparisons with other models, its core conclusion matches exactly with the Correct Answer. There are no contradictions between the two answers, and the Generated Answer includes all critical information present in the Correct Answer. The additional context provided in the Generated Answer doesn't detract from its correctness.</explanation>
<is_correct>true</is_correct>
</content>


Evaluating End-to-End:  59%|█████▉    | 59/100 [05:07<03:26,  5.02s/it]

<content>
<explanation>The Generated Answer is correct. Both answers convey the same key information:

1. They both state that you can use either dot product or cosine similarity to calculate the similarity between Voyage embedding vectors
2. They both explain that these methods are equivalent because Voyage embeddings are normalized to length 1
3. The Generated Answer actually provides slightly more explanation about why this equivalence exists, but this additional detail doesn't change the core correctness

While the Generated Answer presents the information in a slightly different order and with different phrasing, the fundamental technical content and meaning is identical to the Correct Answer. There are no contradictions or missing critical pieces of information.</explanation>
<is_correct>true</is_correct>
</content>
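
The equivalence follows from the definition: cosine similarity is the dot product divided by the product of the two vector lengths, and for unit vectors that divisor is 1. A small sketch with made-up two-dimensional vectors standing in for embeddings (the helper names are hypothetical):

```python
import math


def dot(a: list, b: list) -> float:
    return sum(x * y for x, y in zip(a, b))


def cosine(a: list, b: list) -> float:
    # Dot product divided by the product of the two lengths.
    return dot(a, b) / (math.sqrt(dot(a, a)) * math.sqrt(dot(b, b)))


def normalize(v: list) -> list:
    # Scale to length 1, mimicking an already-normalized embedding.
    length = math.sqrt(dot(v, v))
    return [x / length for x in v]


a, b = [3.0, 4.0], [4.0, 3.0]  # made-up vectors, both of length 5
print(dot(a, b), cosine(a, b))  # 24.0 0.96
print(round(dot(normalize(a), normalize(b)), 6))  # 0.96
```

With normalized embeddings, the dot product gives the same ranking while skipping the length computations.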


Evaluating End-to-End:  60%|██████    | 60/100 [05:14<03:44,  5.61s/it]

<content>
<explanation>The Generated Answer is correct. It captures all the key points from the Correct Answer and even expands on them in a complementary way. Both answers emphasize that examples help:
1. Reduce misinterpretation of instructions
2. Enforce consistent structure and style
3. Guide Claude toward desired output/performance

The Generated Answer provides additional details and examples, but these don't contradict the core message of the Correct Answer - they simply elaborate on it. The substance of both answers is fundamentally the same, even though they're worded differently. There are no critical omissions or contradictions between the two answers.</explanation>
<is_correct>true</is_correct>
</content>

Processed 60/100 questions. Current Accuracy: 0.7833

Evaluating End-to-End:  61%|██████    | 61/100 [05:20<03:32,  5.45s/it]

<content>
<explanation>The Generated Answer is correct. It accurately identifies and describes the two types of content block deltas:

1. It correctly explains that input JSON deltas contain partial JSON strings for tool use inputs
2. It correctly identifies text deltas as containing text content updates

While the wording is slightly different from the Correct Answer, the substance and key information is the same. Both answers convey that there are two types (text and input JSON deltas), and both explain what each type contains. The Generated Answer even provides some additional context about how the JSON deltas can be accumulated, but this extra detail doesn't contradict the core information in the Correct Answer.

There are no critical omissions or contradictions between the two answers.</explanation>
<is_correct>true</is_correct>
</content>


Evaluating End-to-End:  62%|██████▏   | 62/100 [05:25<03:28,  5.48s/it]

<content>
<explanation>The Generated Answer is incorrect because it focuses on different capabilities than those mentioned in the Correct Answer. The Correct Answer specifically highlights question answering and text analysis as key capabilities that enable interactive systems and personalization. In contrast, the Generated Answer discusses text/code generation and tool use capabilities. While these are valid capabilities of Claude, they are not the specific ones identified in the Correct Answer as enabling interactive systems and personalized experiences. Additionally, the Correct Answer emphasizes understanding sentiment and preferences as part of personalization, which is not mentioned in the Generated Answer. The answers are discussing different aspects of Claude's capabilities without substantial overlap in their core points.</explanation>
<is_correct>false</is_correct>
</content>


Evaluating End-to-End:  63%|██████▎   | 63/100 [05:30<03:18,  5.38s/it]

<content>
<explanation>The Generated Answer is correct. It captures all the key elements from the Correct Answer and presents them in essentially the same order:

1. Both answers mention the message_start event coming first
2. Both describe the content blocks structure with start, delta, and stop events
3. Both mention message_delta events
4. Both include the final message_stop event
5. Both note that ping events may be dispersed throughout

The Generated Answer actually provides slightly more detail by explicitly mentioning that the message_start contains a Message object with empty content, but this additional detail doesn't contradict the Correct Answer. The core sequence and components are identical between both answers.</explanation>
<is_correct>true</is_correct>
</content>
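
The event order listed in this verdict can be written as a pattern. This is a minimal sketch that drops `ping` events and matches the rest; it assumes at least one delta per content block, at least one `message_delta`, and no error events, and the `is_valid_order` helper is hypothetical.

```python
import re

# Assumptions: one or more deltas per block, one or more message_delta events,
# and no error events in the stream.
ORDER = re.compile(
    r"message_start "
    r"(content_block_start (content_block_delta )+content_block_stop )*"
    r"(message_delta )+"
    r"message_stop "
)


def is_valid_order(event_types: list) -> bool:
    """Hypothetical helper: check event types against the expected order."""
    # ping events may appear anywhere, so they are ignored.
    joined = "".join(f"{t} " for t in event_types if t != "ping")
    return ORDER.fullmatch(joined) is not None


stream = ["message_start", "content_block_start", "ping", "content_block_delta",
          "content_block_delta", "content_block_stop", "message_delta",
          "message_stop"]
print(is_valid_order(stream))  # True
```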


Evaluating End-to-End:  64%|██████▍   | 64/100 [05:34<02:56,  4.89s/it]

<content>
<explanation>The Generated Answer is correct. It conveys the same key information as the Correct Answer - specifically that the Claude API allows up to 20 images per request while the claude.ai interface has a 5 image limit. While the Correct Answer uses slightly different wording ("per turn" vs "per request"), the substance and numerical limits stated are identical. There are no critical missing pieces of information or contradictions between the two answers.</explanation>
<is_correct>true</is_correct>
</content>


Evaluating End-to-End:  65%|██████▌   | 65/100 [05:38<02:46,  4.74s/it]

<content>
<explanation>The Generated Answer is correct. It captures the key substance of the Correct Answer, which is that when Claude's response contains an incomplete tool use block due to hitting the max_tokens limit, you should retry with a higher max_tokens value. The Generated Answer conveys the same essential instruction and solution as the Correct Answer, just with slightly different wording. There are no missing critical pieces of information or contradictions between the two answers. Both answers identify the problem (incomplete tool use block due to max_tokens limit) and provide the same solution (retry with higher max_tokens).</explanation>
<is_correct>true</is_correct>
</content>
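
The retry described here can be sketched as a loop. This assumes a truncated tool call shows up as `stop_reason == "max_tokens"` with a `tool_use` block last in the content. The `send` callable (which takes a `max_tokens` value and returns a response dictionary), the doubling policy, and the numeric limits are all hypothetical choices.

```python
def is_truncated_tool_use(response: dict) -> bool:
    """Hypothetical helper: True if the limit was hit inside a tool_use block."""
    content = response["content"]
    return (response["stop_reason"] == "max_tokens"
            and bool(content)
            and content[-1]["type"] == "tool_use")


def send_with_retry(send, max_tokens: int = 1024, ceiling: int = 8192) -> dict:
    """Hypothetical helper: double max_tokens until the tool call is complete."""
    while True:
        response = send(max_tokens)
        if not is_truncated_tool_use(response):
            return response
        if max_tokens >= ceiling:  # assumed cap, so the loop always ends
            raise RuntimeError("tool call still truncated at the ceiling")
        max_tokens = min(max_tokens * 2, ceiling)
```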


Evaluating End-to-End:  66%|██████▌   | 66/100 [05:42<02:32,  4.49s/it]

<content>
<explanation>The Generated Answer is incorrect. While it correctly identifies "develop your test cases" as one of the steps, it differs significantly on the other required step. The Correct Answer states that reviewing Anthropic's guide to developing test cases is the second step, while the Generated Answer claims "build a strong input prompt" is needed. This represents a substantive difference in the steps required, not just a minor wording variation. The Generated Answer is missing the critical component of consulting Anthropic's guide, and instead introduces a different step that isn't mentioned in the Correct Answer.</explanation>
<is_correct>false</is_correct>
</content>


Evaluating End-to-End:  67%|██████▋   | 67/100 [05:50<02:57,  5.37s/it]

<content>
<explanation>The generated answer is partially correct but includes additional information that goes beyond what is specified in the correct answer and may not be accurate according to Anthropic's documentation. While it correctly mentions that you can pre-fill Claude's response using the "Assistant" role in messages, it adds several other claims about system prompts, simulating conversations, and max_tokens that aren't mentioned in the correct answer and may not be accurate implementations of the content parameter specifically. The core functionality - using the content parameter with assistant role to pre-fill responses - is present in the generated answer, but it's mixed with other unverified claims. Since we want to be strict about accuracy when dealing with documentation, and the answer includes potential misinformation alongside the correct information, it should be marked as incorrect.</explanation>
<is_correct>false</is_correct>
</content>


Evaluating End-to-End:  68%|██████▊   | 68/100 [05:55<02:48,  5.28s/it]

<content>
<explanation>The Generated Answer is correct. It captures both key advantages mentioned in the Correct Answer:

1. It correctly states that prompt engineering preserves general knowledge while fine-tuning risks catastrophic forgetting
2. It accurately notes that prompt engineering is more effective at helping models understand and utilize external content/retrieved documents

The Generated Answer essentially restates the same two key points from the Correct Answer, just with slightly different wording. There are no missing critical pieces of information and no contradictions between the two answers. The substance and meaning are identical.</explanation>
<is_correct>true</is_correct>
</content>


Evaluating End-to-End:  69%|██████▉   | 69/100 [05:59<02:38,  5.12s/it]

<content>
<explanation>The Generated Answer is incorrect. The key difference is that the Generated Answer describes steps for using Anthropic's direct API (obtaining an Anthropic account/API key), while the Correct Answer specifically addresses Bedrock API integration, which requires AWS CLI configuration and a Bedrock SDK. These are fundamentally different authentication and setup processes. The Generated Answer misses the critical AWS-specific components required for Bedrock integration and instead describes a different API access path entirely. This represents a substantive difference in the technical requirements and implementation approach, not just a difference in wording.</explanation>
<is_correct>false</is_correct>
</content>


Evaluating End-to-End:  70%|███████   | 70/100 [06:05<02:35,  5.18s/it]

<content>
<explanation>The Generated Answer is correct. It provides the exact same command structure and functionality as the Correct Answer, including:
1. The correct AWS CLI command `aws bedrock list-foundation-models`
2. The correct use of the `--region` parameter
3. The correct use of `--by-provider anthropic`
4. The correct query parameter to get model IDs
5. A specific example using `us-west-2` region

The Generated Answer conveys the same essential information and instructions as the Correct Answer, just with slightly different wording in the explanatory text. There are no missing critical pieces of information or contradictions between the two answers.</explanation>
<is_correct>true</is_correct>
</content>

Processed 70/100 questions. Current Accuracy: 0.7571
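
Because the reported accuracy is cumulative, it smooths over how each batch of ten questions went. A minimal sketch that recovers the per-batch counts from the checkpoints logged at 40, 50, 60, and 70 questions; the `correct_per_batch` helper is hypothetical.

```python
# (questions processed, cumulative accuracy), copied from the log output.
checkpoints = [(40, 0.7750), (50, 0.7600), (60, 0.7833), (70, 0.7571)]


def correct_per_batch(points: list) -> list:
    """Hypothetical helper: correct answers between consecutive checkpoints."""
    # Rounding undoes the four-decimal formatting of the logged accuracy.
    totals = [round(n * accuracy) for n, accuracy in points]
    return [later - earlier for earlier, later in zip(totals, totals[1:])]


print(correct_per_batch(checkpoints))  # [7, 9, 6]
```

These counts match the verdicts in the log: three `false` results in questions 41 to 50, one in 51 to 60, and four in 61 to 70.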

Evaluating End-to-End:  71%|███████   | 71/100 [06:09<02:24,  4.99s/it]

<content>
<explanation>The Generated Answer is correct. Both answers identify that the `input_type` argument/parameter can be passed to specify whether the input text is a query or document. The Generated Answer actually provides additional detail about how the input_type parameter affects processing, but the core information matches exactly with the Correct Answer. Both answers specifically mention that "query" and "document" are the possible values. There are no contradictions between the answers, and the Generated Answer includes all critical information present in the Correct Answer.</explanation>
<is_correct>true</is_correct>
</content>
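
In a RAG pipeline the two `input_type` values map onto the two sides of retrieval: "document" when indexing, "query" when searching. A minimal sketch, assuming `client` is a `voyageai.Client()` whose `embed` method returns an object with an `embeddings` list; the two helpers are hypothetical and the model name is left to the caller.

```python
# Assumption: client is a voyageai.Client() instance.
def embed_documents(client, documents: list, model: str) -> list:
    """Hypothetical helper: one vector per knowledge base chunk, at index time."""
    return client.embed(documents, model=model, input_type="document").embeddings


def embed_query(client, query: str, model: str) -> list:
    """Hypothetical helper: a single vector for the user's question."""
    return client.embed([query], model=model, input_type="query").embeddings[0]
```

Use the same model for both calls so that query and document vectors are comparable.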


Evaluating End-to-End:  72%|███████▏  | 72/100 [06:14<02:15,  4.84s/it]

<content>
<explanation>The Generated Answer is missing a critical piece of information that is present in the Correct Answer. While it correctly describes the basic difference between tool_use deltas (partial JSON strings for input field) and text deltas (simple text updates), it fails to mention that tool_use deltas may have delays between streaming events as the model emits one complete key-value pair at a time. This timing/delay characteristic is an important distinction mentioned in the Correct Answer that is completely absent from the Generated Answer. Since this represents a meaningful omission of a key technical detail about how the streaming works, the Generated Answer cannot be considered fully correct.</explanation>
<is_correct>false</is_correct>
</content>


Evaluating End-to-End:  73%|███████▎  | 73/100 [06:19<02:09,  4.81s/it]

<content>
<explanation>The Generated Answer is correct. It provides the exact same file size limits as the Correct Answer - 5MB for API uploads and 10MB for claude.ai uploads. The Generated Answer simply presents this information in a slightly different format (bullet points) and adds a minor detail about error messages, but the core information about the file size limits matches perfectly with the Correct Answer. There are no contradictions or missing critical pieces of information.</explanation>
<is_correct>true</is_correct>
</content>


Evaluating End-to-End:  74%|███████▍  | 74/100 [06:23<02:02,  4.70s/it]

<content>
<explanation>The Generated Answer is correct. Both answers emphasize the key point of choosing a model that appropriately balances requirements for the specific use case. The Generated Answer actually provides more detail by mentioning Claude 3 Haiku as a specific example, but the core message about selecting a model based on the balance of speed/latency and output quality is present in both answers. There are no contradictions between the two answers, and the Generated Answer captures the essential consideration mentioned in the Correct Answer.</explanation>
<is_correct>true</is_correct>
</content>


Evaluating End-to-End:  75%|███████▌  | 75/100 [06:28<01:58,  4.75s/it]

<content>
<explanation>The Generated Answer captures the key points from the Correct Answer:
1. It correctly identifies voyage-code-2 as the recommended embedding model
2. It correctly states that according to Voyage AI, the model offers 17% better performance compared to alternatives

The only minor difference is that the Generated Answer doesn't mention that the model achieves state-of-the-art results on general-purpose corpora. However, this is a supplementary detail rather than a critical piece of information about the core recommendation and performance comparison. The essential substance about the model recommendation and its 17% performance improvement is accurately conveyed.

Since the Generated Answer maintains the core accuracy of the information without any contradictions, just omitting a non-critical detail, it should be considered correct.</explanation>
<is_correct>true</is_correct>
</content>


Evaluating End-to-End:  76%|███████▌  | 76/100 [06:32<01:52,  4.70s/it]

<content>
<explanation>The Generated Answer is essentially correct. Both answers highlight that the Claude Cookbooks provide interactive Jupyter notebooks that demonstrate API functionality, specifically mentioning PDF uploads and embeddings. While the Generated Answer splits this into two points and adds some additional context about hands-on learning, the core information matches the Correct Answer. There are no contradictions or missing critical pieces of information between the two answers - they're conveying the same fundamental message about how the Cookbook helps developers learn through interactive notebooks and demonstrations.</explanation>
<is_correct>true</is_correct>
</content>


Evaluating End-to-End:  77%|███████▋  | 77/100 [06:38<01:56,  5.08s/it]

<content>
<explanation>The Generated Answer is correct as it captures the core concept presented in the Correct Answer - that the size of the context window directly impacts how much retrieved information can be utilized in RAG. Both answers emphasize that larger context windows allow for better utilization of retrieved information, leading to improved performance. While the Generated Answer goes into more detail about specific implications and practical considerations (like computational resources and latency), it doesn't contradict the Correct Answer. The fundamental relationship between context window size and RAG effectiveness is consistently presented in both answers. The Generated Answer simply elaborates on the basic principle established in the Correct Answer.</explanation>
<is_correct>true</is_correct>
</content>


Evaluating End-to-End:  78%|███████▊  | 78/100 [06:44<01:56,  5.29s/it]

<content>
<explanation>The Generated Answer is correct as it captures all the key points from the Correct Answer and even expands on them in a helpful way. Both answers emphasize:

1. The tool's ability to identify edge cases where prompts might not perform well
2. The capability to rate individual results to assess prompt performance
3. The importance of ensuring consistent performance across different inputs
4. The ability to review results and spot patterns for making improvements
5. The ultimate goal of creating more robust and reliable AI applications

The Generated Answer adds some additional context about the beta status and feedback process, but this doesn't contradict anything in the Correct Answer - it just provides extra information. The core substance and main points about how the Evaluation tool helps improve prompts are consistent between both answers.</explanation>
<is_correct>true</is_correct>
</content>


Evaluating End-to-End:  79%|███████▉  | 79/100 [06:47<01:38,  4.68s/it]

<content>
<explanation>The Generated Answer is correct. Both answers state that Claude 3 Haiku has the fastest comparative latency. The Generated Answer simply adds a bit more context by specifying "among the Claude models" but the core information - that Claude 3 Haiku is the fastest - is identical. There are no contradictions between the answers, and no critical information is missing from the Generated Answer.</explanation>
<is_correct>true</is_correct>
</content>


Evaluating End-to-End:  80%|████████  | 80/100 [06:54<01:47,  5.35s/it]

<content>
<explanation>The Generated Answer is correct. It conveys the same core concept as the Correct Answer - that to have a multi-turn conversation using the Anthropic Messages API, you need to send the full conversation history with each request because the API is stateless. The Generated Answer actually provides more detail through code examples and step-by-step instructions, but the fundamental principle matches the Correct Answer. Both answers emphasize the importance of maintaining and sending the complete conversation history for each API call. There are no contradictions between the answers, and no critical information from the Correct Answer is missing from the Generated Answer.</explanation>
<is_correct>true</is_correct>
</content>

Processed 80/100 questions. Current Accuracy: 0.7750

Evaluating End-to-End:  81%|████████  | 81/100 [07:02<01:56,  6.15s/it]

<content>
<explanation>The Generated Answer is correct as it captures the core message of the Correct Answer. Both answers emphasize that using XML tags to provide a specific role context (like General Counsel) helps Claude catch critical legal issues and risks in contract analysis that might otherwise be missed. While the Generated Answer provides more detail and additional benefits (like improved focus and parseability), it doesn't contradict the Correct Answer and includes the key point about helping to identify critical legal issues that could save the company from significant risks. The essence of both answers is the same - role prompting with XML tags improves Claude's ability to analyze legal contracts by providing important context that leads to better identification of crucial legal issues.</explanation>
<is_correct>true</is_correct>
</content>


Evaluating End-to-End:  82%|████████▏ | 82/100 [07:07<01:41,  5.65s/it]

<content>
<explanation>The Generated Answer is essentially correct. Both answers convey the same core distinction between how the two models handle missing information in tool calls: Claude 3 Opus is more likely to ask for clarification when information is missing, while Claude 3 Sonnet is more likely to try to infer or fill in missing information on its own. While the Generated Answer uses slightly different wording and adds some additional context about the models' general capabilities, the fundamental comparison regarding how they handle missing information matches the Correct Answer. There are no critical omissions or contradictions between the two answers.</explanation>
<is_correct>true</is_correct>
</content>


Evaluating End-to-End:  83%|████████▎ | 83/100 [07:14<01:45,  6.21s/it]

<content>
<explanation>The Generated Answer is correct as it covers all the key points mentioned in the Correct Answer and even provides additional helpful detail. Both answers emphasize:

1. Implementing retry logic for error handling
2. Conducting thorough staging/testing
3. Load testing
4. Error handling and logging setup
5. Gradual rollout process
6. Documentation and training
7. Monitoring and alerting

The Generated Answer expands on these points with more specific implementation details, but the core recommendations align perfectly with the Correct Answer. There are no contradictions between the two answers, and no critical pieces of information from the Correct Answer are missing from the Generated Answer.</explanation>
<is_correct>true</is_correct>
</content>


Evaluating End-to-End:  84%|████████▍ | 84/100 [07:20<01:38,  6.17s/it]

<content>
<explanation>The Generated Answer is correct. It covers all three key evaluation metrics mentioned in the Correct Answer:
1. Accuracy ("Accuracy: The percentage of correct predictions...")
2. Cost ("Average Cost per Classification...")
3. Speed ("95th Percentile Response Time...")

While the Generated Answer provides additional details and context beyond what's in the Correct Answer, it fully encompasses the core evaluation criteria specified in the Correct Answer. The extra information doesn't contradict the Correct Answer, it merely elaborates on it. Since all three essential components (accuracy, cost, and speed) are present and there are no contradictions, the Generated Answer should be considered correct.</explanation>
<is_correct>true</is_correct>
</content>


Evaluating End-to-End:  85%|████████▌ | 85/100 [07:25<01:25,  5.68s/it]

<content>
<explanation>The Generated Answer is correct. Both answers identify the same two recommended methods for learning prompt engineering with Claude:
1. The GitHub prompting tutorial
2. The Google Sheets prompting tutorial

The Generated Answer provides slightly more detail by mentioning that the GitHub tutorial is "example-filled" and that the Google Sheets version is a "lighter weight version," but these are just additional descriptive details that don't change the core substance. The fundamental recommendation of these two specific tutorials matches exactly between both answers. There are no contradictions or missing critical pieces of information.</explanation>
<is_correct>true</is_correct>
</content>


Evaluating End-to-End:  86%|████████▌ | 86/100 [07:32<01:24,  6.04s/it]

<content>
<explanation>The Generated Answer is correct as it captures the key substantive differences outlined in the Correct Answer. Both answers emphasize that:

1. Pretrained LLMs are initially trained on unlabeled text data
2. These base models are not inherently good at following instructions/answering questions
3. Claude has undergone additional training/fine-tuning (including RLHF) to make it more capable at various tasks

While the Generated Answer includes additional details about interpretability and adaptability that aren't mentioned in the Correct Answer, these additions don't contradict the core message. The Generated Answer maintains the essential contrast between basic pretrained models and Claude's enhanced capabilities through additional training.

The substance and main points align between both answers, even though they are worded differently.</explanation>
<is_correct>true</is_correct>
</content>


Evaluating End-to-End:  87%|████████▋ | 87/100 [07:39<01:22,  6.36s/it]

<content>
<explanation>The Generated Answer is correct and actually provides a more detailed expansion of the key points mentioned in the Correct Answer. It covers all the main advantages mentioned in the Correct Answer:

1. Cost and resource efficiency (points 1 and 2)
2. Speed and time efficiency (point 4)
3. Less data requirements (point 5)
4. Flexibility and rapid iteration (point 6)
5. Preservation of general knowledge (point 9)
6. Transparency (point 10)

The Generated Answer not only includes all the core concepts from the Correct Answer but also provides additional relevant details and examples. There are no contradictions between the two answers, and the Generated Answer doesn't miss any critical information from the Correct Answer. While the Generated Answer is more verbose and detailed, the substance and main points align perfectly with the Correct Answer.</explanation>
<is_correct>true</is_correct>
</content>


Evaluating End-to-End:  88%|████████▊ | 88/100 [07:43<01:07,  5.65s/it]

<content>
<explanation>The Generated Answer is correct. Both answers convey the same key information - that you need to run the command `gcloud auth application-default login` to authenticate with GCP before accessing Claude models on Vertex AI. The Generated Answer adds a bit more context about why this authentication is needed (to access resources), but this additional detail doesn't change or contradict the core instruction. The substance and critical information is identical between both answers.</explanation>
<is_correct>true</is_correct>
</content>


Evaluating End-to-End:  89%|████████▉ | 89/100 [07:48<00:58,  5.32s/it]

<content>
<explanation>The Generated Answer captures the core information about the Prompt Generator tool being introduced on May 10th, 2024, and its main purpose of helping users create tailored prompts for specific tasks. While the Correct Answer provides additional context about the Claude iOS app and Claude Team plan, these are supplementary details rather than critical pieces of information about the Prompt Generator capabilities. The Generated Answer accurately conveys the key functionality of the tool - that it helps users create high-quality prompts tailored to specific tasks. There are no contradictions between the two answers, and the essential information about the tool's purpose and functionality is preserved in the Generated Answer, just in a more concise form.</explanation>
<is_correct>true</is_correct>
</content>


Evaluating End-to-End:  90%|█████████ | 90/100 [07:51<00:48,  4.83s/it]

<content>
<explanation>The Generated Answer is correct. It conveys exactly the same information as the Correct Answer - that both Claude 3.5 Sonnet and the Artifacts feature became available on June 20th, 2024. While the wording is slightly different (omitting "both" and having a slightly different sentence structure), the core information and meaning are identical. There are no missing critical details or contradictions between the two answers.</explanation>
<is_correct>true</is_correct>
</content>

Processed 90/100 questions. Current Accuracy: 0.8000

Evaluating End-to-End:  91%|█████████ | 91/100 [07:55<00:39,  4.40s/it]

<content>
<explanation>The Generated Answer is correct. Both answers convey the same key information - that to limit Claude's response to a single token, you should use "max_tokens" with a value of 1. The Generated Answer uses slightly different wording but communicates the same essential concept. There are no missing critical pieces of information or contradictions between the two answers.</explanation>
<is_correct>true</is_correct>
</content>


Evaluating End-to-End:  92%|█████████▏| 92/100 [07:59<00:34,  4.35s/it]

<content>
<explanation>The Generated Answer is correct. Both answers convey the same core concept that temperature controls randomness in model generation. The Generated Answer simply provides more detail and elaboration about what higher and lower temperatures do specifically, but the fundamental meaning matches the Correct Answer. There are no contradictions between the two answers, and the Generated Answer includes all critical information from the Correct Answer. The additional detail in the Generated Answer supplements rather than contradicts the core concept.</explanation>
<is_correct>true</is_correct>
</content>


Evaluating End-to-End:  93%|█████████▎| 93/100 [08:04<00:31,  4.47s/it]

<content>
<explanation>The Generated Answer is partially correct but misses a critical piece of information. While it correctly identifies that API parameters can be specified as additional arguments after the prompt and model (the first way), it completely fails to mention the second key way mentioned in the Correct Answer - the ability to pass in an API key for a specific cell using "api_key". Instead, it just describes the basic syntax of the CLAUDE function. Since one of the two main ways to specify API parameters is missing from the Generated Answer, it cannot be considered fully correct.</explanation>
<is_correct>false</is_correct>
</content>


Evaluating End-to-End:  94%|█████████▍| 94/100 [08:08<00:26,  4.46s/it]

<content>
<explanation>The Generated Answer captures the key points from the Correct Answer:
1. Prefilling with { makes Claude skip the preamble
2. Results in direct JSON output
3. Makes the response more concise
4. Makes it easier for programs to parse

While the wording is slightly different, the substance and meaning are essentially identical. Both answers convey the same core concept about how prefilling with { affects Claude's output formatting and the benefits of doing so. There are no missing critical pieces of information or contradictions between the two answers.</explanation>
<is_correct>true</is_correct>
</content>


Evaluating End-to-End:  95%|█████████▌| 95/100 [08:13<00:22,  4.58s/it]

<content>
<explanation>The Generated Answer is partially correct but contains extra information that is not verified by the Correct Answer. The first two points about the multimodal cookbook and API reference documentation match the Correct Answer's substance. However, the third point about a developer community is not mentioned in the Correct Answer and appears to be additional unverified information. While this extra information doesn't directly contradict the Correct Answer, we should be conservative in our evaluation when additional claims are made that aren't supported by the reference answer. Therefore, the Generated Answer cannot be considered fully correct.</explanation>
<is_correct>false</is_correct>
</content>


Evaluating End-to-End:  96%|█████████▌| 96/100 [08:18<00:19,  4.81s/it]

<content>
<explanation>The Generated Answer is correct as it conveys the same essential information as the Correct Answer. Both answers indicate that:

1. You can specify the API key as a parameter when creating a new Anthropic client
2. If no API key is provided, it defaults to using the ANTHROPIC_API_KEY environment variable

The Generated Answer actually provides more detail by showing code examples in both Python and TypeScript, but the core information matches the Correct Answer. There are no contradictions between the two answers, and no critical information from the Correct Answer is missing from the Generated Answer.</explanation>
<is_correct>true</is_correct>
</content>


Evaluating End-to-End:  97%|█████████▋| 97/100 [08:22<00:13,  4.60s/it]

<content>
<explanation>The Generated Answer is correct. It captures the same two key benefits mentioned in the Correct Answer:

1. Both answers mention identifying edge cases where prompts might fail/falter
2. Both answers emphasize ensuring consistent performance across different test inputs/cases

The Generated Answer breaks these points down in a slightly different format but conveys the same core information about using the Evaluation tool to find problematic cases and ensure reliable performance. There are no contradictions between the answers, and no critical information is missing from the Generated Answer compared to the Correct Answer.</explanation>
<is_correct>true</is_correct>
</content>


Evaluating End-to-End:  98%|█████████▊| 98/100 [08:30<00:10,  5.48s/it]

<content>
<explanation>The Generated Answer is incorrect because it misses a crucial element from the Correct Answer. The Correct Answer emphasizes that the key difference is that the pretrained model is not inherently good at following instructions or answering questions, and that specifically RLHF (reinforcement learning from human feedback) was used to create the helpful and safe Claude assistant. While the Generated Answer mentions "finetuning and optimization," it does not capture this fundamental distinction about the model's base capabilities vs its trained behaviors, nor does it specifically mention RLHF. The Generated Answer instead focuses on more technical and operational aspects like API integration, versioning, and customization, which weren't mentioned in the Correct Answer as key differences. The Generated Answer therefore misses the core conceptual difference between the base model and the final assistant.</explanation>
<is_correct>false</is_correct>
</content>


Evaluating End-to-End:  99%|█████████▉| 99/100 [08:33<00:04,  4.67s/it]

<content>
<explanation>The Generated Answer is exactly identical to the Correct Answer, stating that Anthropic's IPv6 address range is 2607:6bc0::/48. There are no differences in wording or substance, and all critical information is present.</explanation>
<is_correct>true</is_correct>
</content>


Evaluating End-to-End: 100%|██████████| 100/100 [08:37<00:00,  5.18s/it]

<content>
<explanation>The Generated Answer is correct. It identifies the same two methods for specifying the API key as mentioned in the Correct Answer:
1. Using the environment variable ANTHROPIC_API_KEY
2. Passing the API key directly when initializing the client via the api_key parameter

While the Generated Answer is more concise, it captures all the essential information from the Correct Answer. There are no contradictions between the two answers, and no critical information is missing. The differences are merely in phrasing and level of detail, but the core substance is identical.</explanation>
<is_correct>true</is_correct>
</content>

Processed 100/100 questions. Current Accuracy: 0.7900
Detailed results saved to evaluation_results_detailed.csv
Average Precision: 0.4533
Average Recall: 0.7142
Average MRR: 0.7733
Average F1: 0.5546
End-to-End Accuracy: 0.7900
Evaluation complete. Results saved to evaluation_results_level_two.json, evaluation_results_detailed_level_two.csv
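
The summary numbers above can be sanity-checked offline. This is a minimal sketch, assuming the reported F1 is the harmonic mean of the averaged precision and recall, and that end-to-end accuracy is the share of judge verdicts marked true. The helper names f1_score and accuracy_from_log are hypothetical and not part of the notebook.

```python
import re


def f1_score(precision: float, recall: float) -> float:
    """Hypothetical helper: harmonic mean of precision and recall (0.0 if both are zero)."""
    total = precision + recall
    return 2 * precision * recall / total if total else 0.0


def accuracy_from_log(log: str) -> float:
    """Hypothetical helper: fraction of <is_correct> verdicts in the log that are true."""
    verdicts = re.findall(r"<is_correct>(true|false)</is_correct>", log)
    return verdicts.count("true") / len(verdicts) if verdicts else 0.0


# Assumption: F1 is computed from the averaged precision and recall, not per question.
print(round(f1_score(0.4533, 0.7142), 4))  # 0.5546

# The judge's verdicts for questions 91-100, in the order they were logged.
last_ten = ["true", "true", "false", "true", "false", "true", "true", "false", "true", "true"]
log = "\n".join(f"<is_correct>{v}</is_correct>" for v in last_ten)
print(accuracy_from_log(log))  # 0.7
```

Both checks agree with the log: the F1 matches the reported 0.5546, and 72 correct answers out of the first 90 (0.8000) plus 7 of the last 10 gives the final 79 out of 100.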

Evaluating This Method vs Basic RAG

# visualizing our performance
plot_performance("evaluation/json_results", ["Basic RAG", "Summary Indexing"])

[Figure: plot_performance output comparing Basic RAG and Summary Indexing]
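
If you want exact differences rather than a chart, you can compute them from the saved JSON files. This is a minimal sketch, assuming every file in evaluation/json_results uses the same keys that the Level 3 evaluation cell writes (name, average_precision, and so on). The function metric_deltas is a hypothetical helper.

```python
import json
from pathlib import Path

# Assumption: every results file contains "name" plus these metric keys.
METRICS = [
    "average_precision",
    "average_recall",
    "average_f1",
    "average_mrr",
    "end_to_end_accuracy",
]


def metric_deltas(results_dir: str, baseline: str, candidate: str) -> dict[str, float]:
    """Hypothetical helper: candidate minus baseline for each metric, rounded to 4 places."""
    runs = {}
    for path in Path(results_dir).glob("*.json"):
        data = json.loads(path.read_text())
        runs[data["name"]] = data  # Index each run by its display name
    return {m: round(runs[candidate][m] - runs[baseline][m], 4) for m in METRICS}
```

For example, metric_deltas("evaluation/json_results", "Basic RAG", "Summary Indexing") returns one signed difference per metric, where a positive value means summary indexing scored higher.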

Level 3 - Re-Ranking with Claude

In this final enhancement to our retrieval system, we add a reranking step to improve the relevance of the retrieved documents. Vector search scores each document by embedding similarity alone; Claude can read the query and the candidate summaries together and judge which ones actually help answer the question.

The rerank_results function uses Claude to reassess and reorder the initially retrieved documents:

  1. It presents Claude with the query and the summaries of all retrieved documents, each labeled with an index.
  2. It asks Claude to select the k most relevant documents and list them in order of relevance.
  3. It parses Claude's response to get the reranked document indices.
  4. It falls back to the top k results in their original order if the API call fails or no indices can be parsed.
  5. It assigns descending relevance scores to the reranked results.
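
The parsing and fallback steps are where model output can surprise you: in the recorded run, Claude answered "1, 0, 0" for a query that had only two candidates. Here is a minimal sketch of a defensive parser, isolated so it runs without an API call. The function parse_indices is hypothetical, and it assumes the reply uses the <relevant_indices> format with the closing tag possibly trimmed by the stop sequence.

```python
def parse_indices(reply: str, num_results: int, k: int) -> list[int]:
    """Hypothetical helper: extract up to k unique, in-range indices from Claude's reply."""
    # Assumption: indices follow the opening tag; the closing tag may be missing.
    body = reply.split("<relevant_indices>")[-1].split("</relevant_indices>")[0]
    picked = []
    for token in body.split(","):
        token = token.strip()
        if not token.isdecimal():
            continue  # Skips words, empty tokens, and negative numbers
        idx = int(token)
        if idx < num_results and idx not in picked:
            picked.append(idx)  # Keeps the first occurrence, preserving Claude's order
    # Fall back to the original vector-search order if nothing usable was parsed.
    return picked[:k] or list(range(min(k, num_results)))


print(parse_indices("<relevant_indices>4, 11, 3", num_results=20, k=3))  # [4, 11, 3]
print(parse_indices("<relevant_indices>1, 0, 0", num_results=2, k=3))  # [1, 0]
print(parse_indices("I am not sure", num_results=5, k=3))  # [0, 1, 2]
```

Dropping duplicates matters because a repeated index would send the same document to the answering model twice.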

The retrieve_advanced function implements the new retrieval pipeline:

  1. It retrieves more documents than needed from the vector database (default 20, configurable via initial_k).
  2. It calls rerank_results to narrow this larger set to the most relevant documents (default 3, configurable via k).
  3. It builds a new context string from the reranked documents.

This process casts a wide net with fast vector search, then uses Claude to keep only the most pertinent documents. The goal is to give the answering model a small, well-ordered context so that its responses are more accurate.
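
The retrieve-then-rerank pattern can be sketched without any external services. In this toy version, a fixed list stands in for vector search and a word-overlap score stands in for Claude; both are deliberate simplifications. The names two_stage_retrieve and word_overlap, and the sample documents, are hypothetical.

```python
from typing import Callable


def two_stage_retrieve(
    query: str,
    search: Callable[[str, int], list[str]],
    score: Callable[[str, str], float],
    k: int = 3,
    initial_k: int = 20,
) -> list[str]:
    """Hypothetical sketch: fetch initial_k candidates, then keep the k best by score."""
    candidates = search(query, initial_k)
    return sorted(candidates, key=lambda doc: score(query, doc), reverse=True)[:k]


def word_overlap(query: str, doc: str) -> float:
    """Toy stand-in for the LLM reranker: number of words shared by query and doc."""
    return len(set(query.lower().split()) & set(doc.lower().split()))


# Made-up documents, listed in the order a vector search is assumed to return them.
docs = [
    "rate limits overview",
    "streaming responses",
    "set max tokens in a request",
    "tokens and pricing",
]


def search(query: str, n: int) -> list[str]:
    """Toy stand-in for vector search: ignores the query and returns the first n docs."""
    return docs[:n]


query = "how do I set max tokens"
narrow = two_stage_retrieve(query, search, word_overlap, k=1, initial_k=2)
wide = two_stage_retrieve(query, search, word_overlap, k=1, initial_k=4)
print(narrow)  # ['rate limits overview']
print(wide)  # ['set max tokens in a request']
```

The two calls show why initial_k is larger than k: the reranker can only promote documents that the first stage returned.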

In the recorded run (Claude 3 Haiku generating, Claude 3.5 Sonnet judging), our evaluations showed significant improvements:

  • Accuracy increased from 78% in our previous system to 85%.
  • Precision was improved by using our re-ranker to reduce the number of documents shown to the LLM.
  • MRR (Mean Reciprocal Rank) was likely improved by asking Claude to rank the relevance of each document in order.

These improvements demonstrate the effectiveness of incorporating AI-powered reranking in our retrieval process.
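
To see why ranking affects MRR directly, compare the same three documents in two different orders. This is a minimal sketch using the standard definitions of precision and reciprocal rank for a single query; the function names and document IDs are hypothetical and may differ from the notebook's own metric code.

```python
def precision(retrieved: list[str], relevant: set[str]) -> float:
    """Hypothetical helper: share of retrieved documents that are relevant (order-independent)."""
    return sum(doc in relevant for doc in retrieved) / len(retrieved) if retrieved else 0.0


def reciprocal_rank(retrieved: list[str], relevant: set[str]) -> float:
    """Hypothetical helper: 1 / rank of the first relevant document, or 0.0 if none appears."""
    for rank, doc in enumerate(retrieved, start=1):
        if doc in relevant:
            return 1 / rank
    return 0.0


relevant = {"c"}  # Made-up ground truth
before = ["a", "b", "c"]  # Relevant document ranked last
after = ["c", "a", "b"]  # Same documents, relevant one promoted to first

for ranking in (before, after):
    print(round(precision(ranking, relevant), 2), round(reciprocal_rank(ranking, relevant), 2))
# 0.33 0.33
# 0.33 1.0
```

Reordering alone leaves precision unchanged and moves only the reciprocal rank. Precision and recall change only when the reranker selects a different set of documents.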

def rerank_results(query: str, results: list[dict], k: int = 5) -> list[dict]:
# Prepare the summaries with their indices
summaries = []
print(len(results))
for i, result in enumerate(results):
summary = f"[{i}] Document Summary: {result['metadata']['summary']}"
summaries.append(summary)
joined_summaries = "\n\n".join(summaries)
prompt = f"""
Query: {query}
You are about to be given a group of documents, each preceded by its index number in square brackets. Your task is to select the only {k} most relevant documents from the list to help us answer the query.
<documents>
{joined_summaries}
</documents>
Output only the indices of {k} most relevant documents in order of relevance, separated by commas, enclosed in XML tags here:
<relevant_indices>put the numbers of your indices here, seeparted by commas</relevant_indices>
"""
try:
response = client.messages.create(
model="claude-haiku-5-5",
max_tokens=1024,
messages=[{"role": "user", "content": prompt}],
stop_sequences=["</relevant_indices>"],
)
# The reply is "<relevant_indices>1, 4, 7" (the stop sequence trims the closing tag);
# keep only what follows the opening tag.
response_text = get_text(response).strip()
indices_str = response_text.split("<relevant_indices>")[-1].strip()
relevant_indices = []
for idx in indices_str.split(","):
try:
relevant_indices.append(int(idx.strip()))
except ValueError:
continue # Skip invalid indices
print(indices_str)
print(relevant_indices)
# If we didn't get enough valid indices, fall back to the top k by original order
if len(relevant_indices) == 0:
relevant_indices = list(range(min(k, len(results))))
# Ensure we don't have out-of-range indices
relevant_indices = [idx for idx in relevant_indices if idx < len(results)]
# Return the reranked results
reranked_results = [results[idx] for idx in relevant_indices[:k]]
# Assign descending relevance scores
for i, result in enumerate(reranked_results):
result["relevance_score"] = (
100 - i
) # Highest score is 100, decreasing by 1 for each rank
return reranked_results
except Exception as e:
print(f"An error occurred during reranking: {str(e)}")
# Fall back to returning the top k results without reranking
return results[:k]
def retrieve_advanced(
query: str, db: SummaryIndexedVectorDB, k: int = 3, initial_k: int = 20
) -> tuple[list[dict], str]:
# Step 1: Get initial results
initial_results = db.search(query, k=initial_k)
# Step 2: Re-rank results
reranked_results = rerank_results(query, initial_results, k=k)
# Step 3: Generate new context string from re-ranked results
new_context = ""
for result in reranked_results:
chunk = result["metadata"]
new_context += (
f"\n <document> \n {chunk['chunk_heading']}\n\n{chunk['text']} \n </document> \n"
)
return reranked_results, new_context
# The answer_query_advanced function remains unchanged
def answer_query_advanced(query: str, db: SummaryIndexedVectorDB):
documents, context = retrieve_advanced(query, db)
prompt = f"""
You have been tasked with helping us to answer the following query:
<query>
{query}
</query>
You have access to the following documents which are meant to provide context as you answer the query:
<documents>
{context}
</documents>
Please remain faithful to the underlying context, and only deviate from it if you are 100% sure that you know the answer already.
Answer the question now, and avoid providing preamble such as 'Here is the answer', etc
"""
response = client.messages.create(
model="claude-haiku-5-5",
max_tokens=2500,
messages=[{"role": "user", "content": prompt}],
)
return get_text(response)

Evaluation

# Initialize the SummaryIndexedVectorDB
level_three_db = SummaryIndexedVectorDB("anthropic_docs_v3")
level_three_db.load_data("data/anthropic_summary_indexed_docs.json")
import pandas as pd
# Run the evaluations
avg_precision, avg_recall, avg_mrr, f1, precisions, recalls, mrrs = evaluate_retrieval(
retrieve_advanced, eval_data, level_three_db
)
e2e_accuracy, e2e_results = evaluate_end_to_end(answer_query_advanced, level_two_db, eval_data)
# Create a DataFrame
df = pd.DataFrame(
{
"question": [item["question"] for item in eval_data],
"retrieval_precision": precisions,
"retrieval_recall": recalls,
"retrieval_mrr": mrrs,
"e2e_correct": e2e_results,
}
)
# Save to CSV
df.to_csv("evaluation/csvs/evaluation_results_detailed_level_three.csv", index=False)
print("Detailed results saved to evaluation_results_detailed_level_three.csv")
# Plot the results
# Print the results
print(f"Average Precision: {avg_precision:.4f}")
print(f"Average Recall: {avg_recall:.4f}")
print(f"Average F1: {f1:.4f}")
print(f"Average Mean Reciprocal Rank: {avg_mrr:4f}")
print(f"End-to-End Accuracy: {e2e_accuracy:.4f}")
# Save the results to a file
with open("evaluation/json_results/evaluation_results_level_three.json", "w") as f:
json.dump(
{
"name": "Summary Indexing + Re-Ranking",
"average_precision": avg_precision,
"average_recall": avg_recall,
"average_f1": f1,
"average_mrr": avg_mrr,
"end_to_end_accuracy": e2e_accuracy,
},
f,
indent=2,
)
print(
"Evaluation complete. Results saved to evaluation_results_level_three.json, evaluation_results_detailed_level_three.csv, and evaluation_results_level_three.png"
)
Loading vector database from disk.

Evaluating Retrieval:   0%|          | 0/100 [00:00<?, ?it/s]
18

Evaluating Retrieval:   1%|          | 1/100 [00:00<01:31,  1.09it/s]
0,2,7
[0, 2, 7]
15

Evaluating Retrieval:   2%|▏         | 2/100 [00:01<01:30,  1.09it/s]
0,1,2
[0, 1, 2]
20

Evaluating Retrieval:   3%|▎         | 3/100 [00:02<01:21,  1.19it/s]
1,13,15
[1, 13, 15]
20

Evaluating Retrieval:   4%|▍         | 4/100 [00:03<01:18,  1.22it/s]
0,1,6
[0, 1, 6]
9

Evaluating Retrieval:   5%|▌         | 5/100 [00:04<01:21,  1.17it/s]
0,1,2
[0, 1, 2]
11

Evaluating Retrieval:   6%|▌         | 6/100 [00:05<01:21,  1.16it/s]
0,1,2
[0, 1, 2]
20

Evaluating Retrieval:   7%|▋         | 7/100 [00:06<01:20,  1.16it/s]
0,5,11
[0, 5, 11]
9

Evaluating Retrieval:   8%|▊         | 8/100 [00:06<01:21,  1.13it/s]
0,1,7
[0, 1, 7]
20

Evaluating Retrieval:   9%|▉         | 9/100 [00:07<01:19,  1.15it/s]
1,19,10
[1, 19, 10]
10

Evaluating Retrieval:  10%|█         | 10/100 [00:08<01:18,  1.14it/s]
2,0,1
[2, 0, 1]
Processed 10/100 items. Current Avg Precision: 0.5000, Avg Recall: 0.8000, Avg MRR: 1.0000
20

Evaluating Retrieval:  11%|█         | 11/100 [00:09<01:16,  1.16it/s]
0,4,11
[0, 4, 11]
8

Evaluating Retrieval:  12%|█▏        | 12/100 [00:10<01:20,  1.10it/s]
0,3,2
[0, 3, 2]
20

Evaluating Retrieval:  13%|█▎        | 13/100 [00:11<01:17,  1.12it/s]
4,3,6
[4, 3, 6]
20

Evaluating Retrieval:  14%|█▍        | 14/100 [00:12<01:16,  1.12it/s]
9,5,0
[9, 5, 0]
20

Evaluating Retrieval:  15%|█▌        | 15/100 [00:13<01:15,  1.12it/s]
2,7,13
[2, 7, 13]
7

Evaluating Retrieval:  16%|█▌        | 16/100 [00:13<01:13,  1.15it/s]
1,2,0
[1, 2, 0]
19

Evaluating Retrieval:  17%|█▋        | 17/100 [00:14<01:10,  1.17it/s]
1,4,3
[1, 4, 3]
9

Evaluating Retrieval:  18%|█▊        | 18/100 [00:15<01:06,  1.23it/s]
1,5,3
[1, 5, 3]
5

Evaluating Retrieval:  19%|█▉        | 19/100 [00:16<01:04,  1.26it/s]
0,1,3
[0, 1, 3]
20

Evaluating Retrieval:  20%|██        | 20/100 [00:17<01:10,  1.13it/s]
0,17,18
[0, 17, 18]
Processed 20/100 items. Current Avg Precision: 0.4333, Avg Recall: 0.7250, Avg MRR: 0.9667
9

Evaluating Retrieval:  21%|██        | 21/100 [00:18<01:06,  1.18it/s]
0,5,6
[0, 5, 6]
17

Evaluating Retrieval:  22%|██▏       | 22/100 [00:19<01:09,  1.13it/s]
1,9,3
[1, 9, 3]
16

Evaluating Retrieval:  23%|██▎       | 23/100 [00:20<01:11,  1.08it/s]
0,1,2
[0, 1, 2]
20

Evaluating Retrieval:  24%|██▍       | 24/100 [00:21<01:16,  1.01s/it]
0,11,14
[0, 11, 14]
20

Evaluating Retrieval:  25%|██▌       | 25/100 [00:22<01:12,  1.03it/s]
0,14,16
[0, 14, 16]
15

Evaluating Retrieval:  26%|██▌       | 26/100 [00:22<01:07,  1.10it/s]
0,1,4
[0, 1, 4]
6

Evaluating Retrieval:  27%|██▋       | 27/100 [00:23<01:03,  1.15it/s]
0,1,3
[0, 1, 3]
9

Evaluating Retrieval:  28%|██▊       | 28/100 [00:24<00:59,  1.21it/s]
2,1,3
[2, 1, 3]
18

Evaluating Retrieval:  29%|██▉       | 29/100 [00:25<00:58,  1.22it/s]
1,2,11
[1, 2, 11]
20

Evaluating Retrieval:  30%|███       | 30/100 [00:26<00:59,  1.17it/s]
0, 4, 7
[0, 4, 7]
Processed 30/100 items. Current Avg Precision: 0.4556, Avg Recall: 0.7389, Avg MRR: 0.9611
9

Evaluating Retrieval:  31%|███       | 31/100 [00:26<00:56,  1.23it/s]
0,3,4
[0, 3, 4]
9

Evaluating Retrieval:  32%|███▏      | 32/100 [00:27<00:55,  1.23it/s]
1,2,0
[1, 2, 0]
6

Evaluating Retrieval:  33%|███▎      | 33/100 [00:28<00:54,  1.22it/s]
1,0,4
[1, 0, 4]
20

Evaluating Retrieval:  34%|███▍      | 34/100 [00:29<00:55,  1.20it/s]
0,1,3
[0, 1, 3]
20

Evaluating Retrieval:  35%|███▌      | 35/100 [00:30<00:52,  1.25it/s]
0,1,7
[0, 1, 7]
16

Evaluating Retrieval:  36%|███▌      | 36/100 [00:31<00:52,  1.21it/s]
0,1,2
[0, 1, 2]
10

Evaluating Retrieval:  37%|███▋      | 37/100 [00:31<00:53,  1.18it/s]
5,6,8
[5, 6, 8]
20

Evaluating Retrieval:  38%|███▊      | 38/100 [00:32<00:53,  1.17it/s]
4,11,3
[4, 11, 3]
2

Evaluating Retrieval:  39%|███▉      | 39/100 [00:33<00:52,  1.15it/s]
1, 0, 0
[1, 0, 0]
20

Evaluating Retrieval:  40%|████      | 40/100 [00:34<00:50,  1.18it/s]
2,6,16
[2, 6, 16]
Processed 40/100 items. Current Avg Precision: 0.4583, Avg Recall: 0.7167, Avg MRR: 0.9042
20

Evaluating Retrieval:  41%|████      | 41/100 [00:35<00:49,  1.19it/s]
0,1,5
[0, 1, 5]
11

Evaluating Retrieval:  42%|████▏     | 42/100 [00:36<00:46,  1.24it/s]
0,8,2
[0, 8, 2]
12

Evaluating Retrieval:  43%|████▎     | 43/100 [00:36<00:45,  1.26it/s]
1,9,6
[1, 9, 6]
4

Evaluating Retrieval:  44%|████▍     | 44/100 [00:37<00:44,  1.25it/s]
0,1,3
[0, 1, 3]
20

Evaluating Retrieval:  45%|████▌     | 45/100 [00:38<00:43,  1.25it/s]
1, 3, 18
[1, 3, 18]
20

Evaluating Retrieval:  46%|████▌     | 46/100 [00:39<00:42,  1.26it/s]
0,4,5
[0, 4, 5]
7

Evaluating Retrieval:  47%|████▋     | 47/100 [00:40<00:42,  1.24it/s]
0,1,5
[0, 1, 5]
20

Evaluating Retrieval:  48%|████▊     | 48/100 [00:40<00:43,  1.21it/s]
1,0,3
[1, 0, 3]
20

Evaluating Retrieval:  49%|████▉     | 49/100 [00:41<00:43,  1.18it/s]
2,1,12
[2, 1, 12]
4

Evaluating Retrieval:  50%|█████     | 50/100 [00:42<00:42,  1.18it/s]
0,1,2
[0, 1, 2]
Processed 50/100 items. Current Avg Precision: 0.4400, Avg Recall: 0.7033, Avg MRR: 0.8800
8

Evaluating Retrieval:  51%|█████     | 51/100 [00:43<00:44,  1.10it/s]
0,1,3
[0, 1, 3]
4

Evaluating Retrieval:  52%|█████▏    | 52/100 [00:44<00:40,  1.19it/s]
0,3,1
[0, 3, 1]
17

Evaluating Retrieval:  53%|█████▎    | 53/100 [00:45<00:39,  1.18it/s]
1, 2, 3
[1, 2, 3]
20

Evaluating Retrieval:  54%|█████▍    | 54/100 [00:46<00:37,  1.24it/s]
1, 4, 5
[1, 4, 5]
20

Evaluating Retrieval:  55%|█████▌    | 55/100 [00:46<00:34,  1.29it/s]
0,1,8
[0, 1, 8]
20

Evaluating Retrieval:  56%|█████▌    | 56/100 [00:47<00:34,  1.29it/s]
0,2,6
[0, 2, 6]
20

Evaluating Retrieval:  57%|█████▋    | 57/100 [00:48<00:35,  1.20it/s]
0,14,4
[0, 14, 4]
20

Evaluating Retrieval:  58%|█████▊    | 58/100 [00:49<00:36,  1.16it/s]
0,1,2
[0, 1, 2]
7

Evaluating Retrieval:  59%|█████▉    | 59/100 [00:50<00:34,  1.19it/s]
0,1,3
[0, 1, 3]
20

Evaluating Retrieval:  60%|██████    | 60/100 [00:51<00:33,  1.18it/s]
1, 5, 15
[1, 5, 15]
Processed 60/100 items. Current Avg Precision: 0.4444, Avg Recall: 0.7194, Avg MRR: 0.8889
6

Evaluating Retrieval:  61%|██████    | 61/100 [00:52<00:34,  1.13it/s]
2,4,1
[2, 4, 1]
20

Evaluating Retrieval:  62%|██████▏   | 62/100 [00:53<00:37,  1.01it/s]
1,7,11
[1, 7, 11]
5

Evaluating Retrieval:  63%|██████▎   | 63/100 [00:54<00:40,  1.09s/it]
0,1,3
[0, 1, 3]
20

Evaluating Retrieval:  64%|██████▍   | 64/100 [00:55<00:35,  1.02it/s]
1,4,11
[1, 4, 11]
7

Evaluating Retrieval:  65%|██████▌   | 65/100 [00:56<00:33,  1.04it/s]
2,3,4
[2, 3, 4]
20

Evaluating Retrieval:  66%|██████▌   | 66/100 [00:57<00:31,  1.09it/s]
2,15,12
[2, 15, 12]
16

Evaluating Retrieval:  67%|██████▋   | 67/100 [00:57<00:29,  1.12it/s]
1,3,4
[1, 3, 4]
5

Evaluating Retrieval:  68%|██████▊   | 68/100 [00:58<00:28,  1.14it/s]
0, 2, 3
[0, 2, 3]
20

Evaluating Retrieval:  69%|██████▉   | 69/100 [00:59<00:26,  1.16it/s]
2,3,5
[2, 3, 5]
20

Evaluating Retrieval:  70%|███████   | 70/100 [01:00<00:26,  1.12it/s]
0,1,14
[0, 1, 14]
Processed 70/100 items. Current Avg Precision: 0.4333, Avg Recall: 0.7024, Avg MRR: 0.8667
6

Evaluating Retrieval:  71%|███████   | 71/100 [01:01<00:24,  1.16it/s]
1,0,2
[1, 0, 2]
6

Evaluating Retrieval:  72%|███████▏  | 72/100 [01:01<00:22,  1.24it/s]
0,1,2
[0, 1, 2]
17

Evaluating Retrieval:  73%|███████▎  | 73/100 [01:02<00:22,  1.20it/s]
0,3,8
[0, 3, 8]
20

Evaluating Retrieval:  74%|███████▍  | 74/100 [01:04<00:27,  1.04s/it]
3,1,16
[3, 1, 16]
20

Evaluating Retrieval:  75%|███████▌  | 75/100 [01:05<00:24,  1.03it/s]
0, 3, 4
[0, 3, 4]
20

Evaluating Retrieval:  76%|███████▌  | 76/100 [01:06<00:22,  1.07it/s]
3,0,2
[3, 0, 2]
20

Evaluating Retrieval:  77%|███████▋  | 77/100 [01:06<00:20,  1.10it/s]
0,1,16
[0, 1, 16]
20

Evaluating Retrieval:  78%|███████▊  | 78/100 [01:07<00:19,  1.15it/s]
0,4,13
[0, 4, 13]
20

Evaluating Retrieval:  79%|███████▉  | 79/100 [01:08<00:17,  1.22it/s]
10,19,1
[10, 19, 1]
20

Evaluating Retrieval:  80%|████████  | 80/100 [01:11<00:28,  1.44s/it]
0,1,10
[0, 1, 10]
Processed 80/100 items. Current Avg Precision: 0.4375, Avg Recall: 0.7083, Avg MRR: 0.8583
12

Evaluating Retrieval:  81%|████████  | 81/100 [01:12<00:23,  1.25s/it]
2,3,6
[2, 3, 6]
11

Evaluating Retrieval:  82%|████████▏ | 82/100 [01:12<00:20,  1.11s/it]
0, 3, 9
[0, 3, 9]
13

Evaluating Retrieval:  83%|████████▎ | 83/100 [01:13<00:17,  1.05s/it]
0, 2, 6
[0, 2, 6]
12

Evaluating Retrieval:  84%|████████▍ | 84/100 [01:14<00:16,  1.01s/it]
0,1,10
[0, 1, 10]
20

Evaluating Retrieval:  85%|████████▌ | 85/100 [01:15<00:15,  1.01s/it]
0,4,10
[0, 4, 10]
20

Evaluating Retrieval:  86%|████████▌ | 86/100 [01:17<00:15,  1.13s/it]
3,1,16
[3, 1, 16]
20

Evaluating Retrieval:  87%|████████▋ | 87/100 [01:18<00:14,  1.13s/it]
0,5,11
[0, 5, 11]
20

Evaluating Retrieval:  88%|████████▊ | 88/100 [01:19<00:12,  1.03s/it]
1,12,15
[1, 12, 15]
20

Evaluating Retrieval:  89%|████████▉ | 89/100 [01:20<00:11,  1.04s/it]
0,1,11
[0, 1, 11]
20

Evaluating Retrieval:  90%|█████████ | 90/100 [01:20<00:09,  1.06it/s]
0,1,3
[0, 1, 3]
Processed 90/100 items. Current Avg Precision: 0.4333, Avg Recall: 0.7000, Avg MRR: 0.8685
6

Evaluating Retrieval:  91%|█████████ | 91/100 [01:21<00:08,  1.11it/s]
1,2,4
[1, 2, 4]
7

Evaluating Retrieval:  92%|█████████▏| 92/100 [01:22<00:06,  1.16it/s]
0,1,5
[0, 1, 5]
20

Evaluating Retrieval:  93%|█████████▎| 93/100 [01:23<00:05,  1.21it/s]
1, 2, 11
[1, 2, 11]
5

Evaluating Retrieval:  94%|█████████▍| 94/100 [01:23<00:05,  1.20it/s]
0,1,2
[0, 1, 2]
20

Evaluating Retrieval:  95%|█████████▌| 95/100 [01:24<00:04,  1.23it/s]
1, 13, 14
[1, 13, 14]
20

Evaluating Retrieval:  96%|█████████▌| 96/100 [01:25<00:03,  1.06it/s]
1,0,2
[1, 0, 2]
20

Evaluating Retrieval:  97%|█████████▋| 97/100 [01:26<00:02,  1.10it/s]
1,4,15
[1, 4, 15]
20

Evaluating Retrieval:  98%|█████████▊| 98/100 [01:27<00:01,  1.10it/s]
4,14,7
[4, 14, 7]
1

Evaluating Retrieval:  99%|█████████▉| 99/100 [01:28<00:00,  1.29it/s]
0
[0]
17

Evaluating Retrieval: 100%|██████████| 100/100 [01:29<00:00,  1.12it/s]

0,3,8
[0, 3, 8]
Processed 100/100 items. Current Avg Precision: 0.4367, Avg Recall: 0.6933, Avg MRR: 0.8650
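
The averages on the last line come from per-query scores. A minimal sketch using the standard definitions of precision, recall, and reciprocal rank follows; the function names and document IDs are hypothetical. It also assumes F1 is taken from the averaged precision and recall, which reproduces the 0.54 reported in the introduction.

```python
# Hypothetical helpers using the standard metric definitions.
def score_query(retrieved: list[str], relevant: set[str]) -> tuple[float, float, float]:
    """Return (precision, recall, reciprocal rank) for one query."""
    hits = len(set(retrieved) & relevant)
    precision = hits / len(retrieved) if retrieved else 0.0
    recall = hits / len(relevant) if relevant else 0.0
    # Reciprocal rank uses only the position of the first relevant result.
    rr = next(
        (1 / rank for rank, doc in enumerate(retrieved, start=1) if doc in relevant),
        0.0,
    )
    return precision, recall, rr


def f1(precision: float, recall: float) -> float:
    """Harmonic mean of precision and recall."""
    total = precision + recall
    return 2 * precision * recall / total if total else 0.0


# Made-up IDs: one of two relevant chunks is found, at rank 2.
print(score_query(["a", "b", "c"], {"b", "d"}))

# Assumption: F1 is computed from the final averages logged above.
print(round(f1(0.4367, 0.6933), 2))  # 0.54
```

With three results per query, a question with only one relevant chunk can score at most 1/3 on precision even when that chunk is ranked first. This is one plausible reason precision stays low while MRR is high.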

Evaluating End-to-End:   0%|          | 0/100 [00:00<?, ?it/s]
18
0,2,7
[0, 2, 7]

Evaluating End-to-End:   1%|          | 1/100 [00:04<08:08,  4.93s/it]

<content>
<explanation>The Generated Answer is correct. It captures the key elements from the Correct Answer - namely that you can create multiple test cases by clicking the 'Add Test Case' button and filling in values for variables in your prompt, then repeating this process for additional test cases. The Generated Answer actually provides more detail than the Correct Answer by mentioning you can re-run the evaluation suite, but this additional information doesn't contradict the core information. The essential steps and process described are the same in both answers.</explanation>
<is_correct>true</is_correct>
</content>

15
0,1,2
[0, 1, 2]

Evaluating End-to-End:   2%|▏         | 2/100 [00:10<08:48,  5.39s/it]

<content>
<explanation>The Generated Answer is correct. It captures the key points from the Correct Answer:
1. It correctly identifies Voyage AI as Anthropic's recommended embeddings provider
2. It mentions that Voyage AI offers customized/domain-specific models (including specific examples for finance and healthcare)
3. It notes that Voyage AI provides bespoke fine-tuned models for individual customers

While the Generated Answer provides more specific details about Voyage AI's model offerings than the Correct Answer, this additional information doesn't contradict anything in the Correct Answer - it simply elaborates further. The core substance and main points are aligned between both answers.</explanation>
<is_correct>true</is_correct>
</content>

20
1,13,15
[1, 13, 15]

Evaluating End-to-End:   3%|▎         | 3/100 [00:18<10:36,  6.56s/it]

<content>
<explanation>The Generated Answer is correct as it covers all the key points mentioned in the Correct Answer and even provides additional helpful details. Both answers mention the same core success metrics: accuracy, F1 score, consistency, structure, speed, and bias/fairness. Both answers also emphasize the importance of choosing the right model to balance performance and latency based on specific use case requirements. The Generated Answer expands on these concepts by providing more detailed explanations of each metric and discussing the trade-offs between model size and speed, but this additional detail doesn't contradict the Correct Answer - it merely elaborates on it. There are no critical omissions or contradictions between the two answers.</explanation>
<is_correct>true</is_correct>
</content>

20
0,1,6
[0, 1, 6]

Evaluating End-to-End:   4%|▍         | 4/100 [00:24<10:19,  6.46s/it]

<content>
<explanation>The Generated Answer is correct as it captures the same two key advantages of Claude for Sheets mentioned in the Correct Answer:

1. Both answers highlight the ability to test prompts in parallel across evaluation suites, noting this is more efficient than sequential chained prompts.

2. Both answers mention that Claude for Sheets is better suited for office tasks like survey analysis and data processing compared to chained prompts.

The Generated Answer expresses these same core concepts, just with slightly different wording and structure. There are no missing critical pieces of information or contradictions between the two answers.</explanation>
<is_correct>true</is_correct>
</content>

9
0,1,2
[0, 1, 2]

Evaluating End-to-End:   5%|▌         | 5/100 [00:30<09:28,  5.98s/it]

<content>
<explanation>The Generated Answer is correct. Both answers convey the same core information - that missing "\n\nHuman:" and "\n\nAssistant:" turns in the Text Completions API prompt will result in an API error. The Generated Answer provides some additional context about formatting and ordering, but this extra detail doesn't contradict or detract from the main point. The essential message about what happens (an API error occurs) is consistent between both answers.</explanation>
<is_correct>true</is_correct>
</content>

11
0,1,2
[0, 1, 2]

Evaluating End-to-End:   6%|▌         | 6/100 [00:37<10:12,  6.52s/it]

<content>
<explanation>The Generated Answer is correct. It captures all the key points from the Correct Answer and even provides more detailed information while maintaining the same core message. Both answers emphasize that:

1. Tool use requests are priced based on total input and output tokens, just like regular requests
2. There are additional tokens required for tool use, including:
   - The tools parameter
   - Tool use content blocks
   - Tool result content blocks
   - Special system prompt

The Generated Answer expands on these points with more detail but doesn't contradict or omit any critical information from the Correct Answer. The fundamental message about how tool use affects pricing (by adding more tokens that are counted in the same way as regular requests) is consistent between both answers.</explanation>
<is_correct>true</is_correct>
</content>

20
0,5,11
[0, 5, 11]

Evaluating End-to-End:   7%|▋         | 7/100 [00:42<09:12,  5.94s/it]

<content>
<explanation>The Generated Answer is correct. It contains all the essential information from the Correct Answer - specifically the release date (June 27th, 2024) and what features will be available (API usage, billing details, and rate limits). While the Correct Answer provides slightly more detail by mentioning the specific tabs (Usage, Cost, and Rate Limits), this is a minor detail that doesn't change the core meaning. Both answers convey the same fundamental information about what will be available and when.</explanation>
<is_correct>true</is_correct>
</content>

9
0,1,7
[0, 1, 7]

Evaluating End-to-End:   8%|▊         | 8/100 [00:48<09:19,  6.09s/it]

<content>
<explanation>The Generated Answer is correct as it captures both key elements from the Correct Answer:

1. It mentions considering whether the task requires in-depth thinking/complex reasoning (matching the Correct Answer's point about "tasks requires in-depth thinking that a human would need to work through")

2. It acknowledges that CoT increases output length which impacts latency (matching the Correct Answer's point about "increased output length from CoT may impact latency")

The Generated Answer actually provides more detail and examples, but the core substance aligns perfectly with the Correct Answer. There are no contradictions or missing critical pieces of information between the two answers.</explanation>
<is_correct>true</is_correct>
</content>

20
1,19,10
[1, 19, 10]

Evaluating End-to-End:   9%|▉         | 9/100 [00:55<09:34,  6.32s/it]

<content>
<explanation>The Generated Answer is correct. While it provides much more detailed steps and technical implementation details, at its core it conveys the same fundamental concept as the Correct Answer - that Claude can be used to process and summarize PDF documents to make them easier to understand. The Generated Answer expands on this basic concept by providing specific implementation details and examples, but it doesn't contradict or omit any critical information from the Correct Answer. Both answers focus on the key functionality of being able to upload PDFs and have Claude help digest their contents through summarization.</explanation>
<is_correct>true</is_correct>
</content>

10
2,0,1
[2, 0, 1]

Evaluating End-to-End:  10%|█         | 10/100 [00:59<08:28,  5.64s/it]

<content>
<explanation>The Generated Answer is correct. Both answers indicate that you can view the API rate limits in a Rate Limits tab within Anthropic's console interface. The only difference is minor wording variation ("Developer Console" vs "Claude Console") and the Generated Answer's inclusion of the word "new," but these don't change the core substance of the answer. Both answers convey the same essential information about where to find the rate limits.</explanation>
<is_correct>true</is_correct>
</content>

Processed 10/100 questions. Current Accuracy: 1.0000
20
0,4,11
[0, 4, 11]

Evaluating End-to-End:  11%|█         | 11/100 [01:08<09:39,  6.51s/it]

<content>
<explanation>The Generated Answer is correct. While it provides many additional metrics beyond what is mentioned in the Correct Answer, it does include the two key metrics specified in the Correct Answer: the 95th percentile response time (mentioned under "Speed") and cost per classification (mentioned under "Cost"). The Generated Answer expands on these core metrics with additional useful measurements, but crucially does not contradict or omit any of the essential elements from the Correct Answer. The additional metrics it suggests (like F1 score, consistency, etc.) are supplementary but don't invalidate the core correct elements.</explanation>
<is_correct>true</is_correct>
</content>

8
0,3,2
[0, 3, 2]

Evaluating End-to-End:  12%|█▏        | 12/100 [01:14<09:29,  6.47s/it]

<content>
<explanation>The Generated Answer is correct. It captures the key distinction between how system prompts are specified in both APIs:

1. For Text Completions API: Both answers indicate that the system prompt goes before the first "\n\nHuman:" turn in the prompt text
2. For Messages API: Both answers specify that the system prompt is set using a dedicated "system" parameter in the API request

The Generated Answer actually provides helpful concrete examples to illustrate these concepts, which goes beyond but doesn't contradict the Correct Answer. The substance and core information about how to specify system prompts in both APIs is consistent between both answers.</explanation>
<is_correct>true</is_correct>
</content>
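
The distinction the judge describes is easiest to see side by side. This sketch only builds the two request bodies and sends nothing; the model name, token limit, and prompt text are placeholders.

```python
system = "You are a concise assistant."  # placeholder text
question = "What is RAG?"  # placeholder text

# Text Completions: the system prompt precedes the first "\n\nHuman:" turn.
completions_body = {
    "model": "MODEL_NAME",  # placeholder
    "max_tokens_to_sample": 256,
    "prompt": f"{system}\n\nHuman: {question}\n\nAssistant:",
}

# Messages: the system prompt is a separate top-level parameter.
messages_body = {
    "model": "MODEL_NAME",  # placeholder
    "max_tokens": 256,
    "system": system,
    "messages": [{"role": "user", "content": question}],
}
```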

20
4,3,6
[4, 3, 6]

ERROR:root:XML parsing error: mismatched tag: line 13, column 2
Evaluating End-to-End:  13%|█▎        | 13/100 [01:23<10:29,  7.23s/it]

<content>
<explanation>
The Generated Answer is essentially correct and aligns with the core message of the Correct Answer. Both answers emphasize:

1. The use of XML tags (like <thinking> and <answer>) to structure prompts
2. The combination of these tags with chain of thought reasoning
3. The goal of creating high-performance, structured prompts for Claude

While the Generated Answer goes into more detail about specific implementation aspects (like nesting tags and maintaining consistency), and the Correct Answer provides a more specific example of how to prompt Claude, the fundamental concept being conveyed is the same. The Generated Answer doesn't contradict any information in the Correct Answer, and it captures the essential relationship between XML tags and chain of thought reasoning.

The additional details provided in the Generated Answer serve to expand on the core concept rather than contradict or omit any critical information from the Correct Answer.
</explanation>
<is_correct>true</is_correct>
</content>
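
The `mismatched tag` error most likely comes from the explanation itself: it quotes `<thinking>` and `<answer>` without closing them, so a strict XML parser rejects the reply when it reaches `</explanation>`. A minimal sketch of a more tolerant reader, assuming the reply format shown in this log; `read_verdict` is a hypothetical name.

```python
import re
import xml.etree.ElementTree as ET
from typing import Optional


# Hypothetical helper: strict XML first, regex as a fallback.
def read_verdict(reply: str) -> Optional[bool]:
    """Return True or False for the judge's verdict, or None if none is found."""
    try:
        text = ET.fromstring(reply.strip()).findtext("is_correct")
    except ET.ParseError:
        # Unescaped tags in the explanation break XML parsing, so match the tag directly.
        matches = re.findall(
            r"<is_correct>\s*(true|false)\s*</is_correct>", reply, re.IGNORECASE
        )
        # Take the last match, since the verdict follows the explanation.
        text = matches[-1] if matches else None
    if text is None:
        return None
    return {"true": True, "false": False}.get(text.strip().lower())


reply = (
    "<content><explanation>Mentions <thinking> tags.</explanation>"
    "<is_correct>true</is_correct></content>"
)
print(read_verdict(reply))  # True
```

Returning `None` keeps "could not read the verdict" separate from "the judge said false".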

20
9,5,0
[9, 5, 0]

Evaluating End-to-End:  14%|█▍        | 14/100 [01:29<09:51,  6.88s/it]

<content>
<explanation>The Generated Answer is correct. It contains all the same key information as the Correct Answer, just presented in a slightly different format:

1. Both answers identify the same three metrics being measured
2. Both provide the exact same values for each metric:
   - 89.01% accuracy
   - 1.61 seconds for 95th percentile response time
   - $0.0004 for average cost per request/classification

The only difference is in minor wording choices (e.g., "Classification" vs "request routing") which doesn't affect the substantive meaning. The Generated Answer captures all the critical information from the Correct Answer without any contradictions or omissions.</explanation>
<is_correct>true</is_correct>
</content>
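
The three metrics named in this verdict can be computed from per-request records. A minimal sketch, assuming the nearest-rank definition of the 95th percentile; the record layout and sample values are made up and do not reproduce the figures above.

```python
# Hypothetical records: (was_correct, response_seconds, cost_in_dollars).
records = [(i % 10 != 0, i / 10, 0.0005) for i in range(1, 21)]


def summarize(rows: list[tuple[bool, float, float]]) -> dict[str, float]:
    """Return accuracy, nearest-rank p95 response time, and average cost."""
    n = len(rows)
    times = sorted(seconds for _, seconds, _ in rows)
    rank = -(-95 * n // 100)  # ceil(0.95 * n) using integer arithmetic
    return {
        "accuracy": sum(ok for ok, _, _ in rows) / n,
        "p95_seconds": times[rank - 1],
        "avg_cost": sum(cost for _, _, cost in rows) / n,
    }


print(summarize(records))
```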

20
2,7,13
[2, 7, 13]

Evaluating End-to-End:  15%|█▌        | 15/100 [01:34<09:04,  6.41s/it]

<content>
<explanation>The Generated Answer is correct. It contains all the key elements from the Correct Answer:
1. Having clear success criteria
2. Having ways to empirically test against those criteria
3. Having a first draft prompt to improve

The Generated Answer actually provides slightly more detail by mentioning specific documentation sections, but the core substance perfectly matches the Correct Answer. There are no contradictions or missing critical pieces of information. The minor differences in phrasing (like listing the items with numbers vs. combining them in a sentence) don't affect the correctness of the answer.</explanation>
<is_correct>true</is_correct>
</content>

7
1,2,0
[1, 2, 0]

Evaluating End-to-End:  16%|█▌        | 16/100 [01:42<09:33,  6.83s/it]

<content>
<explanation>The Generated Answer is correct. While it provides more detail and context than the Correct Answer, it contains the key information about how mid-response prompting works in both APIs:

1. For the Text Completions API, it correctly states that you can "pre-fill part of Claude's response by including it in the prompt"

2. For the Messages API, it correctly explains that you can "make the last input message have the assistant role, and the response will continue from that content"

These points align perfectly with the substance of the Correct Answer. The additional information about streaming, input/output formats, and other differences between the APIs doesn't contradict the core information, it just provides extra context. Since there are no missing critical pieces of information and no contradictions with the Correct Answer, the Generated Answer should be considered correct.</explanation>
<is_correct>true</is_correct>
</content>
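
A sketch of the two pre-fill styles described in this verdict, building only the prompt portion of each request. The question and pre-fill text are placeholders, and with thinking, a pre-fill skips thinking or returns an error.

```python
question = "Name one vector database technique."  # placeholder text
prefill = "One technique is"  # placeholder; the reply continues from here

# Text Completions: append the partial reply after the Assistant turn marker.
prompt = f"\n\nHuman: {question}\n\nAssistant: {prefill}"

# Messages: make the last input message an assistant turn.
messages = [
    {"role": "user", "content": question},
    {"role": "assistant", "content": prefill},
]
```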

19
1,4,3
[1, 4, 3]

Evaluating End-to-End:  17%|█▋        | 17/100 [01:51<10:18,  7.45s/it]

<content>
<explanation>The Generated Answer is correct. Both answers convey the same core message that when given a role through a system prompt (specifically as CFO), Claude provides more detailed, structured, and actionable financial analysis compared to not having a specific role. The Generated Answer actually provides more detail and examples than the Correct Answer, but crucially does not contradict it. The key points about the role leading to more insightful, structured, and actionable analysis are present in both answers. While the Generated Answer includes additional examples about legal contract analysis, this extra information doesn't detract from or contradict the core message about how role-based prompting affects Claude's responses in the financial analysis context.</explanation>
<is_correct>true</is_correct>
</content>

9
1,5,3
[1, 5, 3]

Evaluating End-to-End:  18%|█▊        | 18/100 [01:59<10:14,  7.49s/it]

<content>
<explanation>The Generated Answer is correct as it covers all the essential elements from the Correct Answer and even provides additional relevant details. Both answers mention:

1. Key quantitative metrics including F1 score, accuracy, precision, and recall
2. The importance of using industry benchmarks, prior experiments, AI research, and expert knowledge to determine specific targets
3. The concept of improvement over baseline

The Generated Answer actually goes into more detail by providing specific examples (like the F1-score target of 0.85) and additional metrics like perplexity and operational metrics. While these details aren't in the Correct Answer, they don't contradict it and only serve to enhance the core message. The substance and main points of both answers align completely.</explanation>
<is_correct>true</is_correct>
</content>

5
0,1,3
[0, 1, 3]

ERROR:root:XML parsing error: mismatched tag: line 9, column 182
Evaluating End-to-End:  19%|█▉        | 19/100 [02:03<08:55,  6.61s/it]

<content>
<explanation>The Generated Answer is correct. It captures the key elements from the Correct Answer:
1. The core concept of combining XML tags with other prompt engineering techniques
2. Specifically mentions multishot prompting using <examples> tags
3. Mentions chain of thought using <thinking> and <answer> tags
4. Notes that this creates "super-structured, high-performance prompts"

While the wording is slightly different, the substance and meaning are identical. There are no missing critical pieces of information and no contradictions between the two answers.</explanation>
<is_correct>true</is_correct>
</content>

20
0,17,18
[0, 17, 18]

Evaluating End-to-End:  20%|██        | 20/100 [02:11<09:06,  6.83s/it]

<content>
<explanation>The Generated Answer is correct as it captures the essential elements from the Correct Answer and even provides additional helpful implementation details. Both answers emphasize:

1. The need to provide a detailed rubric
2. Having the LLM evaluate the output against the rubric
3. Getting a "correct" or "incorrect" result as the final output

The Generated Answer goes into more specific implementation details about functions and steps, but this additional information doesn't contradict the core concept presented in the Correct Answer. The substance of how to use an LLM for grading (providing it with both the rubric and content to grade, then getting a binary evaluation) is consistent between both answers.</explanation>
<is_correct>true</is_correct>
</content>

Processed 20/100 questions. Current Accuracy: 0.9000
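
All 20 verdicts so far read `true`, yet accuracy is 0.9000. The gap matches the two XML parsing errors (questions 13 and 19), which suggests unparsed replies are scored as incorrect. A minimal sketch of reporting both views, assuming `None` marks an unparsed verdict; the function name is hypothetical.

```python
from typing import Optional


# Hypothetical helper: report accuracy with and without unparsed verdicts.
def accuracy_report(verdicts: list[Optional[bool]]) -> dict[str, float]:
    parsed = [v for v in verdicts if v is not None]
    correct = sum(parsed)
    return {
        "strict": correct / len(verdicts),  # unparsed counts as wrong
        "parsed_only": correct / len(parsed) if parsed else 0.0,
        "unparsed": len(verdicts) - len(parsed),
    }


# Questions 1 to 20 as logged: all true, with parse errors on 13 and 19.
verdicts = [None if q in (13, 19) else True for q in range(1, 21)]
print(accuracy_report(verdicts))  # {'strict': 0.9, 'parsed_only': 1.0, 'unparsed': 2}
```

The next checkpoint fits the same reading: two parse errors plus two `false` verdicts (questions 22 and 25) give 26/30, or 0.8667.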
9
0,5,6
[0, 5, 6]

Evaluating End-to-End:  21%|██        | 21/100 [02:20<09:51,  7.48s/it]

<content>
<explanation>The generated answer contains all the essential steps from the correct answer and actually provides more detailed information. The core steps are the same:
1. Subscribe to the model package on AWS Marketplace
2. Select and agree to terms
3. Get the Product ARN for your region
4. Create a JupyterLab space in SageMaker Studio
5. Upload and follow Voyage's notebook for deployment

While the generated answer includes additional information about alternative methods (HTTP API and Python package), this extra information doesn't contradict the correct answer - it just provides additional deployment options. The fundamental process for AWS Marketplace deployment matches the correct answer.</explanation>
<is_correct>true</is_correct>
</content>

17
1,9,3
[1, 9, 3]

Evaluating End-to-End:  22%|██▏       | 22/100 [02:27<09:37,  7.40s/it]

<content>
<explanation>The Generated Answer is incorrect because it misses some critical elements from the Correct Answer. Specifically:

1. It doesn't mention that you should provide a SINGLE tool (exclusivity)
2. It doesn't mention setting the tool_choice parameter to explicitly instruct the model to use that tool
3. It doesn't mention that tool names and descriptions should be written from the model's perspective

While the Generated Answer does discuss JSON formatting and tool usage in general terms, it misses these specific key implementation details that are crucial for properly using tools to generate JSON output. The Generated Answer focuses more on general JSON formatting guidance rather than the specific tool setup requirements outlined in the Correct Answer.</explanation>
<is_correct>false</is_correct>
</content>
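
The three missing elements can be sketched as request parameters: a single tool, a `tool_choice` that forces it, and a name and description written from the model's perspective. The tool name, schema, and mocked response are hypothetical, and no request is sent.

```python
# Hypothetical tool, named for the action the model takes.
tool = {
    "name": "record_sentiment",
    "description": "Record the sentiment of the text as structured JSON.",
    "input_schema": {
        "type": "object",
        "properties": {"label": {"type": "string", "enum": ["pos", "neg"]}},
        "required": ["label"],
    },
}

request_params = {
    "tools": [tool],  # exactly one tool
    "tool_choice": {"type": "tool", "name": tool["name"]},  # force its use
}

# Mocked response content: the structured output is the tool_use block's input.
content = [
    {"type": "tool_use", "id": "toolu_mock", "name": tool["name"], "input": {"label": "pos"}}
]
result = next(block["input"] for block in content if block["type"] == "tool_use")
print(result)  # {'label': 'pos'}
```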

16
0,1,2
[0, 1, 2]

Evaluating End-to-End:  23%|██▎       | 23/100 [02:34<09:32,  7.43s/it]

<content>
<explanation>The Generated Answer is correct and actually provides more detailed information than the Correct Answer while maintaining all the key points. Both answers agree on the fundamental differences:

1. Both mention that Claude 3 Haiku has vision capabilities
2. Both indicate that Claude 3 Haiku is faster and more performant
3. Both note that Claude 3 Haiku has more recent/up-to-date training data

The Generated Answer expands on these points with additional details about context windows, pricing, and language capabilities, but these additions don't contradict the Correct Answer - they simply provide more specific information. The core message about Claude 3 Haiku being more capable, faster, and more up-to-date is consistent between both answers.</explanation>
<is_correct>true</is_correct>
</content>

20
0,11,14
[0, 11, 14]

Evaluating End-to-End:  24%|██▍       | 24/100 [02:40<08:43,  6.89s/it]

<content>
<explanation>The Generated Answer is correct. Both answers emphasize the same key point - that using examples helps reduce misinterpretation of instructions and leads to more accurate outputs from Claude. While the Generated Answer includes additional benefits (enforcing uniform structure/style and helping with complex tasks), it fully encompasses the core benefit mentioned in the Correct Answer. There are no contradictions between the two answers, and the Generated Answer doesn't miss any critical information from the Correct Answer - it actually provides more detail while maintaining the same fundamental point about reducing misinterpretation.</explanation>
<is_correct>true</is_correct>
</content>

20
0,14,16
[0, 14, 16]

Evaluating End-to-End:  25%|██▌       | 25/100 [02:46<08:06,  6.49s/it]

<content>
<explanation>The Generated Answer is incorrect because it focuses on different advantages than what is specified in the Correct Answer. The Correct Answer emphasizes the ability to adapt models through providing domain-specific context in prompts without retraining, while the Generated Answer focuses on resource efficiency and cost-effectiveness. While the Generated Answer may state valid benefits of prompt engineering, it misses the key advantage specified in the Correct Answer about being able to easily adapt models through contextual prompts. The answers are discussing different aspects and advantages, making them substantively different.</explanation>
<is_correct>false</is_correct>
</content>

15
0,1,4
[0, 1, 4]

Evaluating End-to-End:  26%|██▌       | 26/100 [02:51<07:44,  6.28s/it]

<content>
<explanation>The Generated Answer is correct. While it provides more detailed steps than the Correct Answer, the core information about using Anthropic's pre-made template by making a copy of the Claude for Sheets workbook template is present and accurate. The additional information about installation and API key setup doesn't contradict the core message, it simply provides extra context. The essential point about using a pre-made template by making a copy is preserved in both answers.</explanation>
<is_correct>true</is_correct>
</content>

6
0,1,3
[0, 1, 3]

Evaluating End-to-End:  27%|██▋       | 27/100 [02:57<07:24,  6.09s/it]

<content>
<explanation>The Generated Answer is correct. Both answers convey the same core concept that the "index" field identifies which content block the text/changes apply to in the streamed response. While the Correct Answer specifically mentions that multiple deltas can have the same index consecutively, and the Generated Answer focuses more on the updating aspect, they are essentially describing the same functionality - that the index field is used to track and identify which content block is being modified in the streaming process. The Generated Answer doesn't contradict anything in the Correct Answer, and captures the main purpose and relationship between the index field and the streamed content.</explanation>
<is_correct>true</is_correct>
</content>
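
A minimal sketch of how the `index` field routes each delta to its content block, including consecutive deltas that share an index. The events are mocked and the helper name is hypothetical.

```python
from collections import defaultdict


# Hypothetical helper: rebuild each content block's text from streamed deltas.
def collect_text(events: list[dict]) -> dict[int, str]:
    blocks: defaultdict[int, str] = defaultdict(str)
    for event in events:
        if event["type"] == "content_block_delta" and event["delta"]["type"] == "text_delta":
            # index identifies which content block this fragment extends.
            blocks[event["index"]] += event["delta"]["text"]
    return dict(blocks)


# Mocked events: two deltas for block 0, then one for block 1.
events = [
    {"type": "content_block_delta", "index": 0, "delta": {"type": "text_delta", "text": "Hel"}},
    {"type": "content_block_delta", "index": 0, "delta": {"type": "text_delta", "text": "lo"}},
    {"type": "content_block_delta", "index": 1, "delta": {"type": "text_delta", "text": "Hi"}},
]
print(collect_text(events))  # {0: 'Hello', 1: 'Hi'}
```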

9
2,1,3
[2, 1, 3]

Evaluating End-to-End:  28%|██▊       | 28/100 [03:04<07:32,  6.28s/it]

<content>
<explanation>The Generated Answer is correct as it contains all the essential information from the Correct Answer and does not contradict it. Both answers specify:

1. Images must be base64-encoded
2. Images are included as part of the API request
3. The same four supported image formats are listed (JPEG, PNG, GIF, and WebP)

The Generated Answer actually provides additional helpful implementation details, but these extra details don't contradict or omit any of the core information from the Correct Answer. The substance of how to include images and what formats are supported is consistent between both answers.</explanation>
<is_correct>true</is_correct>
</content>
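
A sketch of building a base64 image content block for the four formats listed above. The helper name is hypothetical, and the sample bytes are a stand-in, not a real image.

```python
import base64

SUPPORTED = {"image/jpeg", "image/png", "image/gif", "image/webp"}


# Hypothetical helper: wrap raw image bytes as a content block.
def image_block(data: bytes, media_type: str) -> dict:
    if media_type not in SUPPORTED:
        raise ValueError(f"unsupported media type: {media_type}")
    return {
        "type": "image",
        "source": {
            "type": "base64",
            "media_type": media_type,
            "data": base64.standard_b64encode(data).decode("ascii"),
        },
    }


message = {
    "role": "user",
    "content": [
        image_block(b"placeholder", "image/png"),  # stand-in bytes
        {"type": "text", "text": "Describe this image."},
    ],
}
```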

18
1,2,11
[1, 2, 11]

Evaluating End-to-End:  29%|██▉       | 29/100 [03:11<07:50,  6.62s/it]

<content>
<explanation>The Generated Answer is correct. It captures the key relationship between TTFT and latency, accurately explaining that TTFT is a specific component of overall latency that measures the time to generate the first token. The Generated Answer maintains the core concept from the Correct Answer that TTFT is particularly important for interactive applications/responsiveness. While the Generated Answer provides additional details about factors affecting latency, this extra information doesn't contradict the Correct Answer and simply provides supplementary context. The fundamental relationship between TTFT and latency is accurately represented in both answers.</explanation>
<is_correct>true</is_correct>
</content>
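
To show TTFT as one component of overall latency, here is a minimal sketch that times both on a simulated token stream. The generator, delays, and helper name are hypothetical.

```python
import time
from typing import Iterable, Iterator, Optional


# Hypothetical stand-in for a streamed model response.
def fake_stream() -> Iterator[str]:
    for token in ("a", "b", "c"):
        time.sleep(0.01)
        yield token


def measure(stream: Iterable[str]) -> tuple[Optional[float], float]:
    """Return (time to first token, total latency) in seconds."""
    start = time.perf_counter()
    ttft = None
    for _ in stream:
        if ttft is None:
            ttft = time.perf_counter() - start  # recorded once, at the first token
    return ttft, time.perf_counter() - start


ttft, total = measure(fake_stream())
```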

20
0, 4, 7
[0, 4, 7]

Evaluating End-to-End:  30%|███       | 30/100 [03:19<08:04,  6.92s/it]

<content>
<explanation>The Generated Answer is correct. Both answers convey the same core message that providing examples of edge cases to Claude can improve its performance in routing support tickets. The Generated Answer actually expands on the Correct Answer by providing more detailed explanations of how examples can help with specific types of edge cases (implicit requests, emotional prioritization, intent vs. routing, and issue prioritization). While it provides more detail, it doesn't contradict the Correct Answer, and covers all the key points mentioned in the Correct Answer about improving Claude's ability to handle edge cases in ticket routing. The substance and main point about examples improving performance in edge case scenarios is consistent between both answers.</explanation>
<is_correct>true</is_correct>
</content>

Processed 30/100 questions. Current Accuracy: 0.8667
9
0,3,4
[0, 3, 4]

Evaluating End-to-End:  31%|███       | 31/100 [03:28<08:40,  7.54s/it]

<content>
<explanation>The Generated Answer is correct. It captures all the essential elements from the Correct Answer regarding how the "tool_use" stop_reason functions in Claude's tool use workflow:

1. It explains that Claude determines when a tool can help with a query
2. It mentions that Claude constructs a tool use request
3. It notes that the API response will have a "tool_use" stop_reason
4. It describes how the tool input needs to be extracted and executed client-side
5. It explains that the results need to be sent back to Claude

While the Generated Answer provides more detail and breaks down the workflow into more specific steps, it doesn't contradict the Correct Answer in any way. Instead, it elaborates on the same core concepts. All critical information from the Correct Answer is present in the Generated Answer, and both answers describe the same fundamental process of how the "tool_use" stop_reason facilitates the tool use workflow.</explanation>
<is_correct>true</is_correct>
</content>
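
The client-side steps (check the stop reason, run the tool, send the result back) can be sketched as follows. The response is mocked, and the `add` tool and helper name are hypothetical.

```python
from typing import Optional

# Hypothetical tool registry.
TOOLS = {"add": lambda a, b: a + b}


def next_user_turn(response: dict) -> Optional[dict]:
    """Run requested tools and build the follow-up message, or return None if done."""
    if response["stop_reason"] != "tool_use":
        return None
    results = [
        {
            "type": "tool_result",
            "tool_use_id": block["id"],  # links the result to its request
            "content": str(TOOLS[block["name"]](**block["input"])),
        }
        for block in response["content"]
        if block["type"] == "tool_use"
    ]
    return {"role": "user", "content": results}


mock = {
    "stop_reason": "tool_use",
    "content": [{"type": "tool_use", "id": "toolu_mock", "name": "add", "input": {"a": 2, "b": 3}}],
}
print(next_user_turn(mock)["content"][0]["content"])  # 5
```

In a full loop, the assistant turn containing the `tool_use` block is appended to the conversation before this message.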

9
1,2,0
[1, 2, 0]

Evaluating End-to-End:  32%|███▏      | 32/100 [03:33<07:47,  6.88s/it]

<content>
<explanation>The Generated Answer is correct. It contains all the key information from the Correct Answer:
1. It correctly identifies the "overloaded_error" event as the error that may be sent during high usage periods
2. It correctly states this corresponds to HTTP 529 error code in non-streaming contexts
3. It correctly specifies this is for streaming responses

The Generated Answer is essentially a restatement of the Correct Answer with very minor wording differences that don't affect the substance of the response. There are no missing critical pieces of information and no contradictions between the two answers.</explanation>
<is_correct>true</is_correct>
</content>

6
1,0,4
[1, 0, 4]

Evaluating End-to-End:  33%|███▎      | 33/100 [03:38<07:00,  6.28s/it]

<content>
<explanation>The Generated Answer is incorrect. While it correctly identifies "text delta" as one type, it fails to specifically identify "input_json_delta" as the second type, instead vaguely referring to "other delta types (not specified)". The Correct Answer clearly states that the two specific types are "text_delta" and "input_json_delta". By being vague and non-specific about the second type, the Generated Answer misses a critical piece of information that is present in the Correct Answer. This makes the Generated Answer incomplete and therefore incorrect.</explanation>
<is_correct>false</is_correct>
</content>

20
0,1,3
[0, 1, 3]

Evaluating End-to-End:  34%|███▍      | 34/100 [03:42<06:17,  5.73s/it]

<content>
<explanation>The generated answer is incorrect. While it correctly states that Claude 3.5 Sonnet became generally available on June 20th, 2024, it fails to mention the separate date for tool use availability (May 30th, 2024). The correct answer clearly indicates these were two separate events with different dates. This is a critical piece of missing information, as the question specifically asked about both Claude 3.5 Sonnet AND tool use availability dates. The generated answer only addresses one of these two important elements.</explanation>
<is_correct>false</is_correct>
</content>

20
0,1,7
[0, 1, 7]

Evaluating End-to-End:  35%|███▌      | 35/100 [03:47<05:58,  5.51s/it]

<content>
<explanation>The Generated Answer is correct. It conveys the same essential information as the Correct Answer - that Anthropic launched Claude.ai and the Claude iOS app first in Europe in May 2024, followed by Canada in June 2024. While the Generated Answer includes specific dates (May 13th and June 5th) that aren't in the Correct Answer, and mentions the API for Canada's launch, these are just additional details that don't contradict the core sequence of events. The fundamental ordering and timing (Europe in May, Canada in June) matches perfectly between both answers.</explanation>
<is_correct>true</is_correct>
</content>

16
0,1,2
[0, 1, 2]

Evaluating End-to-End:  36%|███▌      | 36/100 [03:55<06:31,  6.11s/it]

<content>
<explanation>The Generated Answer is correct. It captures all the essential elements from the Correct Answer:

1. It correctly explains that a "tool_use" stop_reason indicates Claude has decided to use a tool
2. It outlines the same key steps needed to continue the conversation:
   - Extracting the tool name and input from Claude's request
   - Executing the tool code client-side
   - Sending back a tool_result content block to Claude

The Generated Answer even provides some additional helpful context about Claude analyzing the results to formulate a final response, but this doesn't contradict anything in the Correct Answer. The core substance and key procedural steps are identical between both answers, just expressed with slightly different wording.</explanation>
<is_correct>true</is_correct>
</content>
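
The three steps the judge lists (extract the tool name and input, run the tool client-side, send back a tool_result block) can be sketched as follows. This is a minimal sketch that represents the API response as plain dictionaries. The `build_tool_result_message` helper, the `add` tool, and the sample response are hypothetical and do not come from this cookbook.

```python
def build_tool_result_message(response, tools):
    """Hypothetical helper: answer Claude's tool requests, or return None if there are none."""
    if response["stop_reason"] != "tool_use":
        return None
    results = []
    for block in response["content"]:
        if block["type"] != "tool_use":
            continue  # skip any text blocks in the response
        # Run the requested tool client-side with the input Claude supplied
        output = tools[block["name"]](**block["input"])
        results.append({
            "type": "tool_result",
            "tool_use_id": block["id"],  # ties the result to the request
            "content": str(output),
        })
    return {"role": "user", "content": results}


# Hypothetical tool registry and response, for illustration only
tools = {"add": lambda a, b: a + b}
response = {
    "stop_reason": "tool_use",
    "content": [
        {"type": "text", "text": "Let me add those."},
        {"type": "tool_use", "id": "tool_1", "name": "add", "input": {"a": 2, "b": 3}},
    ],
}
message = build_tool_result_message(response, tools)
```

To continue the conversation, append Claude's response as an assistant turn, then this message as the next user turn.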

10
5,6,8
[5, 6, 8]

Evaluating End-to-End:  37%|███▋      | 37/100 [04:02<06:38,  6.32s/it]

<content>
<explanation>The Generated Answer is incorrect for a few reasons:

1. The Generated Answer lists additional libraries (`time` and `typing`) that are not mentioned in the Correct Answer and may not actually be part of the example code being referenced.

2. The Generated Answer includes a statement that contradicts the purpose described in the Correct Answer - it states "The code does not directly evaluate tone or style" while the Correct Answer specifically refers to "evaluating tone and style in a customer service chatbot."

While both answers do mention the anthropic library, the Generated Answer includes potentially incorrect additional information and contradicts the core purpose stated in the Correct Answer. These differences are substantial enough to make the Generated Answer incorrect.</explanation>
<is_correct>false</is_correct>
</content>

20
4,11,3
[4, 11, 3]

Evaluating End-to-End:  38%|███▊      | 38/100 [04:09<06:49,  6.60s/it]

<content>
<explanation>The Generated Answer is incorrect. It describes authentication methods for the standard Claude API, not for accessing Claude models through Amazon Bedrock. The correct authentication methods involve AWS credentials (either direct credentials or using AWS credential providers), while the Generated Answer talks about using ANTHROPIC_API_KEY. These are fundamentally different authentication approaches since Bedrock requires AWS-specific credentials. The Generated Answer shows no awareness of AWS authentication requirements and instead provides completely different, incorrect authentication methods.</explanation>
<is_correct>false</is_correct>
</content>

2
1, 0, 0
[1, 0, 0]
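
Each group of three lines in this log appears to show the number of candidate documents, the text that follows the `<relevant_indices>` tag in the re-ranker's reply, and the parsed indices. Here there seem to be only two candidates, and the reply repeats index 0 to fill three slots, which would put the same document into the context twice. A minimal sketch of a more defensive parser is below; `parse_rerank_indices` is a hypothetical name, and `k=3` is assumed from the three indices printed per question.

```python
def parse_rerank_indices(text, num_candidates, k=3):
    """Hypothetical helper: turn an index string like '1, 0, 0' into unique, in-range indices."""
    indices = []
    for token in text.split(","):
        token = token.strip()
        if not token.isdecimal():
            continue  # ignore anything that is not a non-negative integer
        idx = int(token)
        # Keep the first occurrence only, and drop indices past the candidate list
        if idx < num_candidates and idx not in indices:
            indices.append(idx)
    return indices[:k]  # assumption: at most k documents are kept


print(parse_rerank_indices("1, 0, 0", num_candidates=2))  # [1, 0]
```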

Evaluating End-to-End:  39%|███▉      | 39/100 [04:15<06:38,  6.53s/it]

<content>
<explanation>The Generated Answer is correct. While it provides more detail and context than the Correct Answer, it captures the same core concept of balancing two key factors: (1) the risk/potential of prompt leaks and (2) the impact on model performance/degradation due to added complexity. The Generated Answer expands on these points and provides additional context about implementation considerations, but the fundamental trade-off described matches the Correct Answer. There are no contradictions between the two answers, and no critical pieces of information from the Correct Answer are missing from the Generated Answer.</explanation>
<is_correct>true</is_correct>
</content>

20
2,6,16
[2, 6, 16]

Evaluating End-to-End:  40%|████      | 40/100 [04:24<07:18,  7.31s/it]

<content>
<explanation>The Generated Answer is correct as it conveys the same core message as the Correct Answer. Both answers emphasize that:

1. Selecting the right Claude model based on specific requirements is a key way to reduce latency
2. Different Claude models have different capabilities and performance characteristics
3. The goal is to find the optimal balance between speed and capabilities for your specific use case

While the Generated Answer goes into more specific detail about individual models (Opus, Sonnet, Haiku) and their characteristics, this additional detail doesn't contradict the Correct Answer - it merely expands upon it. The fundamental point about choosing the right model to optimize for speed while meeting your needs is preserved in both answers.

There are no critical omissions or contradictions between the two answers. The Generated Answer effectively communicates the same key concept about model selection for latency optimization.</explanation>
<is_correct>true</is_correct>
</content>

Processed 40/100 questions. Current Accuracy: 0.8000
20
0,1,5
[0, 1, 5]

Evaluating End-to-End:  41%|████      | 41/100 [04:31<06:50,  6.96s/it]

<content>
<explanation>The Generated Answer is correct. It contains all the essential information from the Correct Answer and even provides more detailed implementation context. Both answers specify using the client.messages.stream() method and iterating over the stream.text_stream attribute. The Generated Answer includes a practical code example that demonstrates exactly how to implement this functionality, but this additional detail doesn't change the core correctness of the answer. There are no contradictions between the two answers, and no critical information is missing from the Generated Answer when compared to the Correct Answer.</explanation>
<is_correct>true</is_correct>
</content>

11
0,8,2
[0, 8, 2]

Evaluating End-to-End:  42%|████▏     | 42/100 [04:37<06:38,  6.86s/it]

<content>
<explanation>The Generated Answer is correct. Both answers convey the same key information:

1. Both explain that you can guide/shape Claude's response by pre-filling part of it in the messages list (though they word it slightly differently)

2. Both identify "max_tokens" as the parameter used to generate short responses

While the Correct Answer specifies "last position" of the messages list and gives "1" as a specific example value for max_tokens, these are minor details that don't change the core substance of the answer. The Generated Answer accurately captures the main concepts about pre-filling responses and using max_tokens to control response length.

There are no missing critical pieces of information or contradictions between the two answers.</explanation>
<is_correct>true</is_correct>
</content>

12
1,9,6
[1, 9, 6]

Evaluating End-to-End:  43%|████▎     | 43/100 [04:45<06:53,  7.26s/it]

<content>
<explanation>The Generated Answer is correct. Both answers convey the same core message: that having a larger volume of test cases with automated grading is preferable to having fewer test cases with high-quality human grading. While the Generated Answer provides more detailed explanations and supporting points, the fundamental conclusion matches the Correct Answer. There are no contradictions between the two answers, and no critical pieces of information from the Correct Answer are missing from the Generated Answer. The additional detail in the Generated Answer simply elaborates on why this approach is better, but doesn't change the core message.</explanation>
<is_correct>true</is_correct>
</content>

4
0,1,3
[0, 1, 3]

Evaluating End-to-End:  44%|████▍     | 44/100 [04:51<06:24,  6.86s/it]

<content>
<explanation>The Generated Answer is incorrect. According to the Correct Answer, the two required fields are "index" and "delta", where "delta" contains the "type" and "text". The Generated Answer incorrectly states that the two required fields are "type" and "text". This is a substantive difference, not just a wording variation, as it misidentifies the top-level required fields in the event structure. The Generated Answer is missing the critical "index" field requirement and incorrectly elevates "type" and "text" (which are actually nested within the "delta" field) to be the main required fields.</explanation>
<is_correct>false</is_correct>
</content>

20
1, 3, 18
[1, 3, 18]

Evaluating End-to-End:  45%|████▌     | 45/100 [04:58<06:20,  6.91s/it]

<content>
<explanation>The Generated Answer is correct. It captures the two key interactive ways to learn Claude's capabilities that were mentioned in the Correct Answer:

1. The Claude Cookbooks with their interactive Jupyter notebooks
2. The Developer Console with its prompt generator tool

The Generated Answer actually provides slightly more detail than the Correct Answer, but the core substance is the same. The mention of VoyageAI and additional details about the Developer Console don't contradict the Correct Answer - they're just supplementary information. Both answers focus on the same two main interactive learning methods, and there are no critical omissions or contradictions between them.</explanation>
<is_correct>true</is_correct>
</content>

20
0,4,5
[0, 4, 5]

Evaluating End-to-End:  46%|████▌     | 46/100 [05:05<06:06,  6.79s/it]

<content>
<explanation>The Generated Answer is correct. The core explanation given in the Correct Answer - that breaking tasks into subtasks improves accuracy because each subtask gets Claude's full attention and reduces errors compared to doing everything at once - is fully captured in the Generated Answer's first point about accuracy. While the Generated Answer goes on to list additional benefits (clarity, traceability, mitigation of hallucinations), these are supplementary points that don't contradict the core explanation. The Generated Answer simply provides more detail while maintaining the fundamental reasoning presented in the Correct Answer. There are no contradictions between the two answers, and the Generated Answer includes all critical information from the Correct Answer.</explanation>
<is_correct>true</is_correct>
</content>

7
0,1,5
[0, 1, 5]

Evaluating End-to-End:  47%|████▋     | 47/100 [05:12<06:05,  6.90s/it]

<content>
<explanation>The Generated Answer is correct and actually provides more detailed information while maintaining the core concept from the Correct Answer. Both answers emphasize the key point that Messages streaming responses can contain multiple content blocks of varying types, making them more complex than Text Completions streaming. The Generated Answer expands on this by providing specific examples of the different event types and explaining the structural differences between the two formats, but this additional detail doesn't contradict the core message - it simply provides more context. The substance of both answers aligns, with the Generated Answer effectively capturing and expanding upon the main point about the increased complexity and multiple content block nature of Messages streaming responses.</explanation>
<is_correct>true</is_correct>
</content>

20
1,0,3
[1, 0, 3]

Evaluating End-to-End:  48%|████▊     | 48/100 [05:17<05:33,  6.41s/it]

<content>
<explanation>The Generated Answer is incorrect. While it correctly identifies claude.ai and the web Console as one way to experiment with Claude (matching the Correct Answer), it adds a second method about following the Quickstart guide for API calls that is not mentioned in the Correct Answer. Since the Generated Answer includes additional information that is not validated by the Correct Answer, and we cannot verify if this is accurate based on the provided Correct Answer, we must mark this as incorrect. The Correct Answer specifically only mentions claude.ai and the web Console as the two ways to experiment with Claude.</explanation>
<is_correct>false</is_correct>
</content>

20
2,1,12
[2, 1, 12]

Evaluating End-to-End:  49%|████▉     | 49/100 [05:25<05:48,  6.84s/it]

<content>
<explanation>The Generated Answer is correct. Both answers convey the same core concept that chain prompts help reduce errors by breaking complex tasks into smaller, more manageable subtasks that Claude can focus on individually. The Generated Answer expands on this basic principle with additional details and examples, but does not contradict or omit any critical information from the Correct Answer. The fundamental mechanism described (breaking tasks into subtasks to improve accuracy and consistency) is the same in both answers. While the Generated Answer provides more detail about specific implementations and benefits, these additions complement rather than contradict the core message of the Correct Answer.</explanation>
<is_correct>true</is_correct>
</content>

4
0,1,2
[0, 1, 2]

Evaluating End-to-End:  50%|█████     | 50/100 [05:30<05:13,  6.27s/it]

<content>
<explanation>The Generated Answer is correct. Both answers state that an overloaded_error event corresponds to HTTP status code 529 in a non-streaming context for the Claude API. While the Correct Answer uses slightly more formal language ("would normally correspond to"), the core information - the 529 status code - is identical in both answers. The difference in phrasing does not change the fundamental meaning or accuracy of the response.</explanation>
<is_correct>true</is_correct>
</content>

Processed 50/100 questions. Current Accuracy: 0.8000
8
0,1,3
[0, 1, 3]

Evaluating End-to-End:  51%|█████     | 51/100 [05:37<05:18,  6.50s/it]

<content>
<explanation>The Generated Answer is correct. It captures the exact same two ways to specify the embedding format as mentioned in the Correct Answer:

1. Both answers indicate that leaving the format unspecified will return embeddings as lists of floating-point numbers
2. Both answers state that setting the format to "base64" will return the embeddings as Base64 encodings

The Generated Answer simply presents the information in a more structured bullet-point format, but conveys the same essential information as the Correct Answer. There are no missing critical details or contradictions between the two answers.</explanation>
<is_correct>true</is_correct>
</content>

4
0,3,1
[0, 3, 1]

Evaluating End-to-End:  52%|█████▏    | 52/100 [05:44<05:19,  6.66s/it]

<content>
<explanation>The Generated Answer is correct as it captures all the essential elements from the Correct Answer:

1. It correctly explains that tool_use content blocks are sent as partial JSON strings
2. It mentions that these are sent as content_block_delta events
3. It notes that the client needs to accumulate these deltas
4. It mentions that parsing happens after receiving a content_block_stop event
5. It references both Pydantic and SDK helpers as parsing options

While the wording and structure differ slightly, the Generated Answer conveys the same key information and technical details as the Correct Answer. There are no contradictions or missing critical pieces of information.</explanation>
<is_correct>true</is_correct>
</content>
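
The accumulate-then-parse pattern described in this verdict can be sketched with the standard `json` module in place of Pydantic or the SDK helpers. The events are plain dictionaries; `collect_tool_inputs` and the sample events are hypothetical.

```python
import json


def collect_tool_inputs(events):
    """Hypothetical helper: map each tool_use block index to its parsed input."""
    buffers, inputs = {}, {}
    for event in events:
        if (event["type"] == "content_block_delta"
                and event["delta"]["type"] == "input_json_delta"):
            # A fragment may not be valid JSON on its own, so only buffer it
            buffers.setdefault(event["index"], []).append(event["delta"]["partial_json"])
        elif event["type"] == "content_block_stop" and event["index"] in buffers:
            # The block is complete, so the joined string can be parsed
            text = "".join(buffers.pop(event["index"]))
            inputs[event["index"]] = json.loads(text) if text else {}
    return inputs


# Made-up events for illustration
events = [
    {"type": "content_block_delta", "index": 1,
     "delta": {"type": "input_json_delta", "partial_json": '{"city": "Par'}},
    {"type": "content_block_delta", "index": 1,
     "delta": {"type": "input_json_delta", "partial_json": 'is"}'}},
    {"type": "content_block_stop", "index": 1},
]
print(collect_tool_inputs(events))  # {1: {'city': 'Paris'}}
```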

17
1, 2, 3
[1, 2, 3]

Evaluating End-to-End:  53%|█████▎    | 53/100 [05:49<04:49,  6.15s/it]

<content>
<explanation>The Generated Answer is correct. It accurately identifies and describes both tutorials:
1. The GitHub tutorial which covers prompt engineering concepts with examples
2. The Google Sheets tutorial which is described as a lighter-weight version

The Generated Answer captures the key distinctions between the two tutorials and their delivery methods. While the exact wording differs slightly from the Correct Answer, the substance and meaning are essentially identical. The Generated Answer doesn't miss any critical information or make any contradictory claims compared to the Correct Answer.</explanation>
<is_correct>true</is_correct>
</content>

20
1, 4, 5
[1, 4, 5]

Evaluating End-to-End:  54%|█████▍    | 54/100 [05:59<05:28,  7.14s/it]

<content>
<explanation>The Generated Answer is correct and actually provides more comprehensive detail than the Correct Answer while covering all the key points mentioned in it. Specifically, it addresses:

1. The 200K token context window (explicitly mentioned in both answers)
2. Tool use capabilities for integration with specialized applications (mentioned in both)
3. Multimodal input capabilities (mentioned in both)
4. Enterprise-grade security and data handling for sensitive information (mentioned in both)

The Generated Answer expands on these core points with additional relevant details about security certifications, reliability features, and global capabilities, but these additions don't contradict the Correct Answer - they simply provide more context and depth. The fundamental capabilities that make Claude suitable for enterprise use cases are consistently represented in both answers.</explanation>
<is_correct>true</is_correct>
</content>

20
0,1,8
[0, 1, 8]

Evaluating End-to-End:  55%|█████▌    | 55/100 [06:02<04:38,  6.18s/it]

<content>
<explanation>The Generated Answer is incorrect because it omits a key region where Claude.ai API and iOS app are available - the United States. While the Generated Answer correctly mentions Canada and Europe, leaving out the United States represents a significant omission of information. The availability in all three regions (United States, Canada, and Europe) is a critical part of the complete and accurate answer.</explanation>
<is_correct>false</is_correct>
</content>

20
0,2,6
[0, 2, 6]

Evaluating End-to-End:  56%|█████▌    | 56/100 [06:10<04:51,  6.63s/it]

<content>
<explanation>The Generated Answer is correct. It captures both main approaches (push-based using webhooks and pull-based) and accurately describes their key differences in terms of:

1. Scalability - Both answers note that the push-based approach is more scalable
2. Implementation complexity - Both answers indicate that pull-based is easier to implement
3. Key trade-offs - Both answers mention the security implications of exposing public endpoints for webhooks in the push-based approach, and the inefficiency of unnecessary calls in the pull-based approach

The Generated Answer actually provides more detail than the Correct Answer, but all the core concepts align perfectly. There are no contradictions between the two answers, and no critical information from the Correct Answer is missing from the Generated Answer.</explanation>
<is_correct>true</is_correct>
</content>

20
0,14,4
[0, 14, 4]

Evaluating End-to-End:  57%|█████▋    | 57/100 [06:14<04:13,  5.89s/it]

<content>
<explanation>The Generated Answer is completely correct. It contains all the key information from the Correct Answer: the release date (May 10th, 2024), what was released (a prompt generator tool), and where it's available (through the Developer Console). The wording is slightly different but conveys exactly the same information and meaning. There are no missing critical pieces of information or contradictions between the two answers.</explanation>
<is_correct>true</is_correct>
</content>

20
0,1,2
[0, 1, 2]

Evaluating End-to-End:  58%|█████▊    | 58/100 [06:19<03:54,  5.58s/it]

<content>
<explanation>The Generated Answer is correct. Both answers convey the same core message that Claude 3 Sonnet provides the optimal balance between intelligence and speed for high-throughput tasks, specifically mentioning sales forecasting and targeted marketing as examples. The Generated Answer actually provides slightly more detail by directly quoting from the documentation, but the fundamental meaning is identical to the Correct Answer. There are no contradictions or missing critical information between the two answers.</explanation>
<is_correct>true</is_correct>
</content>

7
0,1,3
[0, 1, 3]

Evaluating End-to-End:  59%|█████▉    | 59/100 [06:27<04:13,  6.18s/it]

<content>
<explanation>The Generated Answer is correct. It contains all the key information from the Correct Answer and even provides additional helpful context and explanation. The core points that:
1. Similarity can be calculated using dot product
2. This is equivalent to cosine similarity
3. This equivalence is due to Voyage embeddings being normalized to length 1

are all present in the Generated Answer. The additional mathematical explanation and code example don't contradict anything in the Correct Answer - they just provide supplementary detail.</explanation>
<is_correct>true</is_correct>
</content>
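
The equivalence holds because cosine similarity divides the dot product by the product of the two vector lengths, and that product is 1 for normalized embeddings. A minimal sketch with made-up two-dimensional vectors and hypothetical helper names (`dot`, `cosine`, `normalize`):

```python
import math


def dot(a, b):
    return sum(x * y for x, y in zip(a, b))


def cosine(a, b):
    # Dot product divided by the product of the vector lengths
    return dot(a, b) / (math.sqrt(dot(a, a)) * math.sqrt(dot(b, b)))


def normalize(v):
    # Scale the vector to length 1
    length = math.sqrt(dot(v, v))
    return [x / length for x in v]


# Made-up vectors standing in for embeddings
a, b = normalize([3.0, 4.0]), normalize([4.0, 3.0])
print(math.isclose(dot(a, b), cosine(a, b)))  # True
```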

20
1, 5, 15
[1, 5, 15]

Evaluating End-to-End:  60%|██████    | 60/100 [06:34<04:21,  6.55s/it]

<content>
<explanation>The Generated Answer is correct as it captures the key substance of the Correct Answer, just with more detail and elaboration. Both answers emphasize that examples help improve Claude's performance on complex tasks by:

1. Providing better guidance and context (reducing misinterpretation as mentioned in the Correct Answer)
2. Helping maintain consistent structure/format (mentioned in both answers)
3. Leading to more accurate and desired outputs (both answers touch on this)

While the Generated Answer goes into more specific detail about things like reducing hallucinations and breaking down complex tasks, it doesn't contradict the Correct Answer. Rather, it expands upon the core concepts presented in the Correct Answer. The fundamental message about examples improving performance through better guidance, consistency, and accuracy is preserved across both answers.</explanation>
<is_correct>true</is_correct>
</content>

Processed 60/100 questions. Current Accuracy: 0.8167
6
2,4,1
[2, 4, 1]

Evaluating End-to-End:  61%|██████    | 61/100 [06:40<04:04,  6.27s/it]

<content>
<explanation>The Generated Answer is correct. It accurately identifies and describes both types of content block deltas:

1. Text deltas containing the "text" field for text content updates
2. Input JSON deltas containing the "partial_json" field for JSON input updates

While the wording is slightly different from the Correct Answer, the substance and key information is the same. The Generated Answer effectively communicates that these deltas represent partial/incremental updates to their respective content types (text and JSON input). There are no missing critical pieces of information or contradictions between the two answers.</explanation>
<is_correct>true</is_correct>
</content>

20
1,7,11
[1, 7, 11]

Evaluating End-to-End:  62%|██████▏   | 62/100 [06:45<03:44,  5.92s/it]

<content>
<explanation>The Generated Answer is correct as it captures the same key capabilities mentioned in the Correct Answer, just with slightly more detail and different phrasing. Both answers highlight:

1. Question answering/interactive capabilities for building systems like chatbots
2. Text analysis capabilities for personalization through understanding sentiment and preferences

The Generated Answer expands on these points with more specific examples (like customer support chatbots and educational AI tutors), but the core capabilities described are the same. There are no contradictions or missing critical pieces of information between the two answers.</explanation>
<is_correct>true</is_correct>
</content>

5
0,1,3
[0, 1, 3]

Evaluating End-to-End:  63%|██████▎   | 63/100 [06:52<03:48,  6.17s/it]

<content>
<explanation>The Generated Answer is correct. It captures all the key elements from the Correct Answer and presents them in essentially the same order:

1. Both answers mention the message_start event coming first
2. Both describe the content blocks structure with start, delta, and stop events
3. Both mention message_delta events
4. Both include the message_stop event at the end
5. Both note that ping events may be dispersed throughout

The Generated Answer actually provides slightly more detail in its structure, but the core information matches perfectly with the Correct Answer. There are no contradictions between the two answers, and no critical pieces of information are missing from the Generated Answer.</explanation>
<is_correct>true</is_correct>
</content>
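
The event order listed above can be written as a small grammar and checked with a regular expression. This is a sketch only: `is_valid_event_order` is a hypothetical helper, it ignores error events, and the repetition counts (any number of content blocks and deltas, at least one message_delta) are assumptions.

```python
import re

# Assumption: zero or more blocks, zero or more deltas per block, one or more message_delta
EVENT_ORDER = re.compile(
    r"message_start "
    r"(content_block_start (content_block_delta )*content_block_stop )*"
    r"(message_delta )+"
    r"message_stop"
)


def is_valid_event_order(event_types):
    """Hypothetical helper: check a list of event type names against the order above."""
    # ping events may appear anywhere, so drop them before matching
    sequence = " ".join(t for t in event_types if t != "ping")
    return EVENT_ORDER.fullmatch(sequence) is not None


stream = ["message_start", "content_block_start", "ping", "content_block_delta",
          "content_block_stop", "message_delta", "message_stop"]
print(is_valid_event_order(stream))  # True
```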

20
1,4,11
[1, 4, 11]

Evaluating End-to-End:  64%|██████▍   | 64/100 [06:56<03:27,  5.76s/it]

<content>
<explanation>The Generated Answer is correct. Both answers convey the same key information: that the Claude API allows up to 20 images per request, while the claude.ai interface has a limit of 5 images. While the Correct Answer provides slightly more context by mentioning "Messages API" and "per turn," the core numerical limits are identical and accurately stated in the Generated Answer. The substance and critical information about the image limits are preserved, even if expressed more concisely.</explanation>
<is_correct>true</is_correct>
</content>

7
2,3,4
[2, 3, 4]

Evaluating End-to-End:  65%|██████▌   | 65/100 [07:01<03:11,  5.48s/it]

<content>
<explanation>The Generated Answer is correct. It captures the key substance of the Correct Answer, which is that when Claude's response contains an incomplete tool use block due to hitting the max_tokens limit, you should retry with a higher max_tokens value. The Generated Answer conveys the same essential instruction and solution as the Correct Answer, just with slightly different wording. There are no missing critical pieces of information or contradictions between the two answers. Both answers communicate the same core concept and recommended action.</explanation>
<is_correct>true</is_correct>
</content>
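
The retry rule in this verdict can be sketched as a loop. `send` is a hypothetical callable standing in for the API request, responses are plain dictionaries, and doubling the budget up to a cap is an assumed policy rather than a documented one.

```python
def request_with_retry(send, max_tokens, limit):
    """Hypothetical helper: retry while the response ends in a truncated tool_use block."""
    while True:
        response = send(max_tokens)
        content = response["content"]
        truncated_tool_use = (
            response["stop_reason"] == "max_tokens"
            and bool(content)
            and content[-1]["type"] == "tool_use"
        )
        if not truncated_tool_use or max_tokens >= limit:
            return response, max_tokens
        # Assumption: double the budget, never exceeding the caller's limit
        max_tokens = min(max_tokens * 2, limit)


def fake_send(max_tokens):
    # Stand-in for the API: pretend the tool call needs at least 400 tokens
    reason = "tool_use" if max_tokens >= 400 else "max_tokens"
    return {"stop_reason": reason, "content": [{"type": "tool_use"}]}


response, used = request_with_retry(fake_send, max_tokens=128, limit=4096)
print(response["stop_reason"], used)  # tool_use 512
```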

20
2,15,12
[2, 15, 12]

Evaluating End-to-End:  66%|██████▌   | 66/100 [07:06<02:59,  5.27s/it]

<content>
<explanation>The Generated Answer is incorrect. While both answers agree on the first step (developing test cases), they differ on the second step. The Correct Answer states that the second step is to "take a look at Anthropic's guide to developing test cases", while the Generated Answer states it is to "build a strong input prompt". These are substantively different steps. The Generated Answer misses the critical guidance about consulting Anthropic's documentation on test case development, which is specified in the Correct Answer. This represents a meaningful difference in the substance of what needs to be done before running a classification evaluation.</explanation>
<is_correct>false</is_correct>
</content>

16
1,3,4
[1, 3, 4]

Evaluating End-to-End:  67%|██████▋   | 67/100 [07:12<02:59,  5.44s/it]

<content>
<explanation>The Generated Answer is correct. Both answers convey the same core concept - that you can use the content parameter with an "assistant" role message to pre-fill or influence Claude's response. The Generated Answer provides more detail and an example, but the fundamental meaning matches the Correct Answer. Both answers explain that this technique allows you to shape or guide Claude's output. There are no contradictions between the answers, and no critical information from the Correct Answer is missing from the Generated Answer.</explanation>
<is_correct>true</is_correct>
</content>

5
0, 2, 3
[0, 2, 3]

Evaluating End-to-End:  68%|██████▊   | 68/100 [07:18<02:56,  5.51s/it]

<content>
<explanation>The Generated Answer is correct. It captures both key advantages mentioned in the Correct Answer:

1. It correctly states that prompt engineering preserves general knowledge while fine-tuning risks catastrophic forgetting
2. It accurately notes that prompt engineering is more effective at helping models understand and utilize external content/retrieved documents

The Generated Answer essentially restates the same two main points from the Correct Answer, just with slightly different wording. There are no missing critical pieces of information and no contradictions between the two answers. The substance and meaning are identical.</explanation>
<is_correct>true</is_correct>
</content>

20
2,3,5
[2, 3, 5]

Evaluating End-to-End:  69%|██████▉   | 69/100 [07:23<02:51,  5.52s/it]

<content>
<explanation>The Generated Answer is incorrect. While it describes some technical steps involved in using the API, it misses one of the key initial setup requirements mentioned in the Correct Answer - specifically installing and configuring the AWS CLI. The Generated Answer jumps straight to authentication and client creation, while the Correct Answer emphasizes the more foundational setup steps of: 1) Installing/configuring AWS CLI and 2) Installing an SDK. The Generated Answer's steps are more about the implementation details that would come after these initial setup requirements. Since it's missing this critical setup information, it cannot be considered fully correct.</explanation>
<is_correct>false</is_correct>
</content>

20
0,1,14
[0, 1, 14]

ERROR:root:XML parsing error: mismatched tag: line 3, column 601
Evaluating End-to-End:  70%|███████   | 70/100 [07:29<02:49,  5.64s/it]

<content>
<explanation>The Generated Answer is completely correct. It provides the exact same AWS CLI command as the Correct Answer (`aws bedrock list-foundation-models --region=<region> --by-provider anthropic --query "modelSummaries[*].modelId"`), explains that you need to replace `<region>` with your desired region (giving the same example of `us-west-2`), and correctly states that this will list the available Claude models in that region. The substance and technical details are identical between both answers, with only minor differences in phrasing that don't affect the accuracy of the information.</explanation>
<is_correct>true</is_correct>
</content>

Processed 70/100 questions. Current Accuracy: 0.8000
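
The XML parsing error logged at question 70 appears to have cost a point. The run stood at 49/60 correct, and the judge marked 8 of the next 10 answers correct, which would give 57/70 = 0.8143; the reported 0.8000 corresponds to 56/70. The likely cause is the literal `<region>` placeholder in the explanation, which an XML parser reads as an unclosed tag. A minimal sketch of a fallback is below, assuming the judge's reply has the shape printed in this log; `parse_verdict` is a hypothetical helper, not the cookbook's own parser.

```python
import re
import xml.etree.ElementTree as ET


def parse_verdict(text):
    """Hypothetical helper: return True, False, or None if no verdict is found."""
    try:
        value = ET.fromstring(text.strip()).findtext("is_correct")
    except ET.ParseError:
        # Free text in the explanation broke the XML, so search for the tag directly
        matches = re.findall(r"<is_correct>\s*(true|false)\s*</is_correct>",
                             text, re.IGNORECASE)
        # Assumption: the last match is the verdict, since it follows the explanation
        value = matches[-1] if matches else None
    if value is None:
        return None
    return value.strip().lower() == "true"


# Shortened, made-up reply with the same unescaped placeholder
reply = ("<content><explanation>Replace <region> with your region.</explanation>"
         "<is_correct>true</is_correct></content>")
print(parse_verdict(reply))  # True
```

Returning None for a missing verdict lets the caller retry or report the question instead of silently scoring it as incorrect.
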
6
1,0,2
[1, 0, 2]

Evaluating End-to-End:  71%|███████   | 71/100 [07:34<02:41,  5.58s/it]

<content>
<explanation>The Generated Answer is correct. Both answers convey the same core information - that the `input_type` argument can be passed to specify whether the input text is a "query" or "document". The Generated Answer actually provides additional detail about how the input_type affects processing, but this extra information doesn't contradict the Correct Answer. The essential point about the existence and purpose of the `input_type` parameter is accurately conveyed in both answers.</explanation>
<is_correct>true</is_correct>
</content>

6
0,1,2
[0, 1, 2]

Evaluating End-to-End:  72%|███████▏  | 72/100 [07:39<02:30,  5.37s/it]

<content>
<explanation>The generated answer is incomplete compared to the correct answer. While it correctly explains that tool_use deltas contain partial JSON strings and text deltas contain direct text updates, it misses a critical piece of information: that tool_use deltas may have delays between streaming events as the model emits one complete key-value pair at a time. This timing/delay characteristic is an important distinction between the two formats that was specified in the correct answer but omitted from the generated answer.</explanation>
<is_correct>false</is_correct>
</content>

17
0,3,8
[0, 3, 8]

Evaluating End-to-End:  73%|███████▎  | 73/100 [07:46<02:33,  5.68s/it]

<content>
<explanation>The Generated Answer is correct. It accurately states the key file size limits from the Correct Answer: 5MB per image for the API and 10MB per image for claude.ai. While the Generated Answer includes additional information about image quantity limits (20 images per API request and 5 images per turn on claude.ai), this extra information doesn't contradict the core information about file size limits. The substance of the file size limits matches exactly with the Correct Answer, and the additional details don't detract from or contradict this core information.</explanation>
<is_correct>true</is_correct>
</content>

20
3,1,16
[3, 1, 16]

Evaluating End-to-End:  74%|███████▍  | 74/100 [07:50<02:20,  5.39s/it]

<content>
<explanation>The Generated Answer is correct as it conveys the same core message as the Correct Answer. Both answers emphasize the importance of choosing a model that balances speed and output quality based on specific requirements. While the Generated Answer provides additional details about Chain of Thought and its impact on latency, this extra information doesn't contradict the core message. The essential point about balancing speed and quality requirements is present in both answers.</explanation>
<is_correct>true</is_correct>
</content>

20
0, 3, 4
[0, 3, 4]

Evaluating End-to-End:  75%|███████▌  | 75/100 [07:57<02:22,  5.71s/it]

<content>
<explanation>The Generated Answer captures the key points from the Correct Answer:
1. It correctly identifies the voyage-code-2 model as the recommended model
2. It correctly mentions the 17% performance improvement

However, the Generated Answer misses one important detail from the Correct Answer: it doesn't mention that the model achieves state-of-the-art results on general-purpose corpora. This is a significant piece of information about the model's capabilities that was included in the Correct Answer.

Additionally, there's a small error in attributing this to "Anthropic's Voyage AI" - the Correct Answer simply mentions "Voyage AI" as a separate entity.

Since there is a critical piece of information missing (the state-of-the-art performance on general-purpose corpora), this should be marked as incorrect, even though much of the basic information is accurate.</explanation>
<is_correct>false</is_correct>
</content>

20
3,0,2
[3, 0, 2]

Evaluating End-to-End:  76%|███████▌  | 76/100 [08:02<02:15,  5.63s/it]

<content>
<explanation>The Generated Answer is partially correct but not fully aligned with the Correct Answer. While both answers mention interactive Jupyter notebooks and working with PDFs, the Generated Answer diverges by discussing extending Claude's capabilities and VoyageAI, which aren't mentioned in the Correct Answer. The Correct Answer specifically mentions "embeddings" as a key feature, but the Generated Answer only mentions embeddings in the context of VoyageAI, which isn't part of the official answer. Since the Generated Answer misses the direct focus on embeddings as a core feature and includes potentially incorrect information about VoyageAI, it cannot be considered fully correct.</explanation>
<is_correct>false</is_correct>
</content>

20
0,1,16
[0, 1, 16]

Evaluating End-to-End:  77%|███████▋  | 77/100 [08:09<02:13,  5.78s/it]

<content>
<explanation>The Generated Answer is correct as it captures the core concept presented in the Correct Answer - that a larger context window allows the model to incorporate more retrieved information during RAG, which improves the quality of the generated output. The Generated Answer actually provides additional details about latency considerations and trade-offs, but these additions don't contradict the core message of the Correct Answer. Both answers emphasize the fundamental relationship between context window size and the model's ability to effectively utilize retrieved information. The Generated Answer maintains the same essential meaning while expanding on the implications.</explanation>
<is_correct>true</is_correct>
</content>

20
0,4,13
[0, 4, 13]

Evaluating End-to-End:  78%|███████▊  | 78/100 [08:15<02:12,  6.03s/it]

<content>
<explanation>The Generated Answer is correct as it captures all the key elements from the Correct Answer and even expands on them in a helpful way. Both answers emphasize:

1. The tool's ability to identify edge cases where prompts might not work well
2. The capability to rate/evaluate individual results to assess performance
3. The importance of reviewing results across test cases to ensure consistency
4. The ultimate goal of refining prompts to build more robust applications

The Generated Answer adds some additional context about the beta status and feedback process, but this doesn't contradict the Correct Answer - it simply provides extra information. The core substance and main points about how the Evaluation tool helps improve prompts are consistent between both answers.</explanation>
<is_correct>true</is_correct>
</content>

20
10,19,1
[10, 19, 1]

Evaluating End-to-End:  79%|███████▉  | 79/100 [08:20<01:56,  5.54s/it]

<content>
<explanation>The Generated Answer is correct. Both answers identify Claude 3 Haiku as having the fastest comparative latency. The Generated Answer provides additional context about classification tasks and compares it to other models, but the core claim about Haiku being the fastest matches exactly with the Correct Answer. There are no contradictions or missing critical information between the two answers.</explanation>
<is_correct>true</is_correct>
</content>

20
0,1,10
[0, 1, 10]

Evaluating End-to-End:  80%|████████  | 80/100 [08:28<02:09,  6.46s/it]

<content>
<explanation>The Generated Answer is correct. It conveys the same core concept as the Correct Answer - that to have a multi-turn conversation using the Anthropic Messages API, you need to send the full conversation history with each request because the API is stateless. The Generated Answer actually provides more detail and a concrete code example, but the fundamental principle matches exactly with the Correct Answer. Both answers emphasize that:

1. The full conversation history must be included with each request
2. The API is stateless
3. Previous messages (both user and assistant) need to be included

There are no contradictions between the answers, and the Generated Answer doesn't miss any critical information from the Correct Answer. The additional implementation details provided in the Generated Answer don't change the core correctness of the response.</explanation>
<is_correct>true</is_correct>
</content>

Processed 80/100 questions. Current Accuracy: 0.7875
12
2,3,6
[2, 3, 6]

Evaluating End-to-End:  81%|████████  | 81/100 [08:36<02:09,  6.82s/it]

<content>
<explanation>The Generated Answer is correct as it conveys the same core message as the Correct Answer. Both answers emphasize that:

1. Using XML tags to provide a specific role (like General Counsel) improves Claude's analysis of legal contracts
2. The role context helps Claude identify critical legal issues and risks that might be missed without it
3. The analysis is more thorough and valuable with the role context

The Generated Answer actually provides more detail and examples, but the fundamental point about role prompting improving contract analysis capability remains the same. There are no contradictions between the two answers, and no critical information from the Correct Answer is missing from the Generated Answer.</explanation>
<is_correct>true</is_correct>
</content>

11
0, 3, 9
[0, 3, 9]

Evaluating End-to-End:  82%|████████▏ | 82/100 [08:44<02:07,  7.10s/it]

<content>
<explanation>The Generated Answer is incorrect for several reasons:

1. The Generated Answer makes claims about "chain of thought" differences between the models that are not mentioned in the Correct Answer and may not be accurate according to the documentation.

2. The Generated Answer mentions Claude 3 Haiku, which is not relevant to the question about Opus vs Sonnet.

3. Most importantly, the Generated Answer fails to capture the key distinction provided in the Correct Answer: that Opus is more likely to ask users for missing information while Sonnet tends to infer reasonable values on its own. Instead, it makes different claims about transparency and handling ambiguous queries that don't align with the core difference described in the Correct Answer.

While both answers discuss how the models handle missing information differently, the specific nature of those differences as described in the Generated Answer contradicts or misses the key point made in the Correct Answer.</explanation>
<is_correct>false</is_correct>
</content>

13
0, 2, 6
[0, 2, 6]

Evaluating End-to-End:  83%|████████▎ | 83/100 [08:50<01:59,  7.02s/it]

<content>
<explanation>The Generated Answer is correct as it covers all the key points mentioned in the Correct Answer and even provides additional helpful detail. Both answers emphasize:

1. Implementing retry logic for error handling
2. Conducting thorough staging/testing
3. Load testing
4. Error handling and logging setup
5. Gradual rollout process
6. Documentation and training
7. Monitoring and alerting

The Generated Answer expands on these points with more specific implementation details, but the core recommendations align perfectly with the Correct Answer. There are no contradictions between the two answers, and no critical pieces of information from the Correct Answer are missing from the Generated Answer.</explanation>
<is_correct>true</is_correct>
</content>

12
0,1,10
[0, 1, 10]

Evaluating End-to-End:  84%|████████▍ | 84/100 [08:58<01:54,  7.18s/it]

<content>
<explanation>The Generated Answer is correct. While it provides more detail and additional metrics (like F1-score and consistency), it includes all three key elements from the Correct Answer:

1. Accuracy (explicitly mentioned)
2. Cost (explicitly mentioned)
3. Speed (explicitly mentioned as response time)

The Generated Answer expands upon these core concepts but doesn't contradict them. The additional information provided (like F1-score, consistency, and interpretability) are supplementary details that don't detract from or contradict the main points in the Correct Answer. Since all three critical elements from the Correct Answer are present in the Generated Answer, and there are no contradictions, the Generated Answer should be considered correct.</explanation>
<is_correct>true</is_correct>
</content>

20
0,4,10
[0, 4, 10]

Evaluating End-to-End:  85%|████████▌ | 85/100 [09:03<01:37,  6.47s/it]

<content>
<explanation>The Generated Answer is correct. Both answers identify the same two recommended methods for learning prompt engineering with Claude:
1. The GitHub prompting tutorial
2. The Google Sheets prompting tutorial

The Generated Answer provides slightly more detail by mentioning that the GitHub tutorial is "example-filled" and that the Google Sheets version is a "lighter weight version," but these are just additional descriptive details that don't change the core substance. The fundamental information about the two recommended learning methods matches between both answers.</explanation>
<is_correct>true</is_correct>
</content>

20
3,1,16
[3, 1, 16]

Evaluating End-to-End:  86%|████████▌ | 86/100 [09:11<01:36,  6.89s/it]

<content>
<explanation>The Generated Answer is correct as it captures all the key points from the Correct Answer and expands on them without contradicting anything. Both answers emphasize:

1. The fundamental difference in training - pretrained LLMs are trained on raw text data for next-word prediction, while Claude undergoes additional RLHF training

2. The difference in capabilities - pretrained LLMs require more prompt engineering to be useful, while Claude is better at directly following instructions and being helpful

3. The purpose of the additional training - to make Claude more helpful, honest, and capable at various tasks

While the Generated Answer provides more detail and structure, it maintains complete alignment with the core message of the Correct Answer. There are no contradictions or missing critical pieces of information.</explanation>
<is_correct>true</is_correct>
</content>

20
0,5,11
[0, 5, 11]

Evaluating End-to-End:  87%|████████▋ | 87/100 [09:19<01:34,  7.25s/it]

<content>
<explanation>The Generated Answer is correct and actually provides a more detailed expansion of the key points mentioned in the Correct Answer. It covers all the main advantages mentioned in the Correct Answer:

1. Speed and efficiency (mentioned in points 1 and 4)
2. Cost-effectiveness (point 2)
3. Less data and compute requirements (points 1 and 5)
4. Preservation of general knowledge (point 9)
5. Flexibility and rapid iteration (point 6)
6. Transparency (point 10)

The Generated Answer elaborates on these points with more specific examples and explanations, but fundamentally conveys the same core advantages. There are no contradictions between the two answers, and the Generated Answer doesn't miss any critical information from the Correct Answer. In fact, it provides additional valuable context while maintaining alignment with the core concepts presented in the Correct Answer.</explanation>
<is_correct>true</is_correct>
</content>

20
1,12,15
[1, 12, 15]

Evaluating End-to-End:  88%|████████▊ | 88/100 [09:24<01:20,  6.75s/it]

<content>
<explanation>The Generated Answer is correct. The core instruction about running `gcloud auth application-default login` to authenticate with GCP is present and matches exactly with the Correct Answer. While the Generated Answer provides additional context about using the SDK and making requests afterward, this extra information doesn't contradict the core authentication step specified in the Correct Answer. The substance of how to authenticate is identical between both answers.</explanation>
<is_correct>true</is_correct>
</content>

20
0,1,11
[0, 1, 11]

Evaluating End-to-End:  89%|████████▉ | 89/100 [09:31<01:14,  6.74s/it]

<content>
<explanation>The Generated Answer captures the core information about the Prompt Generator tool being introduced on May 10th, 2024, and its main purpose of helping users create tailored prompts for specific tasks. While the Correct Answer provides additional context about the Claude iOS app and Claude Team plan, these are supplementary details rather than critical pieces of information about the Prompt Generator capabilities themselves. The Generated Answer accurately conveys the essential functionality and purpose of the new tool, even if it's more concise. There are no contradictions between the two answers, and the key functionality of helping users create customized prompts is preserved in both versions.</explanation>
<is_correct>true</is_correct>
</content>

20
0,1,3
[0, 1, 3]

Evaluating End-to-End:  90%|█████████ | 90/100 [09:35<00:59,  6.00s/it]

<content>
<explanation>The Generated Answer is correct. It conveys exactly the same information as the Correct Answer - that both Claude 3.5 Sonnet and the Artifacts feature became available on June 20th, 2024. While the wording is slightly different (omitting "both" and having a slightly different sentence structure), the core information and meaning are identical. There are no missing critical details or contradictions between the two answers.</explanation>
<is_correct>true</is_correct>
</content>

Processed 90/100 questions. Current Accuracy: 0.8000
6
1,2,4
[1, 2, 4]

Evaluating End-to-End:  91%|█████████ | 91/100 [09:40<00:50,  5.58s/it]

<content>
<explanation>The Generated Answer is correct. Both answers convey the same core information - that to limit Claude's response to a single token, you should use the "max_tokens" parameter set to 1 in the request. The Generated Answer uses slightly different wording by mentioning "request body" instead of just "request," but this is a minor detail that doesn't change the fundamental meaning. Both answers accurately describe how to achieve the desired single-token limitation using the same parameter with the same value.</explanation>
<is_correct>true</is_correct>
</content>

7
0,1,5
[0, 1, 5]

Evaluating End-to-End:  92%|█████████▏| 92/100 [09:45<00:43,  5.42s/it]

<content>
<explanation>The Generated Answer is correct. Both answers convey the same core concept that temperature controls randomness in the model's output generation. The Generated Answer simply provides more detail and elaboration about what higher and lower temperatures do specifically, but the fundamental meaning matches the Correct Answer. There are no contradictions between the two answers, and the Generated Answer includes the key concept about randomness control that is present in the Correct Answer. The additional details in the Generated Answer serve to explain the concept further rather than change its meaning.</explanation>
<is_correct>true</is_correct>
</content>

20
1, 2, 11
[1, 2, 11]

Evaluating End-to-End:  93%|█████████▎| 93/100 [09:51<00:39,  5.64s/it]

<content>
<explanation>The Generated Answer is incorrect. While it correctly identifies one way to specify API parameters (adding them as additional arguments after the prompt and model), it misses the second key method mentioned in the Correct Answer - the ability to pass in an API key for a specific cell. Instead, it incorrectly states that CLAUDEMESSAGES is the second method. The CLAUDEMESSAGES function is not mentioned in the Correct Answer at all, making this a significant deviation from the correct information. Since one of the two main methods is completely different from what's specified in the Correct Answer, this constitutes a critical error.</explanation>
<is_correct>false</is_correct>
</content>

5
0,1,2
[0, 1, 2]

Evaluating End-to-End:  94%|█████████▍| 94/100 [09:57<00:33,  5.59s/it]

<content>
<explanation>The Generated Answer captures all the key points from the Correct Answer:
1. Prefilling with { causes Claude to skip the preamble
2. Results in direct JSON object output
3. Makes the response more concise
4. Makes it easier for programs to parse

While the wording is slightly different, the substance and meaning are identical. The Generated Answer effectively communicates the same information about how prefilling with a curly brace affects Claude's output behavior. There are no missing critical pieces of information or contradictions between the two answers.</explanation>
<is_correct>true</is_correct>
</content>

20
1, 13, 14
[1, 13, 14]

Evaluating End-to-End:  95%|█████████▌| 95/100 [10:03<00:29,  5.81s/it]

<content>
<explanation>The generated answer is partially correct but contains extra information that is not verified by the correct answer. The first two points about the multimodal cookbook and API reference documentation match the correct answer's substance. However, the third point about the developer community is not mentioned in the correct answer and appears to be additional unverified information. Since this addition doesn't contradict the correct information but rather adds to it, and the core resources (cookbook and API reference) are accurately captured, the generated answer can be considered substantially correct in terms of the key information provided.</explanation>
<is_correct>true</is_correct>
</content>

20
1,0,2
[1, 0, 2]

Evaluating End-to-End:  96%|█████████▌| 96/100 [10:10<00:24,  6.11s/it]

<content>
<explanation>The Generated Answer is correct and actually provides more detailed information than the Correct Answer while maintaining the same core information. Both answers convey that:

1. The API key can be specified as a parameter when creating a new Anthropic client
2. If not provided explicitly, the SDK will default to using the ANTHROPIC_API_KEY environment variable

The Generated Answer goes further by providing specific code examples in both Python and TypeScript, but this additional detail doesn't contradict or omit any of the key information from the Correct Answer. The substance of both answers is essentially the same.</explanation>
<is_correct>true</is_correct>
</content>

20
1,4,15
[1, 4, 15]

Evaluating End-to-End:  97%|█████████▋| 97/100 [10:15<00:17,  5.96s/it]

<content>
<explanation>The Generated Answer is correct. It captures the same two key benefits mentioned in the Correct Answer:

1. Both answers mention identifying edge cases where prompts might fail/falter
2. Both answers discuss ensuring consistent performance across test inputs/cases

The Generated Answer breaks these points out more explicitly with numbering, but the core substance is identical to the Correct Answer. The slight differences in wording (e.g., "rate individual results" vs "test case inputs") don't change the fundamental meaning. Both answers emphasize the tool's ability to help identify problems and ensure reliability across different scenarios.</explanation>
<is_correct>true</is_correct>
</content>

20
4,14,7
[4, 14, 7]

Evaluating End-to-End:  98%|█████████▊| 98/100 [10:23<00:12,  6.44s/it]

<content>
<explanation>The Generated Answer is correct. It captures the key points from the Correct Answer:

1. It acknowledges that the pretrained model is not inherently good at answering questions or following instructions (matching the Correct Answer)

2. It explains that the final version of Claude went through fine-tuning and RLHF to become more helpful and capable (matching the Correct Answer)

While the Generated Answer provides additional details about biases and capabilities, these don't contradict the Correct Answer - they merely expand upon it. The core message about the transformation from pretrained model to final API version through fine-tuning and RLHF is consistent between both answers.

There are no critical pieces of information from the Correct Answer that are missing from the Generated Answer, nor are there any contradictions between the two.</explanation>
<is_correct>true</is_correct>
</content>

1
0
[0]

Evaluating End-to-End:  99%|█████████▉| 99/100 [10:26<00:05,  5.56s/it]

<content>
<explanation>The Generated Answer is exactly identical to the Correct Answer, stating that Anthropic's IPv6 address range is 2607:6bc0::/48. There are no differences in wording or substance, and all critical information is present.</explanation>
<is_correct>true</is_correct>
</content>

17
0,3,8
[0, 3, 8]

Evaluating End-to-End: 100%|██████████| 100/100 [10:31<00:00,  6.32s/it]

<content>
<explanation>The Generated Answer is correct. It captures both key methods for specifying the API key that are mentioned in the Correct Answer:
1. Using the ANTHROPIC_API_KEY environment variable
2. Passing the API key directly when initializing the client

While the Generated Answer is more concise, it contains the same essential information as the Correct Answer. The additional details in the Correct Answer (like mentioning that the environment variable is used "by default") are supplementary and don't change the core correctness of the Generated Answer. There are no contradictions between the two answers, and no critical information is missing.</explanation>
<is_correct>true</is_correct>
</content>

Processed 100/100 questions. Current Accuracy: 0.8100
Detailed results saved to evaluation_results_detailed_level_three.csv
Average Precision: 0.4367
Average Recall: 0.6933
Average F1: 0.5359
Average Mean Reciprocal Rank: 0.865000
End-to-End Accuracy: 0.8100
Evaluation complete. Results saved to evaluation_results_level_three.json, evaluation_results_detailed_level_three.csv, and evaluation_results_level_three.png
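
Two kinds of model reply get parsed in this log. The numeric lines before each question appear to be the candidate count, the re-ranker's raw reply (sometimes with spaces, as in "1, 2, 11"), and the parsed list. The judge's verdict arrives as XML. Below is a minimal sketch of tolerant parsing; `parse_indices` and `parse_verdict` are hypothetical names, and the regex fallback pulls `<is_correct>` out directly, as the notebook's own code does.

```python
import re
import xml.etree.ElementTree as ET


def parse_indices(raw, num_docs):
    """Hypothetical helper: turn a reply such as "1, 2, 11" into valid indices."""
    indices = []
    for part in raw.split(","):
        part = part.strip()
        # Skip anything that is not a number or falls outside the candidate list
        if part.isdecimal() and int(part) < num_docs:
            indices.append(int(part))
    return indices


def parse_verdict(text):
    """Hypothetical helper: return True, False, or None if no verdict is found."""
    try:
        value = ET.fromstring(text.strip()).findtext("is_correct")
    except ET.ParseError:
        # Fallback: ignore the malformed explanation and read only the verdict tag
        matches = re.findall(
            r"<is_correct>\s*(true|false)\s*</is_correct>", text, re.IGNORECASE
        )
        value = matches[-1] if matches else None
    if value is None:
        return None
    return value.strip().lower() == "true"


# Sample malformed reply: <region> is never closed
reply = (
    "<content><explanation>Replace <region> with your region.</explanation>"
    "<is_correct>true</is_correct></content>"
)
print(parse_indices("1, 2, 11", 20))  # [1, 2, 11]
print(parse_verdict(reply))  # True
```

Returning None for an unreadable verdict lets you count parsing failures separately instead of silently scoring them as incorrect answers.
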
# visualizing our performance
plot_performance(
    "evaluation/json_results",
    ["Basic RAG", "Summary Indexing", "Summary Indexing + Re-Ranking"],
    colors=["skyblue", "lightgreen", "salmon"],
)

[Figure: performance comparison of Basic RAG, Summary Indexing, and Summary Indexing + Re-Ranking]
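
One detail helps when reading these numbers: the reported Average F1 of 0.5359 matches the harmonic mean of the averaged precision (0.4367) and averaged recall (0.6933). That is not generally the same as averaging a per-query F1. This small sketch checks the arithmetic; the `f1` helper is a hypothetical name, and the two per-query pairs are made up for illustration.

```python
from statistics import mean


def f1(precision, recall):
    """Hypothetical helper: harmonic mean of precision and recall."""
    total = precision + recall
    return 2 * precision * recall / total if total else 0.0


# Averages reported by the recorded run
print(round(f1(0.4367, 0.6933), 4))  # 0.5359

# Made-up (precision, recall) pairs for two queries
queries = [(1 / 3, 1.0), (1.0, 0.6)]
f1_of_means = f1(mean(p for p, _ in queries), mean(r for _, r in queries))
mean_of_f1s = mean(f1(p, r) for p, r in queries)
print(round(f1_of_means, 4))  # 0.7273
print(round(mean_of_f1s, 4))  # 0.625
```

Either definition works for comparing pipelines, as long as you use the same one for every run.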

Evaluation - Going Deeper with Promptfoo

This guide has illustrated the importance of measuring performance empirically when prompt engineering. You can read more about our empirical methodology for prompt engineering here. A Jupyter Notebook is a great place to start, but as your datasets grow larger and your prompts more numerous, it is important to use tooling that scales with you.

In this section of the guide, we will explore Promptfoo, an open-source LLM evaluation toolkit. To get started, head over to the ./evaluation directory and check out ./evaluation/README.md.

Promptfoo makes it very easy to build automated test suites that compare different models, hyperparameter choices, and prompts against one another.
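
To give a feel for the shape of such a suite, here is a minimal sketch that builds a Promptfoo-style config with prompts, providers, and tests, then prints it as JSON. It is not the config shipped with this guide: the prompt templates and the test case are illustrative, so check the current Promptfoo documentation before using it.

```python
import json

# Provider IDs for current models
models = {
    "Haiku 5.5": "anthropic:messages:claude-haiku-5-5",
    "Sonnet 5.6": "anthropic:messages:claude-sonnet-5-6",
}

config = {
    # Hypothetical prompt variants; {{...}} placeholders are filled from each test's vars
    "prompts": [
        "Answer using the context.\n{{context}}\nQuestion: {{question}}",
        "Context:\n{{context}}\nAnswer briefly: {{question}}",
    ],
    # One provider entry per model
    "providers": [
        {"id": model_id, "label": name}
        for name, model_id in models.items()
    ],
    # Hypothetical test case with a simple substring assertion
    "tests": [
        {
            "vars": {
                "context": "IPv6 address range: 2607:6bc0::/48",
                "question": "What is Anthropic's IPv6 address range?",
            },
            "assert": [{"type": "contains", "value": "2607:6bc0::/48"}],
        }
    ],
}

print(json.dumps(config, indent=2))
```

Each test runs against every prompt and provider pair, so adding another model to the dictionary extends the comparison without touching the test cases.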

As an example, you can run the cell below to compute each provider's average score across all of our test cases and print the best and worst performers. The checked-in data/end_to_end_results.json is a recorded run that compared Claude 3 Haiku ("Haiku: T-0.0") with Claude 3.5 Sonnet ("3.5 Sonnet: T-0.0"). Re-running the Promptfoo eval overwrites it with results for the models in promptfooconfig_end_to_end.yaml.

import json

import numpy as np
import pandas as pd

# Load the JSON file
with open("data/end_to_end_results.json") as f:
    data = json.load(f)

# Extract the results
results = data["results"]["results"]

# Create a DataFrame
df = pd.DataFrame(results)

# Reduce the provider and prompt entries to their labels
df["provider"] = df["provider"].apply(lambda x: x["label"] if isinstance(x, dict) else x)
df["prompt"] = df["prompt"].apply(lambda x: x["label"] if isinstance(x, dict) else x)


# Safely extract a score, returning NaN when no grading result is present
def extract_score(x):
    if isinstance(x, dict) and "score" in x:
        return x["score"] * 100  # Convert to percentage
    return np.nan


df["score"] = df["gradingResult"].apply(extract_score)

# Group by provider and prompt, then calculate mean scores (one column per prompt)
result = df.groupby(["provider", "prompt"])["score"].mean().unstack()

# Fill NaN values with 0
result = result.fillna(0)

# Calculate the average score across all prompts for each provider
result["Average"] = result.mean(axis=1)

# Sort the result by the average score
result = result.sort_values(by="Average", ascending=False)

# Round the results to 2 decimal places
result = result.round(2)

# Calculate overall statistics (the mean and standard deviation are not printed)
overall_average = result["Average"].mean()
overall_std = result["Average"].std()
best_provider = result["Average"].idxmax()
worst_provider = result["Average"].idxmin()

print("\nOverall Statistics:")
print(f"Best Performing Provider: {best_provider} ({result.loc[best_provider, 'Average']:.2f}%)")
print(f"Worst Performing Provider: {worst_provider} ({result.loc[worst_provider, 'Average']:.2f}%)")

Overall Statistics:
Best Performing Provider: 3.5 Sonnet: T-0.0 (85.00%)
Worst Performing Provider: Haiku: T-0.0 (78.00%)
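
Keep in mind that `fillna(0)` scores a provider and prompt pair with no graded results as 0%, which can change the ranking. The following standard-library sketch mimics the same aggregation on made-up records that use the fields the cell reads; `provider_averages`, the labels, and the scores are all hypothetical.

```python
from collections import defaultdict
from statistics import mean

# Made-up records; provider B has no grading result for prompt p2
records = [
    {"provider": {"label": "A"}, "prompt": {"label": "p1"}, "gradingResult": {"score": 0.8}},
    {"provider": {"label": "A"}, "prompt": {"label": "p2"}, "gradingResult": {"score": 0.6}},
    {"provider": {"label": "B"}, "prompt": {"label": "p1"}, "gradingResult": {"score": 0.9}},
    {"provider": {"label": "B"}, "prompt": {"label": "p2"}, "gradingResult": None},
]


def provider_averages(records, fill_missing=None):
    """Hypothetical helper: mean of per-prompt means for each provider, in percent."""
    scores = defaultdict(lambda: defaultdict(list))
    prompts = set()
    for record in records:
        prompt = record["prompt"]["label"]
        prompts.add(prompt)
        cell = scores[record["provider"]["label"]][prompt]
        grading = record["gradingResult"]
        if isinstance(grading, dict) and "score" in grading:
            cell.append(grading["score"] * 100)

    averages = {}
    for provider, cells in scores.items():
        # Empty cells take fill_missing; a value of None drops them from the average
        means = [mean(cells[p]) if cells.get(p) else fill_missing for p in prompts]
        known = [m for m in means if m is not None]
        averages[provider] = round(mean(known), 2) if known else None
    return averages


print(provider_averages(records, fill_missing=0.0))  # {'A': 70.0, 'B': 45.0}
print(provider_averages(records))  # {'A': 70.0, 'B': 90.0}
```

Filling with 0 makes sense if a missing grade should count as a failure. If it only means the run was interrupted, for example by a rate limit, skipping the cell or re-running it gives a fairer comparison.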