Claude Cookbook

Summarization with Claude

Comprehensive guide to summarizing legal documents with evaluation and advanced techniques.

Alexander Bricken
@Briiick
Published on August 7, 2024

Introduction

Summarization is a core natural language processing task: condensing large amounts of text into a shorter, more digestible form while retaining the key information. The ability to quickly extract and synthesize the essential points of a lengthy document is valuable across many industries and applications.

This guide focuses on using Claude for summarization, with a particular emphasis on legal documents. Legal documents are often long and tedious to read, especially when they are dense with fine print and legal terminology. We'll explore techniques for summarizing such documents effectively, methods for evaluating summary quality, and strategies for systematically improving summarization performance.

Key aspects we'll cover include:

  • Crafting effective prompts for summarization
  • Extracting specific metadata from documents
  • Handling longer documents beyond typical token limits
  • Evaluating summary quality using automated methods (e.g., ROUGE scores and Promptfoo custom methods)
  • Iteratively improving summarization performance
  • General tips for optimizing your summarization workflows

By the end of this guide, you'll have a solid understanding of how to implement and refine summarization tasks using Claude, along with a framework for applying these techniques to your own specific use cases.

Before we get going, it's worth talking about evaluation. Judging the quality of a summary is notoriously hard. Unlike many other natural language processing tasks, summarization often lacks clear-cut, objective metrics, and different readers value different aspects of a summary. Traditional metrics like ROUGE scores are useful, but they struggle to capture coherence, factual accuracy, and relevance. The "best" summary also varies with the use case, target audience, and desired level of detail.

Despite these challenges, this guide explores several approaches that combine automated metrics, regular expressions, and task-specific criteria. The most effective setup is usually a combination of these techniques tailored to the summarization task at hand.
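To see why word overlap can mislead, here is a minimal sketch of ROUGE-1 F1 (unigram overlap). It is a simplified stand-in for the rouge-score package, with no stemming and a basic regex tokenizer. The `rouge1_f1` helper and the example sentences are made up for illustration.

```python
import re
from collections import Counter


def rouge1_f1(reference: str, candidate: str) -> float:
    """Hypothetical helper: F1 of unigram overlap between two strings."""
    ref = Counter(re.findall(r"[a-z0-9]+", reference.lower()))
    cand = Counter(re.findall(r"[a-z0-9]+", candidate.lower()))
    overlap = sum((ref & cand).values())  # shared words, clipped to the smaller count
    if overlap == 0:
        return 0.0
    precision = overlap / sum(cand.values())
    recall = overlap / sum(ref.values())
    return 2 * precision * recall / (precision + recall)


# Illustrative sentences, not taken from the sample agreement
reference = "The sublessee pays rent to the sublessor"
swapped = "The sublessor pays rent to the sublessee"  # same words, wrong meaning
paraphrase = "Tenant remits payment to its landlord"  # different words, similar meaning

print(round(rouge1_f1(reference, swapped), 2))  # 1.0
print(round(rouge1_f1(reference, paraphrase), 2))  # 0.15
```

The sentence that reverses the parties gets a perfect score while the faithful paraphrase scores poorly, which is why overlap metrics are best paired with task-specific checks.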

Table of Contents

  1. Setup
  2. Data Preparation
  3. Basic Summarization
  4. Multi-Shot Basic Summarization
  5. Advanced Techniques
  6. Summary Indexed Documents: An Advanced RAG Approach
  7. Evaluations
  8. Iterative Improvement
  9. Conclusion and Best Practices

Setup

To complete this guide, you'll need to install the following packages:

  • anthropic
  • pypdf
  • pandas
  • matplotlib
  • numpy
  • rouge-score
  • nltk
  • seaborn

You'll also need a Claude API key.

Let's start by installing the required packages and setting up our environment:

# Install packages
%pip install anthropic pypdf pandas matplotlib numpy rouge-score nltk seaborn --quiet

import os
import re

import anthropic
import matplotlib.pyplot as plt
import numpy as np
import pandas as pd
import seaborn as sns

# Set up the Anthropic client.
# To keep your key private, store it in a .env file as ANTHROPIC_API_KEY and load it
# like so (requires the python-dotenv package):
# from dotenv import load_dotenv
# load_dotenv()
# Otherwise, replace YOUR_API_KEY with your actual API key.
api_key = os.environ.get("ANTHROPIC_API_KEY", "YOUR_API_KEY")
client = anthropic.Anthropic(api_key=api_key)


def get_text(response):
    """Concatenate the text blocks of a response.

    Current models may return a leading thinking block, so don't index content[0].
    Raises if there is no text at all (e.g. the whole max_tokens budget went to thinking).
    """
    text_blocks = [block.text for block in response.content if block.type == "text"]
    if not text_blocks:
        raise ValueError(
            f"No text block in response (stop_reason={response.stop_reason}); "
            "if stop_reason is 'max_tokens', raise max_tokens."
        )
    return "".join(text_blocks)


print("Setup complete!")

Setup complete!

Data Preparation

Before we can begin summarizing documents, we need to prepare our data. This involves extracting text from PDFs, cleaning the text, and ensuring it's ready for input into our language model. For the purposes of this demo, we have sourced a publicly available Sublease Agreement from the sec.gov website.

To test this on your own PDF, copy it into this directory and change the file path below. To use pasted text instead, skip this step and define text = <text blob>.

Here's a set of functions to handle this process:

import re
import pypdf
pdf_path = "data/Sample Sublease Agreement.pdf"
def extract_text_from_pdf(pdf_path):
with open(pdf_path, "rb") as file:
reader = pypdf.PdfReader(file)
text = ""
for page in reader.pages:
text += page.extract_text() + "\n"
return text
def clean_text(text):
# Remove extra whitespace
text = re.sub(r"\s+", " ", text)
# Remove page numbers
text = re.sub(r"\n\s*\d+\s*\n", "\n", text)
return text.strip()
def prepare_for_llm(text, max_tokens=180000):
# Truncate text to fit within token limit (approximate)
return text[: max_tokens * 4] # Assuming average of 4 characters per token
def get_llm_text(path):
extracted_text = extract_text_from_pdf(path)
cleaned_text = clean_text(extracted_text)
llm_ready_text = prepare_for_llm(cleaned_text)
return llm_ready_text
# You can now use get_llm_text in your LLM prompt
text = get_llm_text(pdf_path)
print(text[:500])
EX-10.32 7 dex1032.htm SUBLEASE AGREEMENT Exhibit 10.32 SUBLEASE AGREEMENT THIS SUBLEASE AGREEMENT (“Sublease ”), is dated as of April 1, 2006, by and between COHEN BROTHERS, LLC d/b/a COHEN & COMP ANY (“Sublessor ”) and TABERNA CAPIT AL MANAGEMENT , LLC (“Sublessee ”), collectively , the “ Parties ” and each a “ Party ”. WHEREAS, Sublessor is the lessee under a written lease agreement dated June 22, 2005 wherein Brandywine Cira, L.P ., a Delaware limited partnership (“ Lessor ”), leased Suite N
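The order of the two substitutions in clean_text matters, because the page-number pattern looks for newlines that the whitespace pattern erases. A minimal sketch of both orderings, using the same two regexes; the helper names and the sample string are hypothetical.

```python
import re


def collapse_whitespace(s: str) -> str:
    # Hypothetical helper: turn every whitespace run (including newlines) into one space
    return re.sub(r"\s+", " ", s)


def drop_page_numbers(s: str) -> str:
    # Hypothetical helper: remove a number that sits alone between two newlines
    return re.sub(r"\n\s*\d+\s*\n", "\n", s)


raw = "end of page one\n 2 \nstart of page two"  # made-up extraction output

wrong_order = drop_page_numbers(collapse_whitespace(raw))
right_order = collapse_whitespace(drop_page_numbers(raw))

print(wrong_order)  # end of page one 2 start of page two
print(right_order)  # end of page one start of page two
```

Keep in mind that this pattern removes any number that appears alone on a line, so it can also drop values from extracted tables.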

This setup allows us to easily process PDF documents and prepare them for summarization. In the next section, we'll start with a basic summarization approach and then build upon it with more advanced techniques.

Basic Summarization

Let's start with a simple function that asks Claude to summarize the text from the document above. We'll improve on this method as we progress through the guide.

While this might seem basic, it already uses two important features: XML tags and stop sequences. The prompt asks Claude to wrap its output in <summary></summary> tags, so we can strip anything before the opening <summary> tag, and the stop sequence </summary> ends generation as soon as the summary is complete. We'll use this pattern throughout the guide.
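The parsing half of this pattern can be tried without an API call. The sketch below uses a hypothetical `extract_summary` helper and a hand-written reply. As an extra assumption, it treats a stop_reason of "max_tokens" as an error, since that means the summary was cut off before the stop sequence was reached.

```python
def extract_summary(reply_text: str, stop_reason: str) -> str:
    """Hypothetical helper: return the text inside the <summary> tags."""
    if stop_reason == "max_tokens":
        raise ValueError("Summary was truncated; raise max_tokens.")
    # If the opening tag is missing, split returns the whole reply unchanged
    body = reply_text.split("<summary>", 1)[-1]
    # The stop sequence normally removes the closing tag; this also handles a leftover one
    return body.split("</summary>", 1)[0].strip()


# Hand-written reply: a preamble, the opening tag, and no closing tag
reply = "Sure, here it is:\n<summary>\n- Term: 5 years\n"
print(extract_summary(reply, "stop_sequence"))  # - Term: 5 years
```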

def basic_summarize(text, max_tokens=8192):
    # Prompt the model to summarize the text
    prompt = f"""Summarize the following text in bullet points. Focus on the main ideas and key details:

    {text}

    Wrap your entire summary in <summary></summary> tags.
    """

    response = client.messages.create(
        model="claude-sonnet-5-5",
        max_tokens=max_tokens,
        system="You are a legal analyst known for highly accurate and detailed summaries of legal documents.",
        messages=[{"role": "user", "content": prompt}],
        stop_sequences=["</summary>"],
    )

    # The reply is wrapped in <summary> tags (the stop sequence trims the closing one);
    # drop anything up to and including the opening tag.
    return get_text(response).split("<summary>", 1)[-1].strip()


basic_response = basic_summarize(text, max_tokens=8192)
print(basic_response)

Key Points:
•Between parties: COHEN BROTHERS, LLC d/b/a COHEN & COMPANY (Sublessor) and TABERNA CAPITAL MANAGEMENT, LLC (Sublessee).
•Signed on April 1, 2006.
•Premises: 2,000 square feet of office space in Suite 1703 in the Cira Center at 2929 Arch Street, Philadelphia.

Major Terms:
•Term: 5 years starting April 1, 2006
•Payment: Fixed rent increases annually from $34.50/sf to $37.34/sf over the term.
•Utilities: Tenant pays for electricity and pro rata share of building expenses.
•Use: General office use only.
•Assignment/Subletting: Requires prior written consent of landlord.

Key Obligations:
•Tenant must maintain insurance including liability and property insurance.  
•Tenant responsible for interior maintenance/condition of the premises.
•Tenant must comply with all building rules and regulations.
•Tenant must maintain premises in good order and repair.

Notable Provisions:
•Sublessor can recapture premises if tenant tries to assign/sublet without proper consent.
•Default provisions give sublessor multiple remedies including termination and accelerated rent.  
•Tenant must indemnify landlord for claims related to tenant's use or actions.
•Tenant responsible for maintaining and repairing interior of premises.

This appears to be a fairly standard commercial office sublease with typical provisions regarding tenant obligations, insurance requirements, default remedies, etc. The sublessor retains significant control and remedies while the sublessee has standard obligations for an office tenant.

This basic approach provides a simple summary, but it may not capture all the nuances we need for legal or financial documents. If you rerun the cell above, you'll also notice that the output has no fixed format: the headings and level of detail can change from run to run, leaving little structure to parse. This makes the summary harder to read, harder to trust (how do we know it didn't miss something?), and trickier to use in a real-world context.
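One rough way to answer "did it miss something?" is to check the summary against a list of facts you already know it should contain. A minimal sketch, assuming a hand-picked checklist; `REQUIRED_FACTS` and `missing_facts` are hypothetical names, and the excerpt is condensed from the output above.

```python
import re

# Hypothetical checklist: fact name -> regex expected to match somewhere in the summary
REQUIRED_FACTS = {
    "start date": r"April 1, 2006",
    "area": r"2,000 square feet",
    "starting rent": r"\$34\.50",
    "original lessor": r"Brandywine",
}


def missing_facts(summary: str, required: dict[str, str]) -> list[str]:
    """Hypothetical helper: names of the facts whose pattern is not found."""
    return [
        name
        for name, pattern in required.items()
        if not re.search(pattern, summary, re.IGNORECASE)
    ]


excerpt = (
    "Signed on April 1, 2006. Premises: 2,000 square feet of office space. "
    "Fixed rent increases annually from $34.50/sf to $37.34/sf over the term."
)
print(missing_facts(excerpt, REQUIRED_FACTS))  # ['original lessor']
```

The full summary above has the same gap: it never names Brandywine Cira, L.P., the lessor identified in the opening lines of the agreement.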

Let's see if we can tweak our prompt to get a more structured version of our summary.

Multi-Shot Basic Summarization

It's pretty cool that we can summarize massive documents so fast, but we can do even better. Before moving on to more advanced techniques, let's add a few examples to our prompt to see if they improve the output and give it some structure.

Note that we haven't changed the format of the request, but we have added two pieces to the prompt:

  1. We tell the model "Do not preamble." This constrains the output to just the answer we want, without the conversational opening you may recognize if you've used Claude before. It's particularly important when the prompt contains few other formatting instructions (later prompts in this guide contain more).
  2. We append three example documents along with their summaries. This is called few-shot or multi-shot prompting, and it helps the model understand what we're looking for.
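If you expect to experiment with the number of examples, the example section of the prompt can be generated instead of written by hand. A minimal sketch using the same numbered tag layout as this section's prompt; `build_examples_block` and the placeholder pairs are hypothetical.

```python
def build_examples_block(pairs: list[tuple[str, str]]) -> str:
    """Hypothetical helper: wrap (document, summary) pairs in numbered tags."""
    blocks = []
    for i, (original, summary) in enumerate(pairs, start=1):
        blocks.append(
            f"<example{i}>\n"
            f"<original{i}>\n{original}\n</original{i}>\n"
            f"<summary{i}>\n{summary}\n</summary{i}>\n"
            f"</example{i}>"
        )
    return "\n\n".join(blocks)


# Placeholder pairs; in practice these would be full documents and reference summaries
pairs = [("Lease text A", "Summary A"), ("Lease text B", "Summary B")]
examples_block = build_examples_block(pairs)
print(examples_block)
```

Each example is a full document, so every pair you add consumes context and increases the cost of each request.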

Let's see how the output changes:

# We import from our data directory to save space in our notebook
from data.multiple_subleases import document1, document2, document3, sample1, sample2, sample3


def basic_summarize_multishot(text, max_tokens=8192):
    # Prompt the model to summarize the text
    prompt = f"""Summarize the following text in bullet points. Focus on the main ideas and key details:

    {text}

    Do not preamble. Wrap your entire summary in <summary></summary> tags.

    Use these examples for guidance in summarizing:

    <example1>
    <original1>
    {document1}
    </original1>
    <summary1>
    {sample1}
    </summary1>
    </example1>

    <example2>
    <original2>
    {document2}
    </original2>
    <summary2>
    {sample2}
    </summary2>
    </example2>

    <example3>
    <original3>
    {document3}
    </original3>
    <summary3>
    {sample3}
    </summary3>
    </example3>
    """

    response = client.messages.create(
        model="claude-sonnet-5-5",
        max_tokens=max_tokens,
        system="You are a legal analyst known for highly accurate and detailed summaries of legal documents.",
        messages=[{"role": "user", "content": prompt}],
        stop_sequences=["</summary>"],
    )

    # The reply is wrapped in <summary> tags (the stop sequence trims the closing one);
    # drop anything up to and including the opening tag.
    return get_text(response).split("<summary>", 1)[-1].strip()


basic_multishot_response = basic_summarize_multishot(text, max_tokens=8192)
print(basic_multishot_response)

Description: This is a sublease agreement between Cohen Brothers, LLC (Sublessor) and Taberna Capital Management, LLC (Sublessee) for office space in Philadelphia.

<parties involved>
Sublessor: Cohen Brothers, LLC d/b/a Cohen & Company
Sublessee: Taberna Capital Management, LLC
Original lessor: Brandywine Cira, L.P.
</parties involved>

<property details> 
Address: 2929 Arch Street, Suite 1703, Philadelphia, PA
Description: 2,000 square feet of office space with access to file space, printers, copiers, kitchen, conference rooms
Permitted use: General office use
</property details>

<term and rent>
Start date: April 1, 2006
End date: 5 years from start date
Monthly rent:
• Months 1-12: $5,750
• Months 13-24: $5,865
• Months 25-36: $5,981.67
• Months 37-48: $6,101.67
• Months 49-60: $6,223.33
</term and rent>

<responsibilities>
Utilities: Not explicitly specified
Maintenance: Not explicitly specified
Repairs: Tenant responsible for damage repairs
Insurance: Tenant required to maintain liability insurance with $3M limit and workers compensation insurance
</responsibilities>

<special provisions>
Default: Detailed events of default and remedies specified
Holdover: Double rent for unauthorized holdover period
Assignment/Subletting: Not permitted without landlord consent
Alterations: Require landlord consent
Access to services: Includes file space, copiers, conference rooms, receptionist services
</special provisions>

If you look at the examples we provided, you'll see that the output above follows the same format (go to data/<any of the .txt files> to compare). We didn't explicitly tell Claude to follow the format of the examples, but it picked up on it anyway. This illustrates the power of few-shot prompting: Claude can generalize from a few examples to new inputs.
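Rather than comparing formats by eye, you could compare the section tags programmatically. A minimal sketch, assuming each section opens with a tag like <parties involved>; the `section_tags` helper and both short strings are hypothetical stand-ins for an example summary and a model output.

```python
import re


def section_tags(summary: str) -> list[str]:
    """Hypothetical helper: opening tag names, in order of appearance."""
    # Excluding "/" from the tag name skips closing tags such as </term and rent>
    return re.findall(r"<([^<>/]+)>", summary)


# Shortened stand-ins for an example summary and a generated one
example = "<parties involved>A</parties involved><term and rent>B</term and rent>"
output = "<parties involved>X</parties involved><term and rent>Y</term and rent>"

print(section_tags(output))  # ['parties involved', 'term and rent']
print(section_tags(output) == section_tags(example))  # True
```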

Advanced Summarization Techniques

Guided Summarization

In guided summarization, we explicitly define a framework for the model to follow. We can do this entirely through the prompt, steering Claude to be more or less verbose, to use more or less technical terminology, or to summarize at a higher or lower level. For legal documents, we can also direct the summary toward specific aspects.

Note that we could likely get the same formatted output shown below by providing examples, as we did in the previous section.
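One way to expose verbosity and terminology as adjustable settings is to turn them into function parameters. This is only a sketch: `build_guided_prompt`, the option names, and the instruction wording are all assumptions that you would want to tune for your own documents.

```python
# Hypothetical option names and wording
DETAIL = {
    "brief": "Use at most two bullet points per category.",
    "detailed": "Include every relevant amount, date, and condition.",
}
AUDIENCE = {
    "lawyer": "Preserve the original legal terminology.",
    "layperson": "Explain legal terms in plain language.",
}


def build_guided_prompt(text, aspects, detail="brief", audience="layperson"):
    """Hypothetical helper: assemble a guided summarization prompt."""
    numbered = "\n".join(f"{i}. {aspect}" for i, aspect in enumerate(aspects, start=1))
    return (
        "Summarize the following legal document. Focus on these key aspects:\n"
        f"{numbered}\n\n"
        f"{DETAIL[detail]} {AUDIENCE[audience]}\n"
        "Wrap your entire summary in <summary></summary> tags.\n\n"
        f"Document text:\n{text}"
    )


prompt = build_guided_prompt(
    "Placeholder document text", ["Parties involved", "Main subject matter"], audience="lawyer"
)
print(prompt)
```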

def guided_legal_summary(text, max_tokens=8192):
    # Prompt the model to summarize the text
    prompt = f"""Summarize the following legal document. Focus on these key aspects:

    1. Parties involved
    2. Main subject matter
    3. Key terms and conditions
    4. Important dates or deadlines
    5. Any unusual or notable clauses

    Provide the summary in bullet points under each category. Wrap your entire summary in <summary></summary> tags.

    Document text:
    {text}
    """

    response = client.messages.create(
        model="claude-sonnet-5-5",
        max_tokens=max_tokens,
        system="You are a legal analyst known for highly accurate and detailed summaries of legal documents.",
        messages=[{"role": "user", "content": prompt}],
        stop_sequences=["</summary>"],
    )

    # The reply is wrapped in <summary> tags (the stop sequence trims the closing one);
    # drop anything up to and including the opening tag.
    return get_text(response).split("<summary>", 1)[-1].strip()


# Example usage
legal_summary = guided_legal_summary(text)
print(legal_summary)

1. Parties Involved
- Sublessor: Cohen Brothers, LLC d/b/a Cohen & Company
- Sublessee: Taberna Capital Management, LLC
- Original Landlord: Brandywine Cira, L.P. (Master Lease landlord)

2. Main Subject Matter
- Sublease agreement for Suite 1703 at Cira Centre, 2929 Arch Street, Philadelphia, PA
- 2,000 square feet of office space within the Master Premises of 13,777 rentable square feet
- Includes furniture, file space, printers, copiers, kitchen, conference room facilities and receptionist/secretarial services

3. Key Terms and Conditions
- Initial Term: 5 years from April 1, 2006 
- Fixed Rent: Escalating annual rent schedule starting at $34.50/sq ft in Year 1 ($69,000 annually) up to $37.34/sq ft in Year 5 ($74,680 annually)
- Pro rata share of operating expenses and utilities
- No assignment or subletting without Sublessor's prior written consent
- Sublessee takes premises "AS IS"
- Sublessee must maintain required insurance coverage
- Default provisions for non-payment, breach of lease terms, bankruptcy, etc.

4. Important Dates/Deadlines  
- Commencement Date: April 1, 2006
- Expiration Date: 5 years from Commencement Date
- Fixed Rent payable monthly in advance on 1st of each month
- 5-day grace period for late payments before default

5. Notable Clauses
- Indemnification requirements for both parties
- Holdover rent at 2x monthly rate if Sublessee remains after term ends
- Sublessor not liable for utilities/services interruption
- Sublessee responsible for any construction liens
- Confession of judgment provision
- Waiver of jury trial provision

This certainly makes it easier to parse out the most relevant sections of the document and understand the implications of specific line items and important clauses.
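Structured figures are also easier to sanity-check. As a small sketch, we can recompute the rent from the rates and square footage in the summaries above, assuming annual rent is rate times area and is paid in twelve equal installments. The `annual_and_monthly` helper is hypothetical.

```python
from decimal import ROUND_HALF_UP, Decimal


def annual_and_monthly(rate_per_sqft: str, sqft: int) -> tuple[Decimal, Decimal]:
    """Hypothetical helper. Assumes annual = rate * area and monthly = annual / 12."""
    annual = Decimal(rate_per_sqft) * sqft
    monthly = (annual / 12).quantize(Decimal("0.01"), rounding=ROUND_HALF_UP)
    return annual, monthly


for year, rate in [(1, "34.50"), (5, "37.34")]:
    annual, monthly = annual_and_monthly(rate, 2000)
    print(f"Year {year}: ${annual:,.2f} annually, ${monthly:,.2f} monthly")
# Year 1: $69,000.00 annually, $5,750.00 monthly
# Year 5: $74,680.00 annually, $6,223.33 monthly
```

These match the annual totals in this summary and the first and last monthly amounts in the multi-shot summary, so the two outputs are at least consistent with each other.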

Domain-Specific Guided Summarization

You could give the above guided summarization prompt to any type of document, but we can make it even more powerful by tailoring it to specific document types. For example, if we know we're dealing with a sublease agreement, we can guide the model to focus on the most relevant legal terms and concepts for that particular type of document. This would be most relevant when we are working on a specific use case using Claude and explicitly know the most relevant values we want to extract.
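If your pipeline handles several document types, one option is to keep the aspects in a lookup table and fall back to the general list for unknown types. A minimal sketch: the aspect wording comes from this guide's prompts, while the table layout and the `aspects_for` helper are hypothetical.

```python
GENERAL_ASPECTS = [
    "Parties involved",
    "Main subject matter",
    "Key terms and conditions",
    "Important dates or deadlines",
    "Any unusual or notable clauses",
]

# Hypothetical lookup table; add one entry per document type you support
ASPECTS_BY_TYPE = {
    "sublease": [
        "Parties involved (sublessor, sublessee, original lessor)",
        "Property details (address, description, permitted use)",
        "Term and rent (start date, end date, monthly rent, security deposit)",
        "Responsibilities (utilities, maintenance, repairs)",
        "Consent and notices (landlord's consent, notice requirements)",
        "Special provisions (furniture, parking, subletting restrictions)",
    ],
}


def aspects_for(doc_type: str) -> list[str]:
    """Hypothetical helper: domain-specific aspects, or the general list as a fallback."""
    return ASPECTS_BY_TYPE.get(doc_type.strip().lower(), GENERAL_ASPECTS)


print(len(aspects_for("Sublease")))  # 6
print(len(aspects_for("unknown type")))  # 5
```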

Here's how we might modify our guided summarization function for sublease agreements. We also add a 'model' parameter so we can choose a different model for each task:

def guided_sublease_summary(text, model="claude-sonnet-5-5", max_tokens=8192):
    # Prompt the model to summarize the sublease agreement
    prompt = f"""Summarize the following sublease agreement. Focus on these key aspects:

    1. Parties involved (sublessor, sublessee, original lessor)
    2. Property details (address, description, permitted use)
    3. Term and rent (start date, end date, monthly rent, security deposit)
    4. Responsibilities (utilities, maintenance, repairs)
    5. Consent and notices (landlord's consent, notice requirements)
    6. Special provisions (furniture, parking, subletting restrictions)

    Provide the summary in bullet points nested within the XML header for each section. For example:

    <parties involved>
    - Sublessor: [Name]
    // Add more details as needed
    </parties involved>

    If any information is not explicitly stated in the document, note it as "Not specified". Do not preamble. Wrap your entire summary in <summary></summary> tags.

    Sublease agreement text:
    {text}
    """

    response = client.messages.create(
        model=model,
        max_tokens=max_tokens,
        system="You are a legal analyst specializing in real estate law, known for highly accurate and detailed summaries of sublease agreements.",
        messages=[{"role": "user", "content": prompt}],
        stop_sequences=["</summary>"],
    )

    # The reply is wrapped in <summary> tags (the stop sequence trims the closing one);
    # drop anything up to and including the opening tag.
    return get_text(response).split("<summary>", 1)[-1].strip()


# Example usage
sublease_summary = guided_sublease_summary(text)
print(sublease_summary)

<parties involved>
- Sublessor: Cohen Brothers, LLC (d/b/a Cohen & Company) 
- Sublessee: Taberna Capital Management, LLC
- Original Lessor: Brandywine Cira, L.P. (Master Lease holder)
</parties involved>

<property details>
- Address: 2929 Arch Street, Suite 1703, Philadelphia, PA
- Description: 2,000 square feet of office space in Suite 1703 
- Permitted Use: General office use
- Includes: Access to file space, printers, copiers, kitchen, conference rooms, receptionist/secretarial services
</property details>

<term and rent>
- Start Date: April 1, 2006
- End Date: 5 years from commencement
- Monthly Rent: Escalating schedule starting at $5,750 in year 1 up to $6,223.33 in year 5
- Security Deposit: Not specified
</term and rent>

<responsibilities>
- Utilities: Sublessee pays proportional share of utilities and operating expenses
- Maintenance: Sublessor responsible for base building maintenance
- Repairs: Sublessee responsible for repairs due to its use
- Insurance: Sublessee must maintain general liability and property insurance
</responsibilities>

<consent and notices>
- Landlord's Consent: Required for assignment/subletting
- Notice Requirements: All notices must be in writing and delivered to specified addresses
- Sublessor's Consent: Required for alterations, improvements, signage
</consent and notices>

<special provisions>
- Furniture: Included in lease
- Parking: Not included
- Assignment: No assignment/subletting without Sublessor's consent
- Default Remedies: Specified remedies including termination and accelerated rent
</special provisions>

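Because each section of the summary is wrapped in XML-style tags, we can parse the sections out individually (this could also be done with JSON or another format). The tag names contain spaces, which XML does not allow, so we use a regular expression rather than an XML parser: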

import re
def parse_sections_regex(text):
pattern = r"<(.*?)>(.*?)</\1>"
matches = re.findall(pattern, text, re.DOTALL)
parsed_sections = {}
for tag, content in matches:
items = [item.strip("- ").strip() for item in content.strip().split("\n") if item.strip()]
parsed_sections[tag] = items
return parsed_sections
# Parse the sections
parsed_sections = parse_sections_regex(sublease_summary)
# Check if parsing was successful
if isinstance(parsed_sections, dict) and "parties involved" in parsed_sections:
print("Parties involved:")
for item in parsed_sections["parties involved"]:
print(f"- {item}")
else:
print("Error: Parsing failed or 'parties involved' section not found.")
print("Parsed result:", parsed_sections)
Parties involved:
- Sublessor: Cohen Brothers, LLC (d/b/a Cohen & Company)
- Sublessee: Taberna Capital Management, LLC
- Original Lessor: Brandywine Cira, L.P. (Master Lease holder)
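From here it's a short step to JSON. The sketch below assumes most items follow a "Key: value" shape and maps "Not specified" to null so that missing fields are easy to detect downstream. The `items_to_dict` helper and the "other" bucket are hypothetical, and the sample input is a shortened copy of the parsed summary.

```python
import json


def items_to_dict(items: list[str]) -> dict:
    """Hypothetical helper: convert 'Key: value' strings into a dictionary."""
    record = {}
    for item in items:
        key, sep, value = item.partition(":")  # split on the first colon only
        if not sep:
            # Keep unlabeled items instead of silently dropping them
            record.setdefault("other", []).append(item)
            continue
        value = value.strip()
        record[key.strip()] = None if value.lower() == "not specified" else value
    return record


sections = {"term and rent": ["Start Date: April 1, 2006", "Security Deposit: Not specified"]}
as_json = json.dumps({tag: items_to_dict(items) for tag, items in sections.items()})
print(as_json)
# {"term and rent": {"Start Date": "April 1, 2006", "Security Deposit": null}}
```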

Including the Context of Multiple Documents (Meta-Summarization)

What if we have many documents related to the same client? We can handle this with chunking: break the documents into smaller, manageable pieces, summarize each piece separately, and then combine those summaries into a single meta-summary. This is particularly helpful when summarizing a large number of documents or a single very long one.

Here's an example of how we might do this:

from data.multiple_subleases import document1, document2, document3
def chunk_text(text, chunk_size=2000):
return [text[i : i + chunk_size] for i in range(0, len(text), chunk_size)]
def summarize_long_document(text, max_tokens=8192):
chunks = chunk_text(text)
# Iterate over chunks and summarize each one
# We use guided_legal_summary here, but you can use basic_summarize or any other summarization function
# Note that we'll also use Haiku for the interim summaries, and Sonnet for the final summary
chunk_summaries = [
guided_sublease_summary(chunk, model="claude-haiku-5-5", max_tokens=max_tokens)
for chunk in chunks
]
final_summary_prompt = f"""
You are looking at the chunked summaries of multiple documents that are all related. Combine the following summaries of the document from different truthful sources into a coherent overall summary:
{"".join(chunk_summaries)}
1. Parties involved (sublessor, sublessee, original lessor)
2. Property details (address, description, permitted use)
3. Term and rent (start date, end date, monthly rent, security deposit)
4. Responsibilities (utilities, maintenance, repairs)
5. Consent and notices (landlord's consent, notice requirements)
6. Special provisions (furniture, parking, subletting restrictions)
Provide the summary in bullet points nested within the XML header for each section. For example:
<parties involved>
- Sublessor: [Name]
// Add more details as needed
</parties involved>
If any information is not explicitly stated in the document, note it as "Not specified". Wrap your entire summary in <summary></summary> tags.
Summary:
"""
response = client.messages.create(
model="claude-sonnet-5-5",
max_tokens=max_tokens,
system="You are a legal expert that summarizes notes on one document.",
messages=[{"role": "user", "content": final_summary_prompt}],
stop_sequences=["</summary>"],
)
# The reply is wrapped in <summary> tags (the stop sequence trims the closing one);
# drop anything up to and including the opening tag.
return get_text(response).split("<summary>", 1)[-1].strip()
# Example usage
# combine 3 documents (all related) together
text = document1 + document2 + document3
long_summary = summarize_long_document(text)
print(long_summary)
<parties involved>
- Sublessor: Apex Innovations, Inc. (Delaware corporation) later identified as TechHub Enterprises, LLC
- Sublessee: NanoSphere Solutions, Inc. and Quantum Dynamics, LLC (California LLC)
- Original Lessor: Innovate Properties, LLP
</parties involved>

<property details>
- Address: 9876 Innovation Park, Building C, San Francisco, CA 94107
- Description: Approximately 15,000-25,000 square feet of office and laboratory space
- Permitted Use: General office purposes, research and development, and laboratory uses consistent with BSL-2 facility requirements
</property details>

<term and rent>
- Start Date: September 1, 2023
- End Date: August 31, 2026 (with option to extend for 3-5 additional years)
- Monthly Rent: Starting at $75,000/month with annual 3% increases
- Security Deposit: $450,000-$787,500
</term and rent>

<responsibilities>
- Utilities: Sublessee responsible for all utilities and services, including electricity, gas, water, sewer, telephone, internet, and janitorial
- Maintenance: Sublessee responsible for interior maintenance, repairs and replacements, including walls, floors, ceilings, doors, windows, fixtures
- Repairs: Sublessee responsible for repairs except building structure, exterior walls, roof which are Sublessor's responsibility
</responsibilities>

<consent and notices>
- Landlord's Consent: Required for assignments, subletting, alterations
- Notice Requirements: 30 days written notice for defaults, insurance changes; 9-12 months notice for term extensions
</consent and notices>

<special provisions>
- Furniture: Right to install furniture/equipment 15-30 days before commencement
- Parking: Non-exclusive right to use common parking facilities
- Subletting Restrictions: No assignment/subletting without prior written consent, except to affiliated entities
- Additional: Hazardous materials restrictions, OFAC compliance requirements, jury trial waiver
</special provisions>
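This meta-summary appears to blend terms from different agreements (two sublessors, a range for the security deposit). One likely contributor is that the documents are concatenated before chunking, so chunks carry no record of their source and can be cut mid-word. Here is a sketch of an alternative: chunk each document separately on word boundaries, with overlap, and keep the document ID. The helper names and default sizes are assumptions.

```python
def chunk_words(text: str, chunk_size: int = 300, overlap: int = 50) -> list[str]:
    """Hypothetical helper: overlapping windows of words (sizes are word counts)."""
    if not 0 <= overlap < chunk_size:
        raise ValueError("overlap must be non-negative and smaller than chunk_size")
    words = text.split()
    chunks = []
    for start in range(0, len(words), chunk_size - overlap):
        chunks.append(" ".join(words[start : start + chunk_size]))
        if start + chunk_size >= len(words):
            break  # this window reached the end; another would contain only overlap
    return chunks


def labeled_chunks(documents: dict[str, str], **kwargs) -> list[tuple[str, str]]:
    """Hypothetical helper: (doc_id, chunk) pairs that never span two documents."""
    return [
        (doc_id, chunk)
        for doc_id, content in documents.items()
        for chunk in chunk_words(content, **kwargs)
    ]


docs = {"doc1": "a b c d e f", "doc2": "g h i"}  # toy documents
pairs = labeled_chunks(docs, chunk_size=4, overlap=1)
print(pairs)  # [('doc1', 'a b c d'), ('doc1', 'd e f'), ('doc2', 'g h i')]
```

Prefixing each interim summary with its document ID would give the final prompt what it needs to attribute terms to the right agreement.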

Summary Indexed Documents: An Advanced RAG Approach

Summary Indexed Documents is an approach to Retrieval-Augmented Generation (RAG) that operates at the document level: it uses a short summary of each document to decide which whole documents are relevant to a query.

This can work better than traditional chunk-level RAG when documents are large or when retrieving exactly the right document is crucial.

How It Works

  1. Document Summarization: Generate a concise summary for each document in your corpus (only a subset of each document's text is summarized, which keeps this step fast).
  2. Context Window Optimization: Ensure all summaries fit within the context window of your language model.
  3. Relevancy Scoring: Ask a model to rate the relevance of each summary to the query.
  4. Reranking (Optional): Apply reranking techniques to further refine and compress the top-K results.
  5. Answering: Answer the query using the top-ranked documents.
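Step 2 can be approximated with the same four-characters-per-token heuristic used in Data Preparation. A minimal sketch, assuming the 180,000-token input budget from prepare_for_llm and reserving 8,192 tokens for the reply; both helper names are hypothetical, and a real tokenizer will give different counts.

```python
import math


def estimate_tokens(text: str, chars_per_token: int = 4) -> int:
    # Hypothetical helper: rough estimate only, not a real tokenizer
    return math.ceil(len(text) / chars_per_token)


def summaries_fit(summaries: list[str], budget: int = 180_000, reserve: int = 8_192) -> bool:
    """Hypothetical helper: do all summaries plus the reserved reply fit in the budget?"""
    return sum(estimate_tokens(s) for s in summaries) + reserve <= budget


summary = "x" * 2_000  # stands in for a summary of about 500 tokens
print(summaries_fit([summary] * 100))  # True
print(summaries_fit([summary] * 400))  # False
```

If the check fails, you could shorten the summaries or score them in separate requests.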

There are some distinct advantages to this approach:

  • More efficient way of ranking documents for retrieval, using less context than traditional RAG methods.
  • Superior Performance on Specific Tasks: Outperforms other RAG methods, consistently ranking the correct document first.
  • Optimized Information Retrieval: Reranking helps compress results, ensuring the most concise and relevant information is presented to the model.
class LegalSummaryIndexedDocuments:
def __init__(self, client):
self.client = client # Claude client
self.documents: list[dict[str, str]] = [] # List of docs to store
self.summaries: list[str] = []
def add_document(self, doc_id: str, content: str):
# Adds a document to the index
self.documents.append({"id": doc_id, "content": content})
def generate_summaries(self):
# Generates summaries for all documents in the index
for doc in self.documents:
summary = self._generate_legal_summary(doc["content"])
self.summaries.append(summary)
def _generate_legal_summary(self, content: str) -> str:
# Note how we constrain the content to a maximum of 2000 words. We do this because we don't need that much information for the intial ranking.
prompt = f"""
Summarize the following sublease agreement. Focus on these key aspects:
1. Parties involved (sublessor, sublessee, original lessor)
2. Property details (address, description, permitted use)
3. Term and rent (start date, end date, monthly rent, security deposit)
4. Responsibilities (utilities, maintenance, repairs)
5. Consent and notices (landlord's consent, notice requirements)
6. Special provisions (furniture, parking, subletting restrictions)
Provide the summary in bullet points nested within the XML header for each section. For example:
<parties involved>
- Sublessor: [Name]
// Add more details as needed
</parties involved>
If any information is not explicitly stated in the document, note it as "Not specified". Wrap your entire summary in <summary></summary> tags.
Sublease agreement text:
{content[:2000]}...
Summary:
"""
response = client.messages.create(
model="claude-sonnet-5-5",
max_tokens=8192,
messages=[{"role": "user", "content": prompt}],
stop_sequences=["</summary>"],
)
# Drop anything up to and including the opening <summary> tag
return get_text(response).split("<summary>", 1)[-1].strip()
def rank_documents(self, query: str, top_k: int = 3) -> list[tuple[str, float]]:
"""
Rank documents based on their relevance to the given query.
We use Haiku here as a cheaper, faster model for ranking.
"""
ranked_scores = []
for summary in self.summaries:
prompt = f"Legal document summary: {summary}\n\nLegal query: {query}\n\nRate the relevance of this legal document to the query on a scale of 0 to 10. Only output the numeric value:"
response = client.messages.create(
model="claude-haiku-5-5",
max_tokens=1024,
output_config={"effort": "low"},
messages=[{"role": "user", "content": prompt}],
)
match = re.search(r"\d+(?:\.\d+)?", get_text(response))
ranked_score = float(match.group()) if match else 0.0
ranked_scores.append(ranked_score)
ranked_indices = np.argsort(ranked_scores)[::-1][:top_k]
return [(self.documents[i]["id"], ranked_scores[i]) for i in ranked_indices]
def extract_relevant_clauses(self, doc_id: str, query: str) -> list[str]:
"""
Extracts relevant clauses from a document based on a query.
"""
doc_content = next(doc["content"] for doc in self.documents if doc["id"] == doc_id)
prompt = f"""
Given the following legal query and document content, extract the most relevant clauses or sections and write the answer to the query.
Provide each relevant clause or section separately, preserving the original legal language:
Legal query: {query}
Document content: {doc_content}...
Relevant clauses or sections (separated by '---'):"""
response = client.messages.create(
model="claude-sonnet-5-5",
max_tokens=8192,
messages=[{"role": "user", "content": prompt}],
)
clauses = re.split(r"\n\s*---\s*\n", get_text(response).strip())
return [clause.strip() for clause in clauses if clause.strip()]
from data.multiple_subleases import document1, document2, document3
lsid = LegalSummaryIndexedDocuments(client=client)
# Add documents
lsid.add_document("doc1", document1)
lsid.add_document("doc2", document2)
lsid.add_document("doc3", document3)
# Generate summaries - this would happen at ingestion
lsid.generate_summaries()
# Rank documents for a legal query
legal_query = "What contract is for the sublessor Apex Innovations, LLC?"
ranked_results = lsid.rank_documents(legal_query)
print("Initial ranking:", ranked_results)
# Extract relevant clauses from the top-ranked document
top_doc_id = ranked_results[0][0]
relevant_clauses = lsid.extract_relevant_clauses(top_doc_id, legal_query)
print("\nRelevant clauses from the top-ranked document:")
for i, clause in enumerate(relevant_clauses[1:], 1):
print(f"Clause {i}: {clause}")
Initial ranking: [('doc1', 8.0), ('doc3', 0.0), ('doc2', 0.0)]

Relevant clauses from the top-ranked document:
Clause 1: COMMERCIAL SUBLEASE AGREEMENT

THIS COMMERCIAL SUBLEASE AGREEMENT (hereinafter referred to as the "Sublease") is made and entered into on this 15th day of August, 2023 (the "Effective Date"), by and between:

SUBLESSOR: Apex Innovations, Inc., a Delaware corporation with its principal place of business at 1234 Tech Boulevard, Suite 5000, San Francisco, CA 94105 (hereinafter referred to as the "Sublessor")
Clause 2: WHEREAS, Sublessor is the Tenant under that certain Master Lease Agreement dated January 1, 2020 (hereinafter referred to as the "Master Lease"), wherein Innovate Properties, LLP (hereinafter referred to as the "Master Lessor") leased to Sublessor those certain premises consisting of approximately 50,000 square feet of office space located at 9876 Innovation Park, Building C, Floors 10-12, San Francisco, CA 94107 (hereinafter referred to as the "Master Premises");
Clause 3: Answer: There appears to be an error in the legal query. The query refers to "Apex Innovations, LLC" but the document shows that the sublessor is actually "Apex Innovations, Inc.", a Delaware corporation. The contract for Apex Innovations, Inc. is:

1. A Commercial Sublease Agreement dated August 15, 2023, where they are the Sublessor
2. A Master Lease Agreement dated January 1, 2020, where they are the Tenant under Innovate Properties, LLP

Best Practices for Summarization RAG

  • Optimal Summary Length: Experiment with different summary lengths to find the right balance between conciseness and informativeness.
  • Iterative Reranking: Consider multiple rounds of reranking for more precise results, especially with larger document sets.
  • Caching: Implement caching mechanisms for summaries and initial rankings to improve performance on repeated queries.
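
The caching advice above could look something like the following minimal sketch, assuming an in-memory store is enough. The names content_key, CachedCalls, fake_summarize, and fake_score are hypothetical, and the two stubs stand in for the Claude calls that produce summaries and relevance scores.

```python
import hashlib
from collections.abc import Callable


def content_key(*parts: str) -> str:
    """Hash the inputs so the key changes whenever any input changes."""
    digest = hashlib.sha256()
    for part in parts:
        encoded = part.encode("utf-8")
        # A length prefix keeps ("ab", "c") and ("a", "bc") from colliding
        digest.update(len(encoded).to_bytes(8, "big"))
        digest.update(encoded)
    return digest.hexdigest()


class CachedCalls:
    """Hypothetical wrapper that memoizes summaries and relevance scores."""

    def __init__(self, summarize: Callable[[str], str], score: Callable[[str, str], float]):
        self._summarize = summarize
        self._score = score
        self._summaries: dict[str, str] = {}
        self._scores: dict[str, float] = {}

    def summary(self, content: str) -> str:
        key = content_key(content)
        if key not in self._summaries:
            self._summaries[key] = self._summarize(content)
        return self._summaries[key]

    def relevance(self, content: str, query: str) -> float:
        summary = self.summary(content)
        key = content_key(summary, query)
        if key not in self._scores:
            self._scores[key] = self._score(summary, query)
        return self._scores[key]


# Hypothetical stubs that count how often the "model" is actually called
calls = {"summarize": 0, "score": 0}


def fake_summarize(content: str) -> str:
    calls["summarize"] += 1
    return content[:40]


def fake_score(summary: str, query: str) -> float:
    calls["score"] += 1
    return 10.0 if query in summary else 0.0


cache = CachedCalls(fake_summarize, fake_score)
doc = "Sublessor: Apex Innovations, Inc."
first = cache.relevance(doc, "Apex")
second = cache.relevance(doc, "Apex")  # served from the cache
print(calls)  # {'summarize': 1, 'score': 1}
```

Keying on content rather than document ID means an edited document is re-summarized automatically. If you change the prompt or model, include those in the key as well.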

Summary Indexed Documents offer a powerful approach to RAG, particularly excelling in scenarios involving large documents or when precise information retrieval is crucial. By leveraging document summarization, log probability scoring, and optional reranking, this method provides an efficient and effective way to retrieve and present relevant information to language models.
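
The optional reranking step is not part of the class in this guide, so here is one possible sketch of it: score the short summaries first, then rescore only a shortlist against the full text. The function retrieve, the sample documents, and word_overlap are hypothetical; word_overlap is a simple stand-in for the model-based relevance rating.

```python
from collections.abc import Callable

Scorer = Callable[[str, str], float]


def retrieve(
    docs: dict[str, dict[str, str]],
    query: str,
    coarse: Scorer,
    fine: Scorer,
    shortlist: int = 2,
) -> list[tuple[str, float]]:
    """Hypothetical two-stage retrieval over summary-indexed documents."""
    # Stage 1: cheap pass over the summaries, keeping the best candidates
    by_summary = sorted(docs, key=lambda d: coarse(docs[d]["summary"], query), reverse=True)
    candidates = by_summary[:shortlist]
    # Stage 2: more expensive pass over the full text of the shortlist only
    rescored = [(d, fine(docs[d]["content"], query)) for d in candidates]
    return sorted(rescored, key=lambda pair: pair[1], reverse=True)


def word_overlap(text: str, query: str) -> float:
    """Hypothetical stand-in scorer: count distinct query words found in the text."""
    return float(len(set(query.lower().split()) & set(text.lower().split())))


# Made-up documents for illustration
docs = {
    "doc_b": {
        "summary": "warehouse sublease involving apex",
        "content": "sublessor northwind sublessee apex",
    },
    "doc_a": {
        "summary": "office sublease involving apex",
        "content": "sublessor apex innovations sublessee contoso",
    },
    "doc_c": {"summary": "retail lease", "content": "landlord fabrikam"},
}

ranking = retrieve(docs, "sublessor apex innovations", word_overlap, word_overlap)
print(ranking)  # [('doc_a', 3.0), ('doc_b', 2.0)]
```

Here the two summaries that mention the party tie in the first stage, and the full-text pass breaks the tie. In practice you might use a cheaper model for the coarse scorer and a stronger one for the fine scorer.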

Evaluations

As mentioned in the introduction to this cookbook, evaluating the quality of a summary is hard. There are many ways to summarize a document, and different summaries may be equally valid. Which aspects of a summary matter most also depends on the use case.
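
A small example can show why word-overlap metrics struggle with this. The sketch below is a simplified ROUGE-1 F1 (lowercased unigrams, no stemming), not the scorer used in this guide's evaluation; the function name and sentences are made up for illustration.

```python
import re
from collections import Counter


def rouge1_f1(reference: str, candidate: str) -> float:
    """Simplified ROUGE-1 F1 (assumption: regex tokenization, no stemming)."""
    ref = Counter(re.findall(r"\w+", reference.lower()))
    cand = Counter(re.findall(r"\w+", candidate.lower()))
    # Counter intersection clips each word to its smaller count
    overlap = sum((ref & cand).values())
    if overlap == 0:
        return 0.0
    precision = overlap / sum(cand.values())
    recall = overlap / sum(ref.values())
    return 2 * precision * recall / (precision + recall)


reference = "The tenant must pay rent monthly"
paraphrase = "Lease payments are due every month"  # faithful, different words
wrong = "The tenant must pay rent annually"  # incorrect, similar words

print(round(rouge1_f1(reference, paraphrase), 2))  # 0.0
print(round(rouge1_f1(reference, wrong), 2))  # 0.83
```

The faithful paraphrase scores zero while the factually wrong sentence scores high, which is why overlap metrics are best combined with task-specific checks.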

You can read more about our empirical methodology for prompt engineering here. A Jupyter Notebook is a great place to start prompt engineering, but as your datasets grow larger and your prompts more numerous, it is important to use tooling that scales with you.

In this section of the guide, we will use Promptfoo, an open-source LLM evaluation toolkit. To get started, head over to the ./evaluation directory and check out ./evaluation/README.md.
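
To give a sense of what a task-specific check can look like, here is a minimal sketch of a custom Python assertion. It assumes Promptfoo's convention of a get_assert(output, context) function returning pass, score, and reason, so confirm the details against the Promptfoo documentation. The section names match the tags in the sublease summaries shown earlier in this guide, and this is not the assertion shipped in ./evaluation.

```python
import re

# Section names match the tags in the guide's sublease summaries
REQUIRED_SECTIONS = ["parties involved", "property details", "term and rent"]


def get_assert(output: str, context: dict) -> dict:
    """Pass only if every required section is present and non-empty."""
    missing = []
    for name in REQUIRED_SECTIONS:
        tag = re.escape(name)
        match = re.search(rf"<{tag}>(.*?)</{tag}>", output, flags=re.DOTALL)
        # "Not specified" counts as content, so sparse documents can still pass
        if not match or not match.group(1).strip():
            missing.append(name)
    return {
        "pass": not missing,
        "score": 1 - len(missing) / len(REQUIRED_SECTIONS),
        "reason": f"Missing sections: {missing}" if missing else "All sections present",
    }


sample = (
    "<parties involved>Sublessor: Apex Innovations, Inc.</parties involved>\n"
    "<property details>Not specified</property details>"
)
result = get_assert(sample, {})
print(result["pass"], result["reason"])  # False Missing sections: ['term and rent']
```

Returning a fractional score alongside the pass flag lets you tell a near miss from a summary that ignored the format entirely.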

Once you have successfully run an evaluation, come back here to view the results. You can also explore them interactively with the command npx promptfoo@latest view.

import re
import matplotlib.pyplot as plt
import pandas as pd
import seaborn as sns
%matplotlib inline
plt.style.use("seaborn-v0_8")
# Load the data
df = pd.read_csv("data/results.csv")
# Function to extract PASS/FAIL and score
def extract_result(text):
match = re.search(r"\[(PASS|FAIL)\]\s*\((\d+\.\d+)\)", str(text))
if match:
return match.group(1), float(match.group(2))
return "UNKNOWN", 0.0
# Apply the extraction to relevant columns
for col in df.columns[2:]:
df[f"{col}_result"], df[f"{col}_score"] = zip(*df[col].apply(extract_result), strict=False)
# Prepare data for grouped accuracy score
# These labels match the provider columns in the checked-in data/results.csv, which is a recorded
# run of Claude 3.5 Sonnet vs Claude 3 Haiku. If you re-run the promptfoo eval, change them to
# match the provider labels in evaluation/promptfooconfig.yaml ("Sonnet", "Haiku").
models = ["3.5 Sonnet", "3.0 Haiku"]
prompts = ["basic_summarize", "guided_legal_summary", "summarize_long_document"]
results = []
for model in models:
for prompt in prompts:
col = f"[{model}] prompts.py:{prompt}_result"
if col in df.columns:
pass_rate = (df[col] == "PASS").mean()
results.append({"Model": model, "Prompt": prompt, "Pass Rate": pass_rate})
result_df = pd.DataFrame(results)
# 1. Grouped bar chart for accuracy scores
plt.figure(figsize=(12, 6))
result_pivot = result_df.pivot(index="Prompt", columns="Model", values="Pass Rate")
result_pivot.plot(kind="bar")
plt.title("Pass Rate by Model and Prompt")
plt.ylabel("Pass Rate")
plt.legend(title="Model")
plt.xticks(rotation=45, ha="right")
plt.tight_layout()
plt.show()
# 2. Box plot of scores
plt.figure(figsize=(8, 8))
score_cols = [col for col in df.columns if col.endswith("_score")]
score_data = df[score_cols].melt()
sns.boxplot(x="variable", y="value", data=score_data)
plt.title("Distribution of Scores")
plt.xticks(rotation=90)
plt.xlabel("Model and Prompt")
plt.ylabel("Score")
plt.tight_layout()
plt.show()
# Display summary statistics
summary_stats = df[[col for col in df.columns if col.endswith("_score")]].describe()
display(summary_stats)

Score statistics by model and prompt (one row per _score column):

Model       Prompt (prompts.py)      count  mean      std       min   25%   50%   75%   max
3.0 Haiku   basic_summarize          9      1.423333  0.135647  1.19  1.40  1.44  1.51  1.60
3.0 Haiku   guided_legal_summary     9      1.443333  0.146969  1.27  1.30  1.45  1.49  1.66
3.0 Haiku   summarize_long_document  9      1.522222  0.092030  1.44  1.46  1.46  1.63  1.66
3.5 Sonnet  basic_summarize          9      1.088889  0.535547  0.00  1.21  1.29  1.40  1.49
3.5 Sonnet  guided_legal_summary     9      1.330000  0.086458  1.23  1.28  1.31  1.34  1.48
3.5 Sonnet  summarize_long_document  9      1.475556  0.285750  0.75  1.45  1.60  1.64  1.65

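[Figure: Pass Rate by Model and Prompt (grouped bar chart; x: Prompt, y: Pass Rate)]

[Figure: Distribution of Scores (box plot; x: Model and Prompt, y: Score)]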

In the recorded run checked in as data/results.csv (Claude 3.5 Sonnet vs Claude 3 Haiku), the best performer by pass rate was 3.5 Sonnet, with a 66% pass rate across all evals and only 3 failed tests out of 45 (a single failed test marks the whole prompt run as a fail). Pass rate is not the only lens: Haiku's mean score was higher on all three prompts. This is just the beginning, since we are using entirely notional data that was either (a) generated by Claude or (b) taken from the SEC's website. With real data we can do much better, because we know more about the specific problem set we are working with.

Iterative Improvement

A closer look at the eval results shows there is still room for improvement. This is where the iterative part of prompt engineering comes in. Here are some steps we can take to improve our results:

  1. Analyze the Promptfoo results to identify strengths and weaknesses. For example, our contains eval failed often, probably because some documents don't include the information required in the XML tags. We should refine this eval to assess performance accurately (but this is just one example!).
  2. Refine prompts to address specific issues (e.g., improve conciseness or completeness). Multi-shot prompting was a strong first attempt, so we should combine it with the advanced techniques to improve performance further.
  3. Experiment with different chunking strategies for long documents.
  4. Tune the max_tokens parameter (sampling parameters such as temperature are not supported on current Claude models).
  5. Implement post-processing steps to enhance summary quality.
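
Steps 3 and 5 can be prototyped without any API calls. This minimal sketch assumes word-based chunking with overlap (token-based or clause-based splitting are alternatives worth testing) and a light cleanup pass; chunk_words, clean_summary, and their parameters are hypothetical.

```python
def chunk_words(text: str, size: int, overlap: int) -> list[str]:
    """Hypothetical chunker: fixed-size word windows that share `overlap` words."""
    if not 0 <= overlap < size:
        raise ValueError("overlap must be non-negative and smaller than size")
    words = text.split()
    chunks = []
    for start in range(0, len(words), size - overlap):
        chunks.append(" ".join(words[start : start + size]))
        # Stop once the window reaches the end, so no chunk is pure overlap
        if start + size >= len(words):
            break
    return chunks


def clean_summary(raw: str) -> str:
    """Hypothetical post-processing: strip wrapper text, blanks, and repeated lines."""
    body = raw.split("<summary>", 1)[-1].split("</summary>", 1)[0]
    lines: list[str] = []
    for line in body.splitlines():
        line = line.rstrip()
        # Only consecutive repeats are dropped, so a line may recur in other sections
        if line and (not lines or line != lines[-1]):
            lines.append(line)
    return "\n".join(lines)


chunks = chunk_words("a b c d e f g", size=4, overlap=1)
print(chunks)  # ['a b c d', 'd e f g']

raw = "Here is the summary:\n<summary>\n- Rent: monthly\n- Rent: monthly\n\n- Term: Not specified\n</summary>"
cleaned = clean_summary(raw)
print(cleaned)
```

Overlap reduces the chance that a clause split across a boundary is lost, at the cost of some duplicated content that post-processing may need to remove.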

Conclusion and Best Practices

In this guide, we've covered a range of techniques for summarizing documents with Claude, with a focus on legal documents. Building a good summarization system and eval framework is an art that requires a combination of these methods. As we mentioned at the beginning, summarization is highly subjective, yet we've found feasible ways to evaluate it and build confidence in our results. Remember, too, that you aren't benchmarking against 100% accuracy; you're benchmarking against how well you could perform this complex task yourself. Given the speed and efficiency Claude showed in this guide, a methodical approach like this frees you to spend your time on the real decision making.

To wrap up, here are some best practices to keep in mind:

  1. Craft clear and specific prompts. Use instructions like "don't preamble" to constrain the output.
  2. Include at least 2 examples in the prompt.
  3. Use guided summarization for domain-specific documents.
  4. Use strategies such as chunking or summary indexing for long documents.
  5. Regularly evaluate and refine your approach.
  6. Consider the ethical implications and limitations of AI-generated summaries.
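
Practices 1 through 3 can be combined in a single prompt template. The following is a sketch only: build_prompt, the example and document tags, the section names, and the sample text are all hypothetical, while the "Not specified" fallback and summary tags mirror the prompts in this guide.

```python
def build_prompt(document: str, sections: list[str], examples: list[tuple[str, str]]) -> str:
    """Hypothetical guided, multi-shot summarization prompt."""
    if len(examples) < 2:
        raise ValueError("Provide at least 2 examples")
    # Multi-shot: each example pairs a document with its target summary
    shots = "\n".join(
        f"<example>\n<document>{doc}</document>\n<summary>{summary}</summary>\n</example>"
        for doc, summary in examples
    )
    # Guided: list the domain-specific sections the summary must cover
    guide = "\n".join(f"- {section}" for section in sections)
    return (
        "Summarize the legal document, covering these sections:\n"
        f"{guide}\n"
        'If information is not explicitly stated, note it as "Not specified".\n'
        "Don't preamble. Wrap your entire summary in <summary></summary> tags.\n\n"
        f"{shots}\n\n"
        f"<document>{document}</document>"
    )


# Made-up examples for illustration
examples = [
    ("A subleases to B for 2 years.", "Parties: A, B. Term: 2 years."),
    ("C subleases to D.", "Parties: C, D. Term: Not specified."),
]
prompt = build_prompt("E subleases to F for 1 year.", ["Parties", "Term"], examples)
print(prompt)
```

Including one example with a missing field shows the model what the fallback looks like in practice.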