Claude Cookbook

Text to SQL with Claude

Convert natural language queries to SQL using RAG, chain-of-thought, and self-improvement techniques.

Mahesh Murag
@maheshmurag
Published on September 23, 2024

Introduction

Text to SQL is a natural language processing task that converts questions written in plain language into structured SQL queries. It lets users interact with databases without writing SQL themselves.

Claude can use a database schema as context, interpret complex questions, and generate the SQL statements that answer them. This guide focuses on using Claude to build a robust Text to SQL system.

Why is Text to SQL Useful?

Text to SQL is valuable for several reasons:

  1. Accessibility: Non-technical users can query databases without knowing SQL syntax, making data access easier within organizations.

  2. Efficiency: Data analysts and scientists can quickly prototype queries using natural language.

  3. Integration: It enables more intuitive interfaces for database interactions in applications and chatbots.

  4. Complex Query Generation: LLMs can generate complex SQL queries involving multiple joins, subqueries, and aggregations, which can be time-consuming for humans to write.

What This Guide Covers

This guide walks you through building a Text to SQL system with Claude. We'll cover:

  1. Setting up a test SQLite database
  2. Effective prompting for Text to SQL conversion
  3. RAG (Retrieval Augmented Generation) to handle more complex database systems
  4. Self-improvement and iteration of Claude's outputs
  5. Evaluations

By the end of this guide, you'll understand how to implement and refine Text to SQL tasks using Claude, and have a framework for applying these techniques to your own projects.

Table of Contents

  1. Introduction
  2. Setup
  3. Creating a Basic Text to SQL Prompt
  4. Improving the Prompt with Examples
  5. Using Chain-of-Thought Prompting
  6. Implementing RAG for Complex Database Schemas
  7. Implementing Query Self-Improvement
  8. Evaluations
  9. Further Exploration & Next Steps

Setup

Let's set up our environment and create a test SQLite database with two tables: employees and departments. We'll use this database throughout our guide.

%pip install -q anthropic pandas voyageai matplotlib seaborn

Note: you may need to restart the kernel to use updated packages.

import os
import sqlite3

import pandas as pd
from anthropic import Anthropic
from IPython.display import display

# Set your Anthropic and Voyage AI API keys
os.environ["ANTHROPIC_API_KEY"] = "YOUR_ANTHROPIC_API_KEY"
os.environ["VOYAGE_API_KEY"] = "YOUR_VOYAGE_API_KEY"

# Initialize the Anthropic client (it reads ANTHROPIC_API_KEY from the environment)
client = Anthropic()
MODEL_NAME = "claude-sonnet-5-5"

# Filepath to the SQLite database
DATABASE_PATH = "data/data.db"

Create a Test Database

import random
from datetime import datetime, timedelta

if not os.path.exists(DATABASE_PATH):
    print("Database does not exist. Creating and populating...")

    # SQLite creates the database file but not its parent directory
    os.makedirs(os.path.dirname(DATABASE_PATH), exist_ok=True)

    # Create a new SQLite database and tables
    with sqlite3.connect(DATABASE_PATH) as conn:
        cursor = conn.cursor()
        cursor.executescript("""
        CREATE TABLE IF NOT EXISTS departments (
            id INTEGER PRIMARY KEY,
            name TEXT NOT NULL,
            location TEXT
        );
        CREATE TABLE IF NOT EXISTS employees (
            id INTEGER PRIMARY KEY,
            name TEXT NOT NULL,
            age INTEGER,
            department_id INTEGER,
            salary REAL,
            hire_date DATE,
            FOREIGN KEY (department_id) REFERENCES departments (id)
        );
        """)

        # Insert sample data
        cursor.executemany(
            "INSERT INTO departments VALUES (?,?,?)",
            [
                (1, "HR", "New York"),
                (2, "Engineering", "San Francisco"),
                (3, "Marketing", "Chicago"),
                (4, "Sales", "Los Angeles"),
                (5, "Finance", "Boston"),
                (6, "Customer Support", "Dallas"),
                (7, "Research", "Seattle"),
                (8, "Legal", "Washington D.C."),
                (9, "Product", "Austin"),
                (10, "Operations", "Denver"),
            ],
        )

        first_names = [
            "John", "Jane", "Bob", "Alice", "Charlie", "Diana", "Edward",
            "Fiona", "George", "Hannah", "Ian", "Julia", "Kevin", "Laura",
            "Michael", "Nora", "Oliver", "Patricia", "Quentin", "Rachel", "Steve",
            "Tina", "Ulysses", "Victoria", "William", "Xena", "Yannick", "Zoe",
        ]
        last_names = [
            "Smith", "Johnson", "Williams", "Jones", "Brown", "Davis", "Miller",
            "Wilson", "Moore", "Taylor", "Anderson", "Thomas", "Jackson", "White",
            "Harris", "Martin", "Thompson", "Garcia", "Martinez", "Robinson", "Clark",
            "Rodriguez", "Lewis", "Lee", "Walker", "Hall", "Allen", "Young",
            "King",
        ]

        # Employees are generated randomly, so a fresh database will differ from the output shown here
        employees_data = []
        for i in range(1, 201):  # Generate 200 employees
            name = f"{random.choice(first_names)} {random.choice(last_names)}"
            age = random.randint(22, 65)
            department_id = random.randint(1, 10)
            salary = round(random.uniform(40000, 200000), 2)
            # Hire date falls within roughly the last ten years
            hire_date = (datetime.now() - timedelta(days=random.randint(0, 3650))).strftime(
                "%Y-%m-%d"
            )
            employees_data.append((i, name, age, department_id, salary, hire_date))

        cursor.executemany("INSERT INTO employees VALUES (?,?,?,?,?,?)", employees_data)

    print("Database created and populated successfully.")
else:
    print("Database already exists. Skipping creation and population.")

# Display table contents
with sqlite3.connect(DATABASE_PATH) as conn:
    for table in ["departments", "employees"]:
        df = pd.read_sql_query(f"SELECT * FROM {table}", conn)
        print(f"\n{table.capitalize()} table:")
        display(df)

Database already exists. Skipping creation and population.

Departments table:

   id              name         location
0   1                HR         New York
1   2       Engineering    San Francisco
2   3         Marketing          Chicago
3   4             Sales      Los Angeles
4   5           Finance           Boston
5   6  Customer Support           Dallas
6   7          Research          Seattle
7   8             Legal  Washington D.C.
8   9           Product           Austin
9  10        Operations           Denver

Employees table:

      id             name  age  department_id     salary   hire_date
0      1    Michael Allen   57              9  151012.98  2016-02-04
1      2        Nora Hall   23              8  186548.83  2018-01-27
2      3  Patricia Miller   49              5   43540.04  2020-06-07
3      4   Alice Martinez   48              7  131993.17  2021-01-21
4      5  Patricia Walker   59              5  167151.15  2020-05-24
..   ...              ...  ...            ...        ...         ...
195  196     Hannah Clark   31             10  195944.00  2017-11-08
196  197      Alice Davis   46              5  145584.16  2022-02-13
197  198     Charlie Hall   37              1   53690.40  2024-06-18
198  199     Alice Garcia   50              5   92372.26  2024-02-01
199  200      Laura Young   25              9   64738.56  2015-08-02

[200 rows x 6 columns]

Creating a Basic Text to SQL Prompt

Now that we have our database set up, let's create a basic prompt for Text to SQL conversion. A good prompt should include:

  1. Clear instructions for what we want the model to do
  2. The user's query
  3. The database's schema, so Claude knows how to translate the user's query

def get_schema_info(db_path):
    conn = sqlite3.connect(db_path)
    cursor = conn.cursor()
    schema_info = []

    # Get all tables
    cursor.execute("SELECT name FROM sqlite_master WHERE type='table';")
    tables = cursor.fetchall()

    for (table_name,) in tables:
        # Get columns for this table
        cursor.execute(f"PRAGMA table_info({table_name})")
        columns = cursor.fetchall()

        table_info = f"Table: {table_name}\n"
        table_info += "\n".join(f"  - {col[1]} ({col[2]})" for col in columns)
        schema_info.append(table_info)

    conn.close()
    return "\n\n".join(schema_info)


# Get the schema info
schema = get_schema_info(DATABASE_PATH)
print(schema)

Table: departments
  - id (INTEGER)
  - name (TEXT)
  - location (TEXT)

Table: employees
  - id (INTEGER)
  - name (TEXT)
  - age (INTEGER)
  - department_id (INTEGER)
  - salary (REAL)
  - hire_date (DATE)
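
This schema lists column names and types but not how the tables relate, so Claude has to infer the join from the name department_id. One way to make the relationship explicit is to read SQLite's foreign_key_list pragma. Here is a minimal sketch, assuming a hypothetical helper named describe_foreign_keys and a throwaway in-memory copy of the two tables:

```python
import sqlite3


def describe_foreign_keys(conn):
    """Hypothetical helper: one 'table.column -> table.column' line per declared foreign key."""
    tables = [
        row[0] for row in conn.execute("SELECT name FROM sqlite_master WHERE type='table'")
    ]
    lines = []
    for table in tables:
        # Each row is (id, seq, parent table, child column, parent column, ...)
        for fk in conn.execute(f"PRAGMA foreign_key_list({table})"):
            lines.append(f"{table}.{fk[3]} -> {fk[2]}.{fk[4]}")
    return lines


# Assumption: a trimmed in-memory copy of the guide's tables, for illustration only
demo_conn = sqlite3.connect(":memory:")
demo_conn.executescript("""
CREATE TABLE departments (id INTEGER PRIMARY KEY, name TEXT);
CREATE TABLE employees (
    id INTEGER PRIMARY KEY,
    department_id INTEGER,
    FOREIGN KEY (department_id) REFERENCES departments (id)
);
""")

foreign_keys = describe_foreign_keys(demo_conn)
print(foreign_keys)  # ['employees.department_id -> departments.id']
```

Appending these lines to the schema string is likely to matter most when column names don't reveal which table they point to.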

Now that we have our schema information, let's create a basic prompt:

def generate_prompt(schema, query):
    return f"""
        You are an AI assistant that converts natural language queries into SQL.
        Given the following SQL database schema:

        <schema>
        {schema}
        </schema>

        Convert the following natural language query into SQL:
        <query>
        {query}
        </query>

        Provide only the SQL query in your response, enclosed within <sql> tags.
    """


# Test the prompt
user_query = "What are the names of all employees in the Engineering department?"
prompt = generate_prompt(schema, user_query)
print(prompt)

You are an AI assistant that converts natural language queries into SQL.
        Given the following SQL database schema:

        <schema>
        Table: departments
  - id (INTEGER)
  - name (TEXT)
  - location (TEXT)

Table: employees
  - id (INTEGER)
  - name (TEXT)
  - age (INTEGER)
  - department_id (INTEGER)
  - salary (REAL)
  - hire_date (DATE)
        </schema>

        Convert the following natural language query into SQL:
        <query>
        What are the names of all employees in the Engineering department?
        </query>

        Provide only the SQL query in your response, enclosed within <sql> tags.

Now let's use this prompt with the Claude API to generate SQL:

def generate_sql(prompt):
    response = client.messages.create(
        model=MODEL_NAME,
        max_tokens=1000,
        messages=[{"role": "user", "content": prompt}],
    )
    # Read the text blocks by type; current models may return a leading thinking block
    return "".join(block.text for block in response.content if block.type == "text").strip()


# Generate SQL
result = generate_sql(prompt)
sql = result.split("<sql>")[1].split("</sql>")[0].strip()
print("Generated SQL:")
print(sql)

Generated SQL:
SELECT e.name 
FROM employees e
JOIN departments d ON e.department_id = d.id
WHERE d.name = 'Engineering';
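
The chained split calls are fine for a demo, but they raise a bare IndexError when the opening tag is missing and silently return partial SQL when the response is cut off before the closing tag. A minimal sketch of stricter parsing, assuming a hypothetical helper named extract_tag and a hand-written sample response:

```python
import re


def extract_tag(text, tag):
    """Hypothetical helper: return the contents of the first complete <tag>...</tag> pair."""
    name = re.escape(tag)
    # DOTALL lets the match span multiple lines, as formatted SQL usually does
    match = re.search(rf"<{name}>(.*?)</{name}>", text, flags=re.DOTALL)
    if match is None:
        raise ValueError(f"No complete <{tag}> block found in the response")
    return match.group(1).strip()


# Assumption: a made-up response, not real model output
sample_response = "<sql>\nSELECT name\nFROM employees;\n</sql>"
extracted = extract_tag(sample_response, "sql")
print(extracted)
```

Because both tags are required, a truncated response fails at parse time with a clear message instead of reaching the database.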

Let's test our generated SQL by running it against our database:

def run_sql(sql):
    conn = sqlite3.connect(DATABASE_PATH)
    result = pd.read_sql_query(sql, conn)
    conn.close()
    return result


result = run_sql(sql)
print("Query result:")
display(result)

Query result:

                name
0         Nora Lewis
1       Oliver White
2      William Clark
3     Tina Rodriguez
4       Diana Taylor
5        Nora Taylor
6       Steve Taylor
7      Oliver Martin
8     Tina Rodriguez
9   Quentin Anderson
10      Julia Miller
11     Jane Thompson
12       Julia Clark
13       Diana White
14       Xena Garcia
15      Ulysses Hall
16       Diana Brown
17   Charlie Johnson
18     Michael Clark
19    Yannick Harris

Improving the Prompt with Examples

Our basic prompt works, but we can make it more effective by including examples. This technique, called few-shot prompting, shows the model concrete input-output pairs so it can match the expected format and SQL style.

Let's modify our generate_prompt function to include some examples:

def generate_prompt_with_examples(schema, query):
examples = """
Example 1:
<query>List all employees in the HR department.</<query>
<output>SELECT e.name FROM employees e JOIN departments d ON e.department_id = d.id WHERE d.name = 'HR';</output>
Example 2:
User: What is the average salary of employees in the Engineering department?
SQL: SELECT AVG(e.salary) FROM employees e JOIN departments d ON e.department_id = d.id WHERE d.name = 'Engineering';
Example 3:
User: Who is the oldest employee?
SQL: SELECT name, age FROM employees ORDER BY age DESC LIMIT 1;
"""
return f"""
You are an AI assistant that converts natural language queries into SQL.
Given the following SQL database schema:
<schema>
{schema}
</schema>
Here are some examples of natural language queries and their corresponding SQL:
<examples>
{examples}
</examples>
Now, convert the following natural language query into SQL:
<query>
{query}
</query>
Provide only the SQL query in your response, enclosed within <sql> tags.
"""
# Test the new prompt
user_query = "What are the names and salaries of employees in the Marketing department?"
prompt = generate_prompt_with_examples(schema, user_query)
print(prompt)
You are an AI assistant that converts natural language queries into SQL.
        Given the following SQL database schema:

        <schema>
        Table: departments
  - id (INTEGER)
  - name (TEXT)
  - location (TEXT)

Table: employees
  - id (INTEGER)
  - name (TEXT)
  - age (INTEGER)
  - department_id (INTEGER)
  - salary (REAL)
  - hire_date (DATE)
        </schema>

        Here are some examples of natural language queries and their corresponding SQL:

        <examples>
        
        Example 1:
        <query>List all employees in the HR department.</<query>
        <output>SELECT e.name FROM employees e JOIN departments d ON e.department_id = d.id WHERE d.name = 'HR';</output>

        Example 2:
        User: What is the average salary of employees in the Engineering department?
        SQL: SELECT AVG(e.salary) FROM employees e JOIN departments d ON e.department_id = d.id WHERE d.name = 'Engineering';

        Example 3:
        User: Who is the oldest employee?
        SQL: SELECT name, age FROM employees ORDER BY age DESC LIMIT 1;
    
        </examples>

        Now, convert the following natural language query into SQL:
        <query>
        What are the names and salaries of employees in the Marketing department?
        </query>

        Provide only the SQL query in your response, enclosed within <sql> tags.

Now let's use this improved prompt to generate SQL:

# Generate SQL using the improved prompt
result = generate_sql(prompt)
sql = result.split("<sql>")[1].split("</sql>")[0].strip()
print("Generated SQL:")
print(sql)

# Run the generated SQL
result = run_sql(sql)
print("\nQuery result:")
display(result)

Generated SQL:
SELECT e.name, e.salary 
FROM employees e 
JOIN departments d ON e.department_id = d.id 
WHERE d.name = 'Marketing';

Query result:

                name     salary
0          Zoe Jones  123511.58
1         Jane Smith  120291.41
2         John Young  179126.29
3       Charlie King   43323.02
4         Jane White   65134.81
5         Bob Harris   44083.34
6      Tina Robinson  131015.71
7       Steve Thomas  191563.64
8         Laura Hall  118691.73
9        Fiona Young  167114.79
10     Bob Rodriguez   64961.43
11       Diana Young  123255.78
12       John Harris  118778.51
13     Edward Taylor  112959.56
14  Michael Thompson  136840.04
15    William Taylor   49565.18
16        Diana King  154917.02
17        John Davis   46914.45
18      Julia Garcia   46486.44
19       Nora Wilson  153063.56

The examples show the model how to structure its responses, including join patterns and table aliases. This can lead to more accurate and consistent SQL generation, especially for complex queries.
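
As the example set grows, hand-written strings can drift into different formats. One way to avoid that is to store the examples as data and render them through a single template. A minimal sketch, assuming the hypothetical names FEW_SHOT_EXAMPLES and render_examples and reusing two of the guide's example pairs:

```python
# Hypothetical name: (question, SQL) pairs taken from the few-shot prompt
FEW_SHOT_EXAMPLES = [
    (
        "List all employees in the HR department.",
        "SELECT e.name FROM employees e JOIN departments d "
        "ON e.department_id = d.id WHERE d.name = 'HR';",
    ),
    (
        "Who is the oldest employee?",
        "SELECT name, age FROM employees ORDER BY age DESC LIMIT 1;",
    ),
]


def render_examples(examples):
    """Hypothetical helper: format every pair with the same XML tags."""
    return "\n\n".join(
        f"<example>\n<query>{question}</query>\n<sql>{sql}</sql>\n</example>"
        for question, sql in examples
    )


rendered = render_examples(FEW_SHOT_EXAMPLES)
print(rendered)
```

The rendered string could replace the examples variable inside generate_prompt_with_examples.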

Note: Another technique worth exploring is to include a few rows of real data in the prompt alongside the schema. Sample rows show Claude details the schema omits, such as date formats and the exact spelling of values like department names.
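
A minimal sketch of that idea, assuming a hypothetical helper named get_sample_rows, a pipe-separated layout, and an in-memory table seeded with three of the guide's departments:

```python
import sqlite3


def get_sample_rows(conn, table, limit=3):
    """Hypothetical helper: format up to `limit` rows of a table as prompt text."""
    # Table names can't be bound as parameters, so pass only trusted names
    cursor = conn.execute(f'SELECT * FROM "{table}" LIMIT ?', (limit,))
    header = " | ".join(col[0] for col in cursor.description)
    body = [" | ".join(str(value) for value in row) for row in cursor.fetchall()]
    return "\n".join([f"Sample rows from {table}:", header, *body])


# Assumption: an in-memory copy of part of the departments table
demo_conn = sqlite3.connect(":memory:")
demo_conn.execute("CREATE TABLE departments (id INTEGER PRIMARY KEY, name TEXT, location TEXT)")
demo_conn.executemany(
    "INSERT INTO departments VALUES (?,?,?)",
    [(1, "HR", "New York"), (2, "Engineering", "San Francisco"), (3, "Marketing", "Chicago")],
)

sample = get_sample_rows(demo_conn, "departments", limit=2)
print(sample)
```

The text can be appended to the schema string before building the prompt. These rows are sent to the API, so you may want to mask sensitive columns such as salary first.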

In the next section, we'll explore how to handle more complex queries and improve the model's reasoning process using chain-of-thought prompting.

Using Chain-of-Thought Prompting

Chain-of-thought prompting asks the model to break a problem into steps before answering. For Text to SQL, this helps with queries that combine several operations (joins, filters, aggregations) or require careful reading of the schema.

Let's modify our prompt to incorporate chain-of-thought reasoning using XML tags:

def generate_prompt_with_cot(schema, query):
examples = """
<example>
<query>List all employees in the HR department.</query>
<thought_process>
1. We need to join the employees and departments tables.
2. We'll match employees.department_id with departments.id.
3. We'll filter for the HR department.
4. We only need to return the employee names.
</thought_process>
<sql>SELECT e.name FROM employees e JOIN departments d ON e.department_id = d.id WHERE d.name = 'HR';</sql>
</example>
<example>
<query>What is the average salary of employees hired in 2022?</query>
<thought_process>
1. We need to work with the employees table.
2. We need to filter for employees hired in 2022.
3. We'll use the YEAR function to extract the year from the hire_date.
4. We'll calculate the average of the salary column for the filtered rows.
</thought_process>
<sql>SELECT AVG(salary) FROM employees WHERE YEAR(hire_date) = 2022;</sql>
</example>
"""
return f"""You are an AI assistant that converts natural language queries into SQL.
Given the following SQL database schema:
<schema>
{schema}
</schema>
Here are some examples of natural language queries, thought processes, and their corresponding SQL:
<examples>
{examples}
</examples>
Now, convert the following natural language query into SQL:
<query>
{query}
</query>
Within <thought_process> tags, explain your thought process for creating the SQL query.
Then, within <sql> tags, provide your output SQL query.
"""
# Test the new prompt
user_query = "What are the names and hire dates of employees in the Engineering department, ordered by their salary?"
prompt = generate_prompt_with_cot(schema, user_query)
print(prompt)
You are an AI assistant that converts natural language queries into SQL.
    Given the following SQL database schema:

    <schema>
    Table: departments
  - id (INTEGER)
  - name (TEXT)
  - location (TEXT)

Table: employees
  - id (INTEGER)
  - name (TEXT)
  - age (INTEGER)
  - department_id (INTEGER)
  - salary (REAL)
  - hire_date (DATE)
    </schema>

    Here are some examples of natural language queries, thought processes, and their corresponding SQL:

    <examples>
    
    <example>
    <query>List all employees in the HR department.</query>
    <thought_process>
    1. We need to join the employees and departments tables.
    2. We'll match employees.department_id with departments.id.
    3. We'll filter for the HR department.
    4. We only need to return the employee names.
    </thought_process>
    <sql>SELECT e.name FROM employees e JOIN departments d ON e.department_id = d.id WHERE d.name = 'HR';</sql>
    </example>

    <example>
    <query>What is the average salary of employees hired in 2022?</query>
    <thought_process>
    1. We need to work with the employees table.
    2. We need to filter for employees hired in 2022.
    3. We'll use the YEAR function to extract the year from the hire_date.
    4. We'll calculate the average of the salary column for the filtered rows.
    </thought_process>
    <sql>SELECT AVG(salary) FROM employees WHERE YEAR(hire_date) = 2022;</sql>
    </example>
    
    </examples>

    Now, convert the following natural language query into SQL:
    <query>
    What are the names and hire dates of employees in the Engineering department, ordered by their salary?
    </query>

    Within <thought_process> tags, explain your thought process for creating the SQL query.
    Then, within <sql> tags, provide your output SQL query.
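
Since the model may imitate the SQL in its examples, it's worth checking each example against the target engine. Date handling is a common trap: SQLite has no built-in YEAR function, and strftime returns text, so the year must be compared as a string. A minimal sketch of such a check, assuming a hypothetical helper named compiles and three made-up employee rows:

```python
import sqlite3


def compiles(conn, sql):
    """Hypothetical helper: True if SQLite can prepare the statement."""
    try:
        # EXPLAIN compiles the statement without running it against the data
        conn.execute(f"EXPLAIN {sql}")
        return True
    except sqlite3.Error:
        return False


# Assumption: made-up rows, two of them hired in 2022
demo_conn = sqlite3.connect(":memory:")
demo_conn.execute("CREATE TABLE employees (salary REAL, hire_date DATE)")
demo_conn.executemany(
    "INSERT INTO employees VALUES (?,?)",
    [(100000, "2022-05-11"), (80000, "2022-09-12"), (50000, "2020-01-26")],
)

with_year = "SELECT AVG(salary) FROM employees WHERE YEAR(hire_date) = 2022"
with_text = "SELECT AVG(salary) FROM employees WHERE strftime('%Y', hire_date) = '2022'"
with_int = "SELECT AVG(salary) FROM employees WHERE strftime('%Y', hire_date) = 2022"

print(compiles(demo_conn, with_year))              # False
print(demo_conn.execute(with_text).fetchone()[0])  # 90000.0
print(demo_conn.execute(with_int).fetchone()[0])   # None
```

The last query compiles but matches no rows, which shows that a compile check catches dialect errors but not every logic error.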

Now let's use this chain-of-thought prompt with XML tags to generate SQL:

# Generate SQL using the chain-of-thought prompt
result = generate_sql(prompt)
print("Raw response from Claude:")
print(result)

# Extract thought process and SQL query
thought_process = result.split("<thought_process>")[1].split("</thought_process>")[0].strip()
sql = result.split("<sql>")[1].split("</sql>")[0].strip()

print("\nThought Process:")
print(thought_process)
print("\nGenerated SQL:")
print(sql)

# Run the generated SQL
query_result = run_sql(sql)
print("\nQuery result:")
display(query_result)

Raw response from Claude:
<thought_process>
1. We need to get information about employees in the Engineering department, so we'll need to join employees and departments tables
2. We'll match employees.department_id with departments.id
3. We'll filter for the Engineering department using departments.name
4. We need to select:
   - employee names (from employees table)
   - hire dates (from employees table)
5. The results should be ordered by salary
6. We'll use ORDER BY for the salary sorting
</thought_process>

<sql>
SELECT e.name, e.hire_date 
FROM employees e 
JOIN departments d ON e.department_id = d.id 
WHERE d.name = 'Engineering' 
ORDER BY e.salary;
</sql>

Thought Process:
1. We need to get information about employees in the Engineering department, so we'll need to join employees and departments tables
2. We'll match employees.department_id with departments.id
3. We'll filter for the Engineering department using departments.name
4. We need to select:
   - employee names (from employees table)
   - hire dates (from employees table)
5. The results should be ordered by salary
6. We'll use ORDER BY for the salary sorting

Generated SQL:
SELECT e.name, e.hire_date 
FROM employees e 
JOIN departments d ON e.department_id = d.id 
WHERE d.name = 'Engineering' 
ORDER BY e.salary;

Query result:

                name   hire_date
0     Tina Rodriguez  2019-09-16
1     Yannick Harris  2020-12-17
2        Nora Taylor  2016-08-24
3   Quentin Anderson  2024-02-12
4    Charlie Johnson  2019-01-16
5      Oliver Martin  2016-07-14
6        Julia Clark  2015-09-24
7       Diana Taylor  2023-07-16
8        Xena Garcia  2016-08-03
9      Jane Thompson  2016-06-27
10    Tina Rodriguez  2020-05-04
11     William Clark  2016-07-01
12       Diana White  2018-03-24
13      Oliver White  2017-03-27
14        Nora Lewis  2016-03-01
15      Julia Miller  2019-03-09
16       Diana Brown  2022-09-12
17      Ulysses Hall  2015-05-22
18     Michael Clark  2022-05-11
19      Steve Taylor  2020-01-26

Implementing RAG for Complex Database Schemas

As databases grow larger and more complex, including the entire schema in each prompt becomes impractical. Retrieval Augmented Generation (RAG) helps manage this complexity by retrieving only the schema information most relevant to the user's query.
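
The retrieval step amounts to: turn each column description and the question into vectors, score them by similarity, drop weak matches, and keep the top k. Here is a minimal sketch of that logic that needs no API key. It swaps in word-count vectors as a stand-in for learned embeddings, and the names toy_embed and retrieve, along with the k and threshold values, are hypothetical:

```python
import math
import re
from collections import Counter


def toy_embed(text):
    """Hypothetical stand-in for an embedding model: a unit-length word-count vector."""
    counts = Counter(re.findall(r"[a-z]+", text.lower()))
    norm = math.sqrt(sum(count * count for count in counts.values()))
    return {word: count / norm for word, count in counts.items()}


def retrieve(question, columns, k=2, threshold=0.1):
    """Hypothetical helper: the k most similar columns scoring at or above the threshold."""
    query_vec = toy_embed(question)
    scored = []
    for column in columns:
        # Both vectors have length 1, so the dot product is the cosine similarity
        score = sum(w * query_vec.get(word, 0.0) for word, w in toy_embed(column).items())
        scored.append((score, column))
    scored.sort(key=lambda pair: pair[0], reverse=True)
    return [column for score, column in scored if score >= threshold][:k]


columns = ["employees.salary", "employees.age", "employees.hire_date", "departments.location"]
top = retrieve("average salary of employees", columns)
print(top)  # ['employees.salary', 'employees.age']
```

Word counts only match exact words, so a question about "pay" would miss the salary column; closing that gap is the reason to use learned embeddings.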

First, let's build a simple VectorDB class that uses Voyage AI's embedding models:

import json
import os
import pickle
import sqlite3

import numpy as np
import voyageai


class VectorDB:
    def __init__(self, db_path="./data/vector_db.pkl"):
        self.client = voyageai.Client(api_key=os.getenv("VOYAGE_API_KEY"))
        self.db_path = db_path
        self.load_db()

    def load_db(self):
        # Reuse saved embeddings if present; delete the file to re-embed after a schema change
        if os.path.exists(self.db_path):
            with open(self.db_path, "rb") as file:
                data = pickle.load(file)
            self.embeddings, self.metadata, self.query_cache = (
                data["embeddings"],
                data["metadata"],
                json.loads(data["query_cache"]),
            )
        else:
            self.embeddings, self.metadata, self.query_cache = [], [], {}

    def load_data(self, data):
        if not self.embeddings:
            texts = [item["text"] for item in data]
            # Embed the texts in batches of 128
            self.embeddings = [
                emb
                for batch in range(0, len(texts), 128)
                for emb in self.client.embed(
                    texts[batch : batch + 128], model="voyage-2"
                ).embeddings
            ]
            self.metadata = [item["metadata"] for item in data]  # Store only the inner metadata
            self.save_db()

    def search(self, query, k=5, similarity_threshold=0.3):
        # Cache query embeddings so repeated queries skip the API call
        if query not in self.query_cache:
            self.query_cache[query] = self.client.embed([query], model="voyage-2").embeddings[0]
            self.save_db()

        # Voyage embeddings are normalized to length 1, so the dot product is cosine similarity
        similarities = np.dot(self.embeddings, self.query_cache[query])
        top_indices = np.argsort(similarities)[::-1]
        return [
            {"metadata": self.metadata[i], "similarity": similarities[i]}
            for i in top_indices
            if similarities[i] >= similarity_threshold
        ][:k]

    def save_db(self):
        with open(self.db_path, "wb") as file:
            pickle.dump(
                {
                    "embeddings": self.embeddings,
                    "metadata": self.metadata,
                    "query_cache": json.dumps(self.query_cache),
                },
                file,
            )


# Initialize and load schema data (one entry per column)
vectordb = VectorDB()
if not vectordb.embeddings:
    with sqlite3.connect(DATABASE_PATH) as conn:
        cursor = conn.cursor()
        cursor.execute("SELECT name FROM sqlite_master WHERE type='table';")
        schema_data = [
            {
                "text": f"Table: {table[0]}, Column: {col[1]}, Type: {col[2]}",
                "metadata": {"table": table[0], "column": col[1], "type": col[2]},
            }
            for table in cursor.fetchall()
            for col in cursor.execute(f"PRAGMA table_info({table[0]})").fetchall()
        ]
    vectordb.load_data(schema_data)

# Test the search functionality
test_query = "What is the average salary of employees in each department?"
results = vectordb.search(test_query)
print("Search results:")
for result in results:
    print(f"Similarity: {result['similarity']}, Metadata: {result['metadata']}")

Search results:
Similarity: 0.7318002364429477, Metadata: {'table': 'employees', 'column': 'salary', 'type': 'REAL'}
Similarity: 0.7284569547956667, Metadata: {'table': 'employees', 'column': 'department_id', 'type': 'INTEGER'}
Similarity: 0.6810496067975434, Metadata: {'table': 'departments', 'column': 'name', 'type': 'TEXT'}
Similarity: 0.6697669330753087, Metadata: {'table': 'employees', 'column': 'name', 'type': 'TEXT'}
Similarity: 0.6666317064533499, Metadata: {'table': 'departments', 'column': 'location', 'type': 'TEXT'}
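
Notice that departments.id is not among these top five results, even though the query needs it for the join. Raising k hides the issue on a nine-column database, but may not on a large one. One possible safeguard is to always add the primary and foreign key columns of every retrieved table. A minimal sketch, assuming a hypothetical helper named add_join_keys and an in-memory copy of the schema:

```python
import sqlite3


def add_join_keys(conn, hits):
    """Hypothetical helper: extend (table, column) hits with each table's key columns."""
    expanded = list(hits)
    for table in sorted({table for table, _ in hits}):
        # table_info column 5 is non-zero for primary key columns
        primary = [col[1] for col in conn.execute(f"PRAGMA table_info({table})") if col[5]]
        # foreign_key_list column 3 is the referencing column in this table
        foreign = [fk[3] for fk in conn.execute(f"PRAGMA foreign_key_list({table})")]
        for column in primary + foreign:
            if (table, column) not in expanded:
                expanded.append((table, column))
    return expanded


# Assumption: an in-memory copy of the relevant parts of the guide's schema
demo_conn = sqlite3.connect(":memory:")
demo_conn.executescript("""
CREATE TABLE departments (id INTEGER PRIMARY KEY, name TEXT, location TEXT);
CREATE TABLE employees (
    id INTEGER PRIMARY KEY, name TEXT, salary REAL, department_id INTEGER,
    FOREIGN KEY (department_id) REFERENCES departments (id)
);
""")

# The five search results from the output above
hits = [
    ("employees", "salary"),
    ("employees", "department_id"),
    ("departments", "name"),
    ("employees", "name"),
    ("departments", "location"),
]
expanded = add_join_keys(demo_conn, hits)
print(expanded[len(hits):])  # [('departments', 'id'), ('employees', 'id')]
```

This only covers tables that were already retrieved; a join that passes through an intermediate table would need that table added as well.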

Now, let's update our prompt generation function to use RAG:

def generate_prompt_with_rag(query):
    relevant_schema = vectordb.search(query, k=10, similarity_threshold=0.3)
    schema_info = "\n".join(
        [
            f"Table: {item['metadata']['table']}, Column: {item['metadata']['column']}, Type: {item['metadata']['type']}"
            for item in relevant_schema
        ]
    )
    return generate_prompt_with_cot(schema_info, query)


# Test the RAG-based prompt
user_query = "What is the average salary of employees in each department?"
prompt = generate_prompt_with_rag(user_query)
print("Generated prompt:")
print(prompt)

# Generate and execute SQL
result = generate_sql(prompt)
print("\nGenerated result:")
print(result)

# Extract and run the SQL query
sql = result.split("<sql>")[1].split("</sql>")[0].strip()
print("\nExtracted SQL:")
print(sql)

query_result = run_sql(sql)
print("\nQuery result:")
display(query_result)

Generated prompt:
You are an AI assistant that converts natural language queries into SQL.
    Given the following SQL database schema:

    <schema>
    Table: employees, Column: salary, Type: REAL
Table: employees, Column: department_id, Type: INTEGER
Table: departments, Column: name, Type: TEXT
Table: employees, Column: name, Type: TEXT
Table: departments, Column: location, Type: TEXT
Table: employees, Column: id, Type: INTEGER
Table: departments, Column: id, Type: INTEGER
Table: employees, Column: age, Type: INTEGER
Table: employees, Column: hire_date, Type: DATE
    </schema>

    Here are some examples of natural language queries, thought processes, and their corresponding SQL:

    <examples>
    
    <example>
    <query>List all employees in the HR department.</query>
    <thought_process>
    1. We need to join the employees and departments tables.
    2. We'll match employees.department_id with departments.id.
    3. We'll filter for the HR department.
    4. We only need to return the employee names.
    </thought_process>
    <sql>SELECT e.name FROM employees e JOIN departments d ON e.department_id = d.id WHERE d.name = 'HR';</sql>
    </example>

    <example>
    <query>What is the average salary of employees hired in 2022?</query>
    <thought_process>
    1. We need to work with the employees table.
    2. We need to filter for employees hired in 2022.
    3. We'll use the YEAR function to extract the year from the hire_date.
    4. We'll calculate the average of the salary column for the filtered rows.
    </thought_process>
    <sql>SELECT AVG(salary) FROM employees WHERE YEAR(hire_date) = 2022;</sql>
    </example>
    
    </examples>

    Now, convert the following natural language query into SQL:
    <query>
    What is the average salary of employees in each department?
    </query>

    Within <thought_process> tags, explain your thought process for creating the SQL query.
    Then, within <sql> tags, provide your output SQL query.
    

Generated result:
<thought_process>
1. We need to get salary information from the employees table and department names from the departments table
2. We'll need to JOIN these tables using department_id and id
3. We want to group the results by department since we need averages per department
4. We need to show both the department name and the average salary
5. We'll use AVG() function to calculate the average salary
6. GROUP BY will be used on the department name to get per-department averages
</thought_process>

<sql>
SELECT d.name, AVG(e.salary) as average_salary
FROM employees e
JOIN departments d ON e.department_id = d.id
GROUP BY d.name;
</sql>

Extracted SQL:
SELECT d.name, AVG(e.salary) as average_salary
FROM employees e
JOIN departments d ON e.department_id = d.id
GROUP BY d.name;

Query result:

               name  average_salary
0  Customer Support   140937.064615
1       Engineering   131710.790500
2           Finance   134658.368800
3                HR   106710.123750
4             Legal   127712.166667
5         Marketing   109579.914500
6        Operations   141913.497619
7           Product    99374.619167
8          Research   115082.171667
9             Sales   136531.167826

Implementing Query Self-Improvement

Here, we'll build a self-improvement loop with Claude. Our code executes the SQL that Claude generates and, if it fails, sends the error back so Claude can analyze it and revise the query.

This technique helps with:

  1. Error Handling: It catches and responds to SQL syntax errors and other execution issues.
  2. Iterative Refinement: The model sees its failed query and the resulting error message, and uses them to improve its next attempt.
  3. Success Rate: It increases the likelihood of ending up with a valid, executable SQL query.

The loop stops after max_attempts tries. Each retry is another API call, so adjust this value to fit your latency and cost requirements.

Let's start by creating a function that tries to execute the SQL and provides feedback:

def execute_sql_with_feedback(sql):
try:
result = run_sql(sql)
return True, result, "Query executed successfully."
except Exception as e:
return False, None, str(e)
def generate_prompt_with_self_improvement(query, max_attempts=3):
feedback = None
sql = None
for attempt in range(max_attempts):
if attempt == 0:
prompt = generate_prompt_with_rag(query)
else:
prompt = f"""
The previous SQL query resulted in this error: {feedback}
Analyze the error and provide an improved SQL query.
Original query: {sql}
Explain your changes in <thought_process> tags and provide the corrected SQL in <sql> tags.
"""
response = generate_sql(prompt)
sql = response.split("<sql>")[1].split("</sql>")[0].strip()
print(f"\nAttempt {attempt + 1}:")
success, result, feedback = execute_sql_with_feedback(sql)
if success:
print("SQL executed successfully!")
return sql, result
else:
print("SQL failed to execute")
print("Maximum attempts reached. Could not generate a valid SQL query.")
return None, None
# Test the self-improving SQL generation
user_query = "For each department, show the ratio of the highest paid employee's salary to the lowest paid employee's salary, but only for departments where this ratio is greater than 3"
final_sql, result = generate_prompt_with_self_improvement(user_query)
if final_sql:
print("\nFinal SQL query:")
print(final_sql)
print("\nQuery result:")
display(result)
else:
print("Failed to generate a valid SQL query.")
Attempt 1:
SQL executed successfully!

Final SQL query:
SELECT 
    d.name,
    MAX(e.salary) / MIN(e.salary) as salary_ratio
FROM 
    departments d
    JOIN employees e ON d.id = e.department_id
GROUP BY 
    d.id, d.name
HAVING 
    MAX(e.salary) / MIN(e.salary) > 3;

Query result:

               name  salary_ratio
0                HR      4.542060
1       Engineering      3.106824
2         Marketing      4.421752
3             Sales      4.750024
4           Finance      4.474439
5  Customer Support      4.520068
6          Research      3.420039
7             Legal      4.888909
8           Product      3.687899
9        Operations      4.357528

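This self-improvement loop makes our Text to SQL system more reliable by recovering from execution errors. It cannot detect a query that runs successfully but returns the wrong answer, which is where evaluations come in.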
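
The run above succeeded on the first attempt, so the retry path never executed. To see that path in action without calling the API, you can replace the model with scripted replies. A minimal sketch of the same loop, assuming the hypothetical names refine_sql and scripted_model and two made-up salary rows:

```python
import sqlite3


def refine_sql(ask_model, conn, question, max_attempts=3):
    """Hypothetical loop: retry with the database error until the SQL runs."""
    prompt = question
    for attempt in range(1, max_attempts + 1):
        sql = ask_model(prompt)
        try:
            return sql, conn.execute(sql).fetchall(), attempt
        except sqlite3.Error as error:
            # Keep the question and add the failed SQL plus the error message
            prompt = f"{question}\nThis SQL failed: {sql}\nError: {error}\nReturn corrected SQL."
    return None, None, max_attempts


# Assumption: made-up data for illustration only
demo_conn = sqlite3.connect(":memory:")
demo_conn.execute("CREATE TABLE employees (salary REAL)")
demo_conn.executemany("INSERT INTO employees VALUES (?)", [(90000,), (120000,)])

# Hypothetical stand-in for Claude: first reply uses a column that doesn't exist
replies = iter(["SELECT MAX(pay) FROM employees", "SELECT MAX(salary) FROM employees"])
prompts_seen = []


def scripted_model(prompt):
    prompts_seen.append(prompt)
    return next(replies)


final, rows, attempts = refine_sql(scripted_model, demo_conn, "What is the highest salary?")
print(rows, attempts)  # [(120000.0,)] 2
print(prompts_seen[1])
```

Passing the model in as a function keeps the loop testable, and inspecting the second prompt confirms the error text actually reaches the model.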

Evaluations

Evaluating Text to SQL systems isn't always straightforward. A query can be syntactically valid but return the wrong answer, or return the right answer inefficiently. Difficulty also varies widely, from single-table lookups to complex multi-step queries.

Here, we'll build an evaluation framework using Promptfoo, an open source LLM evaluation toolkit. To get started, check out ./evaluation/README.md.

The tests in our framework vary in difficulty and evaluate the system across several dimensions:

  1. Model Type: We evaluate both a Haiku model and a Sonnet model (see evaluation/promptfooconfig.yaml).
  2. Syntax: We check whether the generated SQL is syntactically valid and executes without errors. This is a basic requirement for any Text to SQL system.
  3. Query Semantics: We verify that the generated SQL captures the intent of the natural language query, for example by selecting the correct tables, joining them properly, and using appropriate aggregations and groupings.
  4. Result Correctness: We execute the generated SQL against a test database and compare the results with the expected outcomes. This confirms that the query not only looks correct but also returns the right data.
  5. Handling Complex Queries: We test the system's ability to handle increasingly complex queries, including multi-table joins, subqueries, window functions, and complex aggregations.
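
The Syntax and Result Correctness checks can be sketched in a few lines of Python. This is not the code in the evaluation directory: the helpers compiles and same_results, the sample rows, and the idea of comparing against a hand-written reference query are assumptions for illustration.

```python
import sqlite3
from collections import Counter


def compiles(conn, sql):
    """Hypothetical syntax check: EXPLAIN compiles the statement without running it."""
    try:
        conn.execute(f"EXPLAIN {sql}")
        return True
    except sqlite3.Error:
        return False


def same_results(conn, generated_sql, reference_sql, ordered=False):
    """Hypothetical correctness check against a hand-written reference query."""
    got = conn.execute(generated_sql).fetchall()
    want = conn.execute(reference_sql).fetchall()
    # Counter ignores row order but still notices missing or duplicated rows.
    return got == want if ordered else Counter(got) == Counter(want)


demo_conn = sqlite3.connect(":memory:")
demo_conn.execute("CREATE TABLE employees (id INTEGER, department_id INTEGER, salary REAL)")
demo_conn.executemany(
    "INSERT INTO employees VALUES (?, ?, ?)",
    [(1, 1, 75000.0), (2, 2, 65000.0), (3, 1, 50000.0)],  # made-up rows
)

reference = "SELECT department_id, COUNT(*) FROM employees GROUP BY department_id"
generated = "SELECT department_id, COUNT(id) AS n FROM employees GROUP BY 1 ORDER BY n"

print(compiles(demo_conn, generated))                 # True
print(compiles(demo_conn, "SELEC 1"))                 # False
print(same_results(demo_conn, generated, reference))  # True
```

Comparing rows rather than SQL text accepts queries that are written differently but return the same data. Pass ordered=True when the question asks for a specific sort order.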

Results

We'll use the code below to visualize the results of a recorded run that compared Claude 3 Haiku ("3H") with Claude 3.5 Sonnet ("3.5S"). The pass rates, latencies, token counts, and costs are hardcoded from that run, so re-run the promptfoo eval to get numbers for current models. In that run, Claude 3.5 Sonnet more consistently passed our assertions using the techniques we covered, but incurred higher latency, cost, and token usage than Claude 3 Haiku.

You can build evaluations like this one to weigh accuracy, latency, and cost for your use case.

import matplotlib.pyplot as plt
import numpy as np

# Data from the recorded promptfoo run (Claude 3 Haiku = "3H", Claude 3.5 Sonnet = "3.5S").
# Replace with your own numbers after re-running the eval on current models.
models = [
    "3H Basic",
    "3H Few-Shot",
    "3H CoT+Few-Shot",
    "3H RAG+Few-Shot+CoT",
    "3.5S Basic",
    "3.5S Few-Shot",
    "3.5S CoT+Few-Shot",
    "3.5S RAG+Few-Shot+CoT",
]
pass_rates = [83.3, 77.8, 88.9, 88.9, 88.9, 94.4, 100, 100]
avg_latencies = [1561, 1758, 2187, 2564, 1887, 2297, 3900, 4614]
avg_tokens = [383, 572, 765, 1001, 309, 496, 765, 984]
costs = [0.0023, 0.0027, 0.0034, 0.0044, 0.020, 0.024, 0.041, 0.050]

# Normalize the data
max_latency = max(avg_latencies)
max_tokens = max(avg_tokens)
max_cost = max(costs)

norm_latencies = [latency / max_latency * 100 for latency in avg_latencies]
norm_tokens = [t / max_tokens * 100 for t in avg_tokens]
norm_costs = [c / max_cost * 100 for c in costs]

# Set up the plot
x = np.arange(len(models))
width = 0.2
fig, ax = plt.subplots(figsize=(15, 8))

# Create the bars
ax.bar(x - 1.5 * width, pass_rates, width, label="Pass Rate (%)", color="green")
ax.bar(x - 0.5 * width, norm_latencies, width, label="Avg. Latency (normalized)", color="blue")
ax.bar(x + 0.5 * width, norm_tokens, width, label="Avg. Tokens (normalized)", color="orange")
ax.bar(x + 1.5 * width, norm_costs, width, label="Cost (normalized)", color="red")

# Customize the plot
ax.set_ylabel("Percentage / Normalized Value")
ax.set_title("Comparison of Model Performance")
ax.set_xticks(x)
ax.set_xticklabels(models, rotation=45, ha="right")
ax.legend()


# Add value labels on the bars
def add_labels(rects):
    for rect in rects:
        height = rect.get_height()
        ax.annotate(
            f"{height:.1f}",
            xy=(rect.get_x() + rect.get_width() / 2, height),
            xytext=(0, 3),  # 3 points vertical offset
            textcoords="offset points",
            ha="center",
            va="bottom",
            rotation=90,
        )


add_labels(ax.containers[0])  # Only add labels for pass rates

plt.tight_layout()
plt.show()

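[Figure: Comparison of Model Performance. Grouped bar chart of pass rate and normalized latency, tokens, and cost for each configuration.]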
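
One simple way to turn these numbers into a decision is to pick the cheapest configuration that meets your requirements. The sketch below reuses the recorded values; the cheapest helper and the thresholds are hypothetical, and latency and cost are in the same units as the lists above.

```python
# (name, pass rate, average latency, cost), copied from the recorded run
runs = [
    ("3H Basic", 83.3, 1561, 0.0023),
    ("3H Few-Shot", 77.8, 1758, 0.0027),
    ("3H CoT+Few-Shot", 88.9, 2187, 0.0034),
    ("3H RAG+Few-Shot+CoT", 88.9, 2564, 0.0044),
    ("3.5S Basic", 88.9, 1887, 0.020),
    ("3.5S Few-Shot", 94.4, 2297, 0.024),
    ("3.5S CoT+Few-Shot", 100, 3900, 0.041),
    ("3.5S RAG+Few-Shot+CoT", 100, 4614, 0.050),
]


def cheapest(runs, min_pass_rate, latency_limit=float("inf")):
    """Hypothetical helper: lowest-cost run meeting both constraints, else None."""
    eligible = [r for r in runs if r[1] >= min_pass_rate and r[2] <= latency_limit]
    return min(eligible, key=lambda r: r[3])[0] if eligible else None


# The thresholds below are example requirements, not recommendations.
print(cheapest(runs, min_pass_rate=85))                      # 3H CoT+Few-Shot
print(cheapest(runs, min_pass_rate=90, latency_limit=3000))  # 3.5S Few-Shot
print(cheapest(runs, min_pass_rate=100))                     # 3.5S CoT+Few-Shot
```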

Running Promptfoo

Run an evaluation with the command promptfoo eval, then view the results with promptfoo view. Here's a preview of what the results look like:

[Screenshots: evaluation results rendered by promptfoo view]
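
Each pass or fail in these results comes from an assertion. Below is a minimal sketch of a custom Query Semantics assertion for the salary ratio question. It assumes promptfoo's Python assertion convention of a get_assert(output, context) function returning pass, score, and reason; check the promptfoo documentation for your version. The REQUIRED patterns are hypothetical and are not taken from this guide's evaluation directory.

```python
import re

# Hypothetical requirements for the salary ratio question.
REQUIRED = {
    "employees table": r"\bemployees\b",
    "departments table": r"\bdepartments\b",
    "JOIN": r"\bjoin\b",
    "GROUP BY": r"\bgroup\s+by\b",
    "HAVING": r"\bhaving\b",
}


def get_assert(output, context):
    """Assumed promptfoo entry point; context is unused in this sketch."""
    match = re.search(r"<sql>(.*?)</sql>", output, re.DOTALL)
    if not match:
        return {"pass": False, "score": 0.0, "reason": "No SQL found in the output"}
    sql = match.group(1)
    missing = [name for name, pattern in REQUIRED.items()
               if not re.search(pattern, sql, re.IGNORECASE)]
    return {
        "pass": not missing,
        # Partial credit: the fraction of required elements that are present.
        "score": (len(REQUIRED) - len(missing)) / len(REQUIRED),
        "reason": "Missing: " + ", ".join(missing) if missing else "All elements present",
    }


sample_output = """<sql>
SELECT d.name, MAX(e.salary) / MIN(e.salary)
FROM departments d JOIN employees e ON d.id = e.department_id
GROUP BY d.id, d.name HAVING MAX(e.salary) / MIN(e.salary) > 3
</sql>"""
print(get_assert(sample_output, {})["pass"])  # True
```

Pattern checks like this can reject equivalent queries (for example, one that filters in an outer query instead of using HAVING), so they work best alongside a result comparison.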

Further Exploration & Next Steps

This guide covers the basics of building a Text to SQL system with Claude. Here are some directions to explore to improve your solution:

Refining Retrieval Performance

As databases grow, it's important to make sure your RAG system finds the most relevant and current information:

  1. Recent usage filter: Focus on fresh, actively maintained data by limiting the RAG lookup to tables that have been queried a minimum number of times within a set timeframe.

  2. Query frequency ranking: Prioritize commonly used data by ranking RAG results according to how often each table is queried in production.

  3. Regular updates: Set up a system to update your vector database when schemas change, keeping it current with your database.

  4. Context-aware embeddings: Try embedding table relationships and usage patterns, along with their names, to improve search relevance.
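
The first three ideas can be sketched as follows. The rerank and schema_fingerprint helpers, the query log format, the similarity scores, and the logarithmic frequency boost with its weight are all assumptions for illustration; tune them against your own evaluations.

```python
import hashlib
import math
import sqlite3
from collections import Counter
from datetime import datetime, timedelta


def rerank(candidates, query_log, now, window_days=30, min_queries=2, weight=0.1):
    """Hypothetical reranker. candidates: (table, similarity); query_log: (table, time)."""
    cutoff = now - timedelta(days=window_days)
    counts = Counter(table for table, ts in query_log if ts >= cutoff)
    scored = [
        # Frequency ranking: log1p keeps very busy tables from swamping similarity.
        (table, similarity + weight * math.log1p(counts[table]))
        for table, similarity in candidates
        if counts[table] >= min_queries  # Recent usage filter
    ]
    return sorted(scored, key=lambda pair: pair[1], reverse=True)


def schema_fingerprint(conn):
    """Hash the table definitions; a changed hash signals that it is time to re-embed."""
    rows = conn.execute(
        "SELECT name, sql FROM sqlite_master WHERE type = 'table' ORDER BY name"
    ).fetchall()
    return hashlib.sha256(repr(rows).encode()).hexdigest()


# Made-up log entries and similarity scores
now = datetime(2024, 9, 1)
query_log = (
    [("employees", now - timedelta(days=1))] * 10
    + [("departments", now - timedelta(days=5))] * 3
    + [("employees_archive", now - timedelta(days=90))] * 5
)
candidates = [("employees_archive", 0.82), ("departments", 0.80), ("employees", 0.75)]
ranked = [table for table, _ in rerank(candidates, query_log, now)]
print(ranked)  # ['employees', 'departments']

demo_conn = sqlite3.connect(":memory:")
demo_conn.execute("CREATE TABLE employees (id INTEGER)")
before = schema_fingerprint(demo_conn)
demo_conn.execute("ALTER TABLE employees ADD COLUMN salary REAL")
print(schema_fingerprint(demo_conn) != before)  # True
```

A hard usage filter also hides newly created tables, so you may want to exempt recent tables from it.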

Adding More Context to Prompts

Beyond the database schema, giving Claude more information about the structure and content of your data can help it generate better queries:

  1. Data samples: Include a few rows of actual data for each relevant table in your prompts. For example:

     <data_sample>
     Sample data for employees table:
     id | name       | age | department_id | salary  | hire_date
     1  | John Doe   | 35  | 2             | 75000.0 | 2020-01-15
     2  | Jane Smith | 28  | 3             | 65000.0 | 2021-03-01
     </data_sample>

  2. Column statistics: Add useful facts about each column, such as:

    • Percentage of empty values
    • Lowest and highest values for number columns
    • Most common values for category columns

  3. Data quality notes: Mention any known issues or special cases with specific columns or tables.

  4. Data catalog information: If you use tools like dbt to manage your data, include relevant details from your data catalog:

    • Table overviews from dbt .yml files
    • Column explanations, including calculations or business rules
    • Table relationships and data lineage
    • Data quality checks and expectations
    • Update frequency for time-sensitive queries

  5. Business context: Add information about how the data is used in your organization, common types of analyses performed, or important business metrics derived from the data.
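
Data samples and column statistics can be generated directly from the database. Here is a minimal sketch for SQLite; the table_context helper, the column_stats tag, the office column, and the sample rows are hypothetical, and it assumes table names come from your own schema rather than from user input.

```python
import sqlite3


def table_context(conn, table, sample_rows=2):
    """Hypothetical helper: build prompt text with sample rows and column statistics."""
    # Assumption: table is a trusted name, since identifiers cannot be bound as parameters.
    cursor = conn.execute(f'SELECT * FROM "{table}" LIMIT ?', (sample_rows,))
    columns = [d[0] for d in cursor.description]
    lines = ["<data_sample>", f"Sample data for {table} table:", " | ".join(columns)]
    lines += [" | ".join(str(value) for value in row) for row in cursor.fetchall()]
    lines += ["</data_sample>", "<column_stats>"]

    total = conn.execute(f'SELECT COUNT(*) FROM "{table}"').fetchone()[0]
    for info in conn.execute(f'PRAGMA table_info("{table}")').fetchall():
        name, col_type = info[1], info[2].upper()
        nulls = conn.execute(
            f'SELECT COUNT(*) FROM "{table}" WHERE "{name}" IS NULL'
        ).fetchone()[0]
        null_pct = 100 * nulls / total if total else 0.0
        if col_type in ("INTEGER", "REAL"):
            low, high = conn.execute(
                f'SELECT MIN("{name}"), MAX("{name}") FROM "{table}"'
            ).fetchone()
            detail = f"min {low}, max {high}"
        else:
            # Treat every non-numeric column as a category and list its top 3 values.
            top = conn.execute(
                f'SELECT "{name}" FROM "{table}" WHERE "{name}" IS NOT NULL '
                f'GROUP BY "{name}" ORDER BY COUNT(*) DESC, "{name}" LIMIT 3'
            ).fetchall()
            detail = "most common: " + ", ".join(str(row[0]) for row in top)
        lines.append(f"{name}: {null_pct:.1f}% null, {detail}")
    lines.append("</column_stats>")
    return "\n".join(lines)


demo_conn = sqlite3.connect(":memory:")
demo_conn.execute("CREATE TABLE employees (id INTEGER, age INTEGER, salary REAL, office TEXT)")
demo_conn.executemany(
    "INSERT INTO employees VALUES (?, ?, ?, ?)",
    [(1, 35, 75000.0, "Austin"), (2, 28, 65000.0, "Boston"), (3, None, 50000.0, "Austin")],
)
context_text = table_context(demo_conn, "employees")
print(context_text)
```

Sample rows become part of the prompt, so mask or omit sensitive columns before including them.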
