Claude Cookbook

The one-liner research agent

Build a research agent using Claude Code SDK with WebSearch for autonomous research.

Rodrigo Olivares
@rodrigo-olivares
Jiri De Jonghe
@JiriDeJonghe
Published on September 12, 2025

Building a One-Liner Research Agent

Research tasks consume hours of expert time: market analysts manually gathering competitive intelligence, legal teams tracking regulatory changes, engineers investigating bug reports across documentation. The core challenge isn't finding information but knowing what to search for next based on what you just discovered.

The Claude Agent SDK makes it possible to build agents that autonomously explore external systems without a predefined workflow. Unlike traditional workflow automations that follow fixed steps, research agents adapt their strategy to what they find: they follow promising leads, reconcile conflicting sources, and recognize when they have enough information to answer the question.

By the end of this cookbook, you'll be able to:

  • Build a research agent that autonomously searches and synthesizes information with a few lines of code

This foundation applies to any task where the information needed isn't available upfront: competitive analysis, technical troubleshooting, investment research, or literature reviews.

Why Research Agents?

Research is an ideal agentic use case for two reasons:

  1. Information isn't self-contained. The input question alone doesn't contain the answer. The agent must interact with external systems (search engines, databases, APIs) to gather what it needs.
  2. The path emerges during exploration. You can't predetermine the workflow. Whether an agent should search for company financials or regulatory filings depends on what it discovers about the business model. The optimal strategy reveals itself through investigation.
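To make both points concrete, here is a minimal sketch of a loop in which each finding determines the next query. It does not use the SDK. The company "Acme", FAKE_INDEX, choose_next(), and research() are all hypothetical, and the hard-coded rules in choose_next() stand in for a decision the model would make in a real agent.

```python
from typing import Optional

# Hypothetical stand-in for an external system such as a search engine.
FAKE_INDEX = {
    "acme business model": "Acme is a regulated lender",
    "acme regulatory filings": "Acme holds a lending license",
    "acme financials": "Acme revenue comes from renewals",
}


def choose_next(finding: str) -> Optional[str]:
    """Hypothetical planner: pick the next query from the latest finding."""
    if "regulated" in finding:
        return "acme regulatory filings"
    if "subscription" in finding:
        return "acme financials"
    return None  # Nothing left to follow up on, so stop searching


def research(first_query: str, max_steps: int = 5) -> list:
    """Search, record the finding, and let the finding select the next step."""
    findings = []
    next_query = first_query
    for _ in range(max_steps):  # The cap guards against endless loops
        if next_query is None:
            break
        finding = FAKE_INDEX[next_query]
        findings.append(finding)
        next_query = choose_next(finding)
    return findings


print(research("acme business model"))
# ['Acme is a regulated lender', 'Acme holds a lending license']
```

Had the first finding mentioned a subscription business, the same loop would have looked up financials instead.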

In its simplest form, a research agent searches the web and synthesizes findings. Below, we'll build exactly that with the Claude Agent SDK's built-in web search tool in just a few lines of code.

Note: The Claude Code documentation has the full list of built-in tools.

Prerequisites

Before following this guide, ensure you have:

Required Knowledge

  • Python fundamentals - comfortable with async/await, functions, and basic data structures
  • Basic understanding of agentic patterns - we recommend reading Building effective agents first if you're new to agents

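Required Tools

  • A Jupyter environment (the cells use %pip and top-level await)
  • An Anthropic API key (stored in a .env file, as described under Setup)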

Recommended:

  • Familiarity with the Claude Agent SDK concepts
  • Understanding of tool use patterns in LLMs

Setup

First, install the required dependencies:

%%capture
%pip install -U claude-agent-sdk python-dotenv

Note: Ensure your .env file contains:

ANTHROPIC_API_KEY=your_key_here

Load your environment variables and choose a model:

from dotenv import load_dotenv

# Read ANTHROPIC_API_KEY from the .env file into the environment
load_dotenv()

MODEL = "claude-opus-5-5"
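load_dotenv() does not raise an error when the .env file is missing, so a forgotten key may only surface later as a failed request. One optional way to catch this early is sketched here; require_env() is a hypothetical helper, not part of the SDK or python-dotenv.

```python
import os


def require_env(name: str) -> str:
    """Hypothetical helper: return an environment variable or fail early."""
    value = os.environ.get(name, "").strip()
    # Treat the placeholder from the sample .env file as "not set"
    if not value or value == "your_key_here":
        raise RuntimeError(f"{name} is not set; check your .env file")
    return value
```

Calling require_env("ANTHROPIC_API_KEY") right after load_dotenv() turns a missing key into an immediate, readable error.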

Building Your First Research Agent

Let's start with the simplest possible implementation: a research agent that can search the web and synthesize findings. With the Claude Agent SDK, this takes just a few lines of code.

The key is the query() function, which creates a stateless agent interaction. We'll provide Claude with a single tool, WebSearch, and let it autonomously decide when and how to use it based on our research question.

from claude_agent_sdk import ClaudeAgentOptions, query

from utils.agent_visualizer import (
    display_agent_response,
    print_activity,
)

messages = []

# Stream messages as the agent works, showing activity and keeping each message
async for msg in query(
    prompt="Research the latest trends in AI agents and give me a brief summary and relevant citation links.",
    options=ClaudeAgentOptions(model=MODEL, allowed_tools=["WebSearch"], setting_sources=[]),
):
    print_activity(msg)
    messages.append(msg)

🤖 Using: WebSearch()
🤖 Using: WebSearch()
🤖 Using: WebSearch()
✓ Tool completed
✓ Tool completed
✓ Tool completed
🤖 Thinking...

display_agent_response(messages)

What's happening here:

  • query() creates a single-turn agent interaction (no conversation memory)
  • allowed_tools=["WebSearch"] gives Claude permission to search the web without asking for approval
  • setting_sources=[] keeps the run self-contained: since claude-agent-sdk 0.2 the SDK otherwise loads your user and project Claude Code settings (CLAUDE.md, MCP servers, hooks), just like the interactive CLI
  • The agent autonomously decides when to search, what queries to run, and how to synthesize results

Visualization utilities from utils.agent_visualizer:

  • print_activity() - Shows the agent's actions in real-time (tool calls, thinking)
  • display_agent_response() - Renders the final response as a styled HTML card
  • visualize_conversation() - Creates a timeline view of the full conversation
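If you want to inspect the collected messages without these utilities, a rough sketch follows that counts tool calls and pulls out the final text. The three dataclasses are simplified stand-ins that assume the SDK's message types expose content, name, and result fields; check the SDK reference before relying on that shape. summarize() and the sample messages are hypothetical.

```python
from collections import Counter
from dataclasses import dataclass
from typing import Optional


# Assumption: simplified stand-ins for the SDK's message and block types.
@dataclass
class ToolUseBlock:
    name: str


@dataclass
class AssistantMessage:
    content: list


@dataclass
class ResultMessage:
    result: Optional[str]


def summarize(messages: list) -> tuple:
    """Hypothetical helper: return (tool call counts, final answer text)."""
    tools = Counter()
    answer = None
    for msg in messages:
        if isinstance(msg, AssistantMessage):
            # Count only tool-use blocks, ignoring other content such as text
            tools.update(b.name for b in msg.content if isinstance(b, ToolUseBlock))
        elif isinstance(msg, ResultMessage):
            answer = msg.result  # Keep the most recent result
    return dict(tools), answer


# Made-up messages for illustration
sample = [
    AssistantMessage([ToolUseBlock("WebSearch") for _ in range(3)]),
    ResultMessage("Summary with citations"),
]
print(summarize(sample))
# ({'WebSearch': 3}, 'Summary with citations')
```

To try it on a real run, swap the stand-ins for the SDK's own types and pass in the messages list.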

That's it! A functional research agent in just a few lines of code. The agent will search for relevant information, follow up on promising leads, and provide a synthesized summary with citations.

The query() function creates a stateless agent interaction. Each call is independent, with no conversation memory and no context from previous queries. This makes it a good fit for one-off research tasks where you need a quick answer without maintaining state.

How tool permissions work:

The allowed_tools=["WebSearch"] parameter gives Claude permission to search without asking for approval. This is critical for autonomous operation:

  • Allowed tools - Claude can use these freely (in this case, WebSearch)
  • Other tools - Available but require approval before use
  • Read-only tools - Tools like Read are allowed by default, without approval
  • Disallowed tools - Add tools to disallowed_tools to remove them entirely from Claude's context
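The four categories above can be read as a simple lookup. This is only a mental model under two assumptions: that a disallowed entry takes precedence over everything else, and that Read and Glob count as read-only. permission_for() is hypothetical and is not how the SDK implements its checks.

```python
# Assumption: an illustrative (incomplete) set of read-only tools.
READ_ONLY_TOOLS = {"Read", "Glob"}


def permission_for(tool: str, allowed_tools=(), disallowed_tools=()) -> str:
    """Hypothetical model of the four permission categories."""
    if tool in disallowed_tools:  # Assumed to win over every other rule
        return "removed"
    if tool in allowed_tools or tool in READ_ONLY_TOOLS:
        return "allowed"
    return "needs approval"


for tool in ["WebSearch", "Read", "Write", "Bash"]:
    print(tool, "->", permission_for(tool, ["WebSearch"], ["Bash"]))
# WebSearch -> allowed
# Read -> allowed
# Write -> needs approval
# Bash -> removed
```

The practical point: leaving a tool out of allowed_tools does not hide it from Claude, whereas listing it in disallowed_tools does.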

When to use stateless queries:

  • One-off research questions where context doesn't matter
  • Parallel processing of independent research tasks
  • Scenarios where you want fresh context for each query

When not to use stateless queries:

  • Multi-turn investigations that build on previous findings
  • Iterative refinement of research based on initial results
  • Complex analysis requiring sustained context
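Because stateless calls share no context, the parallel case listed above maps naturally onto asyncio.gather(). The sketch uses fake_query(), a hypothetical async generator standing in for query(), so it runs without an API key. The helper names and the concurrency limit of 2 are assumptions for illustration.

```python
import asyncio


async def fake_query(prompt: str):
    """Hypothetical stand-in for query(): yields messages asynchronously."""
    await asyncio.sleep(0.01)  # Simulate network latency
    yield f"searching: {prompt}"
    yield f"answer: {prompt}"


async def collect(prompt: str, limit: asyncio.Semaphore) -> list:
    """Run one independent query and gather all of its messages."""
    async with limit:  # Wait here if too many queries are already running
        return [msg async for msg in fake_query(prompt)]


async def research_all(prompts: list, max_concurrent: int = 2) -> list:
    """Run prompts concurrently; results keep the order of the prompts."""
    limit = asyncio.Semaphore(max_concurrent)  # Assumed limit, tune as needed
    return await asyncio.gather(*(collect(p, limit) for p in prompts))


results = asyncio.run(research_all(["topic A", "topic B", "topic C"]))
print([messages[-1] for messages in results])
# ['answer: topic A', 'answer: topic B', 'answer: topic C']
```

In a notebook, where an event loop is already running, use await research_all(...) instead of asyncio.run(...).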

Let's inspect what the agent actually did using the visualize_conversation helper:

from utils.agent_visualizer import visualize_conversation
visualize_conversation(messages)

From Prototype to Production: Three Key Improvements

Our one-line research agent works, but it's limited. Single queries without memory can't handle iterative research ("find X, then analyze Y based on what you found"). Let's look at three ways to improve it.

1. Conversation Memory with ClaudeSDKClient: Stateless queries can't build on previous findings. If you ask "What are the top AI startups?" then "How are they funded?", the second query has no context about which startups you mean. We can use ClaudeSDKClient to maintain conversation history across multiple queries.

2. System Prompts for Specialized Behavior: Research domains often have specific requirements. Financial analysis needs different rigor than tech news summaries. Use the system prompt to encode your research standards, preferred sources, citation format, or output structure. See our agent prompting guide for research-specific examples.

3. Multimodal Research with the Read Tool: Real research isn't just text. Market reports have charts, technical docs have diagrams, competitive analysis requires screenshot comparison. Enable the Read tool so Claude can analyze images, PDFs, and other visual content.
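The first improvement comes down to what context is visible when the second question arrives. The toy model here illustrates that difference with the startup questions from item 1. ToySession and toy_query() are hypothetical and only track prompts; they are not a description of how the SDK stores history.

```python
class ToySession:
    """Hypothetical stateful session: history accumulates across calls."""

    def __init__(self):
        self.history = []

    def ask(self, prompt: str) -> list:
        self.history.append(prompt)
        return list(self.history)  # The context visible for this turn


def toy_query(prompt: str) -> list:
    """Hypothetical stateless call: a fresh session every time."""
    return ToySession().ask(prompt)


# Stateless: the follow-up never sees the first question
toy_query("What are the top AI startups?")
stateless_context = toy_query("How are they funded?")

# Stateful: the follow-up sees both questions
session = ToySession()
session.ask("What are the top AI startups?")
stateful_context = session.ask("How are they funded?")

print(stateless_context)  # ['How are they funded?']
print(stateful_context)  # ['What are the top AI startups?', 'How are they funded?']
```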

Let's implement these three changes for our research agent.

from claude_agent_sdk import ClaudeAgentOptions, ClaudeSDKClient

# System prompt with citation requirements for research quality
RESEARCH_SYSTEM_PROMPT = """You are a research agent specialized in AI.
When providing research findings:
- Always include source URLs as citations
- Format citations as markdown links: [Source Title](URL)
- Group sources in a "Sources:" section at the end of your response"""

messages = []

async with ClaudeSDKClient(
    options=ClaudeAgentOptions(
        model=MODEL,
        cwd="research_agent",
        system_prompt=RESEARCH_SYSTEM_PROMPT,
        allowed_tools=["WebSearch", "Read"],
        max_buffer_size=10 * 1024 * 1024,  # Increase to 10MB for image handling
        setting_sources=[],
    )
) as research_agent:
    # First query: Analyze the chart image
    await research_agent.query("Analyze the chart in research_agent/projects_claude.png")
    async for msg in research_agent.receive_response():
        print_activity(msg)
        messages.append(msg)

    # Second query: Use web search to validate/contextualize the chart findings
    await research_agent.query(
        "Based on the chart analysis, search for recent news or data that validates or provides context for these findings. Include source URLs."
    )
    async for msg in research_agent.receive_response():
        print_activity(msg)
        messages.append(msg)

🤖 Using: Read()
✓ Tool completed
🤖 Thinking...
🤖 Using: Glob()
✓ Tool completed
🤖 Thinking...
🤖 Using: Read()
✓ Tool completed
🤖 Thinking...
🤖 Using: WebSearch()
🤖 Using: WebSearch()
🤖 Using: WebSearch()
🤖 Using: WebSearch()
✓ Tool completed
✓ Tool completed
✓ Tool completed
✓ Tool completed
🤖 Thinking...

🔧 Handling Large Responses and Buffer Limits

When working with images or large data, you may encounter buffer overflow errors:

Fatal error in message reader: Failed to decode JSON: JSON message exceeded maximum buffer size of 1048576 bytes

Why this happens:

  • The default max_buffer_size is 1MB (1,048,576 bytes)
  • Images are base64-encoded in messages, significantly increasing size
  • The chart image (~200KB on disk) grows to about 270KB when base64-encoded, before message overhead; larger images or tool outputs can push a single message past the limit
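The growth follows from how base64 works: every 3 input bytes become 4 output characters, with the last group padded. A quick check of the numbers above, assuming 1KB means 1,024 bytes and ignoring JSON overhead (base64_length() is a hypothetical helper):

```python
import base64

DEFAULT_BUFFER = 1024 * 1024  # 1,048,576 bytes, as in the error message


def base64_length(raw_bytes: int) -> int:
    """Hypothetical helper: padded base64 size, 4 characters per 3 bytes."""
    return 4 * ((raw_bytes + 2) // 3)


chart_bytes = 200 * 1024  # Assumption: treat "~200KB" as exactly 200 * 1024
print(base64_length(chart_bytes))  # 273068
print(len(base64.b64encode(bytes(chart_bytes))))  # 273068

# Largest raw file whose encoding alone still fits in the default buffer
largest_raw = DEFAULT_BUFFER // 4 * 3
print(largest_raw)  # 786432
```

By this arithmetic, any file above 768KB overflows the default buffer from encoding alone, and the practical ceiling is lower once the rest of the message is counted.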

Solution: Set max_buffer_size in ClaudeAgentOptions to a higher value (e.g., 10MB) when working with images or large tool outputs.

Best practices:

  • Set buffer size based on your use case: 10MB for typical multimodal work, higher for large document processing
  • Consider whether you need to pass full images - descriptions or smaller thumbnails sometimes suffice
  • Monitor for buffer errors and raise max_buffer_size if they occur
  • Include citation requirements in your system prompt to ensure verifiable research outputs
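One possible way to size the buffer for your use case is to start from the largest file you expect the agent to read. suggest_buffer_size() is a hypothetical helper, and its safety factor of 4 is an arbitrary allowance for message overhead, not an SDK recommendation.

```python
import math

MB = 1024 * 1024


def suggest_buffer_size(largest_file_bytes: int, safety_factor: int = 4) -> int:
    """Hypothetical helper: estimate max_buffer_size, rounded up to whole MB."""
    encoded = 4 * math.ceil(largest_file_bytes / 3)  # Size after base64 encoding
    padded = encoded * safety_factor  # Assumed headroom for message overhead
    return max(1, math.ceil(padded / MB)) * MB  # Never go below the 1MB default


print(suggest_buffer_size(200 * 1024) // MB)  # 2
print(suggest_buffer_size(3 * MB) // MB)  # 16
```

The result can be passed as max_buffer_size; a fixed 10MB remains the simpler choice when file sizes are unknown.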

What's happening here:

This example combines all three improvements: conversation memory, citation-aware system prompt, and multimodal analysis.

Key components:

Component                             Purpose
-----------------------------------   ----------------------------------------------------
ClaudeSDKClient                       Maintains conversation state across multiple queries
RESEARCH_SYSTEM_PROMPT                Enforces citation formatting and source URLs
allowed_tools=["WebSearch", "Read"]   Enables web search and image/document analysis
max_buffer_size=10MB                  Handles base64-encoded images without overflow

Execution flow:

  1. First query - Analyzes the chart image using the Read tool
  2. First response loop - Collects all messages until the agent completes
  3. Second query - Searches the web to validate/contextualize the chart findings
  4. Context inheritance - The second query remembers the chart analysis from the first

Why ClaudeSDKClient vs query():

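The async with ClaudeSDKClient() context manager keeps one conversation open. Each research_agent.query() call continues that conversation, and receive_response() streams the messages for that turn. The standalone query() function, by contrast, creates an independent, stateless session each time.

View the timeline of both turns: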

visualize_conversation(messages)

Building for Production

Jupyter notebooks are great for learning, but production systems need reusable modules. We've packaged the research agent into research_agent/agent.py with a clean interface:

Core functions:

  • print_activity() - Shows what the agent is doing in real-time (imported from shared utilities)
  • get_activity_text() - Extracts activity text for custom handlers, such as logging or monitoring
  • send_query() - Main entry point for research queries with built-in activity display

Built-in best practices:

The module includes RESEARCH_SYSTEM_PROMPT, which instructs the agent to:

  • Always include source URLs as citations
  • Format citations as markdown links for clean rendering
  • Group all references in a "Sources:" section
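A system prompt asks for this format but does not guarantee it, so production code may want to check the output. Here is a minimal sketch that extracts the markdown links under "Sources:". extract_sources(), the regular expression, and the sample text are assumptions; the pattern does not handle URLs that contain parentheses.

```python
import re

# Assumption: citations look like [Source Title](URL) with an http(s) URL.
LINK_PATTERN = re.compile(r"\[([^\]]+)\]\((https?://[^)\s]+)\)")


def extract_sources(response: str) -> list:
    """Hypothetical helper: (title, url) pairs after the last 'Sources:' marker."""
    _, marker, tail = response.rpartition("Sources:")
    if not marker:  # The section is missing entirely
        return []
    return LINK_PATTERN.findall(tail)


# Made-up response for illustration
sample = """Agents are a growing area.

Sources:
- [Example Report](https://example.com/report)
"""
print(extract_sources(sample))
# [('Example Report', 'https://example.com/report')]
```

An empty list signals that the response should be retried or flagged for review.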

Display control:

The send_query() function has a display_result parameter (default: True):

  • display_result=True - Renders a styled HTML card in Jupyter notebooks
  • display_result=False - Returns only the text result for programmatic use

This agent can now be used in any Python script!
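Top-level await works in notebooks but not in a regular script, so the call needs an event loop. A minimal sketch follows; the send_query() defined here is a hypothetical stub so the example runs offline, and it assumes the real function returns the answer text.

```python
import asyncio


# Hypothetical stub. In a real script, replace it with:
#   from research_agent.agent import send_query
async def send_query(prompt: str, display_result: bool = True) -> str:
    return f"stub answer to: {prompt}"


async def main() -> str:
    # display_result=False skips the notebook HTML card
    return await send_query("What is Anthropic?", display_result=False)


if __name__ == "__main__":
    # asyncio.run() creates the event loop that a notebook would provide
    print(asyncio.run(main()))
```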

For independent questions where conversation context doesn't matter, call send_query() with its default arguments.

The module automatically handles:

  • Activity display during execution
  • Context reset for new conversations
  • Styled HTML rendering of the final response

from research_agent.agent import send_query

# The module handles activity display, context reset, and result visualization internally
result = await send_query("What is the Claude Code SDK? Only do one websearch and be concise")

🤖 Using: WebSearch()
✓ Tool completed
🤖 Thinking...

Next, let's test a multi-turn exchange that reuses the same conversation.

Ask the first question as usual, then pass continue_conversation=True on the follow-up:

result1 = await send_query("What is Anthropic? Only do one websearch and be concise")

🤖 Using: WebSearch()
✓ Tool completed
🤖 Thinking...

# Continue the conversation to dig deeper by setting continue_conversation=True
result2 = await send_query(
    "What are some of their products?",
    continue_conversation=True,
)

🤖 Thinking...

Conclusion

What You Built

In this cookbook, you built three progressively more sophisticated research agents:

  • Stateless research agent - One-line queries for independent research tasks
  • Stateful agent with memory - Multi-turn investigations that build on previous findings
  • Production module - Reusable research functions for integration into applications

Key Takeaways

When to use stateless queries (query()):

  • Independent research questions
  • Parallel processing of unrelated tasks
  • Scenarios requiring fresh context each time

When to use stateful agents (ClaudeSDKClient):

  • Multi-turn investigations building on previous findings
  • Iterative refinement of research
  • Complex analysis requiring sustained context

Research agents excel when information isn't self-contained and the optimal workflow emerges during exploration. Competitive analysis, technical troubleshooting, literature reviews, and investigative journalism all fit this pattern.

Next Steps

This foundation in autonomous research prepares you for enterprise-grade multi-agent systems. In the next notebook, you'll learn to:

  • Orchestrate specialized subagents under a coordinating agent
  • Implement governance through hooks and custom commands
  • Adapt output styles for different stakeholders (executives vs. technical teams)

Next: 01_The_chief_of_staff_agent.ipynb - From single agents to multi-agent orchestration.
