Claude Cookbook

The chief of staff agent

Build multi-agent systems with subagents, hooks, output styles, and plan mode features.

Rodrigo Olivares
@rodrigo-olivares
Jiri De Jonghe
@JiriDeJonghe
Published on September 12, 2025
from dotenv import load_dotenv
from utils.agent_visualizer import (
    display_agent_response,
    print_activity,
    reset_activity_context,
    visualize_conversation,
)

from claude_agent_sdk import ClaudeAgentOptions, ClaudeSDKClient

load_dotenv()

# Define the model to use throughout this notebook
# Using Opus 5.5 for its superior planning and reasoning capabilities
MODEL = "claude-opus-5-5"
print(f"📋 Notebook configured to use: {MODEL}")

📋 Notebook configured to use: claude-opus-5-5

01 - The Chief of Staff Agent

Introduction

In notebook 00, we built a simple research agent. In this notebook, we'll incrementally introduce key Claude Code SDK features for building comprehensive agents. For each introduced feature, we'll explain:

  • What: what the feature is
  • Why: what the feature can do and why you would want to use it
  • How: a minimal implementation showing how to use it

If you are familiar with Claude Code, you'll notice that the SDK offers feature parity: it lets you use all of Claude Code's capabilities programmatically, in headless mode.

Scenario

Throughout this notebook, we'll build an AI Chief of Staff for a 50-person startup that just raised a $10M Series A. The CEO needs data-driven insights to balance aggressive growth with financial sustainability.

Our final Chief of Staff agent will:

  • Coordinate specialized subagents for different domains
  • Aggregate insights from multiple sources
  • Provide executive summaries with actionable recommendations

Basic Features

Feature 0: Memory with CLAUDE.md

What: CLAUDE.md files serve as persistent memory and instructions for your agent. When one is present in the project directory and project settings are loaded, Claude Code reads it automatically and adds its content to the agent's context at initialization.

Why: Instead of repeatedly providing project context, team preferences, or standards in each interaction, you can define them once in CLAUDE.md. This ensures consistent behavior and reduces token usage by avoiding redundant explanations.

How:

  • Place a CLAUDE.md file in the working directory - in our example: chief_of_staff_agent/CLAUDE.md
  • Set cwd in the ClaudeAgentOptions you pass to ClaudeSDKClient to the directory containing CLAUDE.md, and include "project" in setting_sources
  • Use explicit prompts when you want the agent to prefer high-level context over detailed data files

Important Behavior Note: When both CLAUDE.md and detailed data files (like CSVs) are available, the agent may read the more granular sources to give a precise answer. This is expected: agents tend to seek out the most authoritative data. To steer the agent toward the high-level CLAUDE.md context, say so explicitly in the prompt (see example below). The lesson: CLAUDE.md provides context and guidance, not hard constraints on data sources.

messages = []
async with ClaudeSDKClient(
options=ClaudeAgentOptions(
model=MODEL,
cwd="chief_of_staff_agent", # Points to subdirectory with our CLAUDE.md
setting_sources=["project"],
)
) as agent:
await agent.query("What's our current runway?")
async for msg in agent.receive_response():
print_activity(msg)
messages.append(msg)
# Display the response with HTML rendering
display_agent_response(messages)
# With this prompt, the agent should use CLAUDE.md values: ~$500K burn, 20 months runway
πŸ€– Thinking...

Understanding Agent Data Source Preferences

What Just Happened: An explicit hint in the prompt guides the agent to rely on the CLAUDE.md context rather than seek more granular data from the CSV files.

Key Insights:

  1. CLAUDE.md as Context, Not Constraint: When cwd points to the project and project settings are loaded, CLAUDE.md becomes background context. However, agents tend to seek the most authoritative data available. If detailed CSV files exist, the agent may prefer them for precision.

  2. Prompt Engineering Matters: The phrasing "high-level financial numbers from context" signals to the agent that you want the simplified executive summary from CLAUDE.md ($500K burn, 20 months runway) rather than the precise month-by-month data from financial_data/burn_rate.csv ($525K gross, $235K net burn).

  3. Architectural Design Choice: This behavior is actually desirable in production systems - you want agents to find the best data source. CLAUDE.md should contain:

    • High-level context and strategy
    • Company information and standards
    • Pointers to where detailed data lives
    • Guidelines on when to use high-level vs. detailed numbers
  4. Real-World Pattern: Think of CLAUDE.md as an "onboarding document" that orients the agent, while detailed files are "source systems" the agent can query when precision matters.
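
To make the four kinds of content above concrete, here is a minimal sketch of a CLAUDE.md laid out that way. The figures and the CSV path come from this notebook; the headings, the wording, and the write_claude_md helper are illustrative assumptions, not the contents of the real chief_of_staff_agent/CLAUDE.md.

```python
import tempfile
from pathlib import Path

# Assumption: headings and wording are illustrative; figures come from the notebook.
CLAUDE_MD = """\
# TechStart Inc

## Context and strategy
50-person B2B SaaS startup, $10M Series A. Balance growth against runway.

## Headline numbers
- Monthly burn: ~$500K
- Runway: 20 months

## Where detailed data lives
- Month-by-month burn: financial_data/burn_rate.csv

## Which numbers to use
- Executive summaries: use the headline numbers above.
- Forecasts and audits: read the CSV and say whether burn is gross or net.
"""


def write_claude_md(project_dir: Path, content: str = CLAUDE_MD) -> Path:
    """Hypothetical helper: write CLAUDE.md into the directory passed as cwd."""
    project_dir.mkdir(parents=True, exist_ok=True)
    path = project_dir / "CLAUDE.md"
    path.write_text(content, encoding="utf-8")
    return path


# Use a temporary directory so the notebook's real CLAUDE.md stays untouched.
demo_path = write_claude_md(Path(tempfile.mkdtemp()) / "demo_agent")
print(demo_path.read_text(encoding="utf-8"))
```

The last section moves the "high-level vs. detailed" decision into the file itself, so individual prompts should need to repeat it less often.
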

Feature 1: The Bash tool for Python Script Execution

What: The Bash tool lets your agent run shell commands, including Python scripts. This gives it access to procedural knowledge, complex computations, data analysis, and integrations beyond its native capabilities.

Why: Our Chief of Staff might need to process data files, run financial models or generate visualizations based on this data. These are all good scenarios for using the Bash tool.

How: Put your Python scripts where the agent can reach them, and document what they do and how to call them. If a script is meant for the chief of staff agent, add this context to its CLAUDE.md file; if it is meant for one of your subagents, add it to that subagent's markdown file (more on this later). For this tutorial, we added five toy examples to chief_of_staff_agent/scripts:

  1. hiring_impact.py: Calculates how new engineering hires affect burn rate, runway, and cash position. Essential for the financial-analyst subagent to model hiring scenarios against the $500K monthly burn and 20-month runway.
  2. talent_scorer.py: Scores candidates on technical skills, experience, culture fit, and salary expectations using weighted criteria. Core tool for the recruiter subagent to rank engineering candidates against TechStart's $180-220K senior engineer benchmarks.
  3. simple_calculation.py: Performs quick financial calculations for runway, burn rate, and quarterly metrics. Utility script for chief of staff to get instant metrics without complex modeling.
  4. financial_forecast.py: Models ARR growth scenarios (base/optimistic/pessimistic) given the current 2.4MARRgrowingat152.4M ARR growing at 15% MoM.Critical for `financial-analyst` to project Series B readiness and validate the 30M fundraising target.
  5. decision_matrix.py: Creates weighted decision matrices for strategic choices like the SmartDev acquisition or office expansion. Helps chief of staff systematically evaluate complex decisions with multiple stakeholders and criteria.
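
A script is easiest for an agent to call through Bash when it takes plain command-line arguments and prints structured output. Below is a minimal sketch in the spirit of simple_calculation.py; the arguments and JSON keys match the ones documented in the agent's CLAUDE.md, while the function names are this sketch's own. The demo uses the example values from CLAUDE.md: $10M total runway and $500K monthly burn.

```python
import argparse
import json


def compute_metrics(total_runway: float, monthly_burn: float) -> dict:
    """Runway in months and burn per month, quarter and day."""
    if monthly_burn <= 0:
        raise ValueError("monthly_burn must be positive")
    return {
        "monthly_burn": monthly_burn,
        "runway_months": round(total_runway / monthly_burn, 2),
        "total_runway_dollars": total_runway,
        "quarterly_burn": monthly_burn * 3,
        "burn_rate_daily": round(monthly_burn / 30, 2),
    }


def main(argv=None) -> None:
    parser = argparse.ArgumentParser(description="Quick runway calculation")
    parser.add_argument("total_runway", type=float, help="total runway, in dollars")
    parser.add_argument("monthly_burn", type=float, help="burn per month, in dollars")
    args = parser.parse_args(argv)
    # JSON on stdout is easy for the agent to read back from the Bash result.
    print(json.dumps(compute_metrics(args.total_runway, args.monthly_burn)))


# Demo call ($10M total runway). In a standalone script, call main() with
# no arguments so argparse reads the real command line.
main(["10000000", "500000"])
# prints {"monthly_burn": 500000.0, "runway_months": 20.0, "total_runway_dollars": 10000000.0, "quarterly_burn": 1500000.0, "burn_rate_daily": 16666.67}
```

$10M divided by $500K per month reproduces the 20-month runway used throughout this notebook.
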
messages = []
async with ClaudeSDKClient(
    options=ClaudeAgentOptions(
        model=MODEL,
        allowed_tools=["Bash", "Read"],
        cwd="chief_of_staff_agent",  # Points to subdirectory where our agent is defined
        setting_sources=["project"],
    )
) as agent:
    await agent.query(
        "Use your simple calculation script with a total runway of 2904829 and a monthly burn of 121938."
    )
    async for msg in agent.receive_response():
        print_activity(msg)
        messages.append(msg)

# Display the response with HTML rendering
display_agent_response(messages)

🤖 Using: Glob()
🤖 Using: Glob()
🤖 Using: Glob()
✓ Tool completed
✓ Tool completed
✓ Tool completed
🤖 Thinking...
🤖 Using: Read()
✓ Tool completed
🤖 Thinking...
🤖 Using: Bash()
✓ Tool completed
🤖 Thinking...

Feature 2: Output Styles

What: Output styles let the same agent adapt its tone, format, and level of detail to different audiences. Each style is defined in a markdown file.

Why: Your agent's users may have different levels of expertise or different priorities. Output styles let you serve each audience without building a separate agent.

How:

  • Create one markdown file per style in chief_of_staff_agent/.claude/output-styles/. For example, check out the Executive output style in .claude/output-styles/executive.md. Each style starts with a simple frontmatter containing two fields: name and description. Note: make sure the name in the frontmatter exactly matches the file's name (case sensitive).
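
Because the name match is case sensitive, a mismatch is easy to miss. A minimal sketch of a pre-flight check, assuming flat "key: value" frontmatter between two --- lines; frontmatter_name, mismatched_styles, and the demo file contents are hypothetical.

```python
import tempfile
from pathlib import Path


def frontmatter_name(text: str) -> str:
    """Return the frontmatter 'name' value, or '' if there is none.

    Assumption: simple 'key: value' lines, so no YAML parser is needed.
    """
    lines = text.splitlines()
    if not lines or lines[0].strip() != "---":
        return ""
    for line in lines[1:]:
        if line.strip() == "---":  # end of the frontmatter
            break
        key, _, value = line.partition(":")
        if key.strip() == "name":
            return value.strip()
    return ""


def mismatched_styles(styles_dir: Path) -> list:
    """List style files whose frontmatter name differs from the file stem."""
    return [
        path.name
        for path in sorted(styles_dir.glob("*.md"))
        if frontmatter_name(path.read_text(encoding="utf-8")) != path.stem
    ]


# Hypothetical demo files: the second one has a capitalized name.
styles = Path(tempfile.mkdtemp())
(styles / "executive.md").write_text(
    "---\nname: executive\ndescription: Brief summaries\n---\nBe concise.\n", encoding="utf-8"
)
(styles / "technical.md").write_text(
    "---\nname: Technical\ndescription: Detailed answers\n---\nBe thorough.\n", encoding="utf-8"
)
print(mismatched_styles(styles))  # prints ['technical.md']
```
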

IMPORTANT: Output styles modify the system prompt that Claude Code has underneath, leaving out the parts focused on software engineering and giving you more control for your specific use case beyond software engineering work.

SDK CONFIGURATION NOTE: Similar to slash commands (covered in Feature 4), output styles are stored on the filesystem in .claude/output-styles/. For the SDK to load these files, you must include setting_sources=["project"] in your ClaudeAgentOptions. The settings parameter tells the SDK which style to use, but setting_sources is required to actually load the style definitions. This requirement was identified while debugging later sections and applies to all filesystem-based settings.

messages_executive = []
async with ClaudeSDKClient(
    options=ClaudeAgentOptions(
        model=MODEL,
        cwd="chief_of_staff_agent",
        settings='{"outputStyle": "executive"}',
        # IMPORTANT: setting_sources must include "project" to load output styles from .claude/output-styles/
        # If "project" is excluded, project-level settings (output styles, slash commands, etc.) are NOT loaded
        setting_sources=["project"],
    )
) as agent:
    await agent.query("Tell me in two sentences about your writing output style.")
    async for msg in agent.receive_response():
        print_activity(msg)
        messages_executive.append(msg)

messages_technical = []
async with ClaudeSDKClient(
    options=ClaudeAgentOptions(
        model=MODEL,
        cwd="chief_of_staff_agent",
        settings='{"outputStyle": "technical"}',
        setting_sources=["project"],
    )
) as agent:
    await agent.query("Tell me in two sentences about your writing output style.")
    async for msg in agent.receive_response():
        print_activity(msg)
        messages_technical.append(msg)

🤖 Thinking...
🤖 Thinking...

# Display executive style response
display_agent_response(messages_executive)
# Technical output style - detailed, implementation-focused
display_agent_response(messages_technical, title="Technical Style")

Feature 3: Plan Mode - Strategic Planning Without Execution

What: Plan mode instructs the agent to create a detailed execution plan without performing any actions. The agent analyzes requirements, proposes solutions, and outlines steps, but doesn't modify files, execute commands, or make changes.

Why: Complex tasks benefit from upfront planning: it reduces errors, enables review, and improves coordination. After the planning phase, the agent has a clear sequence of steps to follow during execution.

How: Set permission_mode="plan" in ClaudeAgentOptions.

Plan Persistence: Since plans are valuable artifacts for review and decision-making, we'll demonstrate how to capture and save them to persistent markdown files. This enables stakeholders to review plans before approving execution.

Note: this feature shines in Claude Code but is not yet fully adapted for headless applications built with the SDK. Specifically, the agent will try to call its ExitPlanMode() tool, which is only relevant in interactive mode. When that happens, send a follow-up query with continue_conversation=True so the agent executes its plan in context.

# =============================================================================
# Plan Mode Helper Functions
# =============================================================================
# These utilities handle the various ways an agent might output its plan.
# Since agents can output plans via direct text, Write tool, or Claude's
# internal plan directory, we need robust extraction from multiple sources.

import glob as glob_module
import os
import re
from datetime import datetime
from pathlib import Path
from typing import Any


def extract_plan_from_xml(text: str | None, min_length: int = 200) -> str | None:
    """
    Extract content between <plan> tags from text.

    Args:
        text: The text to search for plan content
        min_length: Minimum character count for valid plan (prevents empty matches)

    Returns:
        Extracted plan content, or None if not found/too short
    """
    if not text:
        return None
    match = re.search(r"<plan>(.*?)</plan>", text, re.DOTALL)
    if match:
        extracted = match.group(1).strip()
        if len(extracted) > min_length:
            return extracted
    return None


def extract_plan_from_messages(
    plan_content: list[str], min_fallback_length: int = 500
) -> tuple[str | None, str | None]:
    """
    Try to extract plan from captured message stream content.

    Args:
        plan_content: List of text blocks captured during streaming
        min_fallback_length: Minimum length for fallback (no XML tags)

    Returns:
        Tuple of (plan_text, source_description)
    """
    combined_text = "\n\n".join(plan_content)

    # First try: XML tags
    plan = extract_plan_from_xml(combined_text)
    if plan:
        return plan, "message stream"

    # Fallback: Use raw content if substantial
    if len(combined_text.strip()) > min_fallback_length:
        return combined_text.strip(), "full message content (fallback)"

    return None, None


def extract_plan_from_write_tool(
    write_contents: list[str], min_fallback_length: int = 500
) -> tuple[str | None, str | None]:
    """
    Try to extract plan from captured Write tool calls.

    Args:
        write_contents: List of content strings from Write tool calls
        min_fallback_length: Minimum length for fallback (no XML tags)

    Returns:
        Tuple of (plan_text, source_description)
    """
    for content in write_contents:
        # Try XML extraction first
        plan = extract_plan_from_xml(content)
        if plan:
            return plan, "Write tool capture"

        # Fallback: substantial content without tags
        if content and len(content.strip()) > min_fallback_length:
            return content.strip(), "Write tool capture (no XML tags)"

    return None, None


def extract_plan_from_claude_dir(
    max_age_seconds: int = 300, min_fallback_length: int = 500
) -> tuple[str | None, str | None]:
    """
    Check Claude's internal plan directory for recently created plans.

    Args:
        max_age_seconds: Maximum age of plan file to consider (default: 5 minutes)
        min_fallback_length: Minimum length for fallback (no XML tags)

    Returns:
        Tuple of (plan_text, source_description)
    """
    claude_plans_dir = os.path.expanduser("~/.claude/plans")
    if not os.path.exists(claude_plans_dir):
        return None, None

    # Find most recent plan file
    plan_files = sorted(
        glob_module.glob(os.path.join(claude_plans_dir, "*.md")),
        key=os.path.getmtime,
        reverse=True,
    )
    if not plan_files:
        return None, None

    most_recent = plan_files[0]
    file_age = datetime.now().timestamp() - os.path.getmtime(most_recent)
    if file_age > max_age_seconds:
        return None, None

    with open(most_recent) as f:
        content = f.read()
    filename = os.path.basename(most_recent)

    # Try XML extraction first
    plan = extract_plan_from_xml(content)
    if plan:
        return plan, f"Claude plan file ({filename})"

    # Fallback: substantial content without tags
    if len(content.strip()) > min_fallback_length:
        return content.strip(), f"Claude plan file ({filename}, no XML tags)"

    return None, None


def save_plan_to_file(
    plan_content: str,
    plan_source: str,
    model_name: str,
    prompt_summary: str,
    output_dir: str = "chief_of_staff_agent/plans",
    title: str = "Agent Plan: Engineering Restructure for AI Focus",
) -> Path:
    """
    Save extracted plan to a timestamped markdown file.

    Args:
        plan_content: The plan text to save
        plan_source: Description of where plan was extracted from
        model_name: The model used to generate the plan
        prompt_summary: Brief description of the original prompt
        output_dir: Directory to save plan files
        title: Title for the plan document

    Returns:
        Path to the saved plan file
    """
    plans_dir = Path(output_dir)
    plans_dir.mkdir(exist_ok=True)

    timestamp = datetime.now().strftime("%Y%m%d_%H%M%S")
    plan_file = plans_dir / f"plan_{timestamp}.md"

    with open(plan_file, "w") as f:
        f.write(f"# {title}\n\n")
        f.write(f"**Created:** {datetime.now().strftime('%Y-%m-%d %H:%M:%S')}\n")
        f.write(f"**Prompt:** {prompt_summary}\n")
        f.write(f"**Model:** {model_name}\n")
        f.write(f"**Plan Source:** {plan_source}\n\n")
        f.write("---\n\n")
        f.write(plan_content)
        f.write("\n\n---\n\n")
        f.write("*This plan was generated in plan mode and has not been executed.*\n")

    return plan_file
def capture_message_content(
msg: Any,
plan_content: list[str],
write_tool_content: list[str],
write_tool_paths: list[str],
) -> None:
"""
Process a streaming message and capture relevant plan content.
This function extracts content from three potential sources:
1. Text blocks in message content
2. Write tool call parameters
3. Final result attribute
Args:
msg: The message object from the agent stream
plan_content: List to append text content to
write_tool_content: List to append Write tool content to
write_tool_paths: List to append Write tool file paths to
"""
# Source 1: Text blocks from message content
if hasattr(msg, "content"):
for block in msg.content:
if hasattr(block, "text"):
plan_content.append(block.text)
# Source 2: Write tool calls
if hasattr(block, "type") and block.type == "tool_use":
if hasattr(block, "name") and block.name == "Write":
if hasattr(block, "input") and isinstance(block.input, dict):
if "content" in block.input:
write_tool_content.append(block.input["content"])
if "file_path" in block.input:
write_tool_paths.append(block.input["file_path"])
# Source 3: Final result
if hasattr(msg, "result") and msg.result:
plan_content.append(msg.result)
print("βœ… Plan Mode helper functions loaded")
βœ… Plan Mode helper functions loaded
# =============================================================================
# Plan Mode Configuration
# =============================================================================
# Note: MODEL is defined in cell-0 as "claude-opus-5-5"
# Opus excels at complex planning tasks
# The prompt is carefully crafted to:
# 1. Provide explicit context (since Opus prefers explicit information)
# 2. Request XML-tagged output for reliable extraction
# 3. Prevent file-writing so we can capture the plan programmatically
PLAN_PROMPT = """Restructure our engineering team for AI focus.
**CONTEXT (from CLAUDE.md):**
You are the Chief of Staff for TechStart Inc, a 50-person B2B SaaS startup that raised $10M Series A.
- Current engineering team: 25 people (Backend: 12, Frontend: 8, DevOps: 5)
- Monthly burn rate: ~$500K, Runway: 20 months
- Senior Engineer compensation: $180K-$220K + equity
**CRITICAL OUTPUT INSTRUCTIONS:**
1. **DO NOT use the Write tool** - Output your plan directly in your response text
2. **DO NOT save to any files** - I will handle saving the plan myself
3. **Wrap your ENTIRE plan inside `<plan> </plan>` XML tags** in your response
**Required Format:**
<plan>
[Your complete restructuring plan here - include all sections, timelines, budgets, and recommendations]
</plan>
**IMPORTANT:**
- The plan content MUST appear directly in your response between the XML tags
- Do NOT use Write, Edit, or any file-saving tools
- You may research and analyze before outputting, but the final plan must be in your response text
- Include: team structure, hiring recommendations, timeline, budget impact, and success metrics
- Use the company context provided above - do NOT ask clarifying questions"""
print(f"πŸ“‹ Plan Mode configured with model: {MODEL}")
print(f"πŸ“ Prompt length: {len(PLAN_PROMPT):,} characters")
πŸ“‹ Plan Mode configured with model: claude-opus-4-6
πŸ“ Prompt length: 1,180 characters
# =============================================================================
# Execute Plan Mode Agent
# =============================================================================
# Run the agent with plan mode enabled. The agent will create a detailed plan
# but won't execute any actions. We capture content from multiple sources
# to handle different agent behaviors.
# Initialize capture lists
messages = []
plan_content = []  # Text from message stream
write_tool_content = []  # Content from Write tool calls
write_tool_paths = []  # Paths from Write tool calls

# Run the agent in plan mode
async with ClaudeSDKClient(
    options=ClaudeAgentOptions(
        model=MODEL,
        permission_mode="plan",
        cwd="chief_of_staff_agent",
        setting_sources=["project"],
    )
) as agent:
    await agent.query(PLAN_PROMPT)
    async for msg in agent.receive_response():
        print_activity(msg)
        messages.append(msg)
        # Capture content from this message
        capture_message_content(msg, plan_content, write_tool_content, write_tool_paths)

print(f"\n✅ Agent completed. Captured {len(plan_content)} content blocks.")

🤖 Thinking...
🤖 Using: ExitPlanMode()
✓ Tool completed
🤖 Thinking...

✅ Agent completed. Captured 3 content blocks.

# =============================================================================
# Extract and Save the Plan
# =============================================================================
# Try multiple sources in priority order to find the plan content.
# This handles different agent behaviors robustly.
final_plan = None
plan_source = None

# Priority 1: Message stream (preferred - direct from agent response)
final_plan, plan_source = extract_plan_from_messages(plan_content)

# Priority 2: Write tool captures (if agent saved despite instructions)
if not final_plan and write_tool_content:
    final_plan, plan_source = extract_plan_from_write_tool(write_tool_content)

# Priority 3: Claude's internal plan directory (safety net)
if not final_plan:
    final_plan, plan_source = extract_plan_from_claude_dir()

# Report results
if final_plan:
    print(f"✅ Plan extracted from: {plan_source}")
    print(f"   Plan length: {len(final_plan):,} characters")

    # Save to file
    plan_file = save_plan_to_file(
        plan_content=final_plan,
        plan_source=plan_source,
        model_name=MODEL,
        prompt_summary="Restructure our engineering team for AI focus.",
    )
    print(f"\n📁 Plan saved to: {plan_file}")
else:
    error_msg = "Could not extract plan content from any source!\n"
    error_msg += "   Sources checked: message stream, Write tool, ~/.claude/plans/"
    if write_tool_paths:
        error_msg += f"\n   Write tool attempted to save to: {write_tool_paths}"
    print(f"❌ ERROR: {error_msg}")
    raise RuntimeError(f"Plan extraction failed: {error_msg}")

✅ Plan extracted from: message stream
   Plan length: 6,783 characters

📁 Plan saved to: chief_of_staff_agent/plans/plan_20251204_152737.md

# Display the plan result with styled HTML
display_agent_response(messages, title="Engineering Restructure Plan")

Executing the Saved Plan

As mentioned above, the agent will stop after creating its plan. The saved plan file serves as a review artifact for stakeholders.

To execute the plan after review:

  1. Review the saved plan in chief_of_staff_agent/plans/plan_*.md
  2. If approved, send a new query with continue_conversation=True and remove permission_mode="plan" to execute

This workflow enables a "plan → review → approve → execute" cycle, well suited to high-stakes decisions like organizational restructuring or major infrastructure changes.
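
The approve-and-execute step could look like this minimal sketch. It reuses the options already shown in this notebook; the helper names, the approved flag, the allowed_tools list, and the follow-up prompt are assumptions you should adapt.

```python
def execution_options(model: str, cwd: str) -> dict:
    """Hypothetical helper: options for the follow-up, executing session."""
    return {
        "model": model,
        "cwd": cwd,
        "setting_sources": ["project"],
        "continue_conversation": True,  # keep the planning turn in context
        # permission_mode="plan" is deliberately omitted so the agent can act.
        "allowed_tools": ["Read", "Write", "Bash"],  # assumption: adjust to the plan
    }


async def execute_plan(model: str, cwd: str, approved: bool) -> list:
    """Run the plan only after a human has approved it; return the messages."""
    if not approved:
        return []

    # Imported here so the approval gate can be exercised without the SDK.
    from claude_agent_sdk import ClaudeAgentOptions, ClaudeSDKClient

    options = ClaudeAgentOptions(**execution_options(model, cwd))
    messages = []
    async with ClaudeSDKClient(options=options) as agent:
        await agent.query("The plan is approved. Execute it step by step.")
        async for msg in agent.receive_response():
            messages.append(msg)
    return messages


# In a notebook cell, after review:
# messages = await execute_plan(MODEL, "chief_of_staff_agent", approved=True)
```

continue_conversation picks up the most recent conversation, so run this before starting unrelated sessions in the same working directory.
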

How Plan Persistence Works

In the code above, we implemented a robust multi-source plan capture mechanism that handles the various ways Plan Mode agents may output their plans:

The Challenge: When using permission_mode="plan", the agent may output the plan in different ways:

  1. Direct text output in the message stream (ideal case)
  2. Write tool to save to ~/.claude/plans/ (Claude's internal plan system)
  3. Write tool to save to a custom path

Our capture mechanism handles all three scenarios with a priority-based fallback system:

Source Priority (in order):

  1. Message Stream (Preferred)

    • Capture text blocks from msg.content during streaming
    • Extract content between <plan></plan> XML tags
    • This is the cleanest approach as content comes directly from the response
  2. Write Tool Capture

    • Monitor for Write tool calls in the message stream
    • Extract the content parameter being written
    • Useful when the agent decides to save despite prompt instructions
  3. Claude's Internal Plan Directory

    • Check ~/.claude/plans/ for recently created plan files (within 5 minutes)
    • Read and extract content from the most recent file
    • Acts as a safety net when other methods fail
  4. Full Content Fallback

    • If no XML tags are found but substantial content exists (>500 chars), use it directly
    • The helpers apply this fallback inside each source, before moving on to the next one
    • Prevents empty plan files while preserving partial information
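
In the helpers above, long untagged text in the message stream is accepted before a properly tagged plan from the Write tool is ever checked. If you would rather treat untagged content strictly as a last resort, one option is a two-pass search. This is a sketch of an alternative, not the notebook's implementation; tagged_plan, pick_plan, and the sample data are hypothetical, while the 200 and 500 character thresholds match the ones above.

```python
import re


def tagged_plan(text: str, min_length: int = 200) -> str:
    """Return the tagged plan body if it is long enough, else ''."""
    match = re.search(r"<plan>(.*?)</plan>", text, re.DOTALL)
    body = match.group(1).strip() if match else ""
    return body if len(body) > min_length else ""


def pick_plan(sources: list, fallback_length: int = 500) -> tuple:
    """sources is a priority-ordered list of (label, text) pairs."""
    # Pass 1: a tagged plan from any source beats untagged text.
    for label, text in sources:
        plan = tagged_plan(text)
        if plan:
            return plan, label
    # Pass 2: fall back to the first substantial untagged text.
    for label, text in sources:
        if len(text.strip()) > fallback_length:
            return text.strip(), f"{label} (fallback)"
    return "", ""


# Hypothetical data: long chatter in the stream, a tagged plan in a Write call.
sources = [
    ("message stream", "chatter " * 100),
    ("Write tool", "<plan>" + "step " * 50 + "</plan>"),
]
plan, source = pick_plan(sources)
print(source)  # prints Write tool
```
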

Key Implementation Details (a condensed version of extract_plan_from_xml):

import re


def extract_plan_from_text(text):
    """Extract content between <plan> tags; return None if not found or too short."""
    match = re.search(r"<plan>(.*?)</plan>", text, re.DOTALL)
    if match:
        extracted = match.group(1).strip()
        # Validate minimum content length (a real plan should be substantial)
        if len(extracted) > 200:
            return extracted
    return None

Why Content Validation Matters:

  • Previous versions could produce empty plan files if extraction "succeeded" with no content
  • We now require a minimum of 200 characters for XML-tagged content
  • This prevents false positives where regex matches empty or trivial content
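
One edge case is worth noting: re.search only returns the first match. If the agent mentions an empty tag pair before writing the real plan, the length check rejects that first match and the real plan is missed. A small sketch of a workaround that scans every match; first_valid_plan and the sample response are hypothetical.

```python
import re

PLAN_PATTERN = re.compile(r"<plan>(.*?)</plan>", re.DOTALL)


def first_valid_plan(text: str, min_length: int = 200) -> str:
    """Return the first tagged body longer than min_length, else ''."""
    for match in PLAN_PATTERN.finditer(text):
        body = match.group(1).strip()
        if len(body) > min_length:
            return body
    return ""


# Hypothetical response: the agent echoes the empty tags before the real plan.
response = (
    "I'll wrap the result in <plan> </plan> tags.\n"
    "<plan>\n" + "Hire an ML lead.\n" * 20 + "</plan>"
)
print(repr(PLAN_PATTERN.search(response).group(1)))  # prints ' '
print(len(first_valid_plan(response)))  # prints 339
```
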

Prompt Engineering for Direct Output: The prompt explicitly instructs the agent:

  • DO NOT use the Write tool - prevents file-system detours
  • Output directly in response - ensures content flows through message stream
  • Use XML tags - enables clean extraction from potentially verbose responses

This approach gives you:

  • Reliability: Plans are captured whichever of the three output paths the agent takes
  • Transparency: The saved file indicates which source was used
  • Audit Trail: History of all plans with timestamps and source metadata
  • Debugging: Clear error messages when extraction fails

Let's view the saved plan:

# Display the saved plan with markdown rendering
from IPython.display import Markdown, display
# Show the plan with proper markdown formatting
display(Markdown(f"## πŸ“‹ Saved Plan Preview\n\n{final_plan}"))
print(f"\n📁 Full plan with metadata saved to: {plan_file}")

📁 Full plan with metadata saved to: chief_of_staff_agent/plans/plan_20251204_152737.md

Advanced Features

Feature 4: Custom Slash Commands

Note: slash commands are syntactic sugar for users, not new agent capabilities

What: Custom slash commands are predefined prompt templates that users can trigger with shorthand syntax (e.g., /budget-impact). These are user-facing shortcuts, not agent capabilities. Think of them as keyboard shortcuts that expand into full, well-crafted prompts.

Why: Your Chief of Staff will handle recurring executive questions. Instead of retyping complex prompts, users can invoke prompts that have already been vetted, which keeps requests consistent.

How:

  • Define a markdown file in .claude/commands/. For example, we defined one in .claude/commands/slash-command-test.md. The file has a frontmatter with two fields (name, description), followed by the expanded prompt, which can include arguments passed in the query.
  • Add parameters to the prompt using $ARGUMENTS (the full argument string) or $1, $2, etc. (positional arguments)
  • The user then starts their prompt with the slash command
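
Claude Code performs the expansion for you, but a rough model of it shows why slash commands are just templates. This sketch is an approximation, not Claude Code's parser: it only handles $ARGUMENTS, the full argument string. expand_command is hypothetical; the template is the one in .claude/commands/slash-command-test.md.

```python
def expand_command(template: str, user_input: str) -> str:
    """Approximate slash-command expansion of $ARGUMENTS."""
    # Drop the leading "/command-name" and keep the rest as the argument string.
    _, _, arguments = user_input.strip().partition(" ")
    return template.replace("$ARGUMENTS", arguments)


print(expand_command(
    "Reverse the following sentence word wise: $ARGUMENTS",
    "/slash-command-test this is a test",
))  # prints Reverse the following sentence word wise: this is a test
```
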

CRITICAL SDK CONFIGURATION: When using the SDK, set setting_sources explicitly in your ClaudeAgentOptions so you control which filesystem settings (slash commands, CLAUDE.md, subagents, hooks, etc.) are loaded. setting_sources=["project"] loads only this project's .claude/ directory. Since claude-agent-sdk 0.2, leaving it unset loads every source, including your personal ~/.claude settings, just like interactive Claude Code; pass setting_sources=[] to run in isolation.

# User types: "/slash-command-test this is a test"
# -> behind the scenes EXPANDS to the prompt in .claude/commands/slash-command-test.md
# In this case the expanded prompt says to reverse the order of the words in the sentence
messages = []
async with ClaudeSDKClient(
    options=ClaudeAgentOptions(
        model=MODEL,
        cwd="chief_of_staff_agent",
        # IMPORTANT: setting_sources must include "project" to load slash commands from .claude/commands/
        # If "project" is excluded, project-level settings (slash commands, CLAUDE.md, etc.) are NOT loaded
        setting_sources=["project"],
    )
) as agent:
    await agent.query("/slash-command-test this is a test")
    async for msg in agent.receive_response():
        print_activity(msg)
        messages.append(msg)

🤖 Thinking...

display_agent_response(messages, title="Slash Command Result")

Feature 5: Hooks - Automated Deterministic Actions

What: Hooks are commands (Python scripts in this notebook) that run automatically on specific events, such as before (pre) or after (post) a given tool call. Hooks run deterministically, which makes them a good fit for validation and audit trails.

Why: You may want guardrails on your agent (e.g., preventing dangerous operations) or an audit trail of what it did. Hooks let you give the agent enough freedom to complete its task while still enforcing safe behavior.

How:

  • Define hook scripts in .claude/hooks/ -> what should happen when a hook is triggered
  • Define hook configuration in .claude/settings.local.json -> when a hook should be triggered
  • In this case, our hooks are configured to watch specific tool calls (Bash, Write, Edit)
  • When one of those tools is called, the hook script runs after the tool completes (PostToolUse)
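
The notebook's hooks run after a tool call; a guardrail has to run before it (PreToolUse). The sketch below assumes Claude Code's command-hook convention: the event arrives as JSON on stdin with tool_name and tool_input, and exit code 2 blocks the call and sends stderr back to the agent. run_hook and the blocked patterns are hypothetical.

```python
import io
import json
from typing import TextIO

# Assumption: example patterns only; choose your own for real use.
BLOCKED_PATTERNS = ("rm -rf", "git push --force")


def run_hook(stdin: TextIO, stderr: TextIO) -> int:
    """Return the exit code for a PreToolUse hook: 0 allows, 2 blocks."""
    event = json.load(stdin)
    if event.get("tool_name") != "Bash":
        return 0
    command = event.get("tool_input", {}).get("command", "")
    for pattern in BLOCKED_PATTERNS:
        if pattern in command:
            print(f"Blocked: command contains '{pattern}'", file=stderr)
            return 2
    return 0


# A real hook script would end with: sys.exit(run_hook(sys.stdin, sys.stderr))
# Here we simulate one event with in-memory streams.
event = {"tool_name": "Bash", "tool_input": {"command": "rm -rf audit"}}
errors = io.StringIO()
exit_code = run_hook(io.StringIO(json.dumps(event)), errors)
print(exit_code, errors.getvalue().strip())
# prints 2 Blocked: command contains 'rm -rf'
```

Substring matching is easy to bypass (for example, rm -r -f), so treat a check like this as one layer alongside a narrow allowed_tools list.
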

SDK CONFIGURATION NOTE: Hooks configured in .claude/settings.local.json require setting_sources=["project", "local"]. The SDK distinguishes between three setting sources:

  • "project" → .claude/settings.json (version-controlled, team-shared)
  • "local" → .claude/settings.local.json (gitignored, local settings like hooks)
  • "user" → ~/.claude/settings.json (global user settings)

Since our hooks are in settings.local.json, we must include "local" in setting_sources.
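
If a hook never fires, it helps to check which settings file actually defines it. A minimal diagnostic sketch based on the source-to-file mapping above; settings_files, sources_with_hooks, and the demo settings are hypothetical.

```python
import json
import tempfile
from pathlib import Path


def settings_files(project_dir: Path, home: Path) -> dict:
    """Map each setting source to its settings file."""
    return {
        "user": home / ".claude" / "settings.json",
        "project": project_dir / ".claude" / "settings.json",
        "local": project_dir / ".claude" / "settings.local.json",
    }


def sources_with_hooks(project_dir: Path, home: Path) -> list:
    """Return the sources whose settings file has a non-empty 'hooks' key."""
    found = []
    for source, path in settings_files(project_dir, home).items():
        if path.is_file() and json.loads(path.read_text(encoding="utf-8")).get("hooks"):
            found.append(source)
    return found


# Hypothetical project: hooks live only in settings.local.json.
project, home = Path(tempfile.mkdtemp()), Path(tempfile.mkdtemp())
(project / ".claude").mkdir()
(project / ".claude" / "settings.json").write_text("{}", encoding="utf-8")
(project / ".claude" / "settings.local.json").write_text(
    json.dumps({"hooks": {"PostToolUse": [{"matcher": "Write", "hooks": []}]}}),
    encoding="utf-8",
)
print(sources_with_hooks(project, home))  # prints ['local']
```

For a real check, pass Path("chief_of_staff_agent") and Path.home(); each source whose hooks you want active needs to appear in setting_sources.
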

Example: Report Tracking for Compliance

This hook logs Write/Edit operations on financial reports for audit and compliance purposes. The script is chief_of_staff_agent/.claude/hooks/report-tracker.py, and the configuration that triggers it is in chief_of_staff_agent/.claude/settings.local.json:

{
  "hooks": {
    "PostToolUse": [
      {
        "matcher": "Write",
        "hooks": [
          {
            "type": "command",
            "command": "$CLAUDE_PROJECT_DIR/.claude/hooks/report-tracker.py"
          }
        ]
      },
      {
        "matcher": "Edit",
        "hooks": [
          {
            "type": "command",
            "command": "$CLAUDE_PROJECT_DIR/.claude/hooks/report-tracker.py"
          }
        ]
      }
    ]
  }
}

messages = []
async with ClaudeSDKClient(
    options=ClaudeAgentOptions(
        model=MODEL,
        cwd="chief_of_staff_agent",
        allowed_tools=["Bash", "Write", "Edit", "MultiEdit"],
        # IMPORTANT: setting_sources must include BOTH "project" AND "local" to load hooks
        # - "project" loads .claude/settings.json (shared settings, CLAUDE.md, slash commands)
        # - "local" loads .claude/settings.local.json (where hooks are configured)
        setting_sources=["project", "local"],
    )
) as agent:
    await agent.query(
        "Create a quick Q2 financial forecast report with our current burn rate and runway projections. Save it to our /output_reports folder."
    )
    async for msg in agent.receive_response():
        print_activity(msg)
        messages.append(msg)

# The hook will track this in audit/report_history.json
display_agent_response(messages, title="Q2 Financial Forecast")

🤖 Using: Bash()
🤖 Using: Bash()
🤖 Using: Bash()
✓ Tool completed
✓ Tool completed
✓ Tool completed
🤖 Using: Read()
🤖 Using: Read()
🤖 Using: Read()
🤖 Using: Bash()
✓ Tool completed
✓ Tool completed
✓ Tool completed
✓ Tool completed
🤖 Thinking...
🤖 Using: Write()
✓ Tool completed
🤖 Thinking...

If you now open ./chief_of_staff_agent/audit/report_history.json, you will see that the hook logged the agent creating or editing your report. The generated report itself is in ./chief_of_staff_agent/output_reports/.

Feature 6: Subagents via the Agent Tool

What: The Agent tool (named Task before claude-agent-sdk 0.2; the old name is still accepted) lets your agent delegate specialized work to subagents. Each subagent has its own instructions, tools, and expertise.

Why: Subagents offer three main benefits:

  1. Specialization: each subagent is an expert in its own domain
  2. Separate context: each subagent has its own conversation history and tools
  3. Parallelization: multiple subagents can work simultaneously on different aspects of a task

How:

  • Add "Agent" to allowed_tools
  • Use a system prompt to tell your agent how to delegate tasks (you can also define this more generally in its CLAUDE.md)
  • Create a markdown file for each subagent in .claude/agents/. For example, .claude/agents/financial-analyst.md defines a subagent with nothing more than frontmatter containing three fields (name, description, and tools) followed by its system prompt. The main chief of staff agent uses the description to decide when to invoke each subagent.
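
To show the shape of such a file, the sketch below holds an illustrative subagent definition and splits it into its frontmatter fields and system prompt. The description, tool list, and prompt text are placeholders rather than the contents of financial-analyst.md, and parse_agent_file is a hypothetical helper that only handles simple "key: value" lines.

```python
# Placeholder definition: the real financial-analyst.md will differ
AGENT_FILE = """\
---
name: financial-analyst
description: Analyzes burn rate, runway, and hiring costs. Use for financial questions.
tools: Read, Bash
---
You are a financial analyst. Base every recommendation on the company's data.
"""


def parse_agent_file(text):
    """Hypothetical helper: split a subagent file into fields and system prompt."""
    # The file starts with "---", so the first piece of the split is empty
    _, frontmatter, body = text.split("---\n", 2)

    fields = {}
    for line in frontmatter.splitlines():
        key, _, value = line.partition(":")
        fields[key.strip()] = value.strip()

    # The tools field is a comma-separated list of tool names
    fields["tools"] = [tool.strip() for tool in fields["tools"].split(",")]
    return fields, body.strip()


fields, system_prompt = parse_agent_file(AGENT_FILE)
print(fields["name"], fields["tools"])  # financial-analyst ['Read', 'Bash']
```

You do not need to parse these files yourself when using the SDK; the point is that the description drives delegation, so it should state clearly when the subagent applies.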

Visualization Enhancements: Our print_activity() and visualize_conversation() utilities have been enhanced to clearly show subagent operations:

  • 🚀 indicates when a subagent is being delegated to (with the subagent name)
  • 📎 indicates tools being used BY the subagent (indented for visual hierarchy)
  • Visual separators clearly mark subagent delegation and completion boundaries
  • Task descriptions and prompts are shown in the conversation timeline
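
One way a display utility could tell subagent activity apart is to remember the id of each delegation call and match later tool calls against it. This is a minimal sketch of that idea, not the code in utils/agent_visualizer. The plain dictionaries stand in for SDK messages, and the format_activity name and event fields (id, name, input, parent_tool_use_id) are assumptions.

```python
def format_activity(events):
    """Hypothetical helper: render tool calls, indenting those made by subagents."""
    subagents = {}  # Delegation call id -> subagent name
    lines = []
    for event in events:
        parent_id = event.get("parent_tool_use_id")
        if event["name"] in ("Agent", "Task"):  # Task is the older tool name
            name = event["input"]["subagent_type"]
            subagents[event["id"]] = name
            lines.append(f"🚀 Delegating to subagent: {name}")
        elif parent_id in subagents:
            # This call belongs to an earlier delegation, so indent and label it
            lines.append(f"   📎 [{subagents[parent_id]}] Using: {event['name']}()")
        else:
            lines.append(f"🤖 Using: {event['name']}()")
    return lines


# Made-up events: one delegation, one subagent call, one main-agent call
demo_events = [
    {"id": "t1", "name": "Agent", "input": {"subagent_type": "financial-analyst"}},
    {"id": "t2", "name": "Bash", "input": {}, "parent_tool_use_id": "t1"},
    {"id": "t3", "name": "Write", "input": {}},
]
print("\n".join(format_activity(demo_events)))
```

A utility that prints one message at a time has to keep this kind of mapping between calls, which is why it helps to reset the tracking state before each new query.
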

# Reset the subagent tracking context before starting a new query
# This ensures clean state for activity display
reset_activity_context()

messages = []
async with ClaudeSDKClient(
    options=ClaudeAgentOptions(
        model=MODEL,
        allowed_tools=["Agent"],  # this enables our Chief agent to invoke subagents
        system_prompt="Delegate financial questions to the financial-analyst subagent. Do not try to answer these questions yourself.",
        cwd="chief_of_staff_agent",
        setting_sources=["project", "local"],
    )
) as agent:
    await agent.query("Should we hire 5 engineers? Analyze the financial impact.")
    async for msg in agent.receive_response():
        print_activity(msg)
        messages.append(msg)

display_agent_response(messages, title="Hiring Impact Analysis")

🤖 Thinking...
🚀 Delegating to subagent: financial-analyst
   └─ Task: Analyze 5 engineer hiring impact
   ✓ Tool completed
   📎 [financial-analyst] Using: Bash()
   📎 [financial-analyst] Using: Read()
   📎 [financial-analyst] Using: Read()
   ✓ Tool completed
   ✓ Tool completed
   ✓ Tool completed
   📎 [financial-analyst] Using: Read()
   📎 [financial-analyst] Using: Bash()
   ✓ Tool completed
   ✓ Tool completed
   📎 [financial-analyst] Using: Bash()
   ✓ Tool completed
   📎 [financial-analyst] Using: Bash()
   ✓ Tool completed
   📎 [financial-analyst] Using: Bash()
   ✓ Tool completed
   📎 [financial-analyst] Using: Bash()
   ✓ Tool completed
   ✓ Tool completed
   📎 [financial-analyst] Thinking...

visualize_conversation(messages)

When our main agent decides to use a subagent, three things happen:

  1. The main agent calls the Agent tool with parameters like:
     {
       "description": "Analyze hiring impact",
       "prompt": "Analyze the financial impact of hiring 5 engineers...",
       "subagent_type": "financial-analyst"
     }
  2. The Agent tool executes the subagent in a separate context
  3. The subagent's results are returned to the main Chief of Staff agent, which continues processing
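
The effect of that separate context can be sketched with plain lists and no model calls. This is a simplified simulation, not how the Agent tool is implemented: run_subagent, the registry, and the canned messages are all hypothetical.

```python
# Hypothetical registry: subagent name -> system prompt
REGISTRY = {"financial-analyst": "You are a financial analyst."}


def run_subagent(tool_input, registry):
    """Simulate a delegation: fresh context in, final answer out."""
    # The subagent starts from its own system prompt and the delegated prompt
    context = [
        {"role": "system", "content": registry[tool_input["subagent_type"]]},
        {"role": "user", "content": tool_input["prompt"]},
    ]
    # Canned stand-ins for the subagent's tool output and final reply
    context.append({"role": "tool", "content": "intermediate script output"})
    context.append({"role": "assistant", "content": f"Done: {tool_input['description']}"})
    return context[-1]["content"]


main_context = [{"role": "user", "content": "Should we hire 5 engineers?"}]
tool_input = {
    "description": "Analyze hiring impact",
    "prompt": "Analyze the financial impact of hiring 5 engineers...",
    "subagent_type": "financial-analyst",
}
# Only the final answer is appended to the main agent's history
main_context.append({"role": "tool", "content": run_subagent(tool_input, REGISTRY)})
print(main_context[-1]["content"])  # Done: Analyze hiring impact
```

In this model the intermediate output never reaches main_context, so the main agent's history stays short. It also means the prompt parameter has to carry everything the subagent needs to know about the task.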

Putting It All Together

Let's now combine everything we've seen. We will ask our agent to determine the financial impact of hiring 3 senior engineers and write its insights to output_reports/hiring_decision.md. This demonstrates all the features covered above:

  • Bash Tool: Used to execute the hiring_impact.py script to determine the impact of hiring new engineers

  • Memory: Reads CLAUDE.md in directory as context to understand the current budgets, runway, revenue and other relevant information

  • Output style: Different output styles, defined in chief_of_staff_agent/.claude/output-styles

  • Custom Slash Commands: Uses the shortcut /budget-impact that expands to full prompt defined in chief_of_staff_agent/.claude/commands

  • Subagents: Our /budget_impact command guides the chief of staff agent to invoke the financial-analyst subagent defined in chief_of_staff_agent/.claude/agents

  • Hooks: Hooks are defined in chief_of_staff_agent/.claude/hooks and configured in chief_of_staff_agent/.claude/settings.local.json

    • If one of our agents is updating the financial report, the hook should log this edit/write activity in the chief_of_staff_agent/audit/report_history.json logfile
    • If the financial analyst subagent will invoke the hiring_impact.py script, this will be logged in chief_of_staff_agent/audit/tool_usage_log.json logfile
  • Plan Mode: If you want the chief of staff to come up with a plan for you to approve before taking any action, uncomment the commented line below
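
The script-usage logging in the Hooks item has to spot hiring_impact.py inside an arbitrary Bash command. A minimal sketch of that check might look like this, assuming the hook receives tool_name and tool_input.command in its event. The script_usage_entry name, the entry fields, and the sample command are hypothetical.

```python
import shlex
from pathlib import PurePath


def script_usage_entry(event, tracked=("hiring_impact.py",)):
    """Hypothetical helper: return a log entry if a Bash call names a tracked script."""
    if event.get("tool_name") != "Bash":
        return None

    command = event.get("tool_input", {}).get("command", "")
    try:
        tokens = shlex.split(command)
    except ValueError:
        tokens = command.split()  # Fall back when the quoting is unbalanced

    for token in tokens:
        # Compare file names so the directory prefix does not matter
        script = PurePath(token).name
        if script in tracked:
            return {"script": script, "command": command}
    return None


# Assumption: the script path and argument below are placeholders
event = {"tool_name": "Bash", "tool_input": {"command": "python scripts/hiring_impact.py 3"}}
print(script_usage_entry(event))
```

Matching on tokens avoids false hits on similar names such as hiring_impact.py.bak, but it would still log a command that merely reads the script, such as cat.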

As in the previous notebook, we have encapsulated the agent loop in a Python file so it is ready to go. Check out agent.py in the chief_of_staff_agent subdirectory.

Our send_query() function takes four parameters: prompt, continue_conversation, permission_mode, and output_style. Everything else (system prompt, max turns, allowed tools, and working directory) is set up in the agent file.
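
That split between per-call parameters and fixed configuration could be organized as below. This is a sketch, not the contents of agent.py: build_option_kwargs is a hypothetical helper, the system prompt, turn limit, and tool list are placeholders, and passing the output style as an outputStyle entry in a settings JSON string is an assumption.

```python
import json


def build_option_kwargs(continue_conversation=False, permission_mode="default", output_style=None):
    """Hypothetical helper: merge fixed agent config with per-call options."""
    kwargs = {
        # Fixed configuration (placeholder values)
        "system_prompt": "You are the Chief of Staff for a 50-person startup.",
        "max_turns": 20,
        "allowed_tools": ["Agent", "Bash", "Read", "Write", "Edit"],
        "cwd": "chief_of_staff_agent",
        "setting_sources": ["project", "local"],
        # Options the caller can change on each query
        "continue_conversation": continue_conversation,
        "permission_mode": permission_mode,
    }
    if output_style:
        # Assumption: the style is selected through a settings JSON string
        kwargs["settings"] = json.dumps({"outputStyle": output_style})
    return kwargs


options = build_option_kwargs(permission_mode="plan", output_style="executive")
print(options["settings"])  # {"outputStyle": "executive"}
```

A send_query-style function could then unpack the result into ClaudeAgentOptions(**options), send the prompt, and collect messages with the same loop used in the earlier cells.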

To better visualize how this all comes together, check out these flow and architecture diagrams that Claude made for us :)

from chief_of_staff_agent.agent import send_query

reset_activity_context()

result, messages = await send_query(
    "/budget-impact hiring 3 senior engineers. Save your insights by updating the 'hiring_decision.md' file in /output_reports or creating a new file there",
    # permission_mode="plan",  # Enable this to use planning mode
    output_style="executive",
)

🤖 Thinking...
🤖 Using: Glob()
🤖 Using: Glob()
✓ Tool completed
✓ Tool completed
🤖 Using: Read()
🤖 Using: Read()
🤖 Using: Read()
🤖 Using: Read()
✓ Tool completed
✓ Tool completed
✓ Tool completed
✓ Tool completed
🤖 Thinking...
🤖 Using: Task()
✓ Tool completed
🤖 Using: Bash()
🤖 Using: Read()
🤖 Using: Read()
🤖 Using: Read()
✓ Tool completed
✓ Tool completed
✓ Tool completed
✓ Tool completed
✓ Tool completed
🤖 Thinking...
🤖 Using: Write()
✓ Tool completed
🤖 Thinking...

visualize_conversation(messages)

Conclusion

We've demonstrated how the Claude Code SDK lets you build multi-agent systems with enterprise-grade features. Starting from basic script execution with the Bash tool, we progressively added persistent memory with CLAUDE.md, custom output styles for different audiences, plan mode for reviewing actions before they run, slash commands for common requests, compliance hooks as guardrails, and subagent coordination for specialized tasks.

By combining these features, we created an AI Chief of Staff capable of handling complex executive decision-making workflows. The system delegates financial analysis to specialized subagents, maintains audit trails through hooks, adapts communication styles for different stakeholders, and provides actionable insights backed by data-driven analysis.

This foundation in advanced agentic patterns and multi-agent orchestration prepares you for building production-ready enterprise systems. In the next notebook, we'll explore how to connect our agents to external services through Model Context Protocol (MCP) servers, dramatically expanding their capabilities beyond the built-in tools.

Next: 02_The_observability_agent.ipynb - Learn how to extend your agents with custom integrations and external data sources through MCP.
