Claude Cookbook

The observability agent

Connect agents to external systems via MCP servers for GitHub monitoring and CI workflows.

Rodrigo Olivares
@rodrigo-olivares
Jiri De Jonghe
@JiriDeJonghe
Published on September 12, 2025
import os
import shutil
import subprocess
from typing import Any

from dotenv import load_dotenv
from IPython.display import Markdown, display
from utils.agent_visualizer import (
    display_agent_response,
    print_activity,
    reset_activity_context,
    visualize_conversation,
)

from claude_agent_sdk import ClaudeAgentOptions, ClaudeSDKClient

02 - The Observability Agent

In the previous notebooks we built a basic research agent and a Chief of Staff multi-agent framework. Both are already powerful, but their reach is limited: the research agent can only search the internet, and the Chief of Staff agent can only interact with its own filesystem.

This is a serious constraint: real-world agents often need to interact with databases, APIs, file systems, and other specialized services. MCP (Model Context Protocol) is an open-source standard for AI-tool integrations that gives our agents a uniform way to connect to these external systems. In this notebook, we will explore how to connect MCP servers to our agent.
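
To make the protocol less abstract, here is a minimal sketch of what a single tool call looks like on the wire. MCP messages are JSON-RPC 2.0, and a server launched as a subprocess exchanges them over stdio, one message per line. The SDK handles this framing for us, so the helper encode_tool_call is hypothetical, and the argument names and values passed to git_log are assumptions for illustration.

```python
import json


def encode_tool_call(request_id: int, tool: str, arguments: dict) -> bytes:
    """Hypothetical helper: frame an MCP tools/call request for a stdio server."""
    message = {
        "jsonrpc": "2.0",
        "id": request_id,  # lets the client match the response to this request
        "method": "tools/call",
        "params": {"name": tool, "arguments": arguments},
    }
    # json.dumps escapes newlines inside strings, so the message stays on one line
    return (json.dumps(message) + "\n").encode("utf-8")


# Assumption: these argument names and values are illustrative
frame = encode_tool_call(1, "git_log", {"repo_path": "/path/to/repo", "max_count": 5})
print(frame.decode("utf-8"), end="")
```

Because every server speaks this same message format, switching from one external system to another is mostly a matter of changing which server the agent launches.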

Need more details on MCP? For comprehensive setup instructions, configuration best practices, and troubleshooting tips, see the Claude Code MCP documentation.

Introduction to MCP Servers

1. The Git MCP server

Let's first give our agent the ability to understand and work with Git repositories. The Git MCP server adds 13 Git-specific tools that let the agent examine commit history, check file changes, create branches, and even make commits. This turns it from a passive observer into an active participant in your development workflow. In this example, we'll configure the agent to explore a repository's history using only Git tools. The task is simple, but the same pattern extends to agents that automatically create pull requests, analyze how code evolves, or help manage complex Git workflows across multiple repositories.

# Get the git repository root (mcp_server_git requires a valid git repo path)
# os.getcwd() may return a subdirectory, so we find the actual repo root
git_executable = shutil.which("git")
if git_executable is None:
    raise RuntimeError("Git executable not found in PATH")

git_repo_root = subprocess.run(  # noqa: S603
    [git_executable, "rev-parse", "--show-toplevel"],
    capture_output=True,
    text=True,
    check=True,
).stdout.strip()

# Define our git MCP server (installed via uv sync from pyproject.toml)
git_mcp: dict[str, Any] = {
    "git": {
        "command": "uv",
        "args": ["run", "python", "-m", "mcp_server_git", "--repository", git_repo_root],
    }
}

messages = []
async with ClaudeSDKClient(
    options=ClaudeAgentOptions(
        model="claude-opus-5-5",
        mcp_servers=git_mcp,
        allowed_tools=["mcp__git"],
        # disallowed_tools ensures the agent ONLY uses MCP tools, not Bash with git commands.
        # "Agent" is the subagent tool (named "Task" before claude-agent-sdk 0.2).
        disallowed_tools=["Bash", "Agent", "WebSearch", "WebFetch"],
        permission_mode="acceptEdits",
        setting_sources=[],  # only the MCP servers configured here; no user/project settings
    )
) as agent:
    await agent.query(
        "Explore this repo's git history and provide a brief summary of recent activity."
    )
    async for msg in agent.receive_response():
        print_activity(msg)
        messages.append(msg)

🤖 Using: mcp__git__git_log()
🤖 Using: mcp__git__git_status()
🤖 Using: mcp__git__git_branch()
✓ Tool completed
✓ Tool completed
✓ Tool completed
🤖 Thinking...
🤖 Using: mcp__git__git_log()
🤖 Using: mcp__git__git_status()
🤖 Using: mcp__git__git_branch()
✓ Tool completed
✓ Tool completed
✓ Tool completed
🤖 Thinking...
display(Markdown(f"\nResult:\n{messages[-1].result}"))
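
Note that allowed_tools=["mcp__git"] names the whole server, which also covers the tools that commit or create branches. The toy model below is a simplified sketch of how the two lists appear to interact, assuming that deny rules win and that a server-level rule covers every tool prefixed with mcp__<server>__. It is not the SDK's actual permission logic: matches and classify are hypothetical helpers, and the write-tool names are assumptions to check against your server's tool list.

```python
def matches(tool: str, rule: str) -> bool:
    """Hypothetical helper: a rule names one tool exactly or a whole MCP server."""
    return tool == rule or (rule.startswith("mcp__") and tool.startswith(rule + "__"))


def classify(tool: str, allowed: list, disallowed: list) -> str:
    """Hypothetical, simplified model of allowed_tools vs. disallowed_tools."""
    # Assumption: a deny rule takes precedence over an allow rule
    if any(matches(tool, rule) for rule in disallowed):
        return "blocked"
    if any(matches(tool, rule) for rule in allowed):
        return "auto-approved"
    return "needs permission"


# Assumption: names of the Git tools that modify the repository
git_write_tools = [
    f"mcp__git__{name}"
    for name in ("git_add", "git_commit", "git_reset", "git_create_branch", "git_checkout")
]

allowed = ["mcp__git"]
disallowed = ["Bash", "Agent", "WebSearch", "WebFetch"]

print(classify("mcp__git__git_commit", allowed, disallowed))  # auto-approved
print(classify("mcp__git__git_commit", allowed, disallowed + git_write_tools))  # blocked
print(classify("mcp__git__git_log", allowed, disallowed + git_write_tools))  # auto-approved
```

For a history-only task like this one, appending the write tools to disallowed_tools is one way to keep the agent from changing the repository.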

2. The GitHub MCP server

Now let's level up from local Git operations to full GitHub platform integration. The official GitHub MCP server offers over 100 tools that span GitHub's ecosystem, from managing issues and pull requests to monitoring CI/CD workflows and analyzing code security alerts. It works with both public and private repositories, so your agent can automate GitHub workflows that would otherwise take several manual steps.

Step 1: Set up your GitHub Token

You need a GitHub Personal Access Token. Create one in your GitHub account settings and add it to the .env file as GITHUB_TOKEN="<token>"

Note: When creating your token, select a "Fine-grained" token with the default options (i.e., public repos, no account permissions). That is the easiest way to get this demo working.
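
A missing token can be hard to diagnose once the agent is running, so it may help to check for it up front. This is a minimal sketch; require_env is a hypothetical helper, and treating the literal <token> placeholder as unset is our own assumption.

```python
import os
from collections.abc import Mapping


def require_env(name: str, env: Mapping[str, str] = os.environ) -> str:
    """Hypothetical helper: return a non-empty variable or fail with a clear message."""
    value = env.get(name, "").strip()
    # Assumption: an unreplaced "<token>" placeholder counts as missing
    if not value or value == "<token>":
        raise RuntimeError(f"{name} is not set; add it to your .env file")
    return value


# A plain dict stands in for os.environ so the example runs without a real token
token = require_env("GITHUB_TOKEN", {"GITHUB_TOKEN": "example-token"})
```

In the notebook, call require_env("GITHUB_TOKEN") after load_dotenv(override=True) so that values from .env are visible.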

This example also needs Docker running on your machine, because we run the GitHub MCP server in a container for security and isolation.

Docker Quick Setup:

  • Install Docker Desktop from docker.com
  • Ensure Docker is running (you'll see the Docker icon in your system tray)
  • Verify with docker --version in your terminal
  • Troubleshooting: If Docker won't start, check that virtualization is enabled in your BIOS. For detailed setup instructions, see the Docker documentation
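
The docker --version command only confirms that the CLI is installed, not that the daemon is up. The checks above can be sketched in Python with docker info, which needs to reach the daemon. The helper docker_ready and its 15-second timeout are assumptions for illustration.

```python
import shutil
import subprocess


def docker_ready(executable: str = "docker", timeout: float = 15.0) -> bool:
    """Hypothetical helper: True if the CLI exists and `info` exits successfully."""
    path = shutil.which(executable)
    if path is None:
        return False  # the CLI is not installed or not on PATH
    try:
        # Assumption: 15 seconds is enough for a running daemon to respond
        proc = subprocess.run([path, "info"], capture_output=True, timeout=timeout)
    except subprocess.TimeoutExpired:
        return False
    return proc.returncode == 0  # non-zero when the daemon cannot be reached


print("Docker ready:", docker_ready())
```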

Step 2: Define the MCP server and start the agent loop!

# Define our GitHub MCP server
load_dotenv(override=True)
github_mcp: dict[str, Any] = {
    "github": {
        "command": "docker",
        "args": [
            "run",
            "-i",
            "--rm",
            "-e",
            "GITHUB_PERSONAL_ACCESS_TOKEN",
            "ghcr.io/github/github-mcp-server",
        ],
        "env": {"GITHUB_PERSONAL_ACCESS_TOKEN": os.environ.get("GITHUB_TOKEN")},
    }
}

# Run our agent
messages = []
async with ClaudeSDKClient(
    options=ClaudeAgentOptions(
        model="claude-opus-5-5",
        mcp_servers=github_mcp,
        allowed_tools=["mcp__github"],
        # disallowed_tools ensures the agent ONLY uses MCP tools, not Bash with gh CLI
        disallowed_tools=["Bash", "Agent", "WebSearch", "WebFetch"],
        permission_mode="acceptEdits",
        setting_sources=[],
    )
) as agent:
    await agent.query(
        "Search for the anthropics/claude-agent-sdk-python repository and give me a few key facts about it."
    )
    async for msg in agent.receive_response():
        print_activity(msg)
        messages.append(msg)

🤖 Using: mcp__github__search_repositories()
✓ Tool completed
🤖 Thinking...
display(Markdown(f"\nResult:\n{messages[-1].result}"))
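
Reading messages[-1].result assumes the run finished and that the last message carries the answer. If a run can be interrupted, a more defensive lookup might look like the sketch below. The helper final_result is hypothetical, and SimpleNamespace objects stand in for real SDK messages.

```python
from types import SimpleNamespace
from typing import Any, Optional


def final_result(messages: list) -> Optional[Any]:
    """Hypothetical helper: return the most recent non-None `result`, if any."""
    for msg in reversed(messages):
        result = getattr(msg, "result", None)  # intermediate messages may lack the attribute
        if result is not None:
            return result
    return None


# Stand-ins for SDK messages (assumption: only the final message has `result`)
finished = [SimpleNamespace(content=[]), SimpleNamespace(result="Key facts")]
interrupted = [SimpleNamespace(content=[])]

print(final_result(finished))  # Key facts
print(final_result(interrupted))  # None
```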

Real use case: An observability agent

With this simple setup, we already have the first piece of a self-healing software system: an agent that diagnoses CI health and recommends what to fix. Here we keep it to a read-only analysis.

load_dotenv(override=True)
prompt = """Analyze the CI health for facebook/react repository.
Examine the most recent runs of the 'CI' workflow and provide:
1. Current status and what triggered the run (push, PR, schedule, etc.)
2. If failing: identify the specific failing jobs/tests and assess severity
3. If passing: note any concerning patterns (long duration, flaky history)
4. Recommended actions with priority (critical/high/medium/low)
Provide a concise operational summary suitable for an on-call engineer.
Do not create issues or PRs - this is a read-only analysis."""

github_mcp: dict[str, Any] = {
    "github": {
        "command": "docker",
        "args": [
            "run",
            "-i",
            "--rm",
            "-e",
            "GITHUB_PERSONAL_ACCESS_TOKEN",
            "ghcr.io/github/github-mcp-server",
        ],
        "env": {"GITHUB_PERSONAL_ACCESS_TOKEN": os.environ.get("GITHUB_TOKEN")},
    }
}

messages = []
async with ClaudeSDKClient(
    options=ClaudeAgentOptions(
        model="claude-opus-5-5",
        mcp_servers=github_mcp,
        allowed_tools=["mcp__github"],
        # IMPORTANT: disallowed_tools is required to actually RESTRICT tool usage.
        # Without this, allowed_tools only controls permission prompting, not availability.
        # The agent would still have access to Bash (and could use `gh` CLI instead of MCP).
        disallowed_tools=["Bash", "Agent", "WebSearch", "WebFetch"],
        permission_mode="acceptEdits",
        setting_sources=[],
    )
) as agent:
    await agent.query(prompt)
    async for msg in agent.receive_response():
        print_activity(msg)
        messages.append(msg)

🤖 Using: mcp__github__get_file_contents()
🤖 Using: mcp__github__list_commits()
✓ Tool completed
✓ Tool completed
🤖 Thinking...
🤖 Using: mcp__github__get_file_contents()
🤖 Using: mcp__github__get_file_contents()
🤖 Using: mcp__github__list_pull_requests()
✓ Tool completed
✓ Tool completed
✓ Tool completed
🤖 Thinking...
🤖 Using: mcp__github__get_commit()
🤖 Using: mcp__github__get_commit()
🤖 Using: mcp__github__get_commit()
🤖 Using: mcp__github__pull_request_read()
🤖 Using: mcp__github__pull_request_read()
🤖 Using: mcp__github__pull_request_read()
✓ Tool completed
✓ Tool completed
✓ Tool completed
✓ Tool completed
✓ Tool completed
✓ Tool completed
🤖 Thinking...
🤖 Using: mcp__github__pull_request_read()
🤖 Using: mcp__github__pull_request_read()
🤖 Using: mcp__github__pull_request_read()
🤖 Using: mcp__github__pull_request_read()
🤖 Using: mcp__github__pull_request_read()
✓ Tool completed
✓ Tool completed
✓ Tool completed
✓ Tool completed
✓ Tool completed
🤖 Thinking...
🤖 Using: mcp__github__search_issues()
🤖 Using: mcp__github__search_issues()
✓ Tool completed
✓ Tool completed
🤖 Thinking...
display(Markdown(f"\nResult:\n{messages[-1].result}"))
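
Since we collected every message, we can also audit which tools the agent called and confirm that it stayed within the GitHub server. This is a minimal sketch: count_tool_calls is a hypothetical helper, it assumes tool-use blocks expose a name attribute inside a message's content list, and SimpleNamespace objects stand in for real SDK messages.

```python
from collections import Counter
from types import SimpleNamespace


def count_tool_calls(messages: list) -> Counter:
    """Hypothetical helper: count tool invocations by tool name."""
    counts = Counter()
    for msg in messages:
        content = getattr(msg, "content", None)
        if not isinstance(content, list):
            continue  # skip messages without content blocks
        for block in content:
            # Assumption: only tool-use blocks have a `name` attribute
            name = getattr(block, "name", None)
            if name is not None:
                counts[name] += 1
    return counts


sample = [
    SimpleNamespace(content=[SimpleNamespace(name="mcp__github__get_commit")] * 3),
    SimpleNamespace(content=[SimpleNamespace(text="Thinking...")]),
    SimpleNamespace(content=[SimpleNamespace(name="mcp__github__search_issues")]),
    SimpleNamespace(result="summary"),
]

counts = count_tool_calls(sample)
# Any name outside the GitHub namespace means the restriction did not hold
unexpected = [name for name in counts if not name.startswith("mcp__github__")]
print(counts["mcp__github__get_commit"], unexpected)  # 3 []
```
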
reset_activity_context()
visualize_conversation(messages)
reset_activity_context()
display_agent_response(messages)
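
In this run the agent relied on commit, pull request, file, and issue tools, and the prompt asked for a read-only analysis. One option is to move both concerns into the server configuration. The sketch below assumes your version of the GitHub MCP server honors the GITHUB_TOOLSETS and GITHUB_READ_ONLY environment variables and offers a toolset named actions; check its README before relying on them. The helper build_github_mcp is hypothetical.

```python
from typing import Any


def build_github_mcp(token: str, toolsets: list, read_only: bool = True) -> dict[str, Any]:
    """Hypothetical helper: build the server config with toolset and read-only settings."""
    env = {
        "GITHUB_PERSONAL_ACCESS_TOKEN": token,
        # Assumption: the server reads a comma-separated toolset list from this variable
        "GITHUB_TOOLSETS": ",".join(toolsets),
    }
    if read_only:
        # Assumption: the server exposes only read tools when this is set
        env["GITHUB_READ_ONLY"] = "1"

    args = ["run", "-i", "--rm"]
    for name in env:
        # `-e NAME` without a value forwards the variable, keeping the token off the command line
        args += ["-e", name]
    args.append("ghcr.io/github/github-mcp-server")

    return {"github": {"command": "docker", "args": args, "env": env}}


config = build_github_mcp("example-token", ["repos", "pull_requests", "issues", "actions"])
```

Under these assumptions, passing config as mcp_servers would let the agent inspect workflow runs directly, and the server itself would expose only read tools.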

Observability Agent as Module

The observability_agent/agent.py module wraps the observability pattern into a reusable send_query function. Internally, it uses the shared visualization utilities from utils.agent_visualizer:

  • reset_activity_context(): Called automatically at the start of each query
  • print_activity(): Provides real-time feedback during execution
  • display_agent_response(): Renders the final result (controlled by display_result parameter)

This means you can use the module with minimal code:

# Import the reusable helper from the module
from observability_agent.agent import send_query

# The module handles activity display, context reset, and result visualization internally
result = await send_query(
    "Check the CI status for the last 2 runs in anthropics/claude-agent-sdk-python. Just do 3 tool calls, be efficient."
)

🤖 Using: mcp__github__list_commits()
✓ Tool completed
🤖 Using: mcp__github__get_commit()
🤖 Using: mcp__github__get_commit()
✓ Tool completed
✓ Tool completed
🤖 Thinking...

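The order in which the three utilities run can be sketched as follows. This is not the module's actual code: run_query and fake_stream are hypothetical, and the utilities are passed in as callbacks so the example runs without the SDK.

```python
import asyncio
from types import SimpleNamespace


async def run_query(stream, reset, on_message, render, display_result=True):
    """Hypothetical wrapper: reset, report each message, then optionally render."""
    reset()  # plays the role of reset_activity_context()
    messages = []
    async for msg in stream:
        on_message(msg)  # plays the role of print_activity()
        messages.append(msg)
    if display_result:
        render(messages)  # plays the role of display_agent_response()
    # Assumption: the final message carries the answer in `result`
    return getattr(messages[-1], "result", None) if messages else None


async def fake_stream():
    """Hypothetical stand-in for agent.receive_response()."""
    yield SimpleNamespace(content=[])
    yield SimpleNamespace(result="done")


events = []
# Inside a notebook, use `await run_query(...)` instead of asyncio.run(...)
answer = asyncio.run(
    run_query(
        fake_stream(),
        reset=lambda: events.append("reset"),
        on_message=lambda msg: events.append("activity"),
        render=lambda msgs: events.append("render"),
    )
)
print(events)  # ['reset', 'activity', 'activity', 'render']
```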

For multi-turn conversations, pass continue_conversation=True so a follow-up query builds on the previous one:

# Example 2: Multi-turn conversation for deeper monitoring
result1 = await send_query("What's the current CI status for facebook/react?")
🤖 Using: mcp__github__list_pull_requests()
🤖 Using: mcp__github__list_commits()
✓ Tool completed
✓ Tool completed
🤖 Thinking...
🤖 Using: mcp__github__pull_request_read()
🤖 Using: mcp__github__pull_request_read()
🤖 Using: mcp__github__pull_request_read()
🤖 Using: mcp__github__get_commit()
✓ Tool completed
✓ Tool completed
✓ Tool completed
✓ Tool completed
🤖 Thinking...

# Continue the conversation to dig deeper
result2 = await send_query(
    "Are there any flaky tests in the recent failures? You can only make one tool call.",
    continue_conversation=True,
)

🤖 Using: mcp__github__search_issues()
✓ Tool completed
🤖 Thinking...

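The same idea generalizes to a scripted triage thread: start fresh with the first question and continue the conversation for the rest. In this minimal sketch, ask_in_sequence and fake_send are hypothetical, and we assume send_query accepts continue_conversation=False to start a new conversation.

```python
import asyncio


async def ask_in_sequence(send, questions: list) -> list:
    """Hypothetical helper: ask questions in order within one conversation."""
    answers = []
    for index, question in enumerate(questions):
        # Assumption: False starts a new conversation; True continues the previous one
        answers.append(await send(question, continue_conversation=index > 0))
    return answers


async def fake_send(question: str, continue_conversation: bool = False) -> tuple:
    """Hypothetical stand-in for send_query that echoes its inputs."""
    return question, continue_conversation


questions = [
    "What's the current CI status for facebook/react?",
    "Are there any flaky tests in the recent failures?",
]
# Inside a notebook, use `await ask_in_sequence(send_query, questions)` instead
answers = asyncio.run(ask_in_sequence(fake_send, questions))
print([continued for _, continued in answers])  # [False, True]
```

The questions run sequentially rather than concurrently because each follow-up depends on the context built by the previous turn.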

Conclusion

We've demonstrated how the Claude Code SDK enables seamless integration with external systems through the Model Context Protocol (MCP). Starting with local Git operations through the Git MCP server, we progressively expanded to full GitHub platform integration with access to over 100 GitHub-specific tools. This transformed our agent from a local assistant into a powerful observability system capable of monitoring workflows, analyzing CI/CD failures, and providing actionable insights for production systems.

The resulting autonomous agent monitors GitHub Actions workflows, distinguishes real failures from security restrictions, and provides detailed analysis of test failures. It shows how agents can take an active part in your DevOps workflow, moving from passive monitoring to intelligent incident response.

This concludes, for now, our journey through the Claude Code SDK tutorial series. We've progressed from simple research agents to sophisticated multi-agent orchestration, and finally to external system integration through MCP. Together, these patterns provide the foundation for building production-ready agentic systems that can handle real-world complexity while maintaining governance, compliance, and observability.

What You've Learned Across All Notebooks

From Notebook 00 (Research Agent)

  • Core SDK fundamentals with query() and ClaudeSDKClient
  • Basic tool usage with WebSearch and Read
  • Simple agent loops and conversation management

From Notebook 01 (Chief of Staff)

  • Advanced features: memory, output styles, planning mode
  • Multi-agent coordination through subagents
  • Governance through hooks and custom commands
  • Enterprise-ready agent architectures

From Notebook 02 (Observability Agent)

  • External system integration via MCP servers
  • Real-time monitoring and incident response
  • Production workflow automation
  • Scalable agent deployment patterns

The complete implementations of all three agents are available in their respective directories (research_agent/, chief_of_staff_agent/, observability_agent/) and can serve as starting points for integrating agents into your production systems.
