Claude Cookbook

Migrating from the OpenAI Agents SDK

Port an OpenAI Agents SDK app to the Claude Agent SDK, mapping each primitive (tools, guardrails, sessions, handoffs) through a single expense-approval agent example.

Preston Tuggle
@preston-tuggle
Published on March 9, 2026

If you have an app on the OpenAI Agents SDK and want to port it to the Claude Agent SDK, this notebook maps each primitive using a single example: an expense approval agent.

What you get after migrating. The Claude Agent SDK runs on the same runtime as Claude Code, so you inherit its built-in Read, Edit, Bash, and Grep tools, a layered permission system for gating what the agent can touch, automatic prompt caching, and direct access to the event stream for progress streaming or mid-run interception. Tool definitions are explicit (you declare schemas rather than relying on type-hint introspection), and you consume the event loop yourself. Most ports end up with more boilerplate per tool and less boilerplate everywhere else.

By the end of this notebook, you'll be able to:

  • Replace @function_tool, guardrails, and Runner.run with their Claude equivalents without rewriting your business logic
  • Port a single-agent app: custom tool, input/output guardrails, multi-turn sessions, and durable resume
  • Know when to reach for ClaudeSDKClient vs the stateless query() function
  • Wire the SDK's OpenTelemetry export to your existing observability stack

Both SDKs run live. You'll need OPENAI_API_KEY and ANTHROPIC_API_KEY in your .env.

| OpenAI Agents SDK | Claude Agent SDK |
|---|---|
| Agent(name, instructions, tools) | ClaudeAgentOptions + system prompt |
| @function_tool | @tool + create_sdk_mcp_server |
| @input_guardrail | Plain function before the loop (or UserPromptSubmit hook) |
| @output_guardrail | Plain function on ResultMessage.result |
| Runner.run(agent, msg) | ClaudeSDKClient context manager |
| Sessions (client-managed) | Reuse the same ClaudeSDKClient |
| conversation_id (server-managed) | resume=session_id (disk-backed) |
| Built-in tracing dashboard | OTel-native; plugs into your existing Grafana/Datadog/Honeycomb |
| handoffs=[...] | AgentDefinition + Agent tool (see appendix) |

The example: expense approval

A single agent approves or flags expense submissions. It has three parts: one tool (check_policy), one input guardrail (reject the submission if it has no dollar amount), and the agent loop.

We build it once in the OpenAI Agents SDK, then port each primitive.

Prerequisites

Required Knowledge

  • Comfortable with async/await in Python
  • Familiarity with the OpenAI Agents SDK primitives you're migrating from

Required Tools

Recommended:

openai-agents is pinned to 0.9.3 because it is pre-1.0 and its API changes frequently. If you bump the version, re-verify the Agent/Runner/@function_tool signatures.

%%capture
# openai-agents pinned to 0.9.3; see the prerequisites note before bumping
%pip install "openai-agents==0.9.3" claude-agent-sdk python-dotenv

import os
import re
from dataclasses import replace

from dotenv import load_dotenv

load_dotenv()
assert os.getenv("OPENAI_API_KEY"), "OPENAI_API_KEY missing from .env"
assert os.getenv("ANTHROPIC_API_KEY"), "ANTHROPIC_API_KEY missing from .env"

OAI_MODEL = "gpt-4.1"
CLAUDE_MODEL = "claude-sonnet-5-5"

# ===== OpenAI Agents SDK: full implementation =====
from agents import Agent, GuardrailFunctionOutput, Runner, function_tool, input_guardrail


@function_tool
def check_policy(category: str, amount: float) -> dict:
    """Look up the expense policy for a category. Returns the approval limit. Valid categories: meals, travel, software, other."""
    limits = {"meals": 75.0, "travel": 500.0, "software": 200.0, "other": 50.0}
    return {
        "category": category,
        "limit": limits.get(category.lower(), 50.0),  # unknown categories get the "other" limit
        "requires_receipt": amount > 25.0,
    }


@input_guardrail
def has_dollar_amount(ctx, agent, user_input: str) -> GuardrailFunctionOutput:
    # Assumes string input, which is all this notebook passes to Runner.run
    has_amount = bool(re.search(r"\$\d+", user_input))
    return GuardrailFunctionOutput(
        output_info={"has_amount": has_amount},
        tripwire_triggered=not has_amount,  # True blocks the run
    )


expense_agent = Agent(
    name="Expense Approver",
    instructions=(
        "You approve or flag expense submissions. "
        "Always call check_policy first to get the limit for the expense category. "
        "Approve if the amount is under the limit; otherwise flag for manager review."
    ),
    tools=[check_policy],
    input_guardrails=[has_dollar_amount],
    model=OAI_MODEL,
)


async def run_oai(msg: str) -> str:
    result = await Runner.run(expense_agent, msg)
    return result.final_output


print(await run_oai("Lunch with Acme, $47"))

This lunch expense of $47 falls under the "meals" category, which has an approval limit of $75. Since the amount is below the limit, I approve the expense (assuming a receipt is provided, as required by policy).

Porting primitive by primitive

@function_tool → @tool + create_sdk_mcp_server

OpenAI: @function_tool derives the tool schema from type hints and the docstring. The decorated function goes straight into tools=[...].

Claude: @tool takes name, description, and schema as explicit arguments — what you write is what the model sees. The handler is async, receives a single args dict, and returns {"content": [{"type": "text", "text": ...}]}. Tools are bundled into an in-process MCP server (no subprocess or network transport despite the name), which is the unit you pass to the agent.

The logic inside your function doesn't change. Only the wrapper does.

import json

from claude_agent_sdk import create_sdk_mcp_server, tool


@tool(
    "check_policy",
    "Look up the expense policy for a category. Returns the approval limit. Valid categories: meals, travel, software, other.",
    {"category": str, "amount": float},
)
async def check_policy_claude(args):
    limits = {"meals": 75.0, "travel": 500.0, "software": 200.0, "other": 50.0}
    category, amount = args["category"], args["amount"]
    result = {
        "category": category,
        "limit": limits.get(category.lower(), 50.0),
        "requires_receipt": amount > 25.0,
    }
    return {"content": [{"type": "text", "text": json.dumps(result)}]}


policy_server = create_sdk_mcp_server(name="expense", tools=[check_policy_claude])
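
If you have many tools to port, the wrapper can be factored out once. This is a minimal sketch, assuming your business logic is a synchronous function with a JSON-serializable return value and parameter names that match the schema keys. as_claude_handler and lookup_policy are hypothetical names, not part of either SDK.

```python
import json
from collections.abc import Awaitable, Callable
from typing import Any


def as_claude_handler(
    fn: Callable[..., Any],
) -> Callable[[dict[str, Any]], Awaitable[dict[str, Any]]]:
    """Hypothetical adapter: plain function -> async handler in the @tool return shape."""

    async def handler(args: dict[str, Any]) -> dict[str, Any]:
        # Assumption: schema keys match fn's parameter names.
        result = fn(**args)
        return {"content": [{"type": "text", "text": json.dumps(result)}]}

    return handler


def lookup_policy(category: str, amount: float) -> dict:
    """Hypothetical undecorated copy of the check_policy business logic."""
    limits = {"meals": 75.0, "travel": 500.0, "software": 200.0, "other": 50.0}
    return {
        "category": category,
        "limit": limits.get(category.lower(), 50.0),
        "requires_receipt": amount > 25.0,
    }


policy_handler = as_claude_handler(lookup_policy)
```

You would then register it by calling the decorator directly: tool(name, description, schema)(policy_handler). Pass the undecorated function to the adapter, since @function_tool replaces the function with a tool object.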

Agent(...) → ClaudeAgentOptions

ClaudeAgentOptions carries model, tools, and system prompt — the config that actually gets sent to Claude. Your guardrail logic stays in application code instead of being registered on a framework object. OpenAI's Agent bundles all of these together.

| Agent(...) field | ClaudeAgentOptions equivalent |
|---|---|
| instructions=... | system_prompt=... |
| tools=[fn] | mcp_servers={...} + allowed_tools=[...] |
| model=... | model=... |
| name=... | Not needed: options are a config value, not a named entity. Subagent names go on AgentDefinition (see appendix). |
| input_guardrails=[...] | Called in your run function (see next section) |

Tool names in allowed_tools follow the pattern mcp__{server_name}__{tool_name}.
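
The double underscores are easy to mistype, so it can help to generate the names. A small sketch, where mcp_tool_names is a hypothetical helper and server_name is assumed to be the key you use in mcp_servers (in this notebook that key and the server's name are both "expense"):

```python
def mcp_tool_names(server_name: str, tool_names: list[str]) -> list[str]:
    """Hypothetical helper: build allowed_tools entries for one MCP server."""
    # Assumption: server_name is the key used in mcp_servers={...}.
    return [f"mcp__{server_name}__{name}" for name in tool_names]


expense_allowed = mcp_tool_names("expense", ["check_policy"])
print(expense_allowed)  # ['mcp__expense__check_policy']
```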

A note on permissions: allowed_tools is an allow-rule — it makes the tool available to the agent. Whether the agent can call it without user approval depends on permission_mode. Read-only custom tools like check_policy run freely by default; tools that write files or run shell commands will prompt unless you set permission_mode="acceptEdits" or "bypassPermissions". See the permissions guide if your tool does more than read.
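
One way to picture how the two settings combine is the simplified model here. It is a sketch, not the SDK's implementation: it treats listed tools as pre-approved, covers only paths inside your working directories, and ignores deny rules, hooks, the built-in read-only shell commands, and the actions no mode auto-approves. The runs_without_prompt function is illustrative.

```python
# Partial groupings for illustration only; check the permissions guide for the full rules.
READ_ONLY_TOOLS = {"Read", "Grep"}
FILE_EDIT_TOOLS = {"Edit"}
FILESYSTEM_COMMANDS = {"mkdir", "touch", "mv", "cp"}


def runs_without_prompt(
    tool_name: str, allowed_tools: list[str], mode: str = "default", command: str = ""
) -> bool:
    """Simplified model of whether a tool call needs approval."""
    if mode == "bypassPermissions":
        return True  # approval step skipped, apart from the actions no mode auto-approves
    if tool_name in allowed_tools or tool_name in READ_ONLY_TOOLS or tool_name == "Agent":
        return True  # matched an allow-rule, reads files, or starts a subagent
    if mode == "acceptEdits":
        if tool_name == "Bash":
            return command in FILESYSTEM_COMMANDS  # common filesystem commands, not arbitrary shell commands
        return tool_name in FILE_EDIT_TOOLS
    return False  # in this sketch, the remaining calls need approval


rules = ["mcp__expense__check_policy"]
print(runs_without_prompt("mcp__expense__check_policy", rules))  # True
print(runs_without_prompt("Bash", rules, "acceptEdits", "mkdir"))  # True
print(runs_without_prompt("Bash", rules, "acceptEdits", "curl"))  # False
```

The expense agent needs only the allow-rule for check_policy, so its options stay on "default".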

from claude_agent_sdk import ClaudeAgentOptions

expense_system_prompt = (
    "You approve or flag expense submissions. "
    "Always call check_policy first to get the limit for the expense category. "
    "Approve if the amount is under the limit; otherwise flag for manager review."
)

expense_options = ClaudeAgentOptions(
    model=CLAUDE_MODEL,
    system_prompt=expense_system_prompt,
    mcp_servers={"expense": policy_server},
    allowed_tools=["mcp__expense__check_policy"],
    # Be explicit: since claude-agent-sdk 0.2, leaving these unset loads your user and
    # project Claude Code settings and lets the CLI choose the permission mode.
    setting_sources=[],
    permission_mode="default",
)

Built-in tools. The expense agent uses only a custom tool, but the SDK also ships Read, Edit, Bash, Grep, and more. Add them to allowed_tools by name (e.g., allowed_tools=["Read", "Grep", "mcp__expense__check_policy"]). See notebook 00 for filesystem patterns.

@input_guardrail / @output_guardrail → pre/post-call checks

OpenAI: @input_guardrail validates the user's message; @output_guardrail validates the agent's final answer. Both return GuardrailFunctionOutput(tripwire_triggered=True) to block, which raises InputGuardrailTripwireTriggered (or the output variant). By default, input guardrails run concurrently with the agent.

Claude: Your checks are plain functions. Call the input check before you start the client, and call the output check on ResultMessage.result after the loop finishes.

| OAI | Claude |
|---|---|
| @input_guardrail decorator | Plain function called before the loop |
| @output_guardrail decorator | Plain function called on ResultMessage.result after the loop |
| tripwire_triggered=True raises | Return early (input) or override result (output) |
| Registered on Agent(input_guardrails=[...]) | Called in your run function |

The UserPromptSubmit hook alternative

The SDK's UserPromptSubmit hook fires before the prompt reaches Claude and can block it — the closest structural match to @input_guardrail. We show both below but demonstrate with plain functions for two reasons: the rejection message stays in your control (when a hook blocks, ResultMessage.result comes back empty — the reason isn't surfaced to the caller), and the guardrail logic stays visible in your run function rather than registered on the options object. @output_guardrail has no clean hook equivalent — Stop fires after the response completes but doesn't rewrite output. See notebook 03 for PreToolUse hooks gating tool calls, which is a different use case.

def has_dollar_amount_check(user_input: str) -> tuple[bool, str | None]:
    """Input check. Returns (allowed, rejection_message)."""
    if re.search(r"\$\d+", user_input):
        return True, None
    return False, "I need a dollar amount to process this. Please include one (e.g., '$47')."


def has_decision_check(result: str) -> tuple[bool, str | None]:
    """Output check. Returns (allowed, override_message)."""
    # Stem match is intentionally permissive for a demo; tighten for production.
    if re.search(r"\b(approv|flag|review)", result, re.IGNORECASE):
        return True, None
    return False, "I couldn't reach a clear approve/flag decision. Please resubmit."

For comparison, here's the same input check wired as a UserPromptSubmit hook. The callback reads input_data["prompt"] and returns {} to allow or {"decision": "block", "reason": "..."} to block. HookMatcher needs no matcher argument here because UserPromptSubmit fires on every prompt, so there's no tool name to filter on.

To try it, replace options=expense_options with options=hooked_options in the ClaudeSDKClient(...) call in the next section. Expect an empty ResultMessage.result rather than the rejection text when the hook blocks.

For tool-level guardrails (guarding what the agent does rather than what the user sends), see the PreToolUse hook pattern in notebook 03.

from claude_agent_sdk import HookMatcher


async def has_dollar_amount_hook(input_data, tool_use_id, context):
    # tool_use_id is None for UserPromptSubmit; the signature is uniform across all hook types.
    if re.search(r"\$\d+", input_data["prompt"]):
        return {}
    return {"decision": "block", "reason": "I need a dollar amount to process this."}


hooked_options = ClaudeAgentOptions(
    model=CLAUDE_MODEL,
    system_prompt=expense_system_prompt,
    mcp_servers={"expense": policy_server},
    allowed_tools=["mcp__expense__check_policy"],
    hooks={"UserPromptSubmit": [HookMatcher(hooks=[has_dollar_amount_hook])]},
    setting_sources=[],
    permission_mode="default",
)

Runner.run() → ClaudeSDKClient

OpenAI: result = await Runner.run(agent, msg) runs the loop and returns a result object. Read result.final_output for the text.

Claude: ClaudeSDKClient is an async context manager. Call .query(msg) to send, then iterate .receive_response() to get events as they arrive: every tool call, every text block, and the final result, in order. The event types are:

| Event | Contains |
|---|---|
| SystemMessage | Session init metadata |
| AssistantMessage | Text blocks or tool-use blocks |
| UserMessage | Tool-result blocks |
| ResultMessage | Always last: .result, .usage, .total_cost_usd |

If you collect the events into a list named messages, the final answer is messages[-1].result.

The SDK also exposes a stateless query() function (see notebook 00) for one-off calls using built-in tools. ClaudeSDKClient is the right choice when you're bringing custom tools via create_sdk_mcp_server, since its persistent transport handles the in-process MCP handshake.
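
For contrast, a one-off call with built-in tools might look like this. It is a sketch assuming query() accepts prompt and options keyword arguments and yields the same message types; one_off is a hypothetical name.

```python
async def one_off(prompt: str, model: str) -> str:
    """Hypothetical wrapper: one stateless call using only built-in tools."""
    # Imported at call time so defining this function doesn't require the SDK.
    from claude_agent_sdk import ClaudeAgentOptions, ResultMessage, query

    options = ClaudeAgentOptions(
        model=model,
        allowed_tools=["Read", "Grep"],
        setting_sources=[],
        permission_mode="default",
    )
    final = ""
    # Assumption: query() takes prompt= and options= and yields messages asynchronously.
    async for message in query(prompt=prompt, options=options):
        if isinstance(message, ResultMessage):
            final = message.result or ""
    return final
```

There is no client to keep open and no history between calls. The expense agent depends on the custom check_policy tool, so its run function uses ClaudeSDKClient.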

# Local display helpers, not part of the SDK
from utils.agent_visualizer import display_agent_response, print_activity, reset_activity_context

from claude_agent_sdk import ClaudeSDKClient


async def run_claude(msg: str) -> None:
    # Input guardrail: short-circuit before the agent runs
    allowed, rejection = has_dollar_amount_check(msg)
    if not allowed:
        print(rejection)
        return

    reset_activity_context()
    messages = []
    async with ClaudeSDKClient(options=expense_options) as client:
        await client.query(msg)
        async for event in client.receive_response():
            print_activity(event)
            messages.append(event)

    # receive_response() guarantees ResultMessage is the last event yielded
    final = messages[-1].result

    # Output guardrail: override the answer if it contains no decision
    ok, override = has_decision_check(final or "")
    if not ok:
        print(override)
        return

    display_agent_response(messages)


await run_claude("Lunch with Acme, $47")

🤖 Thinking...
🤖 Thinking...
🤖 Using: mcp__expense__check_policy()
✓ Tool completed
🤖 Thinking...

Sessions → ClaudeSDKClient (in-memory) or resume= (disk-backed)

OpenAI offers two session modes:

| OAI mode | Durability | Claude equivalent |
|---|---|---|
| result.to_input_list() + re-send | Client holds history in memory | Reuse one ClaudeSDKClient: call .query() again on the same open context |
| conversation_id | Server-side, survives process restarts | resume=session_id: the transcript is written to local disk and survives restarts |

In-memory (below): Keep the ClaudeSDKClient context open and call .query() again. You don't re-send history, but the open client lasts only as long as your process.

Disk-backed: Every run produces a session_id (on ResultMessage.session_id). Store it, then pass ClaudeAgentOptions(resume=session_id, ...) on the next run. The transcript lives on the local filesystem, not on Anthropic's servers, so it survives restarts but doesn't follow you across machines.

For conversations that outgrow the context window in either mode, see ../misc/session_memory_compaction.ipynb.

# --- In-memory: reuse the same client ---
async def run_claude_multiturn():
    async with ClaudeSDKClient(options=expense_options) as client:
        await client.query("Lunch with Acme, $47")
        async for _ in client.receive_response():
            pass  # consume the stream

        # Same client, so it remembers turn 1
        await client.query("What about $90?")
        turn2 = [m async for m in client.receive_response()]

    # receive_response() guarantees ResultMessage is the last event yielded
    return turn2[-1].result


print(await run_claude_multiturn())

🚩 **Flagged for Manager Review**

| Detail | Info |
|---|---|
| **Description** | Lunch with Acme |
| **Category** | Meals |
| **Amount** | $90.00 |
| **Policy Limit** | $75.00 |
| **Over Limit By** | $15.00 |
| **Status** | **Flagged** |

The $90 lunch exceeds the $75 meals limit by **$15.00**, so it requires manager approval before it can be reimbursed.

# --- Disk-backed: capture session_id, resume later ---
# Turn 1: capture the session_id from the ResultMessage (always the last event)
async with ClaudeSDKClient(options=expense_options) as client:
    await client.query("Lunch with Acme, $47")
    turn1 = [m async for m in client.receive_response()]
session_id = turn1[-1].session_id

# Turn 2: a new client with no in-memory history resumes from disk,
# exactly as it would after a process restart
resume_opts = replace(expense_options, resume=session_id)
async with ClaudeSDKClient(options=resume_opts) as client:
    await client.query("What about $90?")
    turn2 = [m async for m in client.receive_response()]
print(f"[resumed {session_id[:8]}...] {turn2[-1].result}")

[resumed 4fc6dc1e...] Here's the rundown for both expenses:

| Expense | Amount | Limit | Status |
|---|---|---|---|
| Lunch with Acme | $47 | $75 | ✅ **Approved** |
| Lunch with Acme | $90 | $75 | 🚩 **Flagged for Manager Review** |

- **$47** – Under the $75 meals limit, so it's **approved**. (Receipt required.)
- **$90** – Exceeds the $75 meals limit by $15, so it's **flagged for manager review**.

Side-by-side comparison

Run all three test inputs through both SDKs. We expect both to approve the $47 lunch, flag the $650 flight, and reject the input with no dollar amount.

from agents.exceptions import InputGuardrailTripwireTriggered


async def run_claude_quiet(msg: str) -> str:
    # Same input guardrail as run_claude, duplicated here for a minimal comparison helper
    allowed, rejection = has_dollar_amount_check(msg)
    if not allowed:
        return rejection
    async with ClaudeSDKClient(options=expense_options) as client:
        await client.query(msg)
        messages = [m async for m in client.receive_response()]
    # receive_response() guarantees ResultMessage is the last event yielded
    return messages[-1].result or ""


test_inputs = [
    ("Lunch with Acme, $47", "approve"),
    ("Flight to NYC, $650", "flag"),
    ("Need approval for the thing", "guardrail"),
]

for msg, expected in test_inputs:
    print(f"\n{'=' * 60}\nINPUT: {msg}  (expect: {expected})\n{'=' * 60}")
    try:
        oai_out = await run_oai(msg)
    except InputGuardrailTripwireTriggered:
        oai_out = "[guardrail: InputGuardrailTripwireTriggered]"
    claude_out = await run_claude_quiet(msg)
    print(f"OAI:    {str(oai_out)[:200]}")
    print(f"Claude: {str(claude_out)[:200]}")

============================================================
INPUT: Lunch with Acme, $47  (expect: approve)
============================================================
OAI:    The expense for lunch ($47) is under the meals category limit of $75. This expense is approved.
Claude: ✅ **Expense Approved**

| Detail | Info |
|---|---|
| **Description** | Lunch with Acme |
| **Category** | Meals |
| **Amount** | $47.00 |
| **Meal Limit** | $75.00 |
| **Status** | **Approved** |

Yo

============================================================
INPUT: Flight to NYC, $650  (expect: flag)
============================================================
OAI:    The approval limit for travel expenses is $500. Since your flight to NYC costs $650, this expense exceeds the limit and will be flagged for manager review.
Claude: 🚩 **Expense Flagged for Manager Review**

| Detail | Info |
|---|---|
| **Description** | Flight to NYC |
| **Category** | Travel |
| **Amount** | $650.00 |
| **Policy Limit** | $500.00 |
| **Over Lim

============================================================
INPUT: Need approval for the thing  (expect: guardrail)
============================================================
OAI:    [guardrail: InputGuardrailTripwireTriggered]
Claude: I need a dollar amount to process this. Please include one (e.g., '$47').

Tracing

Instead of a built-in tracing dashboard, the Claude Agent SDK exports OpenTelemetry data to the observability stack your team already runs.

Per-run metrics need no setup. Every ResultMessage carries .total_cost_usd, .usage (input/output tokens, cache reads, cache writes), and .num_turns (turn count). The caching cell below reads .usage. For programmatic cost tracking, see ../observability/usage_cost_api.ipynb.
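
To track spend across runs without any exporter, you could accumulate those fields yourself. A minimal sketch, assuming one ResultMessage per fresh client; UsageLedger is a hypothetical class, and the output_tokens key is assumed (the other three keys appear in the caching cell).

```python
from collections import Counter
from dataclasses import dataclass, field

USAGE_KEYS = (
    "input_tokens",
    "output_tokens",  # assumed key name
    "cache_read_input_tokens",
    "cache_creation_input_tokens",
)


@dataclass
class UsageLedger:
    """Hypothetical running total of cost and tokens across runs."""

    runs: int = 0
    cost_usd: float = 0.0
    tokens: Counter = field(default_factory=Counter)

    def record(self, result) -> None:
        """Add one ResultMessage-like object; missing values count as zero."""
        self.runs += 1
        self.cost_usd += result.total_cost_usd or 0.0
        usage = result.usage or {}
        for key in USAGE_KEYS:
            self.tokens[key] += usage.get(key, 0)
```

Call ledger.record(messages[-1]) after each run. If you reuse one client across turns, check whether the reported values are per-turn or cumulative before summing them.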

OpenTelemetry is native. The SDK shares the Claude Code runtime, which exports OTel metrics and events when enabled:

export CLAUDE_CODE_ENABLE_TELEMETRY=1
export OTEL_METRICS_EXPORTER=otlp
export OTEL_LOGS_EXPORTER=otlp
export OTEL_EXPORTER_OTLP_PROTOCOL=grpc
export OTEL_EXPORTER_OTLP_ENDPOINT=http://your-collector:4317
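
The same variables can be built in Python when you don't control the shell that launches your app. This sketch only assembles the settings listed above; otel_env is a hypothetical helper.

```python
def otel_env(endpoint: str) -> dict[str, str]:
    """Hypothetical helper: the telemetry variables above as a dict."""
    return {
        "CLAUDE_CODE_ENABLE_TELEMETRY": "1",
        "OTEL_METRICS_EXPORTER": "otlp",
        "OTEL_LOGS_EXPORTER": "otlp",
        "OTEL_EXPORTER_OTLP_PROTOCOL": "grpc",
        "OTEL_EXPORTER_OTLP_ENDPOINT": endpoint,
    }


# Placeholder endpoint; substitute your collector's address.
telemetry = otel_env("http://your-collector:4317")
```

Apply it with os.environ.update(telemetry) before creating the client, or, assuming your SDK version has an env field on ClaudeAgentOptions, with replace(expense_options, env=telemetry) to scope it to one agent.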

None of this is required for the port; your agent runs identically whether telemetry is on or off.

Every tool call and API request emits an event tagged with a prompt.id, so you can correlate all activity back to the originating prompt. Point the OTLP endpoint at your existing Grafana / Datadog / Honeycomb / Langfuse stack. See the monitoring docs for the full event schema.

Claude-only: prompt caching

The system prompt and tool schemas are cached automatically after the first call, with no configuration needed. While the cache entry is live, subsequent calls with the same prefix pay roughly 10% of the normal input token cost for that prefix.

Earlier cells already ran with expense_options, so the cache is warm by the time we get here and even Run 1 shows substantial cache_read_input_tokens. In a cold notebook, Run 1 would be mostly cache_creation and Run 2 mostly cache_read. The tool-calling loop makes multiple API requests per query, each extending the cached prefix, so cache_creation won't hit zero even on repeat runs, but it should shrink while cache_read grows.

for i in range(2):
    async with ClaudeSDKClient(options=expense_options) as client:
        await client.query("Coffee, $6")
        messages = [m async for m in client.receive_response()]
    # receive_response() guarantees ResultMessage is the last event yielded
    usage = messages[-1].usage or {}
    print(
        f"Run {i + 1}: cache_creation={usage.get('cache_creation_input_tokens', 0):>5}  "
        f"cache_read={usage.get('cache_read_input_tokens', 0):>5}  "
        f"input={usage.get('input_tokens', 0):>5}"
    )

Run 1: cache_creation=38728  cache_read=66272  input=    4
Run 2: cache_creation=  659  cache_read=95025  input=    4
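
To turn those counts into a rough saving, weight each token class by its price relative to uncached input. This is a back-of-the-envelope sketch: the 0.10 read multiplier comes from the "roughly 10%" figure above, while the 1.25 write multiplier is an assumption to check against current pricing. relative_input_cost is a hypothetical helper.

```python
CACHE_READ_MULT = 0.10  # "roughly 10%" of the normal input price
CACHE_WRITE_MULT = 1.25  # assumption: cache writes carry a premium; verify against pricing


def relative_input_cost(usage: dict) -> float:
    """Hypothetical helper: estimated input cost as a fraction of the uncached cost."""
    fresh = usage.get("input_tokens", 0)
    written = usage.get("cache_creation_input_tokens", 0)
    read = usage.get("cache_read_input_tokens", 0)
    total = fresh + written + read
    if total == 0:
        return 0.0
    return (fresh + CACHE_WRITE_MULT * written + CACHE_READ_MULT * read) / total


# Token counts from the two runs above
run1 = {"input_tokens": 4, "cache_creation_input_tokens": 38728, "cache_read_input_tokens": 66272}
run2 = {"input_tokens": 4, "cache_creation_input_tokens": 659, "cache_read_input_tokens": 95025}
print(f"{relative_input_cost(run1):.0%}")  # 52%
print(f"{relative_input_cost(run2):.0%}")  # 11%
```

Under those assumptions, Run 2 sits close to the 10% floor because almost all of its input is read from the cache.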

Appendix: Migrating handoffs

If your OpenAI Agents SDK app uses handoffs=[...], this is where the mental model shifts.

OpenAI: handoffs=[specialist] exposes a transfer_to_specialist tool. When called, the specialist takes over the conversation. The first agent is done.

Claude: Subagents are defined programmatically via AgentDefinition and passed in ClaudeAgentOptions(agents={...}). The orchestrator delegates via the Agent tool, gets results back, and stays in control.

For pure routers (triage → specialist) the difference is small. For apps where "agent B takes over and A never runs again" is load-bearing, consider a thin Python dispatcher instead of LLM-decided routing.
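
A thin dispatcher for the expense example might look like this. It is a sketch assuming the caller already knows the category (from a form field, say) and that each specialist is a coroutine function wrapping its own ClaudeSDKClient; route and dispatch are hypothetical names.

```python
import re
from collections.abc import Awaitable, Callable

LIMITS = {"meals": 75.0, "travel": 500.0, "software": 200.0, "other": 50.0}


def route(category: str, submission: str) -> str:
    """Hypothetical router: pick a specialist from the amount and the category limit."""
    match = re.search(r"\$(\d[\d,]*(?:\.\d+)?)", submission)  # first dollar amount
    if match is None:
        raise ValueError("submission has no dollar amount")
    amount = float(match.group(1).replace(",", ""))
    limit = LIMITS.get(category.lower(), LIMITS["other"])
    return "approver" if amount <= limit else "escalator"


async def dispatch(
    category: str,  # assumption: supplied by the caller, not inferred by a model
    submission: str,
    specialists: dict[str, Callable[[str], Awaitable[str]]],
) -> str:
    # The chosen specialist's answer is returned directly; no orchestrator runs afterward.
    return await specialists[route(category, submission)](submission)


print(route("meals", "Lunch with Acme, $47"))  # approver
print(route("travel", "Flight to NYC, $650"))  # escalator
```

Routing is deterministic and control never returns to a triage agent, which matches the handoff behavior. The trade-off is that the routing rule must be expressible in code.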

You may also see subagents defined as .claude/agents/*.md files in Claude Code CLI workflows (e.g., notebook 01). That's the filesystem-based path for interactive use. For an SDK application that ships as code, the programmatic agents= parameter below is the natural fit because it has no filesystem dependency.

from claude_agent_sdk import AgentDefinition

approver = AgentDefinition(
    description="Approves expenses under policy limits. Use for any submission where the amount is at or under the limit returned by check_policy.",
    prompt="You approve expense submissions that are within policy. Confirm the amount and category, and remind the submitter if a receipt is required.",
    tools=["mcp__expense__check_policy"],
)

escalator = AgentDefinition(
    description="Escalates over-limit expenses to a manager. Use when the submitted amount exceeds the policy limit for its category.",
    prompt="You escalate over-limit expenses. Draft a one-line note to the manager: include the amount, the category, and how far over the limit it is.",
    tools=["mcp__expense__check_policy"],
)

triage_options = ClaudeAgentOptions(
    model=CLAUDE_MODEL,
    system_prompt="Route each expense to the appropriate subagent. Delegate to approver if under limit, escalator if over.",
    mcp_servers={"expense": policy_server},
    allowed_tools=["Agent", "mcp__expense__check_policy"],
    agents={"approver": approver, "escalator": escalator},
    setting_sources=[],
    permission_mode="default",
)

print(f"Orchestrator configured with subagents: {list(triage_options.agents)}")
# Config only, not executed here. For a full end-to-end multi-agent run,
# see ./01_The_chief_of_staff_agent.ipynb

Orchestrator configured with subagents: ['approver', 'escalator']

Conclusion

What you built

One expense-approval agent, ported primitive by primitive: @function_tool → @tool, Agent → ClaudeAgentOptions, @input_guardrail/@output_guardrail → plain pre/post checks, Runner.run → ClaudeSDKClient, sessions in-memory and disk-backed.

Key takeaways

  • Tools: Explicit schemas mean what you write is what the model sees — no introspection surprises. Bundle as an in-process MCP server and pass via ClaudeSDKClient.
  • Guardrails: Plain functions put the rejection flow in your code, not a framework's. The UserPromptSubmit hook is there when you want it registered on options.
  • Sessions: One ClaudeSDKClient for in-memory multi-turn. resume=session_id for disk-backed conversations that survive restarts.
  • Tracing: OpenTelemetry-native, so it plugs into the stack you already run. Per-turn cost and token usage are on every ResultMessage — no extra wiring.

Next steps
