Claude Cookbook

Building a session browser

List, read, rename, tag, and fork Agent SDK sessions on disk to build a conversation history sidebar without writing a transcript parser.

Qing Wang
@qing-ant
Published on March 30, 2026

Building a Session Browser

When you ship an agent as a product (a desktop app, an IDE extension, an internal chatbot), the first thing users ask for is the sidebar. They want to see the conversation from last Tuesday, jump back into it, and maybe branch off in a new direction without losing the original. The agent loop is half the product; the other half is session management.

The Claude Agent SDK writes every conversation to a JSONL transcript on disk. It also ships a set of functions that read those transcripts back and organize them, so you can build that sidebar without writing a file parser or walking ~/.claude/projects/ by hand.

By the end of this cookbook, you'll be able to:

  • List and render past sessions for a project, with pagination and metadata like branch, title, and last-modified time
  • Read a stored session's messages back into your UI without spawning the agent
  • Rename, tag, and filter sessions so users can organize their history
  • Fork a session at any point and resume the fork as a live query() call

This is the pattern behind the session sidebar in Claude Code Desktop and the VS Code extension. The same primitives work for any UI you want to put on top of the Agent SDK.

Prerequisites

Before following this guide, ensure you have:

Required Knowledge

  • Python fundamentals, including async/await
  • Basic familiarity with the Agent SDK's query() function (see Notebook 00 for an introduction)

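Required Tools

  • Python, in a Jupyter-style environment (the cells use %pip and top-level await)
  • An Anthropic API key, stored in a .env file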

Setup

Install the required dependencies. Session management functions landed in claude-agent-sdk v0.1.51.

%%capture
%pip install -U "claude-agent-sdk>=0.1.51" python-dotenv pandas

Load your API key from .env and configure the model. We use Haiku here because the demo sessions are short and we want them cheap and fast; in a real product you'd pick whatever model fits your agent.

import os
from pathlib import Path

from dotenv import load_dotenv

load_dotenv()

MODEL = "claude-haiku-5-5"

# All demo sessions live under this project directory. Using a dedicated
# cwd keeps the demo isolated from your real Claude Code sessions.
# Note: this path resolves relative to the kernel's working directory
# (claude_agent_sdk/ when launched per the README).
DEMO_DIR = str(Path("session_browser_demo").resolve())
os.makedirs(DEMO_DIR, exist_ok=True)
print(f"Demo project dir: {DEMO_DIR}")

Demo project dir: /path/to/claude-cookbooks/claude_agent_sdk/session_browser_demo

Part 1: Create some sessions to manage

Session management functions read transcripts that query() (or the Claude Code CLI) has already written. To have something to browse, we first run three short conversations and capture their session IDs.

The cwd option tells the SDK which project directory this conversation belongs to. Transcripts are filed under ~/.claude/projects/<encoded-cwd>/<session-id>.jsonl, so every call with the same cwd ends up in the same bucket. That bucket is what list_sessions(directory=...) reads later.

We disable tools and cap each run at one turn to keep token usage minimal.

from claude_agent_sdk import ClaudeAgentOptions, ResultMessage, query
async def run_one_turn(prompt: str) -> str:
"""Run a single-turn conversation and return its session_id."""
opts = ClaudeAgentOptions(
model=MODEL,
cwd=DEMO_DIR,
max_turns=1,
allowed_tools=[], # text-only, no tool loop
setting_sources=[], # self-contained: don't load user/project settings
permission_mode="default",
)
session_id = None
async for msg in query(prompt=prompt, options=opts):
if isinstance(msg, ResultMessage):
session_id = msg.session_id
preview = (msg.result or "")[:80]
print(f"[{session_id[:8]}] {preview}...")
if session_id is None:
raise RuntimeError("No ResultMessage received; check API key and SDK version.")
return session_id

Three prompts, three sessions. In a real product these would be whatever your users asked the agent.

prompts = [
    "Give me three name ideas for a CLI tool that manages git worktrees.",
    "Explain the difference between a mutex and a semaphore in one paragraph.",
    "Write a haiku about merge conflicts.",
]

demo_session_ids = []
for p in prompts:
    sid = await run_one_turn(p)
    demo_session_ids.append(sid)

print(f"\nCreated {len(demo_session_ids)} sessions.")

[54b0d2d8] Here are three name ideas for a git worktree management CLI tool:

1. **Roots** ...

[9bc70b72] A **mutex** (mutual exclusion lock) is a synchronization primitive that allows o...

[7146a49b] Merge conflicts arise
Both versions now fight for truth
Rebase fixes all...

Created 3 sessions.

Part 2: List and inspect sessions

Build the session list

list_sessions() scans the project's transcript directory and returns metadata for each session, most recently modified first. It reads only file stats plus the head and tail of each transcript, so it stays fast even when the directory has hundreds of files. It spawns no subprocess and makes no API call.

Each SDKSessionInfo carries what you need to render a row in a picker: a display summary, last-modified timestamp, git branch, working directory, and any custom title or tag you've set.

from datetime import datetime

import pandas as pd
from claude_agent_sdk import SDKSessionInfo, list_sessions

sessions = list_sessions(directory=DEMO_DIR)

# Render as a table. In a real UI this would be your sidebar component.
rows = []
for s in sessions:
    rows.append(
        {
            "id": s.session_id[:8],
            "summary": (s.summary[:50] + "...") if len(s.summary) > 50 else s.summary,
            "modified": datetime.fromtimestamp(s.last_modified / 1000).strftime("%H:%M:%S"),
            "branch": s.git_branch or "-",
            "tag": s.tag or "-",
        }
    )
pd.DataFrame(rows)

         id                                            summary  modified branch tag
0  7146a49b               Write a haiku about merge conflicts.  16:50:58   main   -
1  9bc70b72  Explain the difference between a mutex and a s...  16:50:54   main   -
2  54b0d2d8  Give me three name ideas for a CLI tool that m...  16:50:52   main   -

For long histories, pass limit and offset to page through results. A session picker typically loads the first page, then fetches more as the user scrolls:

page_2 = list_sessions(directory=DEMO_DIR, limit=20, offset=20)
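
One way to wrap that in a scroll-friendly loop is a generator that stops at the first short page. This is a sketch: iter_pages is a hypothetical helper, and fake_list stands in for list_sessions so the example runs without any transcripts.

```python
from collections.abc import Callable, Iterator


def iter_pages(fetch: Callable[..., list], page_size: int = 20) -> Iterator[list]:
    """Hypothetical helper: lazily yield pages until the history runs out."""
    offset = 0
    while True:
        page = fetch(limit=page_size, offset=offset)
        if page:
            yield page
        if len(page) < page_size:  # a short (or empty) page is the last one
            return
        offset += page_size


# Stand-in for list_sessions (assumption: it slices the same way).
fake_history = [f"session-{i}" for i in range(45)]


def fake_list(limit: int, offset: int) -> list[str]:
    return fake_history[offset : offset + limit]


print([len(p) for p in iter_pages(fake_list)])  # [20, 20, 5]
```

Against the real API, you would pass functools.partial(list_sessions, directory=DEMO_DIR) as fetch. The order can shift if a session changes between fetches, so de-duplicating rows by session_id in the UI is a reasonable precaution.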

If your app already stored a session ID (say, in your own database alongside a user record) and you just need that one row, get_session_info() is cheaper than listing everything.

from claude_agent_sdk import get_session_info

info = get_session_info(demo_session_ids[0], directory=DEMO_DIR)
print(f"Session:      {info.session_id}")
print(f"Summary:      {info.summary}")
print(f"First prompt: {info.first_prompt}")
print(f"Created:      {datetime.fromtimestamp(info.created_at / 1000)}")
print(f"Size:         {info.file_size:,} bytes")

Session:      54b0d2d8-2cdc-45f6-9888-8951545c93c2
Summary:      Give me three name ideas for a CLI tool that manages git worktrees.
First prompt: Give me three name ideas for a CLI tool that manages git worktrees.
Created:      2026-10-21 16:50:47.943000
Size:         166,035 bytes
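
The database-backed pattern might look like the sketch below. The table schema and both helpers are hypothetical, a plain dict stands in for get_session_info, and we assume the lookup returns None when a transcript no longer exists.

```python
import sqlite3
from collections.abc import Callable

# Hypothetical schema: your app's own mapping from users to session IDs.
db = sqlite3.connect(":memory:")
db.execute("CREATE TABLE user_sessions (user_id TEXT, session_id TEXT PRIMARY KEY)")


def remember(user_id: str, session_id: str) -> None:
    db.execute("INSERT INTO user_sessions VALUES (?, ?)", (user_id, session_id))
    db.commit()


def rows_for_user(user_id: str, lookup: Callable) -> list:
    """Fetch metadata only for this user's sessions, skipping missing ones."""
    cursor = db.execute(
        "SELECT session_id FROM user_sessions WHERE user_id = ? ORDER BY rowid",
        (user_id,),
    )
    infos = [lookup(session_id) for (session_id,) in cursor.fetchall()]
    # Assumption: lookup returns None for a deleted transcript.
    return [info for info in infos if info is not None]


remember("alice", "s1")
remember("alice", "s2")
remember("bob", "s3")
on_disk = {"s1": "Worktree names", "s3": "Haiku"}  # s2 is gone
print(rows_for_user("alice", on_disk.get))  # ['Worktree names']
```

With the SDK, lookup would be lambda sid: get_session_info(sid, directory=DEMO_DIR).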

Read a session's messages

Once a user clicks a session in the sidebar, you load its conversation into the main view. get_session_messages() reconstructs the message chain from the transcript and returns user and assistant turns in order. Like the listing function, it's a pure file read: the agent doesn't need to be running.

Each SessionMessage has a type ("user" or "assistant"), a uuid, and a message dict in the same shape as the Anthropic Messages API (role, content). As in that API, content can be either a plain string or a list of content blocks.

from claude_agent_sdk import get_session_messages
messages = get_session_messages(demo_session_ids[0], directory=DEMO_DIR)
for m in messages:
role = m.type
# content is a list of blocks; pull out the text ones
text_parts = [
b.get("text", "")
for b in m.message.get("content", [])
if isinstance(b, dict) and b.get("type") == "text"
]
text = " ".join(text_parts).strip()
print(f"[{role:>9}] {text[:100]}")
[     user] 
[assistant] 
[assistant] Here are three name ideas for a git worktree management CLI tool:

1. **Roots** — Simple, memorable,

For long sessions, limit and offset let you load one window at a time. A chat view might load the last 50 messages on open, then fetch older pages as the user scrolls up. Offsets count in chronological order (oldest first), so offset=0 is the start of the conversation, and loading the newest window means counting back from the total number of messages.
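
A small sketch of the offset arithmetic for a newest-first chat view. window_from_end is a hypothetical helper, and it assumes you already know the total message count (for example, cached from an earlier full read).

```python
def window_from_end(total: int, page: int, page_size: int = 50) -> tuple[int, int]:
    """Hypothetical helper: (offset, limit) for a page counted from the end.

    page=0 is the newest window, page=1 the one before it, and so on.
    """
    end = max(0, total - page * page_size)  # exclusive upper bound
    start = max(0, end - page_size)  # clamp at the first message
    return start, end - start


print([window_from_end(120, p) for p in range(4)])
# [(70, 50), (20, 50), (0, 20), (0, 0)]
```

Pass the pair on as get_session_messages(session_id, directory=DEMO_DIR, limit=limit, offset=offset). A limit of 0 means there is nothing older, so stop fetching instead of making the call.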

Part 3: Organize with titles and tags

Rename a session

Auto-generated summaries are fine for a quick glance, but users often want to give a session a real name. rename_session() appends a title entry to the transcript; list_sessions() picks it up as custom_title on the next read.

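Appends are cheap and last-write-wins: if you rename a session twice, the newer title is the one you see. The file is never rewritten, but the append does count as a modification, so a rename can change a session's position in the list.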

from claude_agent_sdk import rename_session

rename_session(demo_session_ids[0], "Worktree CLI naming brainstorm", directory=DEMO_DIR)
rename_session(demo_session_ids[2], "Haiku corner", directory=DEMO_DIR)

# Verify the titles stuck
for s in list_sessions(directory=DEMO_DIR):
    label = s.custom_title or "(auto)"
    print(f"{s.session_id[:8]}  custom_title={label!r}  summary={s.summary[:40]!r}")

54b0d2d8  custom_title='Worktree CLI naming brainstorm'  summary='Worktree CLI naming brainstorm'
7146a49b  custom_title='Haiku corner'  summary='Haiku corner'
9bc70b72  custom_title='(auto)'  summary='Explain the difference between a mutex a'

Tag and filter

A tag is a single string attached to a session. Use it for whatever categorization your product needs: "archived", "needs-review", "favorite". Pass None to tag_session() to clear it.

A common pattern is soft-delete: instead of removing the transcript file, tag it "__hidden" and filter that out in your list view. The data stays recoverable.

from claude_agent_sdk import tag_session

# Mark two sessions as favorites, hide the other
tag_session(demo_session_ids[0], "favorite", directory=DEMO_DIR)
tag_session(demo_session_ids[2], "favorite", directory=DEMO_DIR)
tag_session(demo_session_ids[1], "__hidden", directory=DEMO_DIR)


def visible_sessions(directory: str, tag_filter: str | None = None) -> list[SDKSessionInfo]:
    """List sessions, hiding soft-deletes and optionally filtering by tag."""
    results = []
    for s in list_sessions(directory=directory):
        if s.tag == "__hidden":
            continue
        if tag_filter is not None and s.tag != tag_filter:
            continue
        results.append(s)
    return results


favorites = visible_sessions(DEMO_DIR, tag_filter="favorite")
print(f"Visible favorites: {len(favorites)}")
for s in favorites:
    print(f"  {s.session_id[:8]}  [{s.tag}]  {s.custom_title or s.summary}")

Visible favorites: 2
  54b0d2d8  [favorite]  Worktree CLI naming brainstorm
  7146a49b  [favorite]  Haiku corner

Tags are single values, not lists. If you need multiple axes (say, a status plus a category), encode them into one string like "review:urgent" and parse on read, or store richer state in your own database keyed on session_id.

Part 4: Fork and resume

Branch from an existing conversation

Forking copies a session's transcript into a new file with freshly remapped message IDs. The original stays untouched. This is the primitive behind "try a different approach" features: the user keeps their original thread and gets a new one to experiment in.

fork_session() writes the new file and returns its ID. It doesn't run the agent, so the fork sits on disk until you resume it with query().

from claude_agent_sdk import fork_session

source = demo_session_ids[0]
fork = fork_session(
    source,
    directory=DEMO_DIR,
    title="Worktree CLI names (round 2)",
)
print(f"Source: {source}")
print(f"Fork:   {fork.session_id}")

# The fork starts with the same message history as the source
source_msgs = get_session_messages(source, directory=DEMO_DIR)
fork_msgs = get_session_messages(fork.session_id, directory=DEMO_DIR)
print(f"Source has {len(source_msgs)} messages, fork has {len(fork_msgs)}")

Source: 54b0d2d8-2cdc-45f6-9888-8951545c93c2
Fork:   21100fd5-9fad-4f9f-bd06-7c430084e1b3
Source has 3 messages, fork has 3

To branch from a specific point rather than the full history, pass up_to_message_id. The fork will contain the source transcript up to and including that message. You can get message UUIDs from get_session_messages()[i].uuid.
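
One prompt can produce several assistant messages (the demo session has two), so a "branch from here" button usually wants the last message of an exchange. A sketch, assuming a tool-free session where every "user" message is a real prompt; end_of_exchange is hypothetical and Msg stands in for SessionMessage.

```python
from dataclasses import dataclass


@dataclass
class Msg:
    """Stand-in for SessionMessage, with only the fields used here."""

    type: str
    uuid: str


def end_of_exchange(messages: list[Msg], n: int) -> str:
    """Hypothetical helper: UUID of the last message in exchange n (0-based)."""
    # Assumption: each "user" message starts a new exchange (no tool results).
    starts = [i for i, m in enumerate(messages) if m.type == "user"]
    if not 0 <= n < len(starts):
        raise IndexError(f"no exchange {n}")
    end = starts[n + 1] if n + 1 < len(starts) else len(messages)
    return messages[end - 1].uuid


history = [
    Msg("user", "u1"), Msg("assistant", "a1"), Msg("assistant", "a2"),
    Msg("user", "u2"), Msg("assistant", "a3"),
]
print(end_of_exchange(history, 0))  # a2
```

The result is what you would hand to fork_session(source, directory=DEMO_DIR, up_to_message_id=...). In sessions with tool use, tool results also travel as user-role messages in the Messages API, so filter those out when finding exchange boundaries.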

Resume the fork into a live query

The fork is just a transcript file. To turn it back into a running conversation, hand its ID to ClaudeAgentOptions.resume. The agent loads the forked history and continues from there.

resume_opts = ClaudeAgentOptions(
    model=MODEL,
    cwd=DEMO_DIR,
    max_turns=1,
    allowed_tools=[],
    setting_sources=[],
    permission_mode="default",
    resume=fork.session_id,
)

async for msg in query(
    prompt="Those were okay. Give me three more names, but punnier.",
    options=resume_opts,
):
    if isinstance(msg, ResultMessage):
        print(f"[fork {fork.session_id[:8]} resumed]")
        print(msg.result)

[fork 21100fd5 resumed]
Here are three punnier names for a git worktree management CLI tool:

1. **Root Beer** — A play on the beverage and managing multiple "roots" of worktrees. Catchy and memorable: `root-beer checkout`, `root-beer list`.

2. **Rebase-ment** — A pun combining "rebase" (a git operation) with "basement" (a foundation/lower level). Perfect for a dev-audience that appreciates git puns: `rebase-ment add`, `rebase-ment clean`.

3. **Leaf It** — A wordplay on "leave it" and "leaf" (tree part). Lighthearted and punny: `leaf-it create`, `leaf-it switch`. Bonus: the repo could have a leaf emoji in the docs.

**My pick:** **Rebase-ment** — it's the cleverest for a developer audience, and it actually describes the tool's function (managing the base/foundation of your worktrees).

The original session is unchanged. List again and you'll see the source and the fork as separate rows with independent histories. The soft-deleted session shows up too, because this call uses list_sessions() directly rather than visible_sessions().

for s in list_sessions(directory=DEMO_DIR):
    marker = "(fork)" if s.session_id == fork.session_id else "      "
    print(f"{marker} {s.session_id[:8]}  {s.custom_title or s.summary[:50]}")

(fork) 21100fd5  Worktree CLI names (round 2)
       54b0d2d8  Worktree CLI naming brainstorm
       9bc70b72  Explain the difference between a mutex and a semap
       7146a49b  Haiku corner

Cleanup

delete_session() removes a transcript file. It's a hard delete, which is why the soft-delete tag pattern from Part 3 is usually the safer default for user-facing UIs.

Here we use it to tidy up everything the demo created.

from claude_agent_sdk import delete_session

# Clean up every session in the demo dir, including the fork
for s in list_sessions(directory=DEMO_DIR):
    delete_session(s.session_id, directory=DEMO_DIR)
    print(f"Deleted {s.session_id[:8]}")

remaining = list_sessions(directory=DEMO_DIR)
print(f"\n{len(remaining)} session(s) remaining.")

Deleted 21100fd5
Deleted 54b0d2d8
Deleted 9bc70b72
Deleted 7146a49b

0 session(s) remaining.

Recap

We built the core of a session browser against the Agent SDK's local transcript store:

  • Listing with list_sessions() gives you everything needed to render a sidebar, and it scales because it reads file stats and head/tail slices rather than parsing whole transcripts.
  • Reading with get_session_messages() loads a conversation back for display without spawning the agent.
  • Organizing with rename_session() and tag_session() appends metadata entries, so it's cheap and the most recent call wins.
  • Forking with fork_session() plus options.resume lets users branch a conversation and keep going without touching the original.

Apart from resuming, which runs the agent through query(), all of these are pure file operations on ~/.claude/projects/. They work whether or not the agent subprocess is running, and they see the same transcripts the Claude Code CLI writes.

Where to go next

  • Wire it to a UI. These functions are UI-agnostic; drop them behind a FastAPI route or an Electron IPC handler and you have the backend for a session sidebar.
  • Cross-host sessions. Transcripts live on the local disk. To share sessions across machines, sync the files or index session IDs and messages into your own store. See Manage sessions on disk for patterns.
  • TypeScript. The same API exists in @anthropic-ai/claude-agent-sdk with camelCase names (listSessions, forkSession, and so on). See the TypeScript SDK reference.
  • The bigger picture. Notebooks 00 through 03 cover building the agent itself. This notebook covers managing what it leaves behind.