Claude Cookbook

Hosting your agent

Deploy the research agent from notebook 00 through three tiers of operational maturity (Docker, Modal, Kubernetes) with the same container image and HTTP interface at every tier.

Kevin Tang
@kevintang513
Anav Sharma
@anav-ant
Published on May 22, 2026

You've built a research agent in notebook 00. It runs on your laptop. Now someone else needs to use it: a teammate, a cron job, a web app, a customer. That means it has to run somewhere other than your terminal, stay up, keep conversations alive across restarts, and not leak your API key.

This notebook takes the exact same agent and deploys it through three tiers:

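| Tier          | Where it runs              | When to use it                                          |
|---------------|----------------------------|---------------------------------------------------------|
| 1. Docker     | Your machine / a single VM | Dev loop, internal tools, single-tenant                 |
| 2. Modal      | Managed serverless         | You want a URL and scale-to-zero without managing infra |
| 3. Kubernetes | Your own cluster           | Multi-tenant, regulated environments, full control      |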

The agent code, the container image, and the HTTP interface are identical across all three. Only the operational machinery around the container changes. Once the agent is containerized behind a stable interface, choosing a host is a deployment decision rather than a rewrite.

Cost to run this notebook end-to-end: roughly $1–2 in Anthropic API calls plus a few cents in Modal compute. Every tier has a teardown step.

All the deployment code lives in hosting/ next to this notebook.

Before you start: should you be using the Agent SDK?

If you're building a customer-facing chat product, look at Claude Managed Agents first. You get hosting, sessions, and a UI out of the box, and you can skip most of this notebook.

The Agent SDK is the right choice when you need programmatic control: batch and job-shaped agents, internal tools, agents embedded in your own backend, or regulated environments where you have to own the infrastructure. If that's you, read on.

The mental model

Three nouns to keep straight:

  • A process is one running Python interpreter with the SDK loaded. It talks to the Anthropic API.
  • A session is one conversation: the prompt history, tool calls, and results that the SDK writes to disk so you can resume= it later.
  • A container is a packaged process plus its filesystem: your agent code, the SDK, Node, and a place for sessions to live.

Unlike in-process SDKs (OpenAI Agents SDK, Google ADK) where an "agent" is an object you instantiate inside your web server, a Claude Agent SDK agent is a process. That makes isolation trivial (one container = one blast radius) but means hosting is a distributed-systems problem, not a pip install problem.

Every deployment, at any tier, has to do the same four jobs:

┌─────────────────────────────────────────────────────────────────────────┐
│ caller ──► gateway ──► [ spawn | route ] ──► agent container ──► API    │
│               │                               ▲     │                   │
│               └── auth (not the agent's job)  │     └── /data (persist) │
│                                               │                         │
│ orchestrator ────────── lifecycle ────────────┘                         │
└─────────────────────────────────────────────────────────────────────────┘

  1. Spawn a container when work arrives
  2. Route each request to the container that owns that session
  3. Lifecycle: kill idle containers, restart crashed ones
  4. Persist session transcripts so a restart doesn't lose the conversation

Tier 1 does all four by hand. Tier 2 delegates spawning and lifecycle to Modal. Tier 3 delegates all four to Kubernetes plus a small gateway. The agent container never changes.
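To make the four jobs concrete, here is a minimal in-memory sketch of how they fit together. It is not code from hosting/: the Orchestrator class, its method names, the idle timeout, and the one-log-file-per-session layout are all assumptions, and crash restarts are left out for brevity.

```python
import itertools
import time
from pathlib import Path


class Orchestrator:
    """Toy model of the four jobs. Every name here is hypothetical."""

    def __init__(self, data_root, idle_seconds=300, clock=time.monotonic):
        self.data_root = Path(data_root)  # storage that outlives any container
        self.idle_seconds = idle_seconds  # assumed timeout; tune per workload
        self.clock = clock
        self.owners = {}     # session_id -> container id
        self.last_seen = {}  # session_id -> time of the last request
        self._ids = itertools.count(1)

    def _spawn(self):
        # Job 1 (spawn): stand-in for docker run, a Modal sandbox, or a pod.
        return f"container-{next(self._ids)}"

    def handle(self, session_id, prompt):
        # Job 2 (route): reuse the owning container, or spawn one if none exists.
        if session_id not in self.owners:
            self.owners[session_id] = self._spawn()
        self.last_seen[session_id] = self.clock()
        # Job 4 (persist): append outside the container. Assumes session_id
        # was already validated as safe to use in a file name.
        log = self.data_root / f"{session_id}.log"
        with open(log, "a", encoding="utf-8") as f:
            f.write(prompt + "\n")
        return self.owners[session_id]

    def reap_idle(self):
        # Job 3 (lifecycle): forget idle containers; their logs stay on disk.
        now = self.clock()
        idle = [s for s, t in self.last_seen.items() if now - t > self.idle_seconds]
        for session_id in idle:
            del self.owners[session_id], self.last_seen[session_id]
        return idle
```

After a reap, the next request for the same session lands on a new container but finds the old log, which is why persistence has to live outside the container.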

The agent we're deploying

We're reusing research_agent/agent.py from notebook 00, the one-liner research agent with WebSearch and Read. If you haven't done notebook 00, do it first; this notebook assumes the agent already works.

The only thing hosting/ adds is a thin HTTP server and a Dockerfile. The system prompt comes straight from research_agent.agent; we import it rather than copy it. One deliberate difference: the hosted server narrows the tool list to WebSearch only. There is no upload path on a server, so the only files Read could reach are other sessions' transcripts and the container's own environment, and a prompt-injected web result could walk the agent into leaking them. The comment in server.py spells out the reasoning.

from research_agent.agent import DEFAULT_MODEL, RESEARCH_SYSTEM_PROMPT
print(f"model: {DEFAULT_MODEL}")
print(RESEARCH_SYSTEM_PROMPT)

model: claude-opus-4-6
You are a research agent specialized in AI.

When providing research findings:
- Always include source URLs as citations
- Format citations as markdown links: [Source Title](URL)
- Group sources in a "Sources:" section at the end of your response
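A rough sketch of how a hosted server might assemble its per-request options from that prompt. The hosted_options helper and the exact deny list are assumptions, not the contents of server.py; the MODEL default follows the model note in tier 1a. The keys are meant to match ClaudeAgentOptions fields, so check them against your SDK version.

```python
import os

# Assumed deny list: tools that could read, write, or execute on the container.
LOCAL_TOOLS = ["Read", "Glob", "Grep", "Edit", "Write", "NotebookEdit", "Bash"]


def hosted_options(system_prompt, sdk_session_id=None, env=os.environ):
    """Hypothetical helper: keyword arguments for one hosted agent turn."""
    options = {
        "system_prompt": system_prompt,  # imported from research_agent.agent
        "model": env.get("MODEL", "claude-sonnet-4-6"),
        "allowed_tools": ["WebSearch"],
        "disallowed_tools": list(LOCAL_TOOLS),
    }
    if sdk_session_id is not None:
        options["resume"] = sdk_session_id  # only set on follow-up turns
    return options
```

You would pass the result as ClaudeAgentOptions(**hosted_options(RESEARCH_SYSTEM_PROMPT)). The sketch denies local tools explicitly because an allow list may only pre-approve tools rather than remove the others, and relying on it alone could leave Read reachable.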

Setup

Create hosting/.env with your API key. This file is gitignored.

%%bash
test -f hosting/.env || cp hosting/.env.example hosting/.env
echo 'Edit hosting/.env and set ANTHROPIC_API_KEY, then re-run this cell.'
grep -q '^ANTHROPIC_API_KEY=sk-ant-' hosting/.env \
  && ! grep -q 'your-key-here' hosting/.env \
  && echo '✅ key looks set'

Edit hosting/.env and set ANTHROPIC_API_KEY, then re-run this cell.

✅ key looks set

Tier 1a — Ephemeral: one prompt, one container, done

The simplest possible deployment: a container that runs the agent once on a prompt from an env var, prints the result, and exits. No server, no sessions, no state.

Model note: the hosting layer defaults to claude-sonnet-4-6 so your test requests stay cheap while you work through this notebook. Set MODEL=claude-opus-4-6 in hosting/.env to match notebook 00's config exactly.

This is enough for a lot of real work: invoice processing, nightly report generation, batch translation, one-off analysis. If your agent's job is "take input, produce output, stop," you don't need anything past this section.

The Dockerfile packages the agent, the SDK, and the Claude Code CLI the SDK drives under the hood. The build context is claude_agent_sdk/ (this directory), not hosting/, because the image needs research_agent/ and utils/ too:

%%bash
# BuildKit writes progress to stderr, so it bypasses tail; add 2>&1 before the pipe to trim it.
docker build -f hosting/Dockerfile -t research-agent . | tail -n 3

#0 building with "orbstack" instance using docker driver

#1 [internal] load build definition from Dockerfile
#1 transferring dockerfile: 2.30kB done
#1 DONE 0.0s

#2 resolve image config for docker-image://docker.io/docker/dockerfile:1
#2 DONE 0.6s

#3 docker-image://docker.io/docker/dockerfile:1@sha256:87999aa3d42bdc6bea60565083ee17e86d1f3339802f543c0d03998580f9cb89
#3 CACHED

#4 [internal] load metadata for docker.io/library/python:3.11-slim
#4 DONE 0.5s

#5 [1/9] FROM docker.io/library/python:3.11-slim@sha256:a3ab0b966bc4e91546a033e22093cb840908979487a9fc0e6e38295747e49ac0
#5 DONE 0.0s

#6 [internal] load build context
#6 transferring context: 814.53kB 0.0s done
#6 DONE 0.0s

#7 [3/9] WORKDIR /app
#7 CACHED

#8 [6/9] COPY research_agent/ ./research_agent/
#8 CACHED

#9 [7/9] COPY utils/ ./utils/
#9 CACHED

#10 [2/9] RUN apt-get update  && apt-get install -y --no-install-recommends curl ca-certificates  && curl -fsSL https://deb.nodesource.com/setup_20.x | bash -  && apt-get install -y --no-install-recommends nodejs  && npm install -g @anthropic-ai/claude-code@2.1.140  && apt-get purge -y curl  && apt-get autoremove -y  && rm -rf /var/lib/apt/lists/*
#10 CACHED

#11 [4/9] COPY hosting/requirements.txt ./hosting/requirements.txt
#11 CACHED

#12 [5/9] RUN pip install --no-cache-dir -r hosting/requirements.txt
#12 CACHED

#13 [8/9] COPY hosting/server.py hosting/run_once.py hosting/entrypoint.sh ./hosting/
#13 CACHED

#14 [9/9] RUN chmod +x hosting/entrypoint.sh  && touch hosting/__init__.py
#14 CACHED

#15 exporting to image
#15 exporting layers done
#15 writing image sha256:b77b20f557cef5e4b9ef01212f3ba3a0895ee97ff8e31f79d9e1dc0cfb7414f5 done
#15 naming to docker.io/library/research-agent done
#15 DONE 0.0s

%%bash
docker run --rm --env-file hosting/.env \
  -e PROMPT='What is the Claude Agent SDK, in one paragraph?' \
  research-agent

🤖 Thinking...

🤖 Using: ToolSearch()

✓ Tool completed

🤖 Thinking...

🤖 Using: WebSearch()

✓ Tool completed

🤖 Using: WebSearch()

✓ Tool completed

🤖 Thinking...

The **Claude Agent SDK** is a developer toolkit from Anthropic — available in Python and TypeScript — that gives developers access to the same tools, agent loop, and context management that power Claude Code, enabling them to build fully autonomous AI agents that can read files, run terminal commands, search the web, edit code, and interact with external APIs without requiring developers to manually implement a tool execution loop. Unlike the standard Claude API (where the developer must handle tool-use loops themselves), the Agent SDK lets Claude manage the agentic loop autonomously, making it straightforward to build sophisticated agents such as finance assistants, personal assistants, customer support bots, and deep research agents that can operate with minimal human intervention.

---

**Sources:**
- [Agent SDK Overview – Claude Code Docs](https://code.claude.com/docs/en/agent-sdk/overview)
- [Building Agents with the Claude Agent SDK – Anthropic Engineering](https://www.anthropic.com/engineering/building-agents-with-the-claude-agent-sdk)
- [Agent SDK Overview – Anthropic API Docs](https://docs.anthropic.com/en/docs/claude-code/sdk/sdk-overview)
- [claude-agent-sdk-python – GitHub](https://github.com/anthropics/claude-agent-sdk-python)
- [claude-agent-sdk-typescript – GitHub](https://github.com/anthropics/claude-agent-sdk-typescript)

That's it. entrypoint.sh sees no serve argument, so run_once.py calls research_agent.agent.send_query() with $PROMPT and exits 0.

When this is enough: job-shaped tasks where each invocation is independent. Run it from a cron job, a queue worker, a CI step, or anywhere else you'd run a CLI.
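As a minimal sketch of that job shape, a batch driver can start one throwaway container per prompt. The image name, env file, and PROMPT variable come from the docker run cell; docker_command, run_batch, and the injectable runner are hypothetical helpers.

```python
import os
import subprocess


def docker_command(image="research-agent", env_file="hosting/.env"):
    # `-e PROMPT` with no value makes docker copy it from the caller's
    # environment, so the prompt never needs shell quoting.
    return ["docker", "run", "--rm", "--env-file", env_file, "-e", "PROMPT", image]


def run_batch(prompts, runner=subprocess.run):
    """Hypothetical driver: one container per prompt, None marks a failed run."""
    results = []
    for prompt in prompts:
        proc = runner(
            docker_command(),
            env={**os.environ, "PROMPT": prompt},
            capture_output=True,
            text=True,
        )
        results.append((prompt, proc.stdout if proc.returncode == 0 else None))
    return results
```

Because each run is independent, a failed prompt can be retried on its own without touching the rest of the batch.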


Tier 1b — Hybrid: add a server so conversations can continue

Ephemeral mode can't hold a conversation; every docker run starts a fresh session. For a chat-shaped agent you need a long-lived process that accepts follow-ups and resumes the right session each time.

hosting/server.py is a ~100-line FastAPI app that does exactly that and nothing more. The interface is the contract every tier conforms to:

GET /health → 200 {"status": "ok"}
POST /sessions/{session_id}/messages → 200 text/event-stream of SDK messages
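The contract is small enough to fake. This is a standard-library stub (not FastAPI, and not server.py) that answers both routes with an echo, which could be handy for testing clients without spending API credits. StubAgent, sse, make_server, and the echo payload are assumptions for illustration.

```python
import json
import re
from http.server import BaseHTTPRequestHandler, ThreadingHTTPServer

ROUTE = re.compile(r"/sessions/[^/]+/messages")


def sse(event, data):
    # One server-sent event; assumes `data` is a single line (compact JSON).
    return f"event: {event}\ndata: {data}\n\n".encode("utf-8")


class StubAgent(BaseHTTPRequestHandler):
    """Hypothetical stand-in that speaks the same two routes."""

    def _start(self, content_type):
        self.send_response(200)
        self.send_header("Content-Type", content_type)
        self.end_headers()

    def do_GET(self):
        if self.path != "/health":
            return self.send_error(404)
        self._start("application/json")
        self.wfile.write(b'{"status": "ok"}')

    def do_POST(self):
        if not ROUTE.fullmatch(self.path):
            return self.send_error(404)
        length = int(self.headers.get("Content-Length", 0))
        prompt = json.loads(self.rfile.read(length))["prompt"]
        self._start("text/event-stream")
        # Echo the prompt instead of calling the SDK.
        reply = {"type": "ResultMessage", "result": f"echo: {prompt}"}
        self.wfile.write(sse("message", json.dumps(reply)))
        self.wfile.write(sse("done", ""))


def make_server(port=8000):
    return ThreadingHTTPServer(("127.0.0.1", port), StubAgent)
```

Call make_server().serve_forever() and the curl commands in this section should work against it unchanged.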

Two things worth noticing in server.py:

  • The server has no auth. The docstring says so loudly. Auth is the gateway's job (tier 3 shows where it goes). The server validates session_id format and trusts the caller.
  • It keeps a small map from your session_id to the SDK's internal one. The SDK generates its own session IDs; you can't choose them. The server learns the SDK's ID from the first turn's ResultMessage and passes it to resume= on follow-ups. The map is persisted next to the transcripts under /data.
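Both points can be sketched in a few lines. The SessionMap class, the session_map.json file name, and the ID pattern are assumptions; server.py may store and validate these differently.

```python
import json
import os
import re
from pathlib import Path

SESSION_ID = re.compile(r"[A-Za-z0-9_-]{1,64}")  # assumed format rule


class SessionMap:
    """Hypothetical map from caller session IDs to SDK session IDs."""

    def __init__(self, data_dir="/data"):
        self.path = Path(data_dir) / "session_map.json"  # assumed file name
        self._map = json.loads(self.path.read_text()) if self.path.exists() else {}

    def resume_id(self, session_id):
        # Format check only; this is not authentication.
        if not SESSION_ID.fullmatch(session_id):
            raise ValueError("invalid session_id")
        return self._map.get(session_id)  # None means this is the first turn

    def remember(self, session_id, sdk_session_id):
        # Call with ResultMessage.session_id once the first turn finishes.
        self._map[session_id] = sdk_session_id
        tmp = self.path.with_suffix(".tmp")
        tmp.write_text(json.dumps(self._map))
        os.replace(tmp, self.path)  # atomic rename: readers never see half a file
```

Writing to a temporary file and renaming it means a restart in the middle of a write leaves the previous map intact.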

Start it with Docker Compose, which also mounts ./sessions at /data so transcripts survive restarts:

%%bash
cd hosting/docker && docker compose up --build -d
sleep 3
curl -s http://localhost:8000/health

 Image research-agent Building

#1 [internal] load local bake definitions
#1 reading from stdin 579B done
#1 DONE 0.0s

#2 [internal] load build definition from Dockerfile
#2 transferring dockerfile: 2.30kB done
#2 DONE 0.0s

#3 resolve image config for docker-image://docker.io/docker/dockerfile:1
#3 DONE 0.2s

#4 docker-image://docker.io/docker/dockerfile:1@sha256:87999aa3d42bdc6bea60565083ee17e86d1f3339802f543c0d03998580f9cb89
#4 CACHED

#5 [internal] load metadata for docker.io/library/python:3.11-slim
#5 DONE 0.2s

#6 [1/9] FROM docker.io/library/python:3.11-slim@sha256:a3ab0b966bc4e91546a033e22093cb840908979487a9fc0e6e38295747e49ac0
#6 DONE 0.0s

#7 [internal] load build context
#7 transferring context: 494B done
#7 DONE 0.0s

#8 [2/9] RUN apt-get update  && apt-get install -y --no-install-recommends curl ca-certificates  && curl -fsSL https://deb.nodesource.com/setup_20.x | bash -  && apt-get install -y --no-install-recommends nodejs  && npm install -g @anthropic-ai/claude-code@2.1.140  && apt-get purge -y curl  && apt-get autoremove -y  && rm -rf /var/lib/apt/lists/*
#8 CACHED

#9 [3/9] WORKDIR /app
#9 CACHED

#10 [4/9] COPY hosting/requirements.txt ./hosting/requirements.txt
#10 CACHED

#11 [7/9] COPY utils/ ./utils/
#11 CACHED

#12 [5/9] RUN pip install --no-cache-dir -r hosting/requirements.txt
#12 CACHED

#13 [6/9] COPY research_agent/ ./research_agent/
#13 CACHED

#14 [8/9] COPY hosting/server.py hosting/run_once.py hosting/entrypoint.sh ./hosting/
#14 CACHED

#15 [9/9] RUN chmod +x hosting/entrypoint.sh  && touch hosting/__init__.py
#15 CACHED

#16 exporting to image
#16 exporting layers done
#16 writing image sha256:feb4e050b95b69f43fa027a2b5a8c87974fba11cd890ba7c669db4aaa459fca0 done
#16 naming to docker.io/library/research-agent done
#16 DONE 0.0s

#17 resolving provenance for metadata file
#17 DONE 0.0s

 Image research-agent Built
 Network docker_default Creating
 Network docker_default Created
 Container docker-research-agent-1 Creating
 Container docker-research-agent-1 Created
 Container docker-research-agent-1 Starting
 Container docker-research-agent-1 Started

{"status":"ok"}

Send a prompt and stream the response (-N disables curl's buffering so you see events as they arrive):

%%bash
curl -N -s -X POST http://localhost:8000/sessions/demo-1/messages \
  -H 'Content-Type: application/json' \
  -d '{"prompt":"What are the three most interesting AI agent trends right now?"}'

event: message
data: {"subtype": "init", "data": {"type": "system", "subtype": "init", "cwd": "/app", "session_id": "77597263-a169-4236-b3d4-8ec14f90fd2b", "tools": ["Task", "TaskOutput", "Bash", "Glob", "Grep", "ExitPlanMode", "Read", "Edit", "Write", "N … [truncated]

event: message
data: {"content": [{"id": "toolu_01LpCYD1mQgNAmiDYq55RHyC", "name": "WebSearch", "input": {"query": "AI agent trends 2026"}}], "model": "claude-sonnet-4-6", "parent_tool_use_id": null, "error": null, "usage": {"input_tokens": 685, "cache_cr … [truncated]

[... 6 events omitted — thinking blocks, tool loading, and web-search result payloads ...]

event: message
data: {"content": [{"text": "Great question! Based on the latest research and reports, here are the **three most interesting AI agent trends** right now in 2026:\n\n---\n\n## \ud83e\udd1d 1. Multi-Agent Systems & Orchestration\nThe era of the single, all-purpose AI agent is giving way to **coordinat … [truncated]

event: message
data: {"subtype": "success", "duration_ms": 20980, "duration_api_ms": 20812, "is_error": false, "num_turns": 3, "session_id": "77597263-a169-4236-b3d4-8ec14f90fd2b", "stop_reason": "end_turn", "total_cost_usd": 0.0502906, "usage": {"input_t … [truncated]

event: done
data:
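A program calling the agent has to parse that stream itself. Here is a minimal client sketch, assuming the event shapes shown in this notebook's outputs (JSON data lines, with the answer in the result field of the ResultMessage). parse_sse, final_result, and ask are hypothetical names.

```python
import json
import urllib.request


def parse_sse(lines):
    """Yield (event, data) pairs from an iterable of text lines."""
    event, data = "message", []
    for line in lines:
        line = line.rstrip("\r\n")
        if not line:  # a blank line ends the current event
            if data:
                yield event, "\n".join(data)
            event, data = "message", []
            continue
        field, _, value = line.partition(":")
        value = value.removeprefix(" ")
        if field == "event":
            event = value
        elif field == "data":
            data.append(value)
    if data:  # tolerate a stream that ends without a trailing blank line
        yield event, "\n".join(data)


def final_result(events):
    # Assumes the answer is carried by the ResultMessage, as in the outputs here.
    for event, data in events:
        if event == "message":
            message = json.loads(data)
            if message.get("type") == "ResultMessage":
                return message.get("result")
    return None


def ask(base_url, session_id, prompt):
    request = urllib.request.Request(
        f"{base_url}/sessions/{session_id}/messages",
        data=json.dumps({"prompt": prompt}).encode("utf-8"),  # data implies POST
        headers={"Content-Type": "application/json"},
    )
    with urllib.request.urlopen(request) as response:
        lines = (raw.decode("utf-8") for raw in response)
        return final_result(parse_sse(lines))
```

For example, ask("http://localhost:8000", "demo-1", "Hello") would return only the final text and skip the intermediate events.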

Now a follow-up to the same session_id. The agent remembers the first turn because the server resumed the session:

%%bash
curl -N -s -X POST http://localhost:8000/sessions/demo-1/messages \
  -H 'Content-Type: application/json' \
  -d '{"prompt":"Tell me more about the second one."}'

event: message
data: {"subtype": "init", "data": {"type": "system", "subtype": "init", "cwd": "/app", "session_id": "77597263-a169-4236-b3d4-8ec14f90fd2b", "tools": ["Task", "TaskOutput", "Bash", "Glob", "Grep", "ExitPlanMode", "Read", "Edit", "Write", "N … [truncated]

event: message
data: {"content": [{"id": "toolu_01YU5m6b66Kh6GcSN1Kbv7zq", "name": "WebSearch", "input": {"query": "context engineering AI agents 2026 techniques best practices"}}], "model": "claude-sonnet-4-6", "parent_tool_use_id": null, "error": null, … [truncated]

[... 5 events omitted — thinking blocks, tool loading, and web-search result payloads ...]

event: message
data: {"content": [{"text": "## \ud83e\uddf1 Deep Dive: Context Engineering\n\nContext engineering has quickly become **the defining AI skill of 2026**. Here's a thorough breakdown:\n\n---\n\n### What Is It, Exactly?\n\nContext engineering is the discipline of **designing what information an AI mode … [truncated]

event: message
data: {"subtype": "success", "duration_ms": 26895, "duration_api_ms": 26791, "is_error": false, "num_turns": 3, "session_id": "77597263-a169-4236-b3d4-8ec14f90fd2b", "stop_reason": "end_turn", "total_cost_usd": 0.08444499999999999, "usage": … [truncated]

event: done
data:

Restart the container and send another follow-up. The volume mount kept /data, so the conversation survives:

%%bash
cd hosting/docker && docker compose restart && sleep 3
curl -N -s -X POST http://localhost:8000/sessions/demo-1/messages \
  -H 'Content-Type: application/json' \
  -d '{"prompt":"Summarize what we have discussed so far."}'

 Container docker-research-agent-1 Restarting
 Container docker-research-agent-1 Started

event: message
data: {"subtype": "init", "data": {"type": "system", "subtype": "init", "cwd": "/app", "session_id": "77597263-a169-4236-b3d4-8ec14f90fd2b", "tools": ["Task", "TaskOutput", "Bash", "Glob", "Grep", "ExitPlanMode", "Read", "Edit", "Write", "NotebookEdit", "WebFetch", "TodoWrite", "WebSearch", "TaskStop", "AskUserQuestion", "Skill", "EnterPlanMode", "EnterWorktree", "ExitWorktree", "CronCreate", "CronDelete", "CronList", "RemoteTrigger", "ToolSearch"], "mcp_servers": [], "model": "claude-sonnet-4-6", "permissionMode": "default", "slash_commands": ["update-config", "debug", "simplify", "batch", "loop", "schedule", "claude-api", "compact", "context", "cost", "heapdump", "init", "pr-comments", "release-notes", "review", "security-review", "insights"], "apiKeySource": "ANTHROPIC_API_KEY", "claude_code_version": "2.1.81", "output_style": "default", "agents": ["general-purpose", "statusline-setup", "Explore", "Plan"], "skills": ["update-config", "debug", "simplify", "batch", "loop", "schedule", "claude-api"], "plugins": [], "uuid": "753db5ec-c432-4634-abb4-048eda1e6acd", "fast_mode_state": "off"}, "type": "SystemMessage"}

event: message
data: {"content": [{"thinking": "The user wants a summary of our conversation so far. No tools needed for this.", "signature": "EtYBCmcIDRgCIkBg3e+9ruTNyro9yQA8kMewU6BzRzlQR/MAvKWUy2kkCH0rl6bddOJ1gJBmcF4L3GPf/pgLkImzUqg1JV4RfUNgKAEyEWNsYXVkZS1zb25uZXQtNC02OABCCHRoaW5raW5nEgxfs2ACXCyvMe8OUvQaDA4MA9sG7f/fI1we2yIwQvNMoFyTGl2/Ps+arqqgLoLYtySrkCOrgNmwcZFIbzQOFWiSJIcsqA7inm8T8n90Kh0wlw1tFbJw0suOLM6okhU+eNc0gCr59ENLuBeZhBgC"}], "model": "claude-sonnet-4-6", "parent_tool_use_id": null, "error": null, "usage": {"input_tokens": 7108, "cache_creation_input_tokens": 0, "cache_read_input_tokens": 0, "cache_creation": {"ephemeral_5m_input_tokens": 0, "ephemeral_1h_input_tokens": 0}, "output_tokens": 0, "service_tier": "standard", "inference_geo": "global"}, "type": "AssistantMessage"}

event: message
data: {"content": [{"text": "Sure! Here's a summary of our conversation so far:\n\n---\n\n### \ud83d\uddc2\ufe0f Conversation Summary\n\n**1. Top 3 AI Agent Trends (May 2026)**\nYou asked about the most interesting AI agent trends right now. Based on web research, the three highlighted were:\n\n- \ud83e\udd1d **Multi-Agent Systems & Orchestration** \u2014 Specialized agents working in coordinated teams, replacing single all-purpose agents. Gartner reported a 1,445% surge in multi-agent system inquiries.\n- \ud83e\uddf1 **Context Engineering** \u2014 Designing the full information architecture around an agent (memory, retrieval, data sources, token budgets) to ensure reliable, high-quality outputs at scale.\n- \ud83d\udee1\ufe0f **Governance & Deterministic Guardrails** \u2014 Shifting from viewing governance as a compliance burden to an enabler, combining dynamic AI with human oversight to safely deploy agents in high-stakes scenarios.\n\n---\n\n**2. Deep Dive into Context Engineering**\nYou asked for more detail on the second trend. Key takeaways included:\n\n- **Context Engineering \u2260 Prompt Engineering** \u2014 It's a broader discipline covering the entire information lifecycle of an agent.\n- **Core techniques** include RAG, memory management, context compression, context offloading, state persistence, and tool output structuring.\n- **Why it matters for agents** \u2014 Unlike chatbots, agents accumulate context over many steps, making careful information design critical to avoid context rot and token blowouts.\n- **RAG alone isn't enough** \u2014 77% of IT leaders agree RAG is insufficient for production AI on its own.\n- Proper context engineering can improve agent task completion rates dramatically (e.g., **83% \u2192 96%**).\n\n---\n\nWould you like to explore any of these topics further?"}], "model": "claude-sonnet-4-6", "parent_tool_use_id": null, "error": null, "usage": {"input_tokens": 7108, "cache_creation_input_tokens": 0, "cache_read_input_tokens": 0, "cache_creation": {"ephemeral_5m_input_tokens": 0, "ephemeral_1h_input_tokens": 0}, "output_tokens": 0, "service_tier": "standard", "inference_geo": "global"}, "type": "AssistantMessage"}

event: message
data: {"subtype": "success", "duration_ms": 8163, "duration_api_ms": 8025, "is_error": false, "num_turns": 1, "session_id": "77597263-a169-4236-b3d4-8ec14f90fd2b", "stop_reason": "end_turn", "total_cost_usd": 0.028029, "usage": {"input_tokens": 7108, "cache_creation_input_tokens": 0, "cache_read_input_tokens": 0, "output_tokens": 447, "server_tool_use": {"web_search_requests": 0, "web_fetch_requests": 0}, "service_tier": "standard", "cache_creation": {"ephemeral_1h_input_tokens": 0, "ephemeral_5m_input_tokens": 0}, "inference_geo": "", "iterations": [{"input_tokens": 7108, "output_tokens": 447, "cache_read_input_tokens": 0, "cache_creation_input_tokens": 0, "cache_creation": {"ephemeral_5m_input_tokens": 0, "ephemeral_1h_input_tokens": 0}, "type": "message"}], "speed": "standard"}, "result": "Sure! Here's a summary of our conversation so far:\n\n---\n\n### \ud83d\uddc2\ufe0f Conversation Summary\n\n**1. Top 3 AI Agent Trends (May 2026)**\nYou asked about the most interesting AI agent trends right now. Based on web research, the three highlighted were:\n\n- \ud83e\udd1d **Multi-Agent Systems & Orchestration** \u2014 Specialized agents working in coordinated teams, replacing single all-purpose agents. Gartner reported a 1,445% surge in multi-agent system inquiries.\n- \ud83e\uddf1 **Context Engineering** \u2014 Designing the full information architecture around an agent (memory, retrieval, data sources, token budgets) to ensure reliable, high-quality outputs at scale.\n- \ud83d\udee1\ufe0f **Governance & Deterministic Guardrails** \u2014 Shifting from viewing governance as a compliance burden to an enabler, combining dynamic AI with human oversight to safely deploy agents in high-stakes scenarios.\n\n---\n\n**2. Deep Dive into Context Engineering**\nYou asked for more detail on the second trend. Key takeaways included:\n\n- **Context Engineering \u2260 Prompt Engineering** \u2014 It's a broader discipline covering the entire information lifecycle of an agent.\n- **Core techniques** include RAG, memory management, context compression, context offloading, state persistence, and tool output structuring.\n- **Why it matters for agents** \u2014 Unlike chatbots, agents accumulate context over many steps, making careful information design critical to avoid context rot and token blowouts.\n- **RAG alone isn't enough** \u2014 77% of IT leaders agree RAG is insufficient for production AI on its own.\n- Proper context engineering can improve agent task completion rates dramatically (e.g., **83% \u2192 96%**).\n\n---\n\nWould you like to explore any of these topics further?", "structured_output": null, "type": "ResultMessage"}

event: done
data:

%%bash
# Teardown tier 1
cd hosting/docker && docker compose down

 Container docker-research-agent-1 Stopping
 Container docker-research-agent-1 Stopped
 Container docker-research-agent-1 Removing
 Container docker-research-agent-1 Removed
 Network docker_default Removing
 Network docker_default Removed

Tier 2 — Modal: same image, now it's a URL

Tier 1 runs on your machine. Tier 2 runs the same Dockerfile on Modal via modal.Sandbox, which gives you a public HTTPS URL, scale-to-zero, and no servers to manage.

That URL is public: anyone who has it can spend your API budget. Tiers 1 and 3 assume an authenticating gateway in front; tier 2 has no gateway, so modal_app.py generates a per-deploy bearer token and passes it as AGENT_AUTH_TOKEN. server.py only enforces the token when that env var is set, so the other tiers are unaffected.
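The opt-in check could look roughly like this. Only AGENT_AUTH_TOKEN and the Bearer header come from the notebook; the authorized function is a hypothetical sketch, not the code in server.py.

```python
import hmac
import os


def authorized(authorization_header, env=os.environ):
    """Hypothetical check: enforce the bearer token only when one is configured."""
    expected = env.get("AGENT_AUTH_TOKEN")
    if not expected:
        return True  # tiers 1 and 3: no token set, so the server trusts the caller
    scheme, _, token = (authorization_header or "").partition(" ")
    # compare_digest avoids leaking the matching prefix length through timing.
    return scheme.lower() == "bearer" and hmac.compare_digest(
        token.encode("utf-8"), expected.encode("utf-8")
    )
```

Note that this design fails open: if the variable is missing by mistake, every request passes, so confirm it is set before sharing a public URL.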

hosting/modal/modal_app.py is short because nothing about the agent changes:

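import secrets

import modal

app = modal.App.lookup("research-agent-hosting", create_if_missing=True)
image = modal.Image.from_dockerfile("hosting/Dockerfile", context_dir=".")
# Volume name taken from the teardown output later in this section.
sessions_volume = modal.Volume.from_name("research-agent-sessions", create_if_missing=True)
auth_token = secrets.token_urlsafe(32)  # fresh bearer token for each deploy
sandbox = modal.Sandbox.create(
    "serve",  # appended to the image's ENTRYPOINT, like compose's `command:`
    app=app,
    image=image,
    secrets=[
        modal.Secret.from_name("anthropic"),
        modal.Secret.from_dict({"AGENT_AUTH_TOKEN": auth_token}),
    ],
    volumes={"/data": sessions_volume},
    encrypted_ports=[8000],  # exposes port 8000 over an HTTPS tunnel
)
print(sandbox.tunnels()[8000].url)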

Persistence uses a modal.Volume mounted at /data, with the same trick as tier 1: CLAUDE_CONFIG_DIR points the SDK's transcript directory at that mount. (If many sandboxes write concurrently and you hit Volume commit-semantics issues, swap in a SessionStore; that's also what tier 3 and production deployments use.)

One-time setup, in your terminal (modal setup opens a browser, so it can't run from a notebook cell):

pip install modal
modal setup

Then create the secret Modal will inject as ANTHROPIC_API_KEY:

%%bash
modal secret create anthropic ANTHROPIC_API_KEY="$(grep ANTHROPIC_API_KEY hosting/.env | cut -d= -f2)"
Created a new secret 'anthropic' with the key 'ANTHROPIC_API_KEY'


Use it in your Modal app:

@app.function(secrets=[modal.Secret.from_name("anthropic")])
def some_function():
    os.getenv("ANTHROPIC_API_KEY")

%%bash
python hosting/modal/modal_app.py | tee /tmp/modal_deploy.out
MODAL_URL=$(awk '/^url:/ {print $2}' /tmp/modal_deploy.out)
MODAL_TOKEN=$(awk '/^token:/ {print $2}' /tmp/modal_deploy.out)
{ echo "MODAL_URL=$MODAL_URL"; echo "MODAL_TOKEN=$MODAL_TOKEN"; } > /tmp/modal_url.env

sandbox: sb-7R7zQ7TtX0h9eKZ8qslvwo
url:     https://ta-01ks91e217n9fymaxjtdc9k5bh-8000-kn9n102ljd7y4majwav00kwg0.w.modal.host
token:   sb-…redacted…

⚠️  The URL is public. The token is the only thing gating it — don't share both.

Try it:
  curl -N -X POST https://ta-01ks91e217n9fymaxjtdc9k5bh-8000-kn9n102ljd7y4majwav00kwg0.w.modal.host/sessions/demo-1/messages \
    -H 'Authorization: Bearer sb-…redacted…' \
    -H 'Content-Type: application/json' \
    -d '{"prompt":"What are the latest AI agent trends?"}'

%%bash
source /tmp/modal_url.env
curl -N -s -X POST "$MODAL_URL/sessions/demo-1/messages" \
  -H "Authorization: Bearer $MODAL_TOKEN" \
  -H 'Content-Type: application/json' \
  -d '{"prompt":"Give me a one-sentence summary of the Claude Agent SDK."}'

event: message
data: {"subtype": "init", "data": {"type": "system", "subtype": "init", "cwd": "/app", "session_id": "1566ffe4-2b20-4a68-82ff-283984b64451", "tools": ["Task", "TaskOutput", "Bash", "Glob", "Grep", "ExitPlanMode", "Read", "Edit", "Write", "N … [truncated]

event: message
data: {"content": [{"id": "toolu_01PPS8yzMBzMnRhG2Hnpk5VL", "name": "WebSearch", "input": {"query": "Claude Agent SDK Anthropic 2026"}}], "model": "claude-sonnet-4-6", "parent_tool_use_id": null, "error": null, "usage": {"input_tokens": 120 … [truncated]

[... 5 events omitted — thinking blocks, tool loading, and web-search result payloads ...]

event: message
data: {"content": [{"text": "The **Claude Agent SDK** is Anthropic's framework that gives developers programmatic access to the same tools, agent loop, and context management that power Claude Code \u2014 enabling the creation of AI agents that can autonomously read files, run commands, search the w … [truncated]

event: message
data: {"subtype": "success", "duration_ms": 12879, "duration_api_ms": 12871, "is_error": false, "num_turns": 3, "session_id": "1566ffe4-2b20-4a68-82ff-283984b64451", "stop_reason": "end_turn", "total_cost_usd": 0.045893199999999995, "usage" … [truncated]

event: done
data:

Same interface, same image, different host. When nothing's calling it, Modal scales the sandbox to zero and you pay nothing.

Tear down so you aren't billed for idle resources:

%%bash
python hosting/modal/teardown.py

terminating sandbox sb-7R7zQ7TtX0h9eKZ8qslvwo
deleted volume research-agent-sessions

Tier 3 — Kubernetes: when you need to own the infrastructure

Tier 3 is for multi-tenant production, regulated environments, or anywhere you need full control over networking, isolation, and cost. The agent image and interface are still identical; what's new is the machinery around it:

  • A gateway in front that authenticates callers and only forwards session_ids they own. This is where the auth that server.py leaves out finally happens.
  • Pod-per-session routing (gateway → Redis → pod) so each conversation gets its own blast radius.
  • A standby pool of pre-warmed pods so new sessions don't pay cold-start latency.
  • Egress lockdown (NetworkPolicy + an allowlisting proxy) so a prompt-injected agent can reach api.anthropic.com and nothing else.
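For egress lockdown, the NetworkPolicy limits agent pods to the proxy, and the proxy decides which destinations are allowed. A minimal sketch of that decision, assuming an HTTP proxy that sees CONNECT request lines; allow_connect and the port 443 rule are assumptions rather than the proxy shipped in hosting/kubernetes/.

```python
ALLOWED = {("api.anthropic.com", 443)}  # port 443 is an assumption


def allow_connect(request_line):
    """Hypothetical allowlist check for a line like 'CONNECT host:port HTTP/1.1'."""
    parts = request_line.split()
    if len(parts) != 3 or parts[0] != "CONNECT":
        return False  # deny anything that is not a tunnel request
    host, sep, port = parts[1].rpartition(":")
    if not sep or not port.isdecimal():
        return False
    # Exact match on the normalized host, never a prefix or substring match.
    return (host.lower().rstrip("."), int(port)) in ALLOWED
```

Exact matching matters: a substring check would also accept a lookalike such as api.anthropic.com.example.net.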

The full manifests, gateway, and a step-by-step architecture walkthrough live in hosting/kubernetes/. It runs end-to-end on a local kind cluster with no cloud account:

cd hosting/kubernetes
ANTHROPIC_API_KEY=sk-ant-... ./kind-quickstart.sh

The quickstart prints bearer tokens for two demo tenants (alice and bob). The gateway scopes every session to the tenant that created it. Send the same curl -N POST /sessions/{id}/messages as in tiers 1 and 2, now aimed at the gateway on :8080 with an Authorization: Bearer <alice-token> header, and it works for alice; the same request with bob's token gets a 403. The README's "Deploying to your own cluster" section covers the registry and ingress changes for a real cluster.
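The gateway's routing decision can be sketched with a dict standing in for Redis. The Gateway class and the spawn_pod callback are this sketch's own helpers; the tenant scoping, the 403, the 401 for a request with no token, the standby pool, and spawning a pod when the pool is empty follow the Kubernetes tier's README.

```python
from collections import deque


class Gateway:
    """Hypothetical tenant-scoped, pod-per-session router."""

    def __init__(self, tokens, standby_pods, spawn_pod):
        self.tokens = tokens                # bearer token -> tenant name
        self.standby = deque(standby_pods)  # pre-warmed pods, not yet assigned
        self.spawn_pod = spawn_pod          # starts a new pod and returns it
        self.sessions = {}                  # session_id -> (tenant, pod); Redis stand-in

    def route(self, token, session_id):
        """Return (HTTP status, pod to forward to or None)."""
        tenant = self.tokens.get(token)
        if tenant is None:
            return 401, None  # unknown caller
        if session_id not in self.sessions:
            # First request claims a warm pod (or spawns one if the pool is empty) and records the owner.
            new_pod = self.standby.popleft() if self.standby else self.spawn_pod()
            self.sessions[session_id] = (tenant, new_pod)
        owner, pod = self.sessions[session_id]
        return (200, pod) if owner == tenant else (403, None)
```

With several gateway replicas, the claim step has to be atomic (for example, Redis SET with NX) so two replicas cannot assign different pods to the same new session.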

The Kubernetes tier builds on internal work by Joe Shamon and Ben Lehrburger.


Making it production-ready

Two production concerns you can wire up in a few lines each. The cells below show the code; the hosting docs cover the full production checklist (auth, graceful shutdown, idle-timeout tuning, autoscaling, cost controls).

Observability

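The SDK emits OpenTelemetry spans for every turn and tool call. Point it at your collector with two env vars; server.py needs no code changes. Telemetry in the underlying Claude Code CLI is opt-in, so you may also need CLAUDE_CODE_ENABLE_TELEMETRY=1 and an exporter setting (check the docs for your version):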

# In docker-compose.yml / modal_app.py / your k8s Deployment:
# OTEL_EXPORTER_OTLP_ENDPOINT=http://your-collector:4317
# OTEL_SERVICE_NAME=research-agent

Liveness

GET /health is already in server.py. Point your orchestrator's liveness probe at it (compose healthcheck:, Modal health checks, k8s livenessProbe).
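The build log shows that the Dockerfile purges curl, so a probe that runs inside the container (such as a compose healthcheck:) needs another HTTP client. A minimal sketch using Python's standard library; the healthy function, its timeout, and the injectable opener are assumptions.

```python
import http.client
import json
import urllib.request


def healthy(url="http://127.0.0.1:8000/health", timeout=3,
            opener=urllib.request.urlopen):
    """Hypothetical probe: True only for a 200 with {"status": "ok"}."""
    try:
        with opener(url, timeout=timeout) as response:
            return response.status == 200 and json.load(response) == {"status": "ok"}
    except (OSError, ValueError, http.client.HTTPException):
        # Connection errors, timeouts, HTTP errors, and bad JSON all count as unhealthy.
        return False
```

End the script with sys.exit(0 if healthy() else 1) (after importing sys) so the orchestrator can read the exit code. A k8s httpGet probe runs from outside the container and does not need this.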

Persistence beyond a volume

The /data volume mount is fine for single-host and Modal. For multi-host production, use a SessionStore adapter that mirrors transcripts to shared storage (S3, Postgres, Redis). Note that SessionStore is a mirror; the local disk write always happens first, and mirror failures emit mirror_error without interrupting the agent.
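The ordering guarantee is easiest to see in code. This sketch models only the semantics described above (local write first, best-effort mirror, mirror_error on failure); append_entry and the mirror and emit callbacks are hypothetical and are not the SDK's SessionStore interface.

```python
import json


def append_entry(path, entry, mirror, emit):
    """Hypothetical model of mirrored persistence, not the SDK API."""
    line = json.dumps(entry)
    # 1. The local write happens first; if it fails, the exception propagates.
    with open(path, "a", encoding="utf-8") as f:
        f.write(line + "\n")
    # 2. The mirror (S3, Postgres, Redis) is best effort.
    try:
        mirror(line)
    except Exception:
        # 3. Report the failure and let the agent keep running.
        emit({"type": "system", "subtype": "mirror_error"})
```

The practical consequence is that shared storage can fall behind the local transcript, so alert on mirror_error rather than ignoring it.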

Wire format

server.py streams raw SDK message types. That's fine for a cookbook; for a real API you'd define a stable wire format so SDK version bumps don't break clients.
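One way to do that is a small translation layer between the SDK's messages and your clients. The input fields match the streamed outputs earlier in this notebook; the to_wire function and the output schema (v, kind, and the rest) are invented for illustration.

```python
WIRE_VERSION = 1  # hypothetical schema version that you control


def to_wire(message):
    """Map one serialized SDK message to zero or more stable client events."""
    kind = message.get("type")
    if kind == "AssistantMessage":
        events = []
        for block in message.get("content", []):
            if "text" in block:
                events.append({"v": WIRE_VERSION, "kind": "text", "text": block["text"]})
            elif "name" in block and "input" in block:
                events.append({"v": WIRE_VERSION, "kind": "tool", "name": block["name"]})
            # Thinking blocks match neither branch and are not forwarded.
        return events
    if kind == "ResultMessage":
        return [{
            "v": WIRE_VERSION,
            "kind": "result",
            "ok": not message.get("is_error", False),
            "cost_usd": message.get("total_cost_usd"),
        }]
    return []  # system and unknown message types stay server-side
```

Dropping unknown types by default means a new SDK message type cannot reach clients until you choose to expose it.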


Choosing your tier

| Tier | What it gives you | Pick it when | Move up when |
|------|-------------------|--------------|--------------|
| 1. Docker | A container on a machine you control. Compose restarts it and a bind mount keeps /data. You operate one Docker host. | Dev loop, internal tools, single-tenant apps, cron/batch jobs. You can restart it by hand and nobody outside your network calls it. | Someone outside that machine needs a URL, or "restart it by hand" stops being acceptable. |
| 2. Modal | The same image behind a public HTTPS URL with scale-to-zero and remote builds. You operate nothing. | You want a callable endpoint today, traffic is bursty or zero most of the time, and a per-deploy bearer token is enough auth. | You need real multi-tenant isolation, network-level egress control, or your platform team requires workloads on their cluster. |
| 3. Kubernetes | Pod-per-session isolation, an authenticating gateway with tenant-scoped sessions, egress lockdown, and a warm standby pool. You operate the cluster, the gateway, and Redis. | Multi-tenant production, regulated environments, or you already run Kubernetes and want agents to follow the same operational model as everything else. | This is the top of this notebook's ladder; from here you tune autoscaling, multi-region routing, and durable session stores rather than migrating. |

The hosting guide's deployment patterns map directly onto these tiers:

  • Ephemeral sessions (pattern 1: one prompt, one process, exit) are tier 1a. There is no server; run the container from cron or a queue worker on any host.
  • Long-running and hybrid sessions (patterns 2 and 3, where a process holds or rehydrates conversation state across turns) are what server.py implements with resume= plus the /data volume. Tiers 1b, 2, and 3 all serve this shape and differ only in who keeps that process alive and how callers reach it.
  • A single container (pattern 4, many sessions multiplexed into one container) is exactly what tiers 1b and 2 run. Tier 3 exists for when that stops being acceptable and each session needs its own blast radius.


Appendix — Porting to other providers

Same hosting/Dockerfile, different deploy command. Each of these exposes port 8000 and gives you a URL; mount something at /data for persistence. If the URL is public and there is no gateway in front, set AGENT_AUTH_TOKEN as in tier 2.

Fly Machines

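fly launch --dockerfile hosting/Dockerfile --no-deploy  # run from claude_agent_sdk/
fly volumes create data --size 1
fly secrets set ANTHROPIC_API_KEY=sk-ant-...
# In fly.toml: set the internal port to 8000, mount the data volume at /data, and run `serve` as the command.
fly deploy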

E2B

from e2b import Sandbox
sbx = Sandbox(template="research-agent") # template built from hosting/Dockerfile
sbx.commands.run("./hosting/entrypoint.sh serve", background=True)
url = sbx.get_host(8000)

Daytona

from daytona import Daytona, CreateSandboxFromImageParams
sbx = Daytona().create(CreateSandboxFromImageParams(image="research-agent"))
sbx.process.exec("./hosting/entrypoint.sh serve")

Cloudflare Containers

import { Container } from "@cloudflare/containers";

// wrangler.toml points at hosting/Dockerfile
export class Agent extends Container { defaultPort = 8000 }

Vercel Sandbox

import { Sandbox } from "@vercel/sandbox";
const sbx = await Sandbox.create({ image: "research-agent", ports: [8000] });
await sbx.runCommand({ cmd: "./hosting/entrypoint.sh", args: ["serve"], detached: true });