Claude Cookbook

Orchestrate subagents at scale with dynamic workflows

Trigger a dynamic workflow from the Agent SDK to fact-check a report against source documents with parallel verifier and skeptic subagents.

Preston Tuggle
@preston-tuggle
Jimmy Chan
@jimmyechan-ant
Published on July 22, 2026

Introduction

Fact-checking a draft investor update means checking many independent claims, applying real judgment to each, and making sure the verification actually runs. That is more work than one context window comfortably holds. Dynamic workflows are a Claude Code feature for tasks like this one, which need more agents than a single conversation can coordinate.

Instead of orchestrating turn by turn, Claude writes a JavaScript orchestration script for the task and passes it to the Workflow tool, whose runtime executes it in the background. The script spawns subagents in parallel or in stages, holds their results in variables, and applies the connecting logic (filtering, loops, verification passes) in plain code. Because the Agent SDK drives the Claude Code runtime, you can launch a workflow straight from Python.

Each of those subagents is a full Claude Code agent. It starts with a clean context, sees only the prompt the script gives it, and works in your session's working directory with the tool allowlist you configured. Every agent runs on your session's model by default, but the script can route a stage to a different one: a cheaper model for mechanical extraction and the strongest one for the hard judgment calls. You steer that from your prompt, or override every agent at once with the CLAUDE_CODE_SUBAGENT_MODEL environment variable. The runtime keeps up to 16 agents running concurrently (fewer on machines with limited CPU cores) and caps a run at 1,000 agents; a workflow that plans more work than the concurrency limit queues it until a slot frees up.
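
One way to picture the queueing behavior is a semaphore with 16 slots. The sketch below is a stand-in built on asyncio, not the runtime's actual scheduler: fake_agent and run_with_limits are hypothetical names.

```python
import asyncio

MAX_CONCURRENT = 16  # concurrency ceiling described above


async def run_with_limits(n_agents: int, limit: int = MAX_CONCURRENT):
    """Hypothetical model of the concurrency limit. Returns (results, peak concurrency)."""
    slots = asyncio.Semaphore(limit)
    running = peak = 0

    async def fake_agent(i: int) -> int:
        nonlocal running, peak
        async with slots:  # waits here until a slot frees up
            running += 1
            peak = max(peak, running)
            await asyncio.sleep(0.01)  # stands in for the agent's work
            running -= 1
        return i

    results = await asyncio.gather(*(fake_agent(i) for i in range(n_agents)))
    return results, peak


results, peak = asyncio.run(run_with_limits(40))
print(len(results), peak)  # 40 16
```

All 40 stand-in agents finish, but no more than 16 run at once. Inside a notebook, where an event loop is already running, use await run_with_limits(40) in place of asyncio.run().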

Because the plan lives in code instead of a model's context window, every item gets the same treatment and verification runs because the script says so. A single run can coordinate dozens to hundreds of agents, and the script is a file you can read, edit, save, and re-run. The cost is tokens: many subagents consume substantially more of them than one agent does. A workflow is worth it when a task outgrows one context window, when verification has to be enforced by structure, or when the orchestration itself is worth keeping.

By the end of this cookbook, you'll be able to:

  • Decide when a task calls for a dynamic workflow instead of a single agent or subagents
  • Trigger a dynamic workflow from the Python Agent SDK and stream its progress
  • Read the orchestration script Claude writes and recognize the patterns inside it (fan-out, adversarial verification)

The worked example fact-checks a draft investor update against its source documents. The same shape (many pieces, real judgment, a verification step) shows up in document audits, content migrations, research synthesis, and triage queues.

Note: All company names, metrics, and customer data in this notebook are fictional and generated for demonstration purposes.

Prerequisites

Required knowledge:

  • Python fundamentals, including async/await
  • Familiarity with the Claude Agent SDK basics (query() and ClaudeAgentOptions). See notebook 00 if you're new to it.

Required tools:

The Agent SDK bundles the Claude Code CLI it drives, and dynamic workflows live in that runtime. They require CLI v2.1.154 or later, which claude-agent-sdk 0.2.90 and up bundle. The install cell below sets that minimum version, so there is nothing else to set up.

Dynamic workflows are available on all paid plans, with Anthropic API access, and on Amazon Bedrock, Google Cloud's Agent Platform, and Microsoft Foundry; see the dynamic workflows documentation for the current details.

Cost note: workflows spawn many subagents, so they use meaningfully more tokens than a single-agent session. Budget roughly $2 to $4 in API usage to run this notebook end to end, and more if a stage fails and the run retries. The workflow run prints its cost when it finishes (the sample run in this notebook reported $0.60).

Setup

Install the SDK and load your API key. The version floor below guarantees an SDK release whose bundled Claude Code CLI supports dynamic workflows, and the next cell checks it. If you upgraded the SDK in a kernel that had already imported an older version, restart the kernel so Python picks up the new one.

%%capture
%pip install -U "claude-agent-sdk>=0.2.90" python-dotenv

import re
import shutil
import time
from pathlib import Path

from dotenv import load_dotenv
from IPython.display import Markdown, display

import claude_agent_sdk
from claude_agent_sdk import (
    AssistantMessage,
    ClaudeAgentOptions,
    ResultMessage,
    TaskNotificationMessage,
    TaskProgressMessage,
    TextBlock,
    ToolResultBlock,
    ToolUseBlock,
    UserMessage,
    query,
)

load_dotenv()

MODEL = "claude-sonnet-5-5"

# Dynamic workflows require Claude Code v2.1.154+; SDK 0.2.90 and later bundle a compatible CLI.
version_match = re.match(r"(\d+)\.(\d+)\.(\d+)", claude_agent_sdk.__version__)
sdk_version = tuple(int(g) for g in version_match.groups()) if version_match else (0, 0, 0)
assert sdk_version >= (0, 2, 90), (
    f"claude-agent-sdk {claude_agent_sdk.__version__} is too old for dynamic workflows - "
    "re-run the install cell, then restart the kernel"
)
print(f"claude-agent-sdk {claude_agent_sdk.__version__}")

claude-agent-sdk 0.2.168

Create the OrbitCart workspace

Our fictional company is OrbitCart, an online cycling-gear store. The next cell writes a small workspace to disk: investor_update.md, a draft investor update that makes 10 factual claims, and a sources/ directory holding the ground truth those claims should trace back to (a monthly sales CSV, customer survey results, an uptime report, and a file of press mentions).

The draft has problems planted in it so the workflow has something real to catch:

  • Claims 1, 4, 5, and 6 contradict the sources. The sales CSV puts Q2 revenue at $4.61M, which is 28% above Q1, while the draft claims $4.8M and 42%. The survey puts NPS at 62, not 71. The uptime report averages 99.71% for the quarter (including a six-hour May incident), not 99.99%. TechPedal called OrbitCart "one of the fastest-growing online cycling retailers", not "the fastest-growing cycling retailer".
  • Claims 7 and 8 are unverifiable. No source mentions the June flash sale or support resolution times.
  • Claims 2, 3, 9, and 10 are supported by at least one source.
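
The numeric parts of this answer key are easy to recompute by hand. Here is a minimal sketch that inlines the figures from the sales CSV and uptime report rather than reading the files; treating the quarter's uptime as an unweighted mean of the three months is an assumption, though it matches the report's 99.71%.

```python
import csv
import io

# Figures copied from the workspace's monthly_sales.csv (new_customers column omitted).
SALES_CSV = """\
month,revenue_usd,orders
2026-01,1150000,9800
2026-02,1180000,10100
2026-03,1270000,9900
2026-04,1480000,12800
2026-05,1520000,12400
2026-06,1610000,13200
"""

rows = list(csv.DictReader(io.StringIO(SALES_CSV)))
q1_rows, q2_rows = rows[:3], rows[3:]

q1_revenue = sum(int(r["revenue_usd"]) for r in q1_rows)
q2_revenue = sum(int(r["revenue_usd"]) for r in q2_rows)
growth_pct = (q2_revenue - q1_revenue) / q1_revenue * 100
q2_orders = sum(int(r["orders"]) for r in q2_rows)

# Assumption: quarter uptime is the unweighted mean of April, May, and June.
monthly_uptime = [99.97, 99.18, 99.98]
avg_uptime = sum(monthly_uptime) / len(monthly_uptime)

print(f"Claim 1: ${q2_revenue / 1e6:.2f}M, up {growth_pct:.0f}%")  # Claim 1: $4.61M, up 28%
print(f"Claim 2: {q2_orders:,} orders")  # Claim 2: 38,400 orders
print(f"Claim 5: {avg_uptime:.2f}% uptime")  # Claim 5: 99.71% uptime
```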

Agents work on files, so the data lives on disk, but we create it in the notebook so you can see exactly what the agents will see. After the run we'll compare the workflow's verdicts against this answer key.

WORKSPACE = Path("orbitcart_data").resolve()
SOURCES = WORKSPACE / "sources"
SOURCES.mkdir(parents=True, exist_ok=True)

# --- The draft investor update: 10 claims for the fact-check workflow ---
(WORKSPACE / "investor_update.md").write_text("""\
# OrbitCart - Q2 2026 Investor Update (DRAFT)
*Prepared by the founding team. Not yet reviewed.*
Dear investors,
Q2 was OrbitCart's strongest quarter yet. Highlights:
1. **Revenue:** Q2 revenue reached **$4.8M, up 42% from Q1**.
2. **Order volume:** We processed **over 38,000 orders** in the quarter.
3. **Customers:** Our active customer base grew to **12,400**.
4. **Customer love:** We earned a **Net Promoter Score of 71**.
5. **Reliability:** The platform maintained **99.99% uptime** across the quarter.
6. **Press:** TechPedal called us **"the fastest-growing cycling retailer in North America."**
7. **Growth:** Our June flash sale was **the biggest single sales day in company history**.
8. **Support:** Customer support resolution time improved to **under 4 hours**.
9. **Catalog:** We launched **3 new product categories** this quarter.
10. **Trust:** **Zero customer data was lost** during the brief May service interruption.
We look forward to discussing these results at the board meeting.
- The OrbitCart team
""")

# --- Source documents: the ground truth the claims should trace back to ---
(SOURCES / "monthly_sales.csv").write_text("""\
month,revenue_usd,orders,new_customers
2026-01,1150000,9800,1020
2026-02,1180000,10100,990
2026-03,1270000,9900,1100
2026-04,1480000,12800,1410
2026-05,1520000,12400,1380
2026-06,1610000,13200,1640
""")

(SOURCES / "customer_survey.txt").write_text("""\
OrbitCart Customer Survey - Q2 2026 Results
Survey window: June 10-17, 2026 | Responses: 2,140
Net Promoter Score (NPS): 62 (Q1: 58)
Active customers at end of Q2: 12,400
Support satisfaction (CSAT): 4.4 / 5
Selected verbatim feedback:
- "Ordering was painless and the bike arrived two days early." (Pro customer, Denver)
- "Great selection, but I wish there were more filter options." (Free customer, Toronto)
- "The team plan made it easy to outfit our whole shop." (Team customer, Portland)
""")

(SOURCES / "uptime_report.txt").write_text("""\
OrbitCart Platform Reliability Report - Q2 2026
April 2026: 99.97% uptime, no incidents
May 2026: 99.18% uptime
- May 14: checkout degraded for 5h 58m during a database failover.
No customer data was lost. Root cause: connection pool exhaustion.
June 2026: 99.98% uptime, no incidents
Quarter average: 99.71%
""")

(SOURCES / "press_coverage.md").write_text("""\
# Press mentions - Q2 2026
## TechPedal, May 3, 2026
"OrbitCart has quietly become one of the fastest-growing online cycling retailers
in North America, on the strength of a no-friction checkout and a generous
returns window."
## Gear & Grease Weekly, June 21, 2026
"The Portland-based startup recently expanded into bike maintenance tools, indoor
training equipment, and cycling apparel - three categories that traditional bike
shops have struggled to move online."
""")

print(f"Workspace: {WORKSPACE.name}/")
print(f"Investor update claims: 10 | Source documents: {len(list(SOURCES.iterdir()))}")

Workspace: orbitcart_data/
Investor update claims: 10 | Source documents: 4

Subagents vs. workflows

The Agent SDK already gives you two ways to run a multi-step task, and dynamic workflows add a third. The difference between them comes down to one question: who holds the plan?

| | Single agent | Subagents | Dynamic workflow |
|---|---|---|---|
| What it is | One agent works step by step | Workers the lead agent spawns | A script the runtime executes |
| Who decides what runs next | Claude, turn by turn | Claude, turn by turn | The script |
| Where intermediate results live | Claude's context window | The lead agent's context window | Script variables |
| What's repeatable | The prompt | The worker definitions | The orchestration itself |
| Scale | One context window | A few delegated tasks per turn | Dozens to hundreds of agents per run |
| Interruption | Restarts the turn | Restarts the turn | Resumable within the same session |

With subagents (the pattern from notebook 01), Claude is the orchestrator. It decides turn by turn what to delegate, and nothing guarantees that it delegates every piece, combines the results at the end, or verifies anything. Every worker's result lands back in the lead agent's context, which is fine for four delegations but not for four hundred. The plan also lives only in Claude's context: interrupt the run and the work restarts from scratch.

A dynamic workflow flips each of those properties. A script decides what runs, intermediate results live in script variables, and the script itself is an artifact you can read, save, edit, and re-run. The price is tokens, since a workflow spawns many subagents. Reach for one when the task is bigger than one context window, when you want verification enforced by structure, or when the orchestration itself is worth keeping.
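
A back-of-the-envelope sketch shows why the location of intermediate results matters. The token sizes below are made-up placeholders and lead_context_tokens is a hypothetical helper; it counts only worker output that reaches the lead agent, ignoring the prompt and the script itself.

```python
TOKENS_PER_RESULT = 1_500  # assumption: size of one worker's result
TOKENS_PER_REPORT = 2_000  # assumption: size of the workflow's final report


def lead_context_tokens(n_workers: int, use_workflow: bool) -> int:
    """Hypothetical estimate of worker output landing in the lead agent's context."""
    if use_workflow:
        # Results stay in script variables; only the returned report comes back.
        return TOKENS_PER_REPORT
    # With subagents, every worker's result is appended to the lead context.
    return n_workers * TOKENS_PER_RESULT


for n in (4, 400):
    print(n, lead_context_tokens(n, False), lead_context_tokens(n, True))
# 4 6000 2000
# 400 600000 2000
```

The workers spend their tokens either way; what changes is how much of their output the lead agent has to hold.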

Anatomy of a dynamic workflow

Triggering a workflow from the Agent SDK takes two things:

  1. Allow the Workflow tool in allowed_tools. This is the tool Claude calls to launch a workflow; the SDK auto-approves tools on this list.
  2. Ask for a workflow in your prompt in plain words: "use a workflow to…". Claude treats a direct request like that as an opt-in to orchestration-as-a-script instead of turn-by-turn work. (The interactive CLI adds a keyword trigger and an /effort ultracode mode; from the SDK, a plainly worded request is all you need.)
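
Those two steps can be sketched in a few lines. The helper names (workflow_kwargs, launch) and the prompt are hypothetical, and passing CLAUDE_CODE_SUBAGENT_MODEL through the options' env field is an assumption about one convenient way to set that variable for the CLI process.

```python
from typing import Optional

# Step 2: ask for a workflow in plain words (hypothetical task).
PROMPT = "Use a workflow to summarize every file in sources/."


def workflow_kwargs(cwd: str, subagent_model: Optional[str] = None) -> dict:
    """Hypothetical helper: keyword arguments for ClaudeAgentOptions."""
    # Step 1: put Workflow on the allowlist.
    kwargs = {"cwd": cwd, "allowed_tools": ["Read", "Glob", "Grep", "Workflow"]}
    if subagent_model:
        # Assumption: env values are forwarded to the Claude Code process.
        kwargs["env"] = {"CLAUDE_CODE_SUBAGENT_MODEL": subagent_model}
    return kwargs


async def launch(prompt: str, cwd: str) -> None:
    """Hypothetical helper: print the type of each streamed message."""
    # Imported here so the rest of the sketch loads without the SDK installed.
    from claude_agent_sdk import ClaudeAgentOptions, query

    options = ClaudeAgentOptions(**workflow_kwargs(cwd))
    async for msg in query(prompt=prompt, options=options):
        print(type(msg).__name__)


print(workflow_kwargs("orbitcart_data"))
```

In a notebook cell, await launch(PROMPT, "orbitcart_data") would start a real, billed run.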

When Claude calls the Workflow tool, it passes a complete JavaScript orchestration script it wrote for your task. The runtime executes that script in the background: your query() stream stays live and progress events flow back while agents run. Because the launch is one turn and the completion is another, the stream yields a ResultMessage for each turn. The last one carries the final result, and the run_agent() helper below keeps that one.

In the SDK there are no interactive permission prompts. Tool calls follow the permission rules you configure, which is why we set an explicit allowed_tools list. (You may still see a read-only call such as Bash succeed outside the allowlist: non-interactive runs auto-allow read-only commands and deny the rest.) The subagents the workflow spawns run in acceptEdits mode and inherit that allowlist.
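
The one-result-per-turn behavior is easy to trip over: code that stops at the first result gets the launch acknowledgment instead of the findings. A minimal sketch, using hypothetical FakeResult and FakeProgress classes and canned text in place of the SDK's real message stream:

```python
import asyncio
from dataclasses import dataclass


@dataclass
class FakeResult:  # hypothetical stand-in for ResultMessage
    result: str


@dataclass
class FakeProgress:  # hypothetical stand-in for TaskProgressMessage
    tool_uses: int


async def fake_stream():
    yield FakeResult("Workflow launched")  # end of the launch turn
    yield FakeProgress(9)  # agents are still running
    yield FakeResult("Final report")  # end of the completion turn


async def first_result(stream):
    async for msg in stream:
        if isinstance(msg, FakeResult):
            return msg.result  # stops too early


async def last_result(stream):
    final = None
    async for msg in stream:
        if isinstance(msg, FakeResult):
            final = msg.result  # overwrite, then keep draining the stream
    return final


print(asyncio.run(first_result(fake_stream())))  # Workflow launched
print(asyncio.run(last_result(fake_stream())))  # Final report
```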

Four things are worth knowing before the first run:

  • The script is a real artifact. The runtime writes it to a file under your session's directory in ~/.claude/projects/ and includes the path in the tool result, so run_agent() below can capture it. We read the script after the run.
  • Findings return to the script instead of landing in report files. Workflow agents hand back what they find as their return value, which is how the results reach script variables. In our runs, an agent that tried to write a report-style file such as SUMMARY.md was told to return the content instead. Real work products (converted documents, code, data files) write to disk normally.
  • Runs can fail and resume. If a stage fails mid-run (for example an agent exhausting its structured-output retries), you'll see a [Failed] notification in the log and Claude typically relaunches the workflow. Agents that already completed return cached results, so the retry mostly redoes the failed stage; expect the cost to rise accordingly. That is the resumability at work, not a broken notebook.
  • Behavior and limits. A workflow runs up to 16 agents concurrently (fewer on machines with limited CPU cores) and at most 1,000 agents per run. The orchestration script itself can't touch your filesystem or shell; only the agents it spawns can. A stopped run is resumable within the same session; a new session starts it fresh.
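
The resume behavior resembles memoization: finished agents replay a stored result, and the retry mostly redoes the failed stage. This sketch keys its own cache by a label, and all function names are hypothetical.

```python
cache = {}  # label -> result; stands in for the session's stored agent results
calls = []  # records which agents actually did work


def cached_agent(label, work):
    """Hypothetical: run work() once per label. A failure stores nothing."""
    if label not in cache:
        calls.append(label)
        cache[label] = work()
    return cache[label]


def toy_workflow(report_fails: bool) -> str:
    verdicts = [
        cached_agent(f"verify-{n}", lambda n=n: f"verdict {n}") for n in (1, 2, 3)
    ]

    def report() -> str:
        if report_fails:
            raise RuntimeError("simulated stage failure")
        return f"report over {len(verdicts)} verdicts"

    return cached_agent("report", report)


try:
    toy_workflow(report_fails=True)  # first launch fails in the last stage
except RuntimeError:
    pass

outcome = toy_workflow(report_fails=False)  # relaunch reuses the three verdicts
print(calls)  # ['verify-1', 'verify-2', 'verify-3', 'report', 'report']
```

The verifiers run once and the report stage runs twice.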

We hand-roll a small logger here instead of reusing the folder's agent_visualizer helpers, because workflows emit TaskProgressMessage and TaskNotificationMessage events those helpers don't cover. The next cell defines the helpers we'll use for the run: run_agent() streams a query and prints a compact activity log, workflow_options() builds the ClaudeAgentOptions, and show_script() displays the orchestration script Claude generated.

# The Workflow tool result mentions the persisted script path and task ID in plain
# text; these regexes scrape it. A convenience for this demo, not a stable API.
SCRIPT_PATH_RE = re.compile(r"Script file: (.+?\.js)")
TASK_ID_RE = re.compile(r"Task ID: (\S+)")


async def run_agent(prompt: str, options: ClaudeAgentOptions) -> dict:
    """Stream a query through the Agent SDK and print a compact activity log.

    Returns a dict with the final result text, the total cost, and - when a
    workflow ran - the path of the orchestration script Claude generated.
    """
    info = {"result": None, "cost_usd": None, "script_path": None}
    last_tool_count = 0  # throttle progress lines
    started = time.monotonic()

    async for msg in query(prompt=prompt, options=options):
        if isinstance(msg, AssistantMessage):
            for block in msg.content:
                if isinstance(block, TextBlock):
                    # Show the first line of Claude's narration
                    if narration := block.text.strip():
                        print(f"\nClaude: {narration.splitlines()[0]}")
                elif isinstance(block, ToolUseBlock):
                    if block.name == "Workflow":
                        script = block.input.get("script", "")
                        n_lines = len(script.splitlines())
                        print(
                            f"\n[Workflow tool] Claude wrote a {n_lines}-line orchestration script"
                        )
                    else:
                        print(f" -> {block.name}")
        elif isinstance(msg, UserMessage):
            blocks = msg.content if isinstance(msg.content, list) else []
            for block in blocks:
                if not isinstance(block, ToolResultBlock):
                    continue
                text = block.content if isinstance(block.content, str) else str(block.content)
                if match := SCRIPT_PATH_RE.search(text):
                    info["script_path"] = match.group(1)
                    task = TASK_ID_RE.search(text)
                    task_id = task.group(1) if task else "?"
                    print(f"[Launched] Workflow running in the background (task {task_id})")
        elif isinstance(msg, TaskProgressMessage):
            # Progress arrives every few seconds; print a line every ~8 new agent tool calls
            tools = msg.usage.get("tool_uses", 0)
            if tools - last_tool_count >= 8:
                last_tool_count = tools
                tokens = msg.usage.get("total_tokens", 0)
                seconds = msg.usage.get("duration_ms", 0) / 1000
                print(
                    f"    ... {tools:>3} agent tool calls | {tokens:>9,} tokens | {seconds:>4.0f}s"
                )
        elif isinstance(msg, TaskNotificationMessage):
            print(f"[{msg.status.capitalize()}] {msg.summary}")
        elif isinstance(msg, ResultMessage):
            # A background workflow yields one result per turn: the launch turn, then the
            # final turn after the workflow completes. Keep the latest and report once.
            info["result"] = msg.result
            info["cost_usd"] = msg.total_cost_usd

    cost = f" | ${info['cost_usd']:.2f}" if info["cost_usd"] is not None else ""
    minutes = (time.monotonic() - started) / 60
    print(f"\n=== Run complete in {minutes:.1f} min{cost} ===")
    return info


def show_script(info: dict) -> None:
    """Render the orchestration script Claude generated during a run."""
    path = info.get("script_path")
    if not path or not Path(path).exists():
        print("No workflow script was generated in this run.")
        return
    display(Markdown(f"```javascript\n{Path(path).read_text()}\n```"))


def workflow_options() -> ClaudeAgentOptions:
    """ClaudeAgentOptions for a workflow-enabled agent working in the OrbitCart workspace."""
    return ClaudeAgentOptions(
        cwd=str(WORKSPACE),
        model=MODEL,
        allowed_tools=["Read", "Write", "Edit", "Glob", "Grep", "Workflow"],
        permission_mode="acceptEdits",
        max_turns=40,
        setting_sources=[],  # self-contained: don't load user/project Claude Code settings
    )

Example: fact-check the investor update

The job: legal won't sign off on investor_update.md until every claim is traced to a source document. There are 10 claims and four source files.

Why a workflow: a single agent checking 10 claims accumulates every source document in its context and starts skimming by claim 7. "Double-check your findings" is also just an instruction, and under context pressure it gets skipped. The workflow below makes verification structural:

  1. Extract: one agent reads the draft and pulls out every factual claim
  2. Verify: one agent per claim, each reading the sources fresh in its own clean context
  3. Adversarial check: a skeptic agent challenges every "confirmed" verdict before it's accepted
  4. Report: one agent compiles the verdicts into a go/no-go report
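
The control flow of those four stages can be sketched in Python with stubbed agents. This is not the JavaScript Claude generates: the function names are hypothetical, only four of the claims are included, and the verdicts are canned, with claim 6 deliberately confirmed by mistake so the skeptic has something to overturn.

```python
import asyncio

# Hypothetical canned answers standing in for model output.
FIRST_PASS = {2: "confirmed", 4: "contradicted", 6: "confirmed", 7: "unverifiable"}
SKEPTIC_REFUTES = {6}
skeptic_calls = []


async def extract() -> list:
    return sorted(FIRST_PASS)


async def verify(claim: int) -> dict:
    return {"claim": claim, "verdict": FIRST_PASS[claim]}


async def skeptic(v: dict) -> dict:
    skeptic_calls.append(v["claim"])
    if v["claim"] in SKEPTIC_REFUTES:
        return {**v, "verdict": "contradicted"}
    return v


async def challenge(v: dict) -> dict:
    # Plain control flow decides which verdicts reach a skeptic.
    return await skeptic(v) if v["verdict"] == "confirmed" else v


async def fact_check() -> dict:
    claims = await extract()  # 1. Extract
    verdicts = await asyncio.gather(*map(verify, claims))  # 2. Verify (fan-out)
    checked = await asyncio.gather(*map(challenge, verdicts))  # 3. Adversarial check
    return {v["claim"]: v["verdict"] for v in checked}  # 4. Report (reduced to a dict)


final = asyncio.run(fact_check())
print(final)
# {2: 'confirmed', 4: 'contradicted', 6: 'contradicted', 7: 'unverifiable'}
```

No confirmed verdict can reach the report without passing through skeptic(), because the code has no other path.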

This is the fan-out + adversarial verification pattern. Notice how much of the prompt below describes the shape of the work rather than the task itself. With workflows, the prompt describes the harness you want.

FACT_CHECK_PROMPT = """\
Use a workflow to fact-check the draft investor update at investor_update.md against
the source documents in sources/.

Structure the workflow exactly like this:

1. EXTRACT: one agent reads investor_update.md and extracts its ten numbered
   highlights as structured output (claim number, claim text). Keep the draft's own
   numbering 1-10 and treat each numbered highlight as exactly one claim, even when it
   bundles two figures.
2. VERIFY: one agent per claim, running in parallel. Each verifier reads the source
   documents in sources/ and returns a verdict as structured output:
   - "confirmed" if a source directly supports the claim (quote the supporting line)
   - "contradicted" if a source conflicts with it (quote the conflicting line and
     state the correct figure)
   - "unverifiable" if no source covers it
   Verifiers must quote the exact lines they relied on. Pay attention to subtle
   differences between what a source says and what the draft claims it says.
3. SKEPTIC: for every "confirmed" verdict, one skeptic agent re-reads the cited
   source and tries to refute the confirmation. If the skeptic finds the citation
   does not actually support the claim, the verdict changes to "contradicted".
4. REPORT: one final agent compiles a markdown fact-check report: a table of every
   claim with its verdict and evidence, then a summary of what must be fixed before
   the update can be sent. Return this report as the workflow result.

The working directory is already set to the folder containing these files. Refer to
every file by relative path (e.g. investor_update.md, sources/monthly_sales.csv) in
the script and in agent prompts; do not embed absolute paths.
"""
factcheck_info = await run_agent(FACT_CHECK_PROMPT, workflow_options())

-> Skill

[Workflow tool] Claude wrote a 79-line orchestration script
[Launched] Workflow running in the background (task wl0y94urk)

Claude: The fact-check workflow is running in the background (run ID `wf_1f07705a-65b`). It has four stages:
    ...   9 agent tool calls |    38,330 tokens |   12s
    ...  17 agent tool calls |    65,728 tokens |   19s
    ...  25 agent tool calls |    93,097 tokens |   27s
    ...  33 agent tool calls |   132,471 tokens |   35s
    ...  41 agent tool calls |   171,435 tokens |   43s
    ...  50 agent tool calls |   198,723 tokens |   52s
[Completed] Dynamic workflow "Extract, verify, skeptic-check, and report on claims in investor_update.md" completed

Claude: The workflow finished. Of the ten claims, four are contradicted, two are unverifiable, and four are confirmed (some with wording caveats). The skeptic upheld all four confirmations, so none were flipped to contradicted.

=== Run complete in 1.3 min | $0.60 ===

display(Markdown(factcheck_info["result"] or "_(no result returned)_"))

Check the verdicts against the answer key, which lists the problems we planted in the data:

| Claim | Planted truth |
|---|---|
| 1. "$4.8M, up 42%" | Contradicted. The CSV totals $4.61M for Q2, up 28% from Q1's $3.6M |
| 4. "NPS of 71" | Contradicted. The survey says 62 |
| 5. "99.99% uptime" | Contradicted. The reliability report says 99.71%, with a 6-hour May incident |
| 6. TechPedal quote | Contradicted. The article says "one of the fastest-growing online cycling retailers", not "the fastest-growing" |
| 7. Flash sale, 8. Support times | Unverifiable. No source covers either |
| 2, 3, 9, 10 | Supported by a source |
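
If you repeat the run, it may help to score it against this key in code. A minimal sketch, assuming you have copied the report's verdicts into a dict by hand; compare() and its category names are hypothetical, and the sample run is invented.

```python
ANSWER_KEY = {
    **dict.fromkeys((1, 4, 5, 6), "contradicted"),
    **dict.fromkeys((7, 8), "unverifiable"),
    **dict.fromkeys((2, 3, 9, 10), "confirmed"),
}


def compare(verdicts: dict) -> dict:
    """Hypothetical helper: sort mismatches by which way they err."""
    diff = {"too_lenient": [], "stricter": [], "mislabeled": []}
    for claim, truth in sorted(ANSWER_KEY.items()):
        got = verdicts.get(claim)
        if got == truth:
            continue
        if got == "confirmed":
            diff["too_lenient"].append(claim)  # a bad claim was let through
        elif truth == "confirmed":
            diff["stricter"].append(claim)  # a supported claim was not confirmed
        else:
            diff["mislabeled"].append(claim)  # any other mismatch on a bad claim
    return diff


# Invented sample: matches the key except that claim 3 was flagged.
sample_run = {**ANSWER_KEY, 3: "unverifiable"}
print(compare(sample_run))  # {'too_lenient': [], 'stricter': [3], 'mislabeled': []}
```

Of the three categories, too_lenient is the one that should stay empty.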

Claim 6 is the one worth dwelling on. A single rushed agent often glosses over the difference between "the fastest-growing" and "one of the fastest-growing." The misquote is much harder to slip past a dedicated verifier with nothing else in its context, and if that verifier did confirm it, a skeptic would get a second look. That precision comes from the structure of the workflow rather than from a smarter model.
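
A small sketch suggests why this misquote is easy to miss on a skim. It compares a loose word-overlap score with a verbatim check; both checks are illustrative stand-ins, not how the verifier agents work.

```python
import re

DRAFT_QUOTE = "the fastest-growing cycling retailer in North America"
SOURCE_TEXT = (
    "OrbitCart has quietly become one of the fastest-growing online cycling retailers\n"
    "in North America, on the strength of a no-friction checkout and a generous\n"
    "returns window."
)


def words(text: str) -> list:
    """Hypothetical tokenizer: lowercase words, keeping hyphens."""
    return re.findall(r"[a-z-]+", text.lower())


draft, source = words(DRAFT_QUOTE), words(SOURCE_TEXT)

# Loose check: share of the draft's words that appear anywhere in the source.
overlap = sum(w in source for w in draft) / len(draft)

# Strict check: the draft's words appear as one contiguous run of whole words.
verbatim = f" {' '.join(draft)} " in f" {' '.join(source)} "

print(f"overlap={overlap:.0%} verbatim={verbatim}")  # overlap=86% verbatim=False
```

Six of the seven words match, yet the quote never appears in the source.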

Don't be surprised if the workflow comes back stricter than our answer key on the supported claims. Claims 3, 9, and 10 are the kind a skeptic pass tends to challenge: the survey confirms the 12,400 figure but no source establishes a prior baseline for "grew" (claim 3); the press article says the company "recently expanded" into three categories without confirming the launches happened within Q2 (claim 9); and while no data was lost in May, a skeptic may object to calling a six-hour outage a "brief" interruption (claim 10). Whether your run confirms them or flags them, that's the adversarial check doing its job. An over-strict flag costs a minute of human review; an under-strict pass costs credibility with investors.

Reading the script Claude wrote

The most instructive artifact is the script itself, because it shows how the work was organized. The Workflow tool result included a path to the persisted script, and run_agent() captured it. As you read the script, note the schema option that forces verifiers to return structured verdicts, and the plain-JavaScript logic between phases: routing only the confirmed verdicts to skeptics costs zero tokens.

show_script(factcheck_info)
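
The script differs from run to run, but the schema-plus-routing idea can be sketched in Python. The field names (claim, verdict, quote) are assumptions, the sample verdicts are hand-written from the source files, and conforms() is a toy checker for this one schema shape rather than a full JSON Schema validator.

```python
# Hypothetical verdict schema; Claude may choose different field names.
VERDICT_SCHEMA = {
    "type": "object",
    "properties": {
        "claim": {"type": "integer"},
        "verdict": {
            "type": "string",
            "enum": ["confirmed", "contradicted", "unverifiable"],
        },
        "quote": {"type": "string"},
    },
    "required": ["claim", "verdict", "quote"],
}
PY_TYPES = {"integer": int, "string": str}


def conforms(obj: dict, schema: dict) -> bool:
    """Toy check of required keys, basic types, and enum values."""
    if any(key not in obj for key in schema["required"]):
        return False
    for key, rule in schema["properties"].items():
        if key not in obj:
            continue
        if not isinstance(obj[key], PY_TYPES[rule["type"]]):
            return False
        if "enum" in rule and obj[key] not in rule["enum"]:
            return False
    return True


verdicts = [
    {"claim": 4, "verdict": "contradicted", "quote": "Net Promoter Score (NPS): 62"},
    {"claim": 10, "verdict": "confirmed", "quote": "No customer data was lost."},
]

# A fixed set of verdict values makes routing an exact comparison, with no model call.
to_skeptic = [v["claim"] for v in verdicts if v["verdict"] == "confirmed"]
print(all(conforms(v, VERDICT_SCHEMA) for v in verdicts), to_skeptic)  # True [10]
```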

How to read a workflow script

Every workflow script uses the same building blocks. The full option set is documented in the Workflow tool entry of the Agent SDK reference, but you can learn most of it by mapping these common primitives to the script your run produced:

| Primitive | What it does |
|---|---|
| export const meta = {name, description, phases} | Declares the workflow's name and phases; the progress UI groups agents under these phases |
| agent(prompt, options) | Spawns one subagent with a clean context: it sees only the prompt string it's given, nothing else. Options can set a label, a phase, a JSON schema for structured output, and a model |
| parallel([...]) | Runs a batch of agents concurrently and waits for all of them (a barrier) before continuing |
| pipeline(items, stage1, stage2, ...) | Runs each item through a sequence of stages independently, so item A can be in stage 2 while item B is still in stage 1 |
| phase("...") | Marks which phase the following agents belong to |
| Plain JavaScript between calls | Filtering, deduplication, merging, and loops, all exact, instant, and free of token cost |
| return {...} | Whatever the script returns is what comes back to your session |
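
The difference between parallel() and pipeline() is easiest to see in the order work finishes. The sketch below is an asyncio analogy for the two behaviors, not the runtime's implementation; the function names and delays are made up, with item B deliberately slower than item A.

```python
import asyncio

DELAYS = {"A": 0.01, "B": 0.1}  # assumption: seconds each item takes per stage


async def stage(name: str, item: str, log: list) -> str:
    """Hypothetical agent call: wait, then record completion."""
    await asyncio.sleep(DELAYS[item])
    log.append(f"{name}:{item}")
    return item


async def with_barrier() -> list:
    # Like two parallel() calls: stage 2 starts only after all of stage 1 is done.
    log = []
    done = await asyncio.gather(*(stage("s1", item, log) for item in DELAYS))
    await asyncio.gather(*(stage("s2", item, log) for item in done))
    return log


async def with_pipeline() -> list:
    # Like pipeline(): each item advances as soon as its own stage 1 finishes.
    log = []

    async def chain(item: str) -> str:
        return await stage("s2", await stage("s1", item, log), log)

    await asyncio.gather(*(chain(item) for item in DELAYS))
    return log


barrier_log = asyncio.run(with_barrier())
pipeline_log = asyncio.run(with_pipeline())
print(barrier_log)  # ['s1:A', 's1:B', 's2:A', 's2:B']
print(pipeline_log)  # ['s1:A', 's2:A', 's1:B', 's2:B']
```

A barrier fits a stage that needs every earlier result at once, such as the final report; a pipeline fits stages that only need their own item.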

Three properties fall out of this design:

  1. The plan is enforced by code. The skeptic pass runs after the verifiers because the script's control flow sequences it that way. Nothing depends on Claude remembering an instruction.
  2. Claude's context stays clean. Every verdict and quoted source line lived in script variables. Only the final compiled report reached the session that launched the workflow.
  3. The script is yours. It's a file on disk. You can read it (we just did), edit it, save it into a project's .claude/workflows/ directory, and re-run it by name. The orchestration becomes a reusable asset for your team.
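
Saving the script amounts to a file copy. A minimal sketch follows, where save_workflow is a hypothetical helper; check the dynamic workflows documentation for how saved workflows are named and discovered. The demo uses a temporary directory and a placeholder script.

```python
import shutil
import tempfile
from pathlib import Path


def save_workflow(script_path, project_dir) -> Path:
    """Hypothetical helper: copy a generated script into .claude/workflows/."""
    dest_dir = Path(project_dir) / ".claude" / "workflows"
    dest_dir.mkdir(parents=True, exist_ok=True)
    dest = dest_dir / Path(script_path).name
    shutil.copyfile(script_path, dest)
    return dest


with tempfile.TemporaryDirectory() as tmp:
    script = Path(tmp) / "generated.js"
    script.write_text("// placeholder script\n")
    saved = save_workflow(script, tmp)
    saved_rel = saved.relative_to(tmp).as_posix()
    saved_text = saved.read_text()

print(saved_rel)  # .claude/workflows/generated.js
```

In this notebook, the source path would be factcheck_info["script_path"]. Choose a project directory outside the workspace, since the cleanup cell deletes it.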

When to reach for a workflow

Dynamic workflows are for the largest and most demanding tasks; single agents and subagents remain the right tools for everything below that. A reasonable decision guide:

| Reach for... | When... |
|---|---|
| A single agent | The task fits in one context window and doesn't need independent verification. Most tasks live here. |
| Subagents | You need a few specialized workers (a researcher, a reviewer) and the lead agent should adapt the plan as results come in |
| A dynamic workflow | The task outgrows one context window (many items, many sources), needs verification you can't afford to skip, or is a process you'll repeat |
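
Read as a rule of thumb, the guide might be encoded like this. The function and its flags are hypothetical, and checking the workflow conditions first is an assumption about precedence when several rows apply.

```python
def choose_approach(
    *,
    outgrows_context: bool = False,
    must_verify: bool = False,
    will_repeat: bool = False,
    needs_specialists: bool = False,
) -> str:
    """Hypothetical encoding of the decision guide."""
    # Assumption: any one workflow condition outweighs the other rows.
    if outgrows_context or must_verify or will_repeat:
        return "dynamic workflow"
    if needs_specialists:
        return "subagents"
    return "single agent"  # the default for most tasks


print(choose_approach())  # single agent
print(choose_approach(needs_specialists=True))  # subagents
print(choose_approach(must_verify=True))  # dynamic workflow
```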

Three cost-control habits worth keeping from this notebook:

  1. Be explicit about structure in the prompt. The harness you describe is the harness you get, including how much verification runs and which stages could use a cheaper model.
  2. Watch the per-run cost. The run above printed its total ($0.60). Workflows that verify everything cost more than workflows that verify nothing, and that dial is set in the prompt.
  3. Keep the data scale honest. We used 10 claims and four sources so this notebook runs in minutes. The same structure scales to hundreds of items. The script doesn't mind the size; your token budget does.
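
To size a larger run before launching it, you can count agents from the prompt's structure. This rough sketch assumes exactly the agents the prompt asks for, no retries, and cost that scales linearly with agent count; the 200-claim scenario and the helper name are hypothetical, and longer sources would raise the per-agent cost.

```python
AGENT_CAP = 1_000  # per-run limit


def agent_count(claims: int, confirmed: int) -> int:
    """Hypothetical count: extractor + verifiers + skeptics + reporter."""
    return 1 + claims + confirmed + 1


# The sample run: 10 claims, 4 confirmed, $0.60 in total.
sample_agents = agent_count(10, 4)
cost_per_agent = 0.60 / sample_agents  # assumption: cost spreads evenly over agents

# Hypothetical larger run with the same 40% confirmation rate.
big_agents = agent_count(200, 80)
big_cost = big_agents * cost_per_agent

# Worst case for the cap: every claim is confirmed, so each needs two agents.
max_claims = (AGENT_CAP - 2) // 2

print(sample_agents, big_agents, max_claims)  # 16 282 499
print(f"~${big_cost:.0f}")  # ~$11
```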

Cleanup

Remove the workspace this notebook created. Skip this cell if you want to poke around the files and the fact-check evidence first, and re-run the workspace-creation cell before running the fact-check again.

shutil.rmtree(WORKSPACE, ignore_errors=True)
print("Workspace removed.")
Workspace removed.

What you learned

Mapping back to the three objectives from the introduction, plus one takeaway on reuse:

  • When to use a workflow: when the task outgrows one context window, when verification must be structural instead of optional, or when the orchestration is worth keeping. Single agents and subagents remain the right tools below that line.
  • How to trigger one from the Agent SDK: allow the Workflow tool in allowed_tools, ask for a workflow in the prompt, and stream the run (launch, progress events, completion) through query().
  • How to read the scripts Claude writes: meta declares phases, agent() spawns clean-context workers, parallel() is a barrier, pipeline() streams items through stages, and plain JavaScript handles the logic in between for free. The fact-check used fan-out + adversarial verification; the same primitives compose into pipelines, tournaments, and triage queues.
  • How to make a workflow reusable: the script is a file. Save it into a project's .claude/workflows/ directory, commit it, and anyone (or any agent) working in that project can re-run the same orchestration by name.

Next steps

  • Point the pattern at your own data. The fact-check workflow works on any claims-vs-sources problem: reports, marketing copy, documentation. The same structure (extract, verify in parallel, challenge, compile) carries to content migrations, triage queues, and "rank many things by judgment" problems.
  • Try a workflow in the Claude Code CLI, where you can watch runs interactively with /workflows and save them with a keystroke. See the dynamic workflows documentation.
  • Compare with the other orchestration approaches in this series: notebook 01 covers subagents in depth, and the Building Effective Agents patterns show the same orchestration ideas implemented directly against the Messages API.
  • Read the Anthropic engineering blog on multi-agent systems, How we built our multi-agent research system, for the research behind when multi-agent setups beat single agents and what they cost.