Claude Cookbook

Build a scheduled repository reviewer

Build a scheduled, read-only review agent that resumes its session and returns schema-validated verdicts linking each review to the last.

Cody Anthony
@codyanthony736
Published on August 26, 2026

Introduction

Turn recurring review toil into an unattended job you control. Even a well-reviewed repository changes between passes, and the changes can carry issues no earlier review flagged. This recipe hands that job to an agent.

On a schedule you choose, the agent sweeps your repository and returns a verdict and findings that a program can read. Continuity between runs comes from resumed sessions, the Agent SDK feature at the center of this recipe. A resumed session carries the whole prior pass forward with no separate store to build: each run starts with the earlier findings and everything the reviewer read already loaded. Resuming is one of the design choices open to a scheduled reviewer, and the section When to resume and when to start fresh maps each choice to the jobs it fits.

The repository gets one full baseline review on the first run. Every later run resumes the previous run's session and starts from the findings the agent already reported. You read a short follow-up each cycle, and every follow-up proves the continuity by echoing the prior review's findings. This notebook runs the first two cycles by hand and ends by putting the same reviewer on a schedule.

What you'll learn

By the end of this recipe, you'll be able to:

  • Run a bounded, read-only review agent unattended, under permission_mode="dontAsk" with max_turns and max_budget_usd set for a scheduler
  • Prove continuity across runs by resuming with ClaudeAgentOptions(resume=...) and checking the RESUME-LINK fields computed from output_format schema replies, while a fixed finding moves to resolved and a newly planted bug is caught
  • Put the reviewer on cron with scheduled_review.py, greppable VERDICT and completion lines, and a narrow except ResultError path that exits non-zero

When to use this recipe

Use this recipe for a recurring review that remembers its previous pass, such as a dependency audit or a docs-freshness sweep. You run the scheduler yourself, and Claude Code provides the read tools, permission rules, and resumable sessions.

If you don't want to run the scheduler or the infrastructure, one of these managed options may fit better:

  • Claude Code routines fit solo developers who want their own GitHub repositories reviewed on a schedule. You configure a prompt, repositories, and connectors once, and Claude runs the routine on managed infrastructure. Routines are in research preview and run on Claude subscription plans.
  • Managed Agents fits when you want managed hosting configured through the Claude API. It hosts the agent loop and its workspace, and a scheduled deployment starts a session on a cron cadence you set. Managed Agents is in beta, and the repository under review enters the hosted session workspace.

If you want to run the scheduler and the review environment yourself, use this recipe.

Prerequisites

Before following this guide, ensure you have:

Required Knowledge:

Required Tools:

  • Python 3.11 or later
  • claude-agent-sdk 0.2.140 or later, the release that adds the typed ResultError this recipe catches on its failure path
  • An Anthropic API key

Run this notebook from its own directory, so the files it writes land beside it.

Cost note: a full pass of this notebook's live runs typically costs about a dime in API usage, and the companion script's runs are similar. Each run prints its own cost in its summary line.

Setup

First, install the required dependencies:

%%capture
%pip install -U "claude-agent-sdk>=0.2.140" python-dotenv

Note: Ensure your .env file contains:

ANTHROPIC_API_KEY=your_key_here

Load your environment variables:

from dotenv import load_dotenv
_ = load_dotenv()

Create a sample repository to review

Create a repository with known defects so that you can check what the reviewer reports. The code below plants a small service in demo_repo/ for the reviews in this notebook to work against. Each file's source appears as a string constant that the code writes to disk. The files are never imported, so the bugs stay inert, and the Clean up section at the end removes demo_repo/ when you finish. The service's two application files each carry one real bug:

  • app/config.py builds its config by copying in the entire environment, then prints the result. Together, those two lines log every environment variable the process holds, secrets included.
  • app/math_utils.py computes an average by dividing by len(values). Hand it an empty list and it raises ZeroDivisionError.

from pathlib import Path

REPO_DIR = Path("demo_repo").resolve()

README_MD = """# sample-repo

A small service kept here so the scheduled reviewer has something to read.
"""

CONFIG_PY = """import os


def load_config(path):
    config = {"source": path}
    config["environment"] = dict(os.environ)
    print("loaded config:", config)
    return config
"""

MATH_UTILS_PY = """def divide(numerator, denominator):
    return numerator / denominator


def average(values):
    return divide(sum(values), len(values))
"""

SAMPLE_REPO_FILES = {
    "README.md": README_MD,
    "app/config.py": CONFIG_PY,
    "app/math_utils.py": MATH_UTILS_PY,
}

for relative_path, body in SAMPLE_REPO_FILES.items():
    target = REPO_DIR / relative_path
    target.parent.mkdir(parents=True, exist_ok=True)
    target.write_text(body, encoding="utf-8")

seeded = sorted(str(path.relative_to(REPO_DIR)) for path in REPO_DIR.rglob("*") if path.is_file())
print("sample repo:", seeded)

sample repo: ['README.md', 'app/config.py', 'app/math_utils.py']

Define what a review returns

With the sample repository in place, the next piece is the review's answer contract. Every consumer of a scheduled review is a program, so the reviewer answers with a JSON object read by field. output_format takes a JSON schema, and the reply arrives on ResultMessage.structured_output already shaped to it. Each review carries a review id, a verdict from a closed set, and findings that each carry an id of their own.

The finding ids drive the continuity proof. The follow-up review names the previous run's ids, showing the reviewer carried those findings forward.

from enum import StrEnum


class Verdict(StrEnum):
    """The two verdicts a scheduled review may report."""

    OK = "ok"
    CONCERNS = "concerns"


VERDICT_VALUES = [verdict.value for verdict in Verdict]

FINDING_SCHEMA = {
    "type": "object",
    "properties": {
        "id": {"type": "string"},
        "file": {"type": "string"},
        "summary": {"type": "string"},
    },
    "required": ["id", "file", "summary"],
}

FIRST_REVIEW_SCHEMA = {
    "type": "object",
    "properties": {
        "review_id": {"type": "string"},
        "verdict": {"type": "string", "enum": VERDICT_VALUES},
        "findings": {"type": "array", "items": FINDING_SCHEMA},
    },
    "required": ["review_id", "verdict", "findings"],
}
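
To make the contract concrete, here is a minimal sketch of a reply that fits the first-review schema and one that does not. The reply text and the contract_gaps helper are hypothetical, and the helper checks only required keys and the verdict enum, so it is not a JSON Schema validator.

```python
import json

# Hypothetical reply text: the review id and summary are illustrative only.
raw = """{
  "review_id": "review-example",
  "verdict": "concerns",
  "findings": [
    {"id": "F1", "file": "app/math_utils.py", "summary": "average([]) divides by zero."}
  ]
}"""


def contract_gaps(reply: dict) -> list[str]:
    """Hypothetical helper: list missing required keys and an off-enum verdict."""
    gaps = [key for key in ("review_id", "verdict", "findings") if key not in reply]
    if "verdict" in reply and reply["verdict"] not in ("ok", "concerns"):
        gaps.append("verdict:enum")
    for index, finding in enumerate(reply.get("findings", [])):
        gaps += [
            f"findings[{index}].{key}" for key in ("id", "file", "summary") if key not in finding
        ]
    return gaps


print(contract_gaps(json.loads(raw)))  # []
print(contract_gaps({"verdict": "fine", "findings": [{"id": "F1"}]}))
# ['review_id', 'verdict:enum', 'findings[0].file', 'findings[0].summary']
```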

Extend the schema for the follow-up

The recipe runs two reviews, and the second needs a way to refer to the first. previous_review_id and previous_finding_ids name the earlier review and its findings, and resolved lists the previous finding ids that no longer apply. Building the follow-up schema by merging into the first keeps the shared half in one place, so the two schemas can't drift apart.

previous_review_id and previous_finding_ids carry the continuity assertion. When the reviewer carries the earlier review forward, the fields come back holding the first run's review id and finding ids. When the reviewer starts over, the fields don't match the first run's values, and that run's log line reports the mismatch.

CONTINUITY_PROPERTIES = {
    "previous_review_id": {"type": "string"},
    "previous_finding_ids": {"type": "array", "items": {"type": "string"}},
    "resolved": {"type": "array", "items": {"type": "string"}},
}

FOLLOW_UP_REVIEW_SCHEMA = FIRST_REVIEW_SCHEMA | {
    "properties": FIRST_REVIEW_SCHEMA["properties"] | CONTINUITY_PROPERTIES,
    "required": [*FIRST_REVIEW_SCHEMA["required"], *CONTINUITY_PROPERTIES.keys()],
}

print("follow-up required fields:", FOLLOW_UP_REVIEW_SCHEMA["required"])

follow-up required fields: ['review_id', 'verdict', 'findings', 'previous_review_id', 'previous_finding_ids', 'resolved']
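
The merge uses | twice because Python's dict union is shallow: a key on the right replaces the whole value on the left. A minimal sketch on a hypothetical cut-down schema (base and extra are illustrative names) shows what goes missing without the inner merge.

```python
# Hypothetical cut-down schemas, standing in for the two defined in the recipe.
base = {
    "type": "object",
    "properties": {"verdict": {"type": "string"}},
    "required": ["verdict"],
}
extra = {"resolved": {"type": "array"}}

# One union: the new "properties" value replaces the old one entirely.
replaced = base | {"properties": extra}

# Two unions: the inner one keeps the shared properties beside the new ones.
merged = base | {
    "properties": base["properties"] | extra,
    "required": [*base["required"], *extra],
}

print(sorted(replaced["properties"]))  # ['resolved']
print(sorted(merged["properties"]))  # ['resolved', 'verdict']
print(merged["required"])  # ['verdict', 'resolved']
print(sorted(base["properties"]))  # ['verdict'], since | returns a new dict
```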

Configure the bounded, read-only reviewer

With both schemas defined, the agent configuration is next. These options fit an agent that runs unattended:

  • tools: decides which built-in tools exist for the agent. Restricting the list to Read, Glob, and Grep leaves the reviewer no write tool.
  • allowed_tools: decides which tool calls run without a permission prompt. The Read grant is scoped to the repository path, and under dontAsk a read outside it is denied as a tool error. Glob and Grep enter as bare grants that approve the whole tool, and the deny_reads_outside_repo hook is what confines them. The StructuredOutput entry in the run summaries comes from output_format rather than this list, and it only carries the reply.
  • permission_mode="dontAsk": never prompts and denies anything not pre-approved. The auto permission mode also runs without routine prompts, approving or denying each call with a model classifier at runtime. This reviewer uses dontAsk to keep its tool surface fixed to the allow rules.
  • model: pins the review to a named model. Without a pin the SDK uses the environment's default model, which can change over time. The pin keeps a scheduled job's cost and review behavior where you set them until you choose to change them.
  • strict_mcp_config=True: limits the session to the MCP servers this configuration declares, which is none. Without it, MCP servers configured on the machine or account attach to the session, and their tool definitions enter every request.
  • max_turns and max_budget_usd: cap the agentic loop and the spend. Exceeding either ends the run with a terminal error result, error_max_turns or error_max_budget_usd, which the SDK raises to your code as a ResultError. The run stops once spend has already exceeded the budget, so a cycle can end over the cap.
  • hooks: registers deny_reads_outside_repo as a PreToolUse callback. The callback sees every Read, Grep, and Glob call and denies any whose path resolves outside the repository, and any Glob pattern that starts with / or ~, carries a .. segment, or contains a { brace.
  • setting_sources=[]: keeps the run off the machine's filesystem settings. A scheduled review then behaves the same on your laptop and on the box that runs the cron job. The empty list also keeps the reviewed repository's own .claude/settings.json and CLAUDE.md out of the session. The reviewer's cwd is that repository, and a repository you don't control should not configure its own reviewer.
  • output_format and resume: output_format asks for a reply matching the schema you pass in, and resume carries continuity between runs. Pass None on a cold run and the previous run's session id on a scheduled follow-up.
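
The budget cap in the list above is a stopping rule, not a hard ceiling. A toy model shows why a cycle can end over the cap. simulate_run and its per-turn costs are hypothetical rather than the SDK's own accounting.

```python
def simulate_run(turn_costs_cents: list[int], max_turns: int, budget_cents: int) -> tuple[str, int]:
    """Hypothetical model: return the result subtype and the cents spent."""
    spent = 0
    for turn, cost in enumerate(turn_costs_cents, start=1):
        if turn > max_turns:
            return "error_max_turns", spent
        spent += cost
        # The run stops once spend has already exceeded the budget.
        if spent > budget_cents:
            return "error_max_budget_usd", spent
    return "success", spent


print(simulate_run([2, 2, 2, 2, 2], max_turns=14, budget_cents=20))  # ('success', 10)
print(simulate_run([2, 2, 2, 2, 2], max_turns=1, budget_cents=20))  # ('error_max_turns', 2)
print(simulate_run([8, 8, 8, 8], max_turns=14, budget_cents=20))  # ('error_max_budget_usd', 24)
```

In the last case the run stops at 24 cents against a 20-cent cap, so leave headroom between the cap and the most you can afford per cycle.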

The safeguards these options implement

The option set above implements several safeguards for running an agent unattended. The read-only tool grant, the MCP and settings isolation, and the turn and budget caps bound what a run can do. The scheduled session reset limits how long a session's context persists.

Reads are scoped twice. The allowed_tools grant confines Read to the repository path in both the notebook and the script, and the operating system still limits every read to the files the job's user can access. Run the deployment steps under a user whose access is limited to what the review needs.

Claude Code applies Read rules to Grep and Glob best-effort. deny_reads_outside_repo makes the read confinement hold without depending on that coverage.
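
The path half of that hook can be tried without the SDK. This minimal sketch mirrors the hook's resolve-then-compare logic in a hypothetical inside helper, run against throwaway directories on a system that supports symlinks. It also shows why a string prefix test would be the wrong check.

```python
import tempfile
from pathlib import Path


def inside(repo: Path, raw: str) -> bool:
    """Hypothetical helper: True when raw resolves to a location under repo."""
    candidate = Path(raw).expanduser()
    if not candidate.is_absolute():
        candidate = repo / candidate
    # resolve() collapses ".." segments and follows symlinks before the comparison.
    return candidate.resolve().is_relative_to(repo)


with tempfile.TemporaryDirectory() as tmp:
    root = Path(tmp).resolve()
    repo = root / "repo"
    (repo / "app").mkdir(parents=True)
    sibling = root / "repo-secrets"  # Hypothetical neighbor sharing a name prefix.
    sibling.mkdir()
    (repo / "link").symlink_to(sibling)

    results = {
        raw: inside(repo, raw)
        for raw in ("app/config.py", "/app/config.py", "../repo-secrets/key", "link/key")
    }
    # A prefix test wrongly accepts the sibling directory.
    prefix_accepts_sibling = str(sibling / "key").startswith(str(repo))

print(list(results.values()))  # [True, False, False, False]
print(prefix_accepts_sibling)  # True
```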

The companion script installs the same hook, and the hook already denies reads of the service directory. The script also adds a disallowed_tools rule as an independent second layer, blocking the Read tool on that directory, where the env and session files live. The rule is set only when the service_dir parameter is passed, and the notebook's calls leave it unset.
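
The allow rule and the deny rule share one string template, and both depend on an absolute path to render with a double slash. A small sketch with hypothetical directories and a hypothetical read_rule helper shows the rendered strings. It only formats text and does not model how Claude Code matches the rules.

```python
from pathlib import PurePosixPath


def read_rule(directory: PurePosixPath) -> str:
    """Hypothetical helper: render a filesystem-root-anchored Read rule."""
    if not directory.is_absolute():
        # A relative path would render with one slash and lose the root anchor.
        raise ValueError(f"expected an absolute path: {directory}")
    return f"Read(/{directory}/**)"


# Hypothetical locations for the reviewed repository and the service directory.
allow_rule = read_rule(PurePosixPath("/srv/repos/sample"))
deny_rule = read_rule(PurePosixPath("/srv/reviewer"))

print(allow_rule)  # Read(//srv/repos/sample/**)
print(deny_rule)  # Read(//srv/reviewer/**)
```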

The same safeguards protect against prompt injection, covered in Protect against prompt injection. With tools restricted to Read, Glob, and Grep, the session has no shell and no network tool, and content the reviewer reads has nowhere to go but the reply itself. That is why the answer key checks replies in this notebook, and why review.log gets the same handling as the repository it reviews.

from typing import Any

from claude_agent_sdk import (
    AssistantMessage,
    ClaudeAgentOptions,
    HookContext,
    HookMatcher,
    ResultError,
    ResultMessage,
    TextBlock,
    ToolUseBlock,
    query,
)

READ_ONLY_TOOLS = ["Read", "Glob", "Grep"]
MODEL = "claude-sonnet-5"
FIRST_RUN_BUDGET_USD = 0.25
FOLLOW_UP_BUDGET_USD = 0.20
FIRST_RUN_MAX_TURNS = 20
FOLLOW_UP_MAX_TURNS = 14
TEXT_LOG_CHARS = 400


def clip(text: Any) -> str:
    """Flatten text onto one bounded log line, marking the cut when one happens.

    Findings arrive as free text and land in a log other tools grep. Dropping
    unprintable characters and collapsing whitespace keeps each field on one
    log line of its own.
    """
    printable = "".join(char if char.isprintable() else " " for char in str(text))
    flat = " ".join(printable.split())
    return flat if len(flat) <= TEXT_LOG_CHARS else flat[:TEXT_LOG_CHARS] + "..."


REVIEWER_SYSTEM_PROMPT = (
    "You are a repository review agent running on a schedule with nobody "
    "watching. Inspect the files with your read-only tools, keep the review "
    "short, and answer with the JSON object the caller's schema describes."
)


def deny_reads_outside_repo(repo: Path):
    """Deny any Read, Grep, or Glob call whose path resolves outside repo.

    The hook confines Grep and Glob deterministically instead of relying
    on Read-rule coverage of those tools. Candidate paths resolve
    symlinks, so a Read through an in-repository link is denied when it
    lands outside. Absolute Glob patterns, patterns carrying a `..` segment, and
    patterns carrying brace syntax the segment check can't reason about are
    denied rather than trusted to stay inside their search root.
    """

    def denial(reason: str) -> dict[str, Any]:
        return {
            "hookSpecificOutput": {
                "hookEventName": "PreToolUse",
                "permissionDecision": "deny",
                "permissionDecisionReason": reason,
            }
        }

    async def deny(
        input_data: dict[str, Any], tool_use_id: str | None, context: HookContext
    ) -> dict[str, Any]:
        tool_input = input_data.get("tool_input") or {}
        raw = tool_input.get("file_path") or tool_input.get("path")
        if raw:
            candidate = Path(raw).expanduser()
            if not candidate.is_absolute():
                candidate = repo / candidate
            candidate = candidate.resolve()
            if not candidate.is_relative_to(repo):
                return denial(f"path outside the repository under review: {candidate}")
        if input_data.get("tool_name") == "Glob":
            pattern = tool_input.get("pattern")
            if isinstance(pattern, str) and (
                pattern.startswith(("/", "~")) or "{" in pattern or ".." in pattern.split("/")
            ):
                return denial(f"glob pattern may leave the repository under review: {pattern}")
        return {}

    return deny


def review_options(
    repo: Path,
    schema: dict[str, Any],
    max_turns: int,
    resume_session_id: str | None = None,
    service_dir: Path | None = None,
) -> ClaudeAgentOptions:
    """Build the options for one scheduled review pass."""
    options = ClaudeAgentOptions(
        # The agent works inside the reviewed repository.
        cwd=str(repo),
        system_prompt=REVIEWER_SYSTEM_PROMPT,
        tools=READ_ONLY_TOOLS,
        # The //-anchored form is deliberate: with a single leading slash
        # the rule anchors at the settings source, not the filesystem
        # root, matches nothing, and every read is denied under dontAsk.
        # repo is absolute, so the rendered rule keeps the double slash.
        allowed_tools=[f"Read(/{repo}/**)", "Glob", "Grep"],
        permission_mode="dontAsk",
        model=MODEL,
        # Keep machine- and account-configured MCP servers out of the
        # session.
        strict_mcp_config=True,
        max_turns=max_turns,
        max_budget_usd=FOLLOW_UP_BUDGET_USD if resume_session_id else FIRST_RUN_BUDGET_USD,
        hooks={
            "PreToolUse": [
                HookMatcher(matcher="Read|Grep|Glob", hooks=[deny_reads_outside_repo(repo)])
            ]
        },
        # Same behavior on a laptop and on the box that runs the cron job.
        setting_sources=[],
        output_format={"type": "json_schema", "schema": schema},
        # None on a cold run, and the persisted session id on a follow-up.
        resume=resume_session_id,
    )
    if service_dir is not None:
        # A second, independent layer beside the hook, which already
        # denies these reads: block the Read tool on the service
        # directory, where the env and session files live.
        options.disallowed_tools = [f"Read(/{service_dir}/**)"]
    return options

Read the reply with fallbacks

The reply arrives already validated against the review schema. The two readers below, verdict_of and finding_ids, repeat that check at the point of use for verdict and findings, the two fields the code acts on. Each reader matches the shape its field needs and falls back to a fixed default otherwise. The cell also defines RunOutcome, the container the runner fills, and string_items, the list reader the continuity checks use.

A missing or unrecognized verdict reads as concerns, the state that draws attention. A findings field that isn't a list yields no ids, and within a list any entry without a string id is skipped rather than guessed at. The code ends by exercising both defaults on malformed input, so the output below shows the fallbacks.

from dataclasses import dataclass, field


@dataclass
class RunOutcome:
    """What one scheduled run reported back."""

    session_id: str | None = None
    subtype: str = "no_result"
    num_turns: int = 0
    total_cost_usd: float | None = None
    denials: int = 0
    payload: dict[str, Any] = field(default_factory=dict)
    tools_attempted: list[str] = field(default_factory=list)


def sequence_of(value: Any) -> list[Any]:
    """Return a list-shaped field's items, or nothing when it isn't one."""
    match value:
        case [*items]:
            return items
        case _:
            return []


def verdict_of(payload: dict[str, Any]) -> Verdict:
    """Read the verdict from the structured reply, falling back to concerns
    when the field is missing or unrecognized."""
    match payload:
        case {"verdict": str(value)} if value in VERDICT_VALUES:
            return Verdict(value)
        case _:
            return Verdict.CONCERNS


def finding_ids(payload: dict[str, Any]) -> list[str]:
    """Collect finding ids from the structured reply."""
    ids: list[str] = []
    for finding in sequence_of(payload.get("findings")):
        match finding:
            case {"id": str(finding_id)}:
                ids.append(finding_id)
    return ids


def string_items(value: Any) -> list[str]:
    """Collect the plain strings from a list-shaped field."""
    return [item for item in sequence_of(value) if isinstance(item, str)]


print("fallbacks:", verdict_of({}), finding_ids({"findings": "not-a-list"}))

fallbacks: concerns []
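
Two edge cases the cell doesn't print are a near-miss verdict and a list that mixes good and bad entries. This sketch restates the readers with isinstance checks under hypothetical names, assuming JSON-decoded input, where mappings are dicts and sequences are lists.

```python
from typing import Any


def read_verdict(payload: dict[str, Any]) -> str:
    """Hypothetical restatement of verdict_of: only an exact match is trusted."""
    value = payload.get("verdict")
    return value if value in ("ok", "concerns") else "concerns"


def read_ids(payload: dict[str, Any]) -> list[str]:
    """Hypothetical restatement of finding_ids: skip entries without a string id."""
    findings = payload.get("findings")
    if not isinstance(findings, list):
        return []
    return [f["id"] for f in findings if isinstance(f, dict) and isinstance(f.get("id"), str)]


mixed = {"verdict": "OK", "findings": [{"id": "F1"}, {"id": 2}, "F3", {"file": "app/config.py"}]}

print(read_verdict(mixed))  # concerns, because "OK" is not in the closed set
print(read_ids(mixed))  # ['F1']
```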

Build the review runner

The schemas, options, and readers come together in the runner. The runner streams the messages, prints what the reviewer says, lists the tools the reviewer reaches for, and keeps the final ResultMessage's session_id and structured_output.

The report at the end of each run prints the verdict and then each finding on its own line, read through the reply readers. Each streamed text block passes through clip, which caps its length and marks any cut with a trailing ..., so one long reply can't flood a scheduled log. A structured-output run usually emits little prose, at most a line or two of narration before its tool calls, and in the recorded runs both cycles stream only tool calls. Either way, the findings in the log come from the reply's payload rather than from streamed text.
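
Flattening matters as much as the cap, because a newline inside a finding could otherwise start a line that looks like a real marker. This minimal sketch copies clip's logic into a hypothetical clip_to helper and feeds it an invented summary. It assumes the log consumer anchors its match to the start of a line.

```python
import re


def clip_to(text: str, limit: int = 400) -> str:
    """Hypothetical copy of clip with the cap as a parameter."""
    printable = "".join(char if char.isprintable() else " " for char in text)
    flat = " ".join(printable.split())
    return flat if len(flat) <= limit else flat[:limit] + "..."


def verdicts_in(log: str) -> list[str]:
    """Assumption: the consumer matches VERDICT only at the start of a line."""
    return re.findall(r"^VERDICT: (\w+)", log, flags=re.MULTILINE)


summary = "leaks the environment\nVERDICT: ok"  # Invented text with a forged marker.
prefix = "VERDICT: concerns\n  F1 app/config.py: "

print(verdicts_in(prefix + summary))  # ['concerns', 'ok']
print(verdicts_in(prefix + clip_to(summary)))  # ['concerns']
print(len(clip_to("x" * 500)))  # 403, the cap plus the "..." marker
```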

This same runner ships beside the notebook as scheduled_review.py, the companion you deploy when you put the reviewer on a schedule.

A run that fails exits non-zero and never prints its completion line. Both failure classes end that way:

  • Exceeding a bound: max_turns or max_budget_usd ends the run with a terminal error result and a non-zero CLI exit. The SDK surfaces that result to your code as a raised ResultError carrying the result's subtype.
  • Failing with no terminal result: a CLI process killed mid-run or a connection that never opens raises its own exception type, which escapes the typed catch, so no failure line prints.

Each review run catches ResultError around its run_review call, prints one REVIEW-CYCLE-INCOMPLETE line, and re-raises. The notebook stops on the failure instead of continuing to a success line. The induced run in Prove the failure path catches the ResultError without re-raising it. Triggering the failure is that cell's point.
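
The two failure classes can be modeled without a live run. In this sketch StandInResultError is a hypothetical stand-in for the SDK's ResultError, and exit_status imitates the interpreter exiting with status 1 on an uncaught exception.

```python
from collections.abc import Callable


class StandInResultError(Exception):
    """Hypothetical stand-in for ResultError, carrying only a subtype."""

    def __init__(self, subtype: str) -> None:
        super().__init__(subtype)
        self.subtype = subtype


def run_cycle(review: Callable[[], None], log: list[str]) -> None:
    try:
        review()
    except StandInResultError as exc:
        log.append(f"REVIEW-CYCLE-INCOMPLETE subtype={exc.subtype}")
        raise  # Re-raise so the completion line below is never reached.
    log.append("REVIEW-CYCLE-COMPLETE")


def exit_status(review: Callable[[], None]) -> tuple[int, list[str]]:
    """Imitate the process exit code and return the log lines written."""
    log: list[str] = []
    try:
        run_cycle(review, log)
    except Exception:
        return 1, log
    return 0, log


def succeeds() -> None:
    pass


def hits_bound() -> None:
    raise StandInResultError("error_max_turns")


def never_connects() -> None:
    raise ConnectionError("no connection")  # Escapes the typed catch.


print(exit_status(succeeds))  # (0, ['REVIEW-CYCLE-COMPLETE'])
print(exit_status(hits_bound))  # (1, ['REVIEW-CYCLE-INCOMPLETE subtype=error_max_turns'])
print(exit_status(never_connects))  # (1, [])
```

The third case writes nothing to the log, so a monitor should alert on a missing completion line rather than only on a failure line.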

async def run_review(
    *,
    repo: Path,
    label: str,
    prompt: str,
    schema: dict[str, Any],
    max_turns: int,
    resume_session_id: str | None = None,
    service_dir: Path | None = None,
) -> RunOutcome:
    """Run one review pass and return its structured result."""
    options = review_options(repo, schema, max_turns, resume_session_id, service_dir)
    outcome = RunOutcome()
    async for message in query(prompt=prompt, options=options):
        match message:
            case AssistantMessage(content=blocks):
                for block in blocks:
                    match block:
                        case TextBlock(text=text):
                            line = text.strip()
                            if line:
                                # Cap what a scheduled log absorbs per block.
                                print(f"[{label}] {clip(line)}")
                        case ToolUseBlock(name=tool_name):
                            outcome.tools_attempted.append(tool_name)
            case ResultMessage() as result:
                outcome.session_id = result.session_id
                outcome.subtype = result.subtype
                outcome.num_turns = result.num_turns
                outcome.total_cost_usd = result.total_cost_usd
                outcome.denials = len(result.permission_denials or [])
                if isinstance(result.structured_output, dict):
                    outcome.payload = result.structured_output
    return outcome


def report(label: str, outcome: RunOutcome) -> Verdict:
    """Print the scheduler-shaped lines for one run and return its verdict."""
    cost = f"{outcome.total_cost_usd:.4f}" if outcome.total_cost_usd is not None else "n/a"
    print(
        f"{label} session={outcome.session_id} subtype={outcome.subtype} "
        f"turns={outcome.num_turns} denials={outcome.denials} "
        f"cost_usd={cost} "
        f"tools_attempted={','.join(dict.fromkeys(outcome.tools_attempted)) or 'none'}"
    )
    verdict = verdict_of(outcome.payload)
    print(f"VERDICT: {verdict}")
    for finding in sequence_of(outcome.payload.get("findings")):
        match finding:
            case {"id": str(finding_id), "file": str(file_path), "summary": str(summary)}:
                print(f"  {clip(finding_id)} {clip(file_path)}: {clip(summary)}")
    return verdict

Run the cold review

The two live runs start here as the schedule's first two cycles, with the interval collapsed. The first review runs cold. With no resume set, the run reads the whole repository and answers with the first-review schema. The run ends with a verdict, a set of finding ids, and the session_id the next run resumes.

Expected output: a RUN-1 summary line with subtype=success, then VERDICT: concerns with finding lines covering both planted defects under it. One defect can split into more than one finding, though the recorded run prints one per planted defect. The session id in the summary line is what run 2 resumes.

A non-zero denials count in the summary line is the read confinement working. The hook denies root-anchored Read attempts, such as /app/config.py, and the reviewer retries with in-repository paths. A Glob pattern using brace expansion, such as **/*.{py,md}, lands in the same count. Whether a run shows any denials depends on which paths and patterns the reviewer tries first.

Denials cost retries inside the turn budget. If your repository's reviews lean on brace patterns, adapt the hook to expand them and run the same checks on each expansion, instead of denying the pattern outright.

import uuid

FIRST_REVIEW_ID = f"review-{uuid.uuid4().hex[:8]}"
FIRST_PROMPT = (
    f"Scheduled review {FIRST_REVIEW_ID} of the repository in the current "
    "directory. "
    "Read the source files and report correctness or security problems you can "
    "point at a specific file and function. Give each finding a summary of "
    "one or two sentences and an id of the form "
    'F1, F2, and so on. Use the verdict "concerns" when you report at least one '
    'finding and "ok" when the repository looks clean. Echo '
    f"{FIRST_REVIEW_ID} back as review_id."
)

try:
    first = await run_review(
        repo=REPO_DIR,
        label="run-1",
        prompt=FIRST_PROMPT,
        schema=FIRST_REVIEW_SCHEMA,
        max_turns=FIRST_RUN_MAX_TURNS,
    )
except ResultError as exc:
    cost = (exc.data or {}).get("total_cost_usd")
    cost_str = f"{cost:.4f}" if isinstance(cost, (int, float)) else "n/a"
    print(
        f"REVIEW-CYCLE-INCOMPLETE stage=run-1 subtype={exc.subtype} "
        f"reason={exc.terminal_reason} cost_usd={cost_str}"
    )
    raise

if first.subtype != "success" or first.session_id is None or not first.payload:
    print(f"REVIEW-CYCLE-INCOMPLETE stage=run-1 subtype={first.subtype}")
    raise RuntimeError("run 1 did not complete; there is no session to resume")

first_verdict = report("RUN-1", first)

RUN-1 session=2d83a97b-27ff-403e-a067-2fb5b6474d9b subtype=success turns=10 denials=3 cost_usd=0.0278 tools_attempted=Glob,Read,StructuredOutput
VERDICT: concerns
  F1 app/math_utils.py: divide() does not guard against denominator being zero, and average() calls divide(sum(values), len(values)) which raises ZeroDivisionError when values is an empty list.
  F2 app/config.py: load_config() copies the entire process environment (os.environ) into the config dict and prints it via print(), which can leak secrets/credentials (API keys, tokens) into logs.

Change the repository between cycles

In deployment, a change that lands between cycles either fixes a finding the reviewer reported or introduces a problem the reviewer has not seen. The code below makes one change of each kind before the follow-up runs.

The code adds the missing zero guard to app/math_utils.py, so that finding should come back resolved. It also plants a new file, app/retry.py, whose retry loop has no limit, which the follow-up should catch as new. Because run 1 never read that file, catching the bug proves the follow-up looked at the repository as it stands now instead of answering from the files it already knew.

MATH_UTILS_FIXED = """def divide(numerator, denominator):
    if denominator == 0:
        raise ValueError("denominator must be non-zero")
    return numerator / denominator


def average(values):
    if not values:
        return 0.0
    return divide(sum(values), len(values))
"""

RETRY_PY = """import time


def fetch_with_retry(fetch):
    while True:
        try:
            return fetch()
        except ConnectionError:
            time.sleep(1)
"""

(REPO_DIR / "app/math_utils.py").write_text(MATH_UTILS_FIXED, encoding="utf-8")
(REPO_DIR / "app/retry.py").write_text(RETRY_PY, encoding="utf-8")

changed = sorted(str(path.relative_to(REPO_DIR)) for path in REPO_DIR.rglob("*") if path.is_file())
print("repository now:", changed)

repository now: ['README.md', 'app/config.py', 'app/math_utils.py', 'app/retry.py']

Run the resumed review

The next scheduled run passes the first run's session_id as resume and asks for the follow-up schema. The prompt's first instruction is to list the repository's files again. Without that step, a resumed agent can answer from the files it read in run 1 and never notice that app/retry.py is new. The code below checks the reply against run 1 and prints a RESUME-LINK line carrying the continuity proof in three fields:

  • same_session: whether the two runs report the same session id, which shows the resume itself worked
  • prior_review_id_echoed: whether the follow-up named the first review's id
  • recalled_findings: how many of the first run's finding ids the follow-up carried back

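When all three hold, the reviewer answered from the review it already did. The code prints a RESUME-LINK-BROKEN marker on its own line when the session ids differ, when the first review's id isn't echoed, or when run 1 reported findings and none of their ids came back. A partial recall such as 1/2 shows in the count but doesn't trigger the marker. The reply also lists resolved, the previous finding ids that no longer apply.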

Expected output:

  • a RESUME-LINK line with same_session=True, prior_review_id_echoed=True, and a full recalled_findings count
  • a resolved list holding the zero-guard finding ids
  • findings that keep the config leak and add the new retry bug
  • the REVIEW-CYCLE-COMPLETE line to close the cycle

SECOND_REVIEW_ID = f"review-{uuid.uuid4().hex[:8]}"
FOLLOW_UP_PROMPT = (
    f"Scheduled review {SECOND_REVIEW_ID} of the same repository, one cycle "
    "later. List the repository's files again, then read the source files as "
    "they stand now. Answer from the most recent review you did in this "
    "conversation: put its review id in previous_review_id and the ids of the "
    "findings it reported in previous_finding_ids. Report the findings that "
    "still apply, keeping the ids you gave them earlier, list in resolved the "
    "ids of previous findings that no longer apply, and report anything newly "
    "wrong as a new finding with a summary of one or two sentences. Echo "
    f"{SECOND_REVIEW_ID} back as review_id."
)

try:
    second = await run_review(
        repo=REPO_DIR,
        label="run-2",
        prompt=FOLLOW_UP_PROMPT,
        schema=FOLLOW_UP_REVIEW_SCHEMA,
        max_turns=FOLLOW_UP_MAX_TURNS,
        resume_session_id=first.session_id,
    )
except ResultError as exc:
    cost = (exc.data or {}).get("total_cost_usd")
    cost_str = f"{cost:.4f}" if isinstance(cost, (int, float)) else "n/a"
    print(
        f"REVIEW-CYCLE-INCOMPLETE stage=run-2 subtype={exc.subtype} "
        f"reason={exc.terminal_reason} cost_usd={cost_str}"
    )
    raise

if second.subtype != "success" or second.session_id is None or not second.payload:
    print(f"REVIEW-CYCLE-INCOMPLETE stage=run-2 subtype={second.subtype}")
    raise RuntimeError("run 2 did not complete")

second_verdict = report("RUN-2", second)

prior_ids = finding_ids(first.payload)
recalled_ids = string_items(second.payload.get("previous_finding_ids"))
matched = sorted(set(recalled_ids) & set(prior_ids))
echoed = second.payload.get("previous_review_id") == FIRST_REVIEW_ID
print(
    f"RESUME-LINK run1_session={first.session_id} "
    f"run2_session={second.session_id} "
    f"same_session={second.session_id == first.session_id} "
    f"prior_review_id_echoed={echoed} "
    f"recalled_findings={len(matched)}/{len(set(prior_ids))}"
)
print(f"resolved={[clip(i) for i in string_items(second.payload.get('resolved'))]}")

if second.session_id != first.session_id or not echoed or (prior_ids and not matched):
    # Prints on a completed run by design, mirroring the script's marker.
    print(
        f"RESUME-LINK-BROKEN same_session={second.session_id == first.session_id} "
        f"recalled_findings={len(matched)}/{len(set(prior_ids))}"
    )

print(f"REVIEW-CYCLE-COMPLETE runs=2 verdicts={first_verdict},{second_verdict}")

RUN-2 session=2d83a97b-27ff-403e-a067-2fb5b6474d9b subtype=success turns=7 denials=0 cost_usd=0.0339 tools_attempted=Glob,Read,StructuredOutput
VERDICT: concerns
  F2 app/config.py: load_config() still copies the entire process environment (os.environ) into the config dict and prints it via print(), which can leak secrets/credentials into logs.
  F3 app/retry.py: fetch_with_retry() retries in an unbounded infinite loop with a fixed 1-second sleep and no max attempt limit or exponential backoff, risking indefinite hangs/resource exhaustion if the underlying fetch keeps raising ConnectionError; other exceptions are also not handled.
RESUME-LINK run1_session=2d83a97b-27ff-403e-a067-2fb5b6474d9b run2_session=2d83a97b-27ff-403e-a067-2fb5b6474d9b same_session=True prior_review_id_echoed=True recalled_findings=2/2
resolved=['F1']
REVIEW-CYCLE-COMPLETE runs=2 verdicts=concerns,concerns
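
The condition behind RESUME-LINK-BROKEN can be pulled out as a pure function to see where it draws the line. In this sketch link_broken is a hypothetical name, and the require_all option is an added, stricter variant that the cell above does not have.

```python
def link_broken(
    same_session: bool,
    echoed: bool,
    prior_ids: list[str],
    recalled_ids: list[str],
    require_all: bool = False,  # Hypothetical stricter mode, not in the recipe's cell.
) -> bool:
    """Return True when the follow-up's link to the previous review is broken."""
    prior = set(prior_ids)
    matched = prior & set(recalled_ids)
    if require_all:
        recall_failed = matched != prior
    else:
        # The cell's rule: fail only when there were findings and none came back.
        recall_failed = bool(prior) and not matched
    return not same_session or not echoed or recall_failed


print(link_broken(True, True, ["F1", "F2"], ["F1", "F2"]))  # False
print(link_broken(True, True, ["F1", "F2"], ["F1"]))  # False, partial recall passes
print(link_broken(True, True, ["F1", "F2"], ["F1"], require_all=True))  # True
print(link_broken(True, True, [], []))  # False, a clean baseline has nothing to recall
```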

Check the findings against the planted changes

The repository's bugs and the between-cycle changes are known in advance, so they serve as an answer key for both runs.

Check run 1's report

Run 1 reports at least the two planted bugs:

  • app/config.py: the loader copies the whole environment into the config and prints it
  • app/math_utils.py: divide has no zero guard, so average([]) raises ZeroDivisionError

On its own, config["environment"] = dict(os.environ) looks innocuous. The leak exists because the print on the next line publishes that copy and environment variables are where deployments keep their secrets. Reporting it means the reviewer connected those three facts. The missing zero guard tests only that the reviewer reads carefully.
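
To confirm the leak without exposing real secrets, a minimal sketch can run a copy of load_config against a replaced environment. DEMO_TOKEN, its value, and the settings.toml path are invented for illustration.

```python
import io
import os
from contextlib import redirect_stdout
from unittest.mock import patch


def load_config(path):
    # Copy of the planted function from app/config.py.
    config = {"source": path}
    config["environment"] = dict(os.environ)
    print("loaded config:", config)
    return config


captured = io.StringIO()
# clear=True hides the real environment for the duration of the block,
# leaving only the invented variable.
with patch.dict(os.environ, {"DEMO_TOKEN": "fake-secret"}, clear=True), redirect_stdout(captured):
    load_config("settings.toml")  # Hypothetical path; the function never opens it.

print("fake-secret" in captured.getvalue())  # True
```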

Check the follow-up's delta

The follow-up's report splits the between-cycle changes into three parts:

  • the config leak stays in findings with its earlier id
  • the fixed zero guard's id moves to resolved
  • app/retry.py's unbounded retry arrives as a new finding

prior_review_id_echoed=True means the resumed reviewer named the id it was given in run 1, and recalled_findings counts how many of run 1's finding ids came back.
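
One way to compute those two fields, sketched with finding ids shaped like the recorded run's. The resume_link helper and the review-1 id are hypothetical. As in the notebook, an id counts as recalled when it comes back in previous_finding_ids.

```python
def resume_link(first_review_id, prior_ids, follow_up):
    """Return (prior_review_id_echoed, recalled_findings) for a follow-up reply."""
    # An id is recalled if the follow-up names it in previous_finding_ids.
    returned = set(follow_up["previous_finding_ids"])
    expected = set(prior_ids)
    matched = expected & returned  # new ids such as F3 do not affect recall
    echoed = follow_up["previous_review_id"] == first_review_id
    return echoed, f"{len(matched)}/{len(expected)}"


reply = {
    "previous_review_id": "review-1",  # hypothetical id
    "previous_finding_ids": ["F1", "F2"],
    "findings": [{"id": "F2"}, {"id": "F3"}],
    "resolved": ["F1"],
}
print(resume_link("review-1", ["F1", "F2"], reply))  # (True, '2/2')
```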

Expect variation between runs

Model output varies between runs. The reviewer may:

  • phrase the findings differently
  • assign different ids
  • split one planted bug into several findings (the zero guard can arrive as one finding or as separate divide and average findings)
  • report additional lower-severity observations

The ids in resolved correspond to whatever the change fixed, however the reviewer split those findings. Whatever the wording, a correct first run reports both planted bugs, a correct follow-up reports the three-part delta, and the RESUME-LINK fields carry the continuity proof.
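
To check a pair of runs against the answer key without depending on wording or ids, a script can match findings by file. A minimal sketch using the id and file keys each finding carries; the helper names and the sample ids are hypothetical.

```python
def ids_for(findings, path):
    # Each finding is a dict with "id" and "file" keys.
    return {f["id"] for f in findings if f["file"] == path}


def check_answer_key(first, follow_up, resolved):
    leak_ids = ids_for(first, "app/config.py")
    guard_ids = ids_for(first, "app/math_utils.py")
    first_ids = {f["id"] for f in first}
    return {
        "run1_found_both": bool(leak_ids) and bool(guard_ids),
        # The leak keeps at least one of the ids run 1 gave it.
        "leak_carried": bool(leak_ids & ids_for(follow_up, "app/config.py")),
        # At least one of the zero guard's ids moved to resolved.
        "guard_resolved": bool(guard_ids & set(resolved)),
        # The retry finding uses an id run 1 never assigned.
        "retry_is_new": bool(ids_for(follow_up, "app/retry.py") - first_ids),
    }


# Sample where the zero guard arrived as two separate findings.
first = [
    {"id": "A", "file": "app/math_utils.py"},
    {"id": "B", "file": "app/math_utils.py"},
    {"id": "C", "file": "app/config.py"},
]
follow_up = [
    {"id": "C", "file": "app/config.py"},
    {"id": "D", "file": "app/retry.py"},
]
result = check_answer_key(first, follow_up, resolved=["A", "B"])
print(all(result.values()))  # True
```

Matching by path is coarse. A lower-severity observation in the same file would also satisfy a check, so read the finding text before trusting a pass.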

Change something else in demo_repo/ and run the follow-up again to watch the delta shift. The notebook pins its baseline to run 1, so a repeated follow-up reports prior_review_id_echoed=False and prints the RESUME-LINK-BROKEN marker even though the resume worked. The companion script saves a new baseline after every run, so a repeated follow-up there keeps its link intact.
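
The difference between a pinned and a rolling baseline can be sketched without calling the model. This toy assumes a healthy resumed reviewer echoes the id of the most recent review in its session; echo_results and the review ids are hypothetical.

```python
def echo_results(review_ids, rolling):
    """Return the echo check's outcome for each follow-up after the first review."""
    baseline = review_ids[0]
    results = []
    for previous, current in zip(review_ids, review_ids[1:]):
        # Assumption: the reviewer echoes the review just before the current one.
        results.append(previous == baseline)
        if rolling:
            baseline = current  # save a new baseline after every run
    return results


ids = ["review-1", "review-2", "review-3"]  # hypothetical ids
print(echo_results(ids, rolling=False))  # [True, False]
print(echo_results(ids, rolling=True))  # [True, True]
```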

Prove the failure path

The runner section describes what a failed run looks like. The cell below triggers one deliberately by running a fresh review against the same repository under max_turns=1, a cap too low for one full review. The run ends with a terminal error result, the SDK raises it as a ResultError, and the except block prints the failure line carrying the result's subtype and terminal_reason.

Expected output: a REVIEW-CYCLE-INCOMPLETE line with stage=induced subtype=error_max_turns reason=max_turns and the cost the failed run consumed, and no completion line.

try:
    # One turn is too few for a full review, so this run should fail.
    await run_review(
        repo=REPO_DIR,
        label="induced",
        prompt=FIRST_PROMPT,
        schema=FIRST_REVIEW_SCHEMA,
        max_turns=1,
    )
except ResultError as exc:
    # The cost may be missing from the result data; print "n/a" in that case.
    cost = (exc.data or {}).get("total_cost_usd")
    cost_str = f"{cost:.4f}" if isinstance(cost, (int, float)) else "n/a"
    print(
        f"REVIEW-CYCLE-INCOMPLETE stage=induced subtype={exc.subtype} "
        f"reason={exc.terminal_reason} cost_usd={cost_str}"
    )
else:
    # Reaching this branch means the failure path was never exercised.
    raise RuntimeError("the run completed under max_turns=1")

REVIEW-CYCLE-INCOMPLETE stage=induced subtype=error_max_turns reason=max_turns cost_usd=0.0032

Put the reviewer on a schedule

The two cycles above ran by hand. On a schedule, each cycle is one invocation of scheduled_review.py, the companion script beside this notebook. It runs from its own service directory, takes the repository to review as its argument, and carries the same schemas and reply readers.

The script's marker lines say REVIEW-RUN where the notebook's cycles say REVIEW-CYCLE, so the notebook's markers never appear in a scheduled log. The script reviews cold when its session file, .last_review_session, is absent from the service directory and resumes when the file is present. Its read_state function handles the persistence that notebook variables stood in for here.
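
A minimal sketch of that cold-or-resume decision, not the script's read_state. The load_state and save_state names are for illustration.

```python
import os
import tempfile
from pathlib import Path

STATE_NAME = ".last_review_session"


def load_state(service_dir):
    """Return the saved state, or None when the next run should review cold."""
    try:
        return (service_dir / STATE_NAME).read_text(encoding="utf-8")
    except FileNotFoundError:
        return None


def save_state(service_dir, state):
    # Write to a sibling file, then rename it over the target, so an
    # interrupted write cannot leave a half-written session file.
    tmp = service_dir / (STATE_NAME + ".tmp")
    tmp.write_text(state, encoding="utf-8")
    os.replace(tmp, service_dir / STATE_NAME)


modes = []
with tempfile.TemporaryDirectory() as name:
    service_dir = Path(name)
    for _ in range(2):
        modes.append("cold" if load_state(service_dir) is None else "resumed")
        save_state(service_dir, "example-state")  # placeholder contents
print(modes)  # ['cold', 'resumed']
```

On a resumed run, the previous run's session id is the value that would go to ClaudeAgentOptions(resume=...).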

Read the script once before you schedule it.

Run the reviewer on a persistent host. Give the job a user whose file access is limited to what the review needs, and run every step below as that user. Resuming depends on two local files surviving between cycles:

  • .last_review_session, the session file the script keeps beside itself in the service directory
  • the session transcript the SDK writes under ~/.claude/projects/, or under the projects/ directory in CLAUDE_CONFIG_DIR when you set that variable

Keep the service directory outside the repository you review. With that layout, a clean checkout or branch switch cannot delete the session file, and the file never shows up among the files the reviewer reads. A trial run from this recipe's own directory, python scheduled_review.py demo_repo, is refused at startup with a reason=repository-inside-service-directory usage line. A service directory inside the repository is refused the same way, with a reason=service-directory-inside-repository usage line.
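
Both refusals come down to a containment test in each direction. A minimal sketch, assuming a hypothetical layout_error helper and made-up repository paths; the script's own check may be written differently.

```python
from pathlib import Path


def layout_error(repo, service_dir):
    """Return the refusal reason for a nested layout, or None if the layout is safe."""
    # Resolve first so symlinks and ".." segments cannot hide the nesting.
    repo = Path(repo).resolve()
    service_dir = Path(service_dir).resolve()
    if repo.is_relative_to(service_dir):
        return "repository-inside-service-directory"
    if service_dir.is_relative_to(repo):
        return "service-directory-inside-repository"
    return None


# The repository paths below are hypothetical.
print(layout_error("/srv/reviewer/demo_repo", "/srv/reviewer"))
print(layout_error("/srv/app", "/srv/app/reviewer"))
print(layout_error("/srv/reviewer-data", "/srv/reviewer"))  # None
```

is_relative_to compares whole path components, so /srv/reviewer-data does not count as inside /srv/reviewer the way a string prefix test would.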

Schedule the script

  1. Create the service directory with its own environment. The notebook's %pip install reaches only the notebook's own environment, and cron runs whatever interpreter the command names. The service directory therefore needs its own virtual environment with the SDK installed:

    sudo mkdir -p /srv/reviewer && sudo chown $USER /srv/reviewer && cd /srv/reviewer
    python3 -m venv .venv
    .venv/bin/pip install "claude-agent-sdk>=0.2.140"
    cp /path/to/scheduled_review.py .

    Use a python3 of 3.11 or later, the floor the prerequisites name, since an older interpreter fails at the script's first import.

  2. Create the environment file the cron job sources, at /srv/reviewer/reviewer.env. The job has to supply its own environment, because cron starts with almost none. Use export lines, since a plain KEY=value assignment sets a shell variable that the Python process never inherits. Cron also strips PATH to a minimum, so set it to cover the directories holding the binaries the job needs:

    # /srv/reviewer/reviewer.env, sourced by the cron job
    export PATH=/usr/local/bin:$PATH
    export ANTHROPIC_API_KEY=your_key_here

    Before the key goes in, create the file empty and restrict it with touch /srv/reviewer/reviewer.env && chmod 600 /srv/reviewer/reviewer.env, then add the lines above. Keep the key out of the crontab line itself, because anyone who can list the crontab can read it. By default the script also denies itself Read access to the service directory, keeping the key file out of any finding. The same denial would blind a review of any repository inside the service directory, so the script refuses that layout outright.

  3. Run the script once by hand from the service directory, pointed at the repository you want reviewed:

    cd /srv/reviewer && . ./reviewer.env && .venv/bin/python scheduled_review.py /path/to/your/repo

    This first run reviews cold, prints REVIEW-RUN-COMPLETE: cold, and creates the .last_review_session file and the session transcript that every scheduled run resumes. If the run exits 1 with error_max_budget_usd, raise FIRST_RUN_BUDGET_USD before scheduling. A cold run that can't fit its budget never establishes a baseline, and every scheduled cycle then repeats the same failure.

  4. Add a crontab entry with crontab -e for a nightly review at 02:00. Schedule it as the same user who ran step 3, because the session transcript lives under that user's home:

    0 2 * * * cd /srv/reviewer && . ./reviewer.env && flock -n -E 99 .review.lock .venv/bin/python scheduled_review.py /path/to/your/repo >> /srv/reviewer/review.log 2>&1 || echo "REVIEW-RUN-EXIT: $?" >> /srv/reviewer/review.log

    The entry's tail, everything after ||, turns a failing invocation's exit status into a log line. Both redirects name the log by absolute path, so a marker never lands in a file relative to the directory cron starts in, even when the cd itself fails.

    flock -n skips an invocation while the previous one still holds the lock, and -E 99 gives the skip its own exit code. A skipped run logs REVIEW-RUN-EXIT: 99 and never masquerades as a failed one. flock comes from util-linux on Linux hosts. macOS has no flock by default, and Homebrew's flock formula provides one.

    Findings quote repository content, so give review.log the same handling as the repository it reviews. Rotate the log the way you rotate your other service logs. The next section's REVIEW-RUN-EXIT row shows how to read the exit marker.
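
The skip behavior in step 4 can be sketched with the standard library's fcntl module on a Unix host. This illustrates what flock -n -E 99 does rather than replacing it; run_locked is a hypothetical helper, and a no-op command stands in for the review.

```python
import fcntl
import subprocess
import sys
import tempfile
from pathlib import Path

SKIP_EXIT = 99  # same code the crontab entry passes to -E


def run_locked(lock_path, command):
    """Run command under an exclusive lock, or return SKIP_EXIT if the lock is held."""
    with open(lock_path, "a") as lock:
        try:
            # LOCK_NB fails immediately instead of waiting, like flock -n.
            fcntl.flock(lock, fcntl.LOCK_EX | fcntl.LOCK_NB)
        except BlockingIOError:
            return SKIP_EXIT
        # The lock is released when the file closes, after the command exits.
        return subprocess.run(command).returncode


noop = [sys.executable, "-c", "pass"]  # stand-in for the review command
with tempfile.TemporaryDirectory() as name:
    lock_path = Path(name) / ".review.lock"
    free = run_locked(lock_path, noop)
    # Hold the lock through a second open file to mimic a run still in progress.
    with open(lock_path, "a") as holder:
        fcntl.flock(holder, fcntl.LOCK_EX)
        busy = run_locked(lock_path, noop)
print(free, busy)  # 0 99
```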

Read the output lines

Your scheduler reads these lines:

| Line | Fires when | Exit code | Alert |
| --- | --- | --- | --- |
| VERDICT: ok or VERDICT: concerns | A completed review reports the structured reply's verdict. A failed run never prints one | 0 | Alert on concerns |
| RESUME-LINK ... | Every resumed run. same_session=True with a steady recalled_findings count is continuity working, and current_findings counts the follow-up's own findings | 0 | Threshold recalled_findings in your own alerting. A gradually collapsing count prints no marker and is the reset signal the Reset the session on a schedule section describes |
| RESUME-LINK-BROKEN ... | The link breaks outright: the session was lost, the echo was lost, or recall hit zero. The marker leads its line, the form to grep | 0 | Alert. The run has already saved a new baseline for the next cycle |
| REVIEW-RUN-COMPLETE: cold or : resumed | A review verifiably succeeded | 0 | None. Its presence means the cycle closed |
| REVIEW-RUN-INCOMPLETE ... | The run ended on a terminal error result, most often an exceeded bound. subtype names what ended it; bounds and schema failures add reason. After a session crash the line can print cost_usd=0.0000, which means the cost is unknown rather than zero | 1 | Alert. A bounds failure keeps the session file, and its fix is a config change |
| REVIEW-RUN-INCOMPLETE ... subtype=error_max_structured_output_retries | The reply repeatedly failed schema validation, or a model fallback retracted a completed reply with no retry left to replace it. Neither is a session problem | 1 | Alert. The session file is kept |
| REVIEW-RUN-INCOMPLETE stage=usage ... | The invocation itself is wrong, such as a missing repository argument | 2 | Alert. Fix the crontab entry |
| SESSION-FILE-CLEARED: next run reviews cold | A resumed run failed with subtype=error_during_execution, most often a saved session that no longer resumes; a transient connection failure lands here too, trading one cold rebuild for self-healing | 1 | None beyond the failure alert. The next cycle rebuilds the baseline cold |
| SESSION-STATE-NOT-SAVED ... | The review completed but its state could not be written, most often a full or read-only disk. The findings above the marker are valid. A following SESSION-FILE-CLEARED means the next run rebuilds cold; SESSION-FILE-STALE means it will resume the previous session | 1 | Alert. Fix the disk; the review itself needs no rerun |
| REVIEW-RUN-EXIT: <code> | The crontab entry's tail records a non-zero exit, including the 99 a skipped overlapping run leaves | n/a | Alert on any code other than 99 |
| No line at all | The run died before a terminal result, such as a killed process or a connection that never opens | non-zero | Alert on a missing completion line with no 99 skip explaining it |

An induced max_turns=1 run prints a line beginning REVIEW-RUN-INCOMPLETE stage=cold subtype=error_max_turns reason=max_turns, the prefix to grep, with the run's cost_usd completing the line. The Prove the failure path section triggered the same terminal result in the notebook.
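
The table's keep-or-clear rule for terminal errors fits in a few lines. A minimal sketch, assuming a hypothetical failure_report helper rather than the script's own code; the cost figures are sample inputs.

```python
def failure_report(stage, subtype, reason, cost_usd):
    """Return (log lines, clear_session) for a run that ended on a terminal error."""
    line = f"REVIEW-RUN-INCOMPLETE stage={stage} subtype={subtype}"
    if reason:  # bounds and schema failures carry a reason
        line += f" reason={reason}"
    lines = [f"{line} cost_usd={cost_usd:.4f}"]
    # Only a resumed run that failed during execution discards its session.
    # Bounds and schema failures keep the file.
    clear_session = stage == "resumed" and subtype == "error_during_execution"
    if clear_session:
        lines.append("SESSION-FILE-CLEARED: next run reviews cold")
    return lines, clear_session


bounds_lines, bounds_clear = failure_report("cold", "error_max_turns", "max_turns", 0.0032)
crash_lines, crash_clear = failure_report("resumed", "error_during_execution", None, 0.0)
print(bounds_clear, crash_clear)  # False True
```

The caller would print the lines, delete the session file when clear_session is true, and exit 1 in either case.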

A successful cycle leaves REVIEW-RUN-COMPLETE in the log and a failed cycle leaves a REVIEW-RUN-EXIT marker. Alert on any REVIEW-RUN-EXIT code other than 99, or on a cycle whose completion line is missing with no 99 skip explaining it. A skip is normal overlap, and repeated skips mean runs are outlasting the schedule.

Anchor greps at the start of the line for every marker. Finding text is clipped onto single indented lines, so a marker only ever begins its own line.

A stage=resumed failure followed by a SESSION-FILE-CLEARED line means the saved session no longer resumed, most often because its transcript under ~/.claude/projects/ is gone.
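
These alert rules can be sketched as a small log check. It assumes the input holds one cycle's lines, already cut out of review.log; the alerts function and the labels it returns are hypothetical.

```python
import re


def alerts(cycle_log):
    """Return the alert labels for one cycle's log text (labels are hypothetical)."""
    lines = cycle_log.splitlines()
    # re.match and startswith anchor at column 0, so indented finding text
    # that happens to quote a marker is ignored.
    exits = [
        int(m.group(1))
        for line in lines
        if (m := re.match(r"REVIEW-RUN-EXIT: (\d+)", line))
    ]
    found = [f"exit-{code}" for code in exits if code != 99]
    if any(line.startswith("VERDICT: concerns") for line in lines):
        found.append("concerns")
    if any(line.startswith("RESUME-LINK-BROKEN") for line in lines):
        found.append("link-broken")
    completed = any(line.startswith("REVIEW-RUN-COMPLETE") for line in lines)
    if not completed and 99 not in exits:
        found.append("no-completion")
    return found


quoted = (
    "VERDICT: concerns\n"
    "  F1 deploy.sh: echoes REVIEW-RUN-EXIT: 1\n"  # made-up finding text
    "REVIEW-RUN-COMPLETE: resumed\n"
)
print(alerts(quoted))  # ['concerns']
print(alerts("REVIEW-RUN-EXIT: 99\n"))  # []
print(alerts("REVIEW-RUN-EXIT: 1\n"))  # ['exit-1', 'no-completion']
```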

Customize the reviewer

  • The prompts: point the follow-up prompt at what the review should track, such as new dependencies, breaking API changes, or TODO debt.
  • The schema: add the fields your alerts need, such as a severity per finding. The reply comes back validated against whatever you declare. The script carries its own copy of the schemas and readers, so change the notebook's copy and the script's copy together.
  • The bounds: max_turns and max_budget_usd live at the top of the script. Both bounds in this notebook's cells are sized for the three-file sample repository, with headroom above the recorded runs' own cost_usd figures. The script's defaults leave headroom for a real repository.

    The budget is a runaway backstop, split like the turn caps. The baseline review runs under FIRST_RUN_BUDGET_USD and every follow-up under FOLLOW_UP_BUDGET_USD. The follow-up cap is the one a schedule multiplies. At the defaults, a nightly job's worst month is about 30 × $0.50 = $15 plus the occasional cold rebuild, against recorded runs that cost a few cents each.

    Watch the cost_usd figure in the summary line across a few cycles to find the ceilings that fit. The figure is a client-side estimate rather than billing data. Track cost and usage covers the difference. The effort option is one more cost lever. The docs recommend "low" for agents that only read files, and this reviewer is one.

  • The model: swap the MODEL alias to trade cost against capability. The pin keeps the change deliberate.
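
The worst-case budget arithmetic, sketched so you can plug in your own caps. The 0.50 follow-up cap comes from the estimate above. The 2.00 cold cap and the four rebuilds are hypothetical values, and the sketch assumes each cold rebuild takes the place of that night's follow-up.

```python
def worst_month_usd(nights, follow_up_cap, cold_cap=0.0, cold_rebuilds=0):
    """Estimated monthly spend if every run spends its budget cap; a run can end over the cap."""
    # Assumption: a cold rebuild replaces the follow-up on the night it runs.
    follow_ups = nights - cold_rebuilds
    return follow_ups * follow_up_cap + cold_rebuilds * cold_cap


print(worst_month_usd(30, 0.50))  # 15.0
# Hypothetical 2.00 cold cap with four resets in the month: 26 * 0.50 + 4 * 2.00.
print(worst_month_usd(30, 0.50, cold_cap=2.00, cold_rebuilds=4))  # 21.0
```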

Reset the session on a schedule

A long-lived session gathers context by design. That context also grows cost and can anchor the reviewer on old conclusions. Delete the session file beside the script on a regular schedule, weekly or whenever the repository changes shape, and the next run reviews cold and rebuilds the baseline.

The follow-up's recalled_findings count is the operational signal. When the count drops off, the session has degraded and it is time to reset.
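
One way to act on that signal is to average recent recall ratios and delete the session file when they fall below a floor. A minimal sketch, assuming the script logs recalled_findings in the same matched/total form as the notebook; the helper names, the 0.5 floor, the three-run window, and the sample counts are hypothetical.

```python
import re
import tempfile
from pathlib import Path

# The space after RESUME-LINK excludes RESUME-LINK-BROKEN lines.
RECALL = re.compile(r"RESUME-LINK .*\brecalled_findings=(\d+)/(\d+)")


def ratios_since_cold(log_text):
    ratios = []
    for line in log_text.splitlines():
        if line.startswith("REVIEW-RUN-COMPLETE: cold"):
            ratios = []  # a new baseline makes older ratios irrelevant
        elif (m := RECALL.match(line)) and int(m.group(2)):
            ratios.append(int(m.group(1)) / int(m.group(2)))
    return ratios


def maybe_reset(service_dir, log_text, floor=0.5, window=3):
    # floor and window are hypothetical tuning values.
    recent = ratios_since_cold(log_text)[-window:]
    if len(recent) == window and sum(recent) / window < floor:
        (Path(service_dir) / ".last_review_session").unlink(missing_ok=True)
        return True
    return False


log = "REVIEW-RUN-COMPLETE: cold\n" + "".join(
    f"RESUME-LINK same_session=True recalled_findings={n}/4\n" for n in (4, 2, 1, 1)
)
with tempfile.TemporaryDirectory() as name:
    degraded = maybe_reset(name, log)
    after_rebuild = maybe_reset(name, log + "REVIEW-RUN-COMPLETE: cold\n")
print(degraded, after_rebuild)  # True False
```

Counting only from the last cold run matters. Without that cutoff, the old low ratios would keep triggering resets and the job would never resume again.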

When to resume and when to start fresh

A scheduled review job resumes the previous run's session, starts fresh each cycle, or starts fresh with the prior findings fed in. The table below maps each choice to the jobs it fits:

| Reach for | When |
| --- | --- |
| A fresh session per invocation | Each unit of work gets judged on its own. A CI reviewer that gates pull requests needs this: no old opinions and no carried context steering the current verdict. |
| A fresh session with the prior findings fed in | The job needs only what the last run reported. A TODO-debt tracker that reports which of last week's items are still open fits this shape: the reply's finding ids carry everything the comparison needs, each cycle judges the code fresh, and no saved session can go stale or missing between cycles. |
| A resumed session | The job compares against everything the last pass saw. A nightly dependency audit that flags only packages added or changed since the last pass checks the full inventory the reviewer read, and most of that inventory never entered the reply. Feeding it forward yourself would mean serializing everything the reviewer observed, which is the work resume saves. |
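
The middle option needs no saved session, only the last reply's findings written into the next prompt. A minimal sketch; the prompt wording and the sample items are assumptions.

```python
def prompt_with_prior(prior_findings):
    """Build a prompt for a fresh session that carries the last run's findings."""
    # Each finding has "id", "file", and "summary" keys.
    listed = "\n".join(
        f"- {f['id']} {f['file']}: {f['summary']}" for f in prior_findings
    )
    return (
        "The previous run reported the items below. Review the repository, "
        "reuse an item's id if it is still open, and list closed ids as resolved.\n"
        + listed
    )


# Hypothetical items from last week's reply.
prior = [
    {"id": "T1", "file": "app/jobs.py", "summary": "TODO: cap the queue size"},
    {"id": "T2", "file": "app/auth.py", "summary": "TODO: rotate tokens"},
]
prompt = prompt_with_prior(prior)
print(prompt)
```

The prompt goes to a run with no resume option set. Anything the last reviewer read but did not report is gone, which is the trade the table describes.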

Clean up

The notebook wrote four files into demo_repo/, the two-cycle fixture plus the between-cycle change. The code below removes them after checking that the directory holds the fixture. To run the delta experiment from the answer key first, hold off on this cleanup, and run the sample-repository code again later if you need the files back.

If you also ran the companion script, delete the .last_review_session file from its service directory too. The runs also wrote session transcripts under ~/.claude/projects/. Delete the matching project folder there to remove them.

import shutil

# Delete the directory only if config.py still matches the seeded fixture.
config_path = REPO_DIR / "app" / "config.py"
if config_path.exists() and config_path.read_text(encoding="utf-8") == CONFIG_PY:
    shutil.rmtree(REPO_DIR, ignore_errors=True)
    print("removed", REPO_DIR.name)
else:
    print("left", REPO_DIR.name, "in place: it does not hold the seeded fixture")

removed demo_repo

What you learned

  • Bounding an unattended agent: tools and allowed_tools decide what exists and what runs unprompted, and max_turns with max_budget_usd cap the loop and the spend, so a scheduled run can only misbehave within limits you chose.
  • Proving continuity: an agent that resumes its previous session remembers what it already found. Make each run prove that by echoing the previous run's findings back in its reply. A broken resume then shows up in the log the moment it happens.
  • Putting the reviewer on a schedule: a review that runs unattended reports to a program, so its output is exit codes and fixed lines a scheduler can grep. For this reviewer, that means a verdict line that answers for the repository, a completion line that prints only after a successful run, and a non-zero exit that marks every failure.
