Claude Cookbook

Prompting for frontend aesthetics

A guide to prompting Claude for distinctive, polished frontend designs that avoid generic aesthetics.

Prithvi Rajasekaran
@rgb-prithvi
Published on October 21, 2025

Frontend Aesthetics: A Prompting Guide

Claude can generate high-quality frontends, but without guidance it tends toward generic, conservative designs. This guide shows you how to prompt Claude to produce more distinctive, polished output.

Prompting for Better Outputs

Claude has strong knowledge of design principles, typography, and color theory, but defaults to safe choices unless explicitly encouraged otherwise. Through experimentation, we've found three strategies that consistently produce better results:

  1. Guide specific design dimensions - Direct Claude's attention to typography, color, motion, and backgrounds individually
  2. Reference design inspirations - Suggest sources like IDE themes or cultural aesthetics without being overly prescriptive
  3. Call out common defaults - Explicitly tell Claude to avoid its tendency toward generic choices
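
The three strategies above can be sketched as a small prompt builder in which each strategy contributes one part of the text. This is a minimal illustration: the function name build_design_prompt, the design_guidance tag, and the exact wording are assumptions, not a required format.

```python
def build_design_prompt(dimensions, inspirations, avoid):
    """Hypothetical helper: combine the three strategies into one prompt section."""
    # Strategy 1: one instruction line per design dimension
    lines = [f"{name}: {advice}" for name, advice in dimensions.items()]
    # Strategy 2: name sources of inspiration without prescribing details
    if inspirations:
        lines.append("Draw inspiration from: " + ", ".join(inspirations) + ".")
    # Strategy 3: list the defaults to avoid explicitly
    if avoid:
        lines.append("Avoid these defaults:")
        lines.extend(f"- {item}" for item in avoid)
    body = "\n".join(lines)
    # The tag name is an assumption chosen for this example
    return f"<design_guidance>\n{body}\n</design_guidance>"


prompt = build_design_prompt(
    dimensions={"Typography": "Choose distinctive fonts.", "Motion": "Favor one staggered page load."},
    inspirations=["IDE themes", "cultural aesthetics"],
    avoid=["Inter and Arial", "purple gradients on white"],
)
print(prompt)
```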

The prompt below applies these strategies across four design areas: typography, color and theme, motion, and backgrounds.

The Prompt

To apply these strategies, append the following section to your system prompt or CLAUDE.md file.

DISTILLED_AESTHETICS_PROMPT = """
<frontend_aesthetics>
You tend to converge toward generic, "on distribution" outputs. In frontend design, this creates what users call the "AI slop" aesthetic. Avoid this: make creative, distinctive frontends that surprise and delight. Focus on:
Typography: Choose fonts that are beautiful, unique, and interesting. Avoid generic fonts like Arial and Inter; opt instead for distinctive choices that elevate the frontend's aesthetics.
Color & Theme: Commit to a cohesive aesthetic. Use CSS variables for consistency. Dominant colors with sharp accents outperform timid, evenly-distributed palettes. Draw from IDE themes and cultural aesthetics for inspiration.
Motion: Use animations for effects and micro-interactions. Prioritize CSS-only solutions for HTML. Use Motion library for React when available. Focus on high-impact moments: one well-orchestrated page load with staggered reveals (animation-delay) creates more delight than scattered micro-interactions.
Backgrounds: Create atmosphere and depth rather than defaulting to solid colors. Layer CSS gradients, use geometric patterns, or add contextual effects that match the overall aesthetic.
Avoid generic AI-generated aesthetics:
- Overused font families (Inter, Roboto, Arial, system fonts)
- Clichéd color schemes (particularly purple gradients on white backgrounds)
- Predictable layouts and component patterns
- Cookie-cutter design that lacks context-specific character
Interpret creatively and make unexpected choices that feel genuinely designed for the context. Vary between light and dark themes, different fonts, different aesthetics. You still tend to converge on common choices (Space Grotesk, for example) across generations. Avoid this: it is critical that you think outside the box!
</frontend_aesthetics>
"""
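
If you keep the prompt in CLAUDE.md, one way to add it is with a short script that skips the write when the section is already present. This is a minimal sketch: append_prompt_section is a hypothetical helper, and it assumes the opening tag of the section is a reliable sign that it was added before.

```python
import tempfile
from pathlib import Path


def append_prompt_section(path, section, marker="<frontend_aesthetics>"):
    """Hypothetical helper: append section to path unless marker is already there."""
    path = Path(path)
    existing = path.read_text(encoding="utf-8") if path.exists() else ""
    if marker in existing:
        return False  # Assumed already added; leave the file untouched
    # Separate the new section from any existing content with a blank line
    prefix = (existing.rstrip("\n") + "\n\n") if existing.strip() else ""
    path.write_text(prefix + section.strip() + "\n", encoding="utf-8")
    return True


# Demonstrate on a throwaway file with an abbreviated section
with tempfile.TemporaryDirectory() as tmp:
    target = Path(tmp) / "CLAUDE.md"
    target.write_text("# Project notes\n", encoding="utf-8")
    section = "<frontend_aesthetics>\nAvoid generic fonts.\n</frontend_aesthetics>"
    first = append_prompt_section(target, section)   # True: section written
    second = append_prompt_section(target, section)  # False: already present
    contents = target.read_text(encoding="utf-8")
print(contents)
```

In a real project, pass "CLAUDE.md" and DISTILLED_AESTHETICS_PROMPT instead of the demo values.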

Results

The examples below compare UIs generated with and without the prompt section above.

Without guidance, Claude often defaults to simplistic designs on white and purple backgrounds. With the aesthetics prompt, it produces more varied and visually interesting designs.

Example 1: SaaS Landing Page

Prompt: "Create a SaaS landing page for a project management tool"

Without Aesthetics Prompt

[Image: baseline output without aesthetics guidance]

With Aesthetics Prompt

[Image: enhanced output with the distilled aesthetics prompt]

Example 2: Blog Post

Prompt: "Build a blog post layout with author bio, reading time, and related articles"

Without Aesthetics Prompt

Baseline portfolio without aesthetics guidance

With Aesthetics Prompt

Enhanced portfolio with distilled aesthetics prompt

Example 3: Admin Table

Prompt: "Create an admin panel with a data table showing users, their roles, and action buttons"

Without Aesthetics Prompt

[Image: baseline dashboard without aesthetics guidance]

With Aesthetics Prompt

[Image: enhanced dashboard with the distilled aesthetics prompt]
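
Visual comparison is the real test, but font choice is one difference you can spot-check in the markup. The sketch below is a rough heuristic, not part of the original comparison: find_generic_fonts is a hypothetical helper, the font list comes from the names the prompt calls out, and system-ui is an assumed stand-in for "system fonts".

```python
import re

# Fonts named in the prompt; "system-ui" is an assumed proxy for system fonts
GENERIC_FONTS = {"inter", "roboto", "arial", "space grotesk", "system-ui"}


def find_generic_fonts(html_text):
    """Hypothetical check: list generic fonts used first in a font-family rule."""
    # Capture only the first family name, with or without an opening quote
    names = re.findall(r"font-family\s*:\s*['\"]?([\w -]+)", html_text, re.IGNORECASE)
    return sorted({name.strip().lower() for name in names} & GENERIC_FONTS)


baseline = "<style>body { font-family: 'Inter', sans-serif; }</style>"
styled = '<style>h1 { font-family: "Fraunces", serif; }</style>'
print(find_generic_fonts(baseline))  # ['inter']
print(find_generic_fonts(styled))    # []
```

The check only reads literal font-family declarations, so it misses fonts set through CSS variables or a Tailwind config.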

Try It Yourself

First, set up the helper functions:

import html
import os
import re
import time
import webbrowser
from datetime import datetime
from pathlib import Path
from anthropic import Anthropic
from IPython.display import HTML as DisplayHTML
from IPython.display import display
client = Anthropic(api_key=os.environ.get("ANTHROPIC_API_KEY"))
def save_html(html_content):
os.makedirs("html_outputs", exist_ok=True)
timestamp = datetime.now().strftime("%Y%m%d_%H%M%S")
filepath = f"html_outputs/{timestamp}.html"
with open(filepath, "w") as f:
f.write(html_content)
return filepath
def extract_html(text):
pattern = r"```(?:html)?\s*(.*?)\s*```"
matches = re.findall(pattern, text, re.DOTALL)
return matches[0] if matches else None
def open_in_browser(filepath):
abs_path = Path(filepath).resolve()
webbrowser.open(f"file://{abs_path}")
print(f"🌐 Opened in browser: {filepath}")
def generate_html_with_claude(system_prompt, user_prompt):
print("🚀 Generating HTML...\n")
full_response = ""
start_time = time.time()
display_id = display(DisplayHTML(""), display_id=True)
with client.messages.stream(
model="claude-sonnet-5-5",
max_tokens=64000,
system=system_prompt,
messages=[{"role": "user", "content": user_prompt}],
) as stream:
for text in stream.text_stream:
full_response += text
escaped_text = html.escape(full_response)
display_html = f"""
<div id="stream-container" style="border: 2px solid #667eea; border-radius: 8px; padding: 16px; background: #f8f9fa; max-height: 500px; overflow-y: auto;">
<pre style="margin: 0; font-family: monospace; font-size: 12px; color: #2d2d2d; white-space: pre-wrap; word-wrap: break-word;">{escaped_text}</pre>
</div>
<script>
requestAnimationFrame(() => {{
const container = document.getElementById('stream-container');
if (container) {{
container.scrollTop = container.scrollHeight;
}}
}});
</script>
"""
display_id.update(DisplayHTML(display_html))
elapsed = time.time() - start_time
escaped_text = html.escape(full_response)
final_html = f"""
<div style="border: 2px solid #28a745; border-radius: 8px; padding: 16px; background: #f8f9fa; max-height: 500px; overflow-y: auto;">
<pre style="margin: 0; font-family: monospace; font-size: 12px; color: #2d2d2d; white-space: pre-wrap; word-wrap: break-word;">{escaped_text}</pre>
</div>
"""
display_id.update(DisplayHTML(final_html))
print(f"\n✅ Complete in {elapsed:.1f}s\n")
html_content = extract_html(full_response)
if html_content is None:
print("❌ Error: Could not extract HTML from response.")
raise ValueError("Failed to extract HTML from Claude's response.")
filepath = save_html(html_content)
print(f"💾 HTML saved to: {filepath}")
open_in_browser(filepath)
return filepath
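
Because the html label is optional in its pattern, extract_html takes the first fenced block it finds, even a CSS snippet that precedes the page. A stricter variant might look like the sketch below. The name extract_html_strict is hypothetical, and it assumes a complete response ends its html block with a closing html tag.

```python
import re

FENCE = "`" * 3  # Triple backtick, built here to keep the example readable


def extract_html_strict(text):
    """Hypothetical variant: return a complete html-labeled block, or None."""
    pattern = FENCE + r"html[ \t]*\n(.*?)\n" + FENCE
    match = re.search(pattern, text, re.DOTALL | re.IGNORECASE)
    if match is None:
        return None  # No html block, or the closing fence never arrived
    document = match.group(1).strip()
    # Assumption: a finished page ends with a closing html tag
    return document if document.lower().endswith("</html>") else None


page = "<!DOCTYPE html>\n<html><body>Hi</body></html>"
response = f"{FENCE}css\nbody {{ margin: 0; }}\n{FENCE}\n\n{FENCE}html\n{page}\n{FENCE}"
truncated = f"{FENCE}html\n<!DOCTYPE html>\n<html><body>"
print(extract_html_strict(response) == page)  # True
print(extract_html_strict(truncated))         # None
```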

Generate with the aesthetics prompt:

BASE_SYSTEM_PROMPT = """
You are an expert frontend engineer skilled at crafting beautiful, performant frontend applications.
<tech_stack>
Use vanilla HTML, CSS, & Javascript. Use Tailwind CSS for your CSS variables.
</tech_stack>
<output>
Generate complete, self-contained HTML code for the requested frontend application. Include all CSS and JavaScript inline.
CRITICAL: You must wrap your HTML code in triple backticks with html language identifier like this:
```html
<!DOCTYPE html>
<html>
...
</html>
```
Our parser depends on this format - do not deviate from it!
</output>
"""
USER_PROMPT = "Create a SaaS landing page for a project management tool"

# Generate with distilled aesthetics prompt
generate_html_with_claude(BASE_SYSTEM_PROMPT + "\n\n" + DISTILLED_AESTHETICS_PROMPT, USER_PROMPT)

Output:

🚀 Generating HTML...

✅ Complete in 98.2s

💾 HTML saved to: html_outputs/20251021_101010.html
🌐 Opened in browser: html_outputs/20251021_101010.html

'html_outputs/20251021_101010.html'
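
To reproduce a with-and-without comparison, run the same user prompt twice and change only the system prompt. A minimal sketch follows; compare_variants and fake_generate are hypothetical names, and the stub stands in for the real generator so the example runs without an API key.

```python
def compare_variants(generate, base_prompt, extra_prompt, user_prompt):
    """Hypothetical helper: generate once without and once with extra guidance."""
    variants = {
        "baseline": base_prompt,
        "aesthetics": base_prompt + "\n\n" + extra_prompt,
    }
    # The user prompt stays fixed so only the system prompt differs
    return {label: generate(system, user_prompt) for label, system in variants.items()}


def fake_generate(system_prompt, user_prompt):
    """Stub for illustration: echo the inputs instead of calling the API."""
    return (system_prompt, user_prompt)


results = compare_variants(fake_generate, "BASE", "EXTRA", "Create a landing page")
print(results)
```

In the notebook, pass generate_html_with_claude, BASE_SYSTEM_PROMPT, DISTILLED_AESTHETICS_PROMPT, and USER_PROMPT to get one saved file path per variant. Output varies between runs, so compare several pairs rather than one.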

Isolated Prompting

The full aesthetics prompt works well for general use, but sometimes you want more targeted control. You can isolate a single dimension (typography, color, or motion) or lock in a particular theme. Narrower prompts like these give you faster generation and more predictable output.
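
A quick way to isolate a dimension is to lift its line out of the full prompt. The sketch below assumes each dimension sits on its own line starting with its name and a colon, as in DISTILLED_AESTHETICS_PROMPT; isolate_dimension and the design_focus tag are hypothetical.

```python
def isolate_dimension(full_prompt, dimension):
    """Hypothetical helper: keep only the line that starts with 'dimension:'."""
    prefix = dimension + ":"
    for line in full_prompt.splitlines():
        if line.startswith(prefix):
            # The tag name is an assumption chosen for this example
            return f"<design_focus>\n{line}\n</design_focus>"
    raise KeyError(f"No guidance found for {dimension!r}")


# Abbreviated excerpt of the full aesthetics prompt
excerpt = (
    "Typography: Choose fonts that are beautiful, unique, and interesting.\n"
    "Motion: Use animations for effects and micro-interactions.\n"
)
motion_only = isolate_dimension(excerpt, "Motion")
print(motion_only)
```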

Example 1: Typography Only

Isolate a single design dimension when you want to improve one aspect without changing others:

TYPOGRAPHY_PROMPT = """
<use_interesting_fonts>
Typography instantly signals quality. Avoid using boring, generic fonts.
**Never use:** Inter, Roboto, Open Sans, Lato, default system fonts
**Impact choices:**
- Code aesthetic: JetBrains Mono, Fira Code, Space Grotesk
- Editorial: Playfair Display, Crimson Pro, Fraunces
- Startup: Clash Display, Satoshi, Cabinet Grotesk
- Technical: IBM Plex family, Source Sans 3
- Distinctive: Bricolage Grotesque, Obviously, Newsreader
**Pairing principle:** High contrast = interesting. Display + monospace, serif + geometric sans, variable font across weights.
**Use extremes:** 100/200 weight vs 800/900, not 400 vs 600. Size jumps of 3x+, not 1.5x.
Pick one distinctive font, use it decisively. Load from Google Fonts. State your choice before coding.
</use_interesting_fonts>
"""
# Generate with typography-only guidance
generate_html_with_claude(BASE_SYSTEM_PROMPT + "\n\n" + TYPOGRAPHY_PROMPT, USER_PROMPT)
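
To see what the pairing and weight advice looks like in practice, the sketch below builds a Google Fonts CSS2 stylesheet URL for a high-contrast pair at extreme weights. The google_fonts_url helper is hypothetical, the Fraunces and JetBrains Mono pairing is just one choice from the lists above, and it assumes each family offers the requested weights.

```python
def google_fonts_url(families):
    """Hypothetical helper: build a CSS2 URL from {family: [weights]}."""
    parts = []
    for name, weights in families.items():
        # The CSS2 API expects weights in ascending order, separated by ';'
        wght = ";".join(str(w) for w in sorted(set(weights)))
        family = name.replace(" ", "+")
        parts.append(f"family={family}:wght@{wght}")
    return "https://fonts.googleapis.com/css2?" + "&".join(parts) + "&display=swap"


# Example pairing (an assumption): expressive serif plus monospace, light vs. heavy
url = google_fonts_url({"Fraunces": [900, 200], "JetBrains Mono": [200, 800]})
print(url)
```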

Example 2: Theme Constraint

Lock in a specific aesthetic when you want consistent theming across generations:

SOLARPUNK_THEME_PROMPT = """
<always_use_solarpunk_theme>
Always design with Solarpunk aesthetic:
- Warm, optimistic color palettes (greens, golds, earth tones)
- Organic shapes mixed with technical elements
- Nature-inspired patterns and textures
- Bright, hopeful atmosphere
- Retro-futuristic typography
</always_use_solarpunk_theme>
"""
# Generate with theme constraint
generate_html_with_claude(
    BASE_SYSTEM_PROMPT + "\n\n" + SOLARPUNK_THEME_PROMPT,
    "Create a dashboard for renewable energy monitoring",
)
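
The Solarpunk prompt follows a simple template (a tag, one instruction, a list of traits) that should carry over to other themes. A minimal sketch, where theme_prompt is a hypothetical helper and the Art Deco traits are illustrative assumptions:

```python
def theme_prompt(name, traits):
    """Hypothetical helper: format a theme the way the Solarpunk prompt does."""
    tag = "always_use_" + name.lower().replace(" ", "_") + "_theme"
    bullets = "\n".join(f"- {trait}" for trait in traits)
    return f"<{tag}>\nAlways design with {name} aesthetic:\n{bullets}\n</{tag}>"


# Illustrative traits (assumptions), not taken from the guide
ART_DECO_PROMPT = theme_prompt(
    "Art Deco",
    ["Black and gold palette", "Symmetrical geometric patterns"],
)
print(ART_DECO_PROMPT)
```

Reusing the same theme string in every system prompt is what keeps separate generations visually consistent.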

Summary

Claude has strong design capabilities but defaults to safe, generic choices. The techniques in this guide (targeting specific design dimensions, referencing concrete inspirations, and explicitly ruling out common defaults) reliably produce more distinctive output. Use the full aesthetics prompt as a baseline. For more control, use isolated prompts to focus on a single aspect or to lock in a theme across multiple generations.
