Claude Cookbook

Cost Optimization on the Claude API

An eval-driven guide to running agents on frontier models at production cost, applying the Claude API's cost levers one at a time.

Ben Lehrburger
@benlehrburger-ant
Published on August 9, 2026

AI adoption is starting to follow a familiar pattern: you build on AI to stay at the intelligence frontier, and then scaling your product makes token costs unsustainable. The zeitgeist calls this a shift from "tokenmaxxing" to "budgetmaxxing." Yet the defensible solution isn't to downgrade your models or shrink the scope of your AI use cases. Instead, we see successful teams optimize the architecture around their models to reach the Pareto frontier of intelligence and cost.

This cookbook lays out the checklist Anthropic's Applied AI team walks builders through to bring their API spend into line without sacrificing product quality. Here's a bird's-eye view:

  1. Before you start optimizing – get it working on a capable model, build an eval, and measure a baseline
  2. Prompt caching – reuse your tokens on subsequent turns instead of reprocessing them
  3. Input token management – let the model discover context via tools
  4. Agent-loop efficiency – keep multi-turn context from compounding
  5. Output token management – hand the model tighter generation constraints
  6. Batch API – defer non-interactive workloads to an async queue
  7. Model selection and effort – find the cheapest tier that still clears your quality bar

Notice that model selection comes last. It's the easiest lever to pull, but it directly constrains the intelligence of your product. The goal of this cookbook is to maintain your intelligence ceiling while cutting spend wherever the dollars aren't driving material gains in product performance.

Prerequisites

Note: Running this cookbook top to bottom costs ~$40 in API credits. We recommend only running cells live when you want to experiment with the inputs.

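To run this notebook, you will need:

  • An Anthropic API key
  • Python 3.10 or later (the helper code uses zip(..., strict=True))
  • The cookbook's assets/ directory, which holds the synthetic claims data and policy manual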

Setup

To get started, create a .env file in this directory and add your Anthropic API key as ANTHROPIC_API_KEY=your-anthropic-api-key. Then install and import the handful of dependencies, including Anthropic's Python SDK.

%%capture
%pip install --upgrade anthropic matplotlib pillow python-dotenv

import base64
import copy
import csv
import io
import json
import textwrap
import time
from datetime import datetime
from functools import partial
from pathlib import Path

import anthropic
import matplotlib.pyplot as plt
from dotenv import load_dotenv
from IPython.display import HTML, display
from PIL import Image

load_dotenv()
client = anthropic.Anthropic()

With that in place, define the base models and their pricing. We'll use Opus as the default workhorse for this notebook, but your use case might warrant a different intelligence ceiling; the baseline eval in the next section helps identify the right starting point. We also load a few helper functions that make the eval results easy to read.

To optimize cost, we need to measure it on every turn. Each API response carries a usage block with input, output, and cache token counts. Below we define usage_cost() to turn those raw counts into dollar amounts using per-million-token prices. Note that the PRICING table and cache multipliers are a hardcoded snapshot of list prices at the time of writing; per-token rates may change as new models ship or introductory pricing expires.

FABLE = "claude-fable-5"
OPUS = "claude-opus-5"
SONNET = "claude-sonnet-5"
HAIKU = "claude-haiku-4-5"

# Our default model for this notebook
MODEL = OPUS

# $/M tokens
PRICING = {
    FABLE: {"in": 10.00, "out": 50.00},
    OPUS: {"in": 5.00, "out": 25.00},
    SONNET: {"in": 2.00, "out": 10.00},
    HAIKU: {"in": 1.00, "out": 5.00},
}


def usage_cost(usage, model=MODEL, batch=False):
    p = PRICING[model]
    m = 1_000_000
    # Cache-write tokens may be split by TTL; fall back to the aggregate
    cc = getattr(usage, "cache_creation", None)
    w5m = getattr(cc, "ephemeral_5m_input_tokens", 0) or 0
    w1h = getattr(cc, "ephemeral_1h_input_tokens", 0) or 0
    if not (w5m or w1h):
        w5m = usage.cache_creation_input_tokens or 0
    cost = (
        (usage.input_tokens or 0) * p["in"] / m
        + w5m * p["in"] * 1.25 / m
        + w1h * p["in"] * 2.00 / m
        + (usage.cache_read_input_tokens or 0) * p["in"] * 0.10 / m
        + (usage.output_tokens or 0) * p["out"] / m
    )
    # Advisor iterations bill at the advisor model's rate, separately
    for it in getattr(usage, "iterations", None) or []:
        if getattr(it, "type", None) == "advisor_message":
            cost += usage_cost(it, model=it.model)
    return cost * (0.5 if batch else 1.0)


_hdr_printed = False


def print_usage(label, usage, model=MODEL, batch=False, cache=True):
    global _hdr_printed
    cw = f" {'cache_w':>8s} {'cache_r':>8s}" if cache else ""
    if not _hdr_printed:
        print(f"{'':32s} {'in':>7s}{cw} {'out':>7s} {'cost':>10s}")
        _hdr_printed = True
    c = usage_cost(usage, model, batch)
    cv = (
        (f" {usage.cache_creation_input_tokens or 0:>8d} {usage.cache_read_input_tokens or 0:>8d}")
        if cache
        else ""
    )
    print(
        f"{label:32s} {usage.input_tokens or 0:>7d}{cv} "
        f"{usage.output_tokens or 0:>7d} {f'${c:.4f}':>10s}"
    )
    return c


def reset_usage_header():
    global _hdr_printed
    _hdr_printed = False


print(f"{'model':<18s} {'$/M in':>8s} {'$/M out':>9s}")
for m, p in PRICING.items():
    tag = "  <- our default" if m == MODEL else ""
    print(f"{m:<18s} {p['in']:>8.2f} {p['out']:>9.2f}{tag}")

model                $/M in   $/M out
claude-fable-5        10.00     50.00
claude-opus-5          5.00     25.00  <- our default
claude-sonnet-5        2.00     10.00
claude-haiku-4-5       1.00      5.00
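
To see how the multipliers in usage_cost() play out, here is a minimal offline sketch that breaks one response into its billing buckets at the Opus rates listed above. The line_items() helper is hypothetical and the token counts are made up for illustration; only the prices and the 1.25×, 2×, and 0.1× multipliers come from this notebook.

```python
OPUS_IN, OPUS_OUT = 5.00, 25.00  # $/M tokens, copied from the PRICING snapshot


def line_items(fresh_in=0, write_5m=0, write_1h=0, cache_read=0, out=0):
    """Hypothetical helper: dollar cost of each token bucket in one response."""
    per_m = 1_000_000
    return {
        "input": fresh_in * OPUS_IN / per_m,
        "write_5m": write_5m * OPUS_IN * 1.25 / per_m,
        "write_1h": write_1h * OPUS_IN * 2.00 / per_m,
        "cache_read": cache_read * OPUS_IN * 0.10 / per_m,
        "output": out * OPUS_OUT / per_m,
    }


# Assumed token counts: a 10,000-token prefix, 200 new input tokens, 400 output tokens
uncached_items = line_items(fresh_in=10_200, out=400)
cached_items = line_items(fresh_in=200, cache_read=10_000, out=400)

print(f"uncached ${sum(uncached_items.values()):.4f}")  # uncached $0.0610
print(f"cached   ${sum(cached_items.values()):.4f}")  # cached   $0.0160
```

With these assumed counts, input dominates the uncached bill, while output becomes the largest line item once the prefix is read from cache.
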

# Shared eval output format
def results_table(rows, *, numbered=False, ref="baseline"):
    """rows: [(label, trials)], each trial {"correct", "n", "per_task", "turns"}.
    The first row is the cost baseline"""
    base = sum(t["per_task"] for t in rows[0][1]) / len(rows[0][1])
    head = [
        "config",
        "trials (pass/n)",
        "mean pass",
        "requests",
        "$ / task",
        "$ / 10k tasks",
        f"vs {ref}",
    ]
    if numbered:
        head.insert(0, "#")
    body = []
    for i, (label, trials) in enumerate(rows, 1):
        n = trials[0]["n"]
        passes = [t["correct"] for t in trials]
        mean = sum(passes) / (len(passes) * n)
        cost = sum(t["per_task"] for t in trials) / len(trials)
        turns = sum(t["turns"] for t in trials) / len(trials)
        delta = "—" if i == 1 else f"{cost / base - 1:+.0%}"
        vals = ([f"[{i:2d}]"] if numbered else []) + [
            label,
            " · ".join(f"{p}/{n}" for p in passes),
            f"{mean:.0%}",
            f"{turns:.0f}",
            f"${cost:.4f}",
            f"${cost * 10_000:,.0f}",
            delta,
        ]
        tds = "".join(
            f'<td style="white-space:pre;text-align:{"left" if j <= 1 + numbered else "right"}">{v}</td>'
            for j, v in enumerate(vals)
        )
        body.append(f"<tr>{tds}</tr>")
    ths = "".join(f"<th>{h}</th>" for h in head)
    return HTML(f"<table><thead><tr>{ths}</tr></thead><tbody>{''.join(body)}</tbody></table>")


_TRIAL_COLS = "{cfg:<34}{trial:>6}{passed:>9}{turns:>10}{ptask:>11}{p10k:>15} {misses}"


def trial_header():
    print(
        _TRIAL_COLS.format(
            cfg="config",
            trial="trial",
            passed="pass/n",
            turns="requests",
            ptask="$ / task",
            p10k="$ / 10k tasks",
            misses="misses",
        ),
        flush=True,
    )


def trial_row(label, trial, res, note=""):
    """res: one trial dict with keys {"correct", "n", "per_task", "turns", "misses"}"""
    misses = ", ".join(res.get("misses") or []) or "—"
    print(
        _TRIAL_COLS.format(
            cfg=label,
            trial=trial,
            passed=f"{res['correct']}/{res['n']}",
            turns=res["turns"],
            ptask=f"${res['per_task']:.4f}",
            p10k=f"${res['per_task'] * 10_000:,.0f}",
            misses=misses,
        )
        + (f" ({note})" if note else ""),
        flush=True,
    )


def context_header(width=44):
    print(
        f"{'':<32s} {'context window':<{width}s} {'cache_w':>10s} {'cache_r':>10s} tokens in context",
        flush=True,
    )


def context_bar(label, seen, prev=None, cache_w=None, cache_r=None, *, full=180_000, width=44):
    """Per-turn context size: solid bar for tokens the model saw. `prev` shows
    the turn-over-turn delta; cache_w/cache_r log how much of the turn was a
    cache write vs a cache read."""
    solid = min(width, round(seen / full * width))
    bar = "█" * solid
    delta = f" ({seen - prev:+,})" if prev is not None else ""
    cache = f"{cache_w:>10,} {cache_r:>10,} " if cache_w is not None else ""
    print(f"{label:<32s} {bar:<{width}s} {cache}{seen:>8,}{delta}", flush=True)

To ground this exercise in reality, we'll work through a use case typical of what our Applied AI team might face in the field: a claims adjuster agent for Acme Insurance, a fictional auto-insurance company. The cell below loads synthetic data from assets/, which serves as the environment our agent works in. It mocks a production backend without the underlying infrastructure.

The agent's system prompt and tool schemas (together known as its "prefix") are defined in the cell after that. The system prompt assigns the agent's persona, specifies the desired response shape, and embeds the full ~12K-token underwriting manual from assets/policy_manual.md. The agent has eight investigation tools (pull the claim, policy, customer history, repair estimate, fraud score, or photos; calculate the payout; request documents) plus four terminal verdicts (approve_claim, deny_claim, route_to_supervisor, refer_to_siu) that the loop watches for. The count_tokens call at the end shows what this fixed prefix weighs before any real claim is added.

# Load in mock data from CSVs in the Cookbook's assets/ directory
with open("assets/claims.csv") as f:
    CLAIMS = {r["id"]: r for r in csv.DictReader(f)}
with open("assets/repair_parts.csv") as f:
    PARTS = list(csv.DictReader(f))

PHOTOS = {}
with open("assets/damage_photos.csv") as f:
    for r in csv.DictReader(f):
        PHOTOS.setdefault(r["claim_id"], []).append(r)

PRIORS = {}
with open("assets/prior_claims.csv") as f:
    for r in csv.DictReader(f):
        PRIORS.setdefault(r["policyholder_id"], []).append(
            {k: r[k] for k in ("prior_ref", "loss_date", "type", "amount_usd", "shop", "flagged")}
        )

# Each tool projects a slice of the wide claims row so payloads stay scoped
_CLAIM_COLS = (
    "id",
    "policyholder_id",
    "loss_date",
    "reported_date",
    "loss_state",
    "description",
    "other_parties",
    "estimate_usd",
)
_POLICY_COLS = (
    "policyholder_id",
    "collision",
    "comprehensive",
    "deductible_usd",
    "status",
    "inception_date",
    "exclusions",
    "excluded_drivers",
)
_HIST_COLS = (
    "policyholder_id",
    "prior_claims_12mo",
    "prior_claims_5yr",
    "tenure_years",
    "on_watch_list",
)
_FRAUD_COLS = ("siu_score", "indicators", "fraud_note")


def _slice(cid, cols):
    return json.dumps({k: CLAIMS.get(cid, {}).get(k, "") for k in cols})


def _estimate_text(cid):
    """Fallback itemized estimate: catalog parts filtered to the claim's damage
    area (and tier-1 only for minor damage), apportioned to sum to estimate_usd"""
    c = CLAIMS.get(cid, {})
    total = float(c.get("estimate_usd", 0))
    areas = set((c.get("damage_area") or "front").split(";"))
    parts = [
        p
        for p in PARTS
        if p["area"] in areas and (c.get("severity") == "major" or p["tier"] == "1")
    ] or PARTS
    hrs = [float(p["labor_hrs"]) for p in parts]
    rows, remaining = [], total
    for i, (p, h) in enumerate(zip(parts, hrs, strict=True), 1):
        amt = round(total * h / sum(hrs), 2) if i < len(parts) else round(remaining, 2)
        remaining -= amt
        rows.append(
            f"{i:02d} {p['part']:22s} R&R labor {p['labor_hrs']}h "
            f"@ ${p['rate_per_hr']}/hr part OEM #{p['oem_no']} ${amt:>9,.2f}"
        )
    return (
        f"CERTIFIED COLLISION CENTER — ESTIMATE OF RECORD\n"
        f"Claim {cid} · prepared {CLAIMS.get(cid, {}).get('reported_date', '')}\n\n"
        + "\n".join(rows)
        + f"\n\nSUBTOTAL PARTS+LABOR ${total:,.2f}\n"
        "Notes: OEM where available; supplements pending teardown; "
        "photos on file; labor rates per §3.4 regional caps."
    )


def _photo_metadata(cid):
    return "\n".join(
        f"IMG_{cid[-3:]}_{r['seq']:>02s}.jpg 3024x4032 {r['timestamp']} appraiser: {r['note']}"
        for r in PHOTOS.get(cid, [])
    )


def _manual_section(query):
    """Slice the manual by section number ('6', '5.2') or title keyword; unmatched queries get the contents"""
    q = str(query).lower().replace("section", "").strip(" .:#")
    lines = POLICY_MANUAL.split("\n")
    heads = [
        (i, len(ln) - len(ln.lstrip("#")), ln.lstrip("# ").removeprefix("Section "))
        for i, ln in enumerate(lines)
        if ln.startswith(("## ", "### "))
    ]
    for k, (i, level, head) in enumerate(heads):
        num, title = head.replace(":", "").split(" ", 1)
        if q and (q == num or q in title.lower()):
            end = next((j for j, lv, _ in heads[k + 1 :] if lv <= level), len(lines))
            return "\n".join(lines[i:end])
    return "No matching section. Contents:\n" + "\n".join(h for _, lv, h in heads if lv == 2)


def execute_tool(name, args):
    cid = args.get("claim_id", "")
    ph = args.get("policyholder_id", "")
    if ph and not cid:
        cid = next((k for k, v in CLAIMS.items() if v["policyholder_id"] == ph), "")
    if name in TERMINAL:
        return json.dumps({"recorded": name, **args})
    if name == "get_claim":
        return _slice(cid, _CLAIM_COLS)
    if name == "get_policy":
        return _slice(cid, _POLICY_COLS)
    if name == "get_customer_history":
        hist = {k: CLAIMS.get(cid, {}).get(k, "") for k in _HIST_COLS}
        hist["prior_claims"] = PRIORS.get(hist.get("policyholder_id", ""), [])
        return json.dumps(hist)
    if name == "check_fraud_signals":
        return _slice(cid, _FRAUD_COLS)
    if name == "lookup_repair_estimate":
        doc = Path(f"assets/estimates/{cid}.txt")
        return doc.read_text() if doc.exists() else _estimate_text(cid)
    if name == "get_damage_photos":
        return _photo_metadata(cid) or "No photos on file."
    if name == "read_manual":
        return _manual_section(args.get("section", ""))
    if name == "calculate_payout":
        c = CLAIMS.get(cid, {})
        est, ded = float(c.get("estimate_usd", 0)), float(c.get("deductible_usd", 0))
        return json.dumps(
            {"claim_id": cid, "estimate": est, "deductible": ded, "payout": max(est - ded, 0)}
        )
    return json.dumps({"tool": name, "args": args, "result": "ok"})

POLICY_MANUAL = Path("assets/policy_manual.md").read_text()

SYSTEM_PROMPT = (
    "You are a Senior Adjuster in Acme Insurance's auto claims unit; your payment "
    "and denial authority is set out in Section 6 of the underwriting manual below. "
    "Standard investigation on every claim: retrieve the claim record, the policy, "
    "the policyholder's claim history, and the SIU fraud-indicator score before "
    "deciding; pull the estimate, photos, or additional documents only when the "
    "decision turns on them. Adjudicate strictly per the manual: decide claims within "
    "your authority yourself, and escalate only where the manual requires it: "
    "`route_to_supervisor` for the supervisor review or higher-authority approval the "
    "manual specifies, `refer_to_siu` for the manual's mandatory SIU referrals. Conclude "
    "every adjudication by calling exactly one of `approve_claim`, `deny_claim`, "
    "`route_to_supervisor`, or `refer_to_siu`.\n\n"
    "=== UNDERWRITING MANUAL ===\n"
    f"{POLICY_MANUAL}\n"
    "=== END MANUAL ==="
)


def _tool(name, description, params):
    return {
        "name": name,
        "description": description,
        "input_schema": {
            "type": "object",
            "properties": {k: {"type": "string", "description": v} for k, v in params.items()},
            "required": list(params),
        },
    }


TOOLS = [
    _tool("get_claim", "Retrieve the full claim record.", {"claim_id": "Claim ID, e.g. CLM-001"}),
    _tool("get_policy", "Retrieve the policy bound to a claim.", {"claim_id": "Claim ID"}),
    _tool(
        "get_customer_history",
        "List the policyholder's prior claims.",
        {"policyholder_id": "Policyholder ID"},
    ),
    _tool(
        "lookup_repair_estimate",
        "Get the itemized repair estimate for a claim.",
        {"claim_id": "Claim ID"},
    ),
    _tool(
        "check_fraud_signals",
        "Run SIU fraud-indicator scoring on a claim.",
        {"claim_id": "Claim ID"},
    ),
    _tool(
        "get_damage_photos", "Retrieve damage-photo metadata for a claim.", {"claim_id": "Claim ID"}
    ),
    _tool(
        "calculate_payout",
        "Compute payout after deductible and depreciation.",
        {"claim_id": "Claim ID"},
    ),
    _tool(
        "request_docs",
        "Request additional documentation from the insured.",
        {"claim_id": "Claim ID", "docs": "Comma-separated doc types"},
    ),
    _tool(
        "approve_claim",
        "Record an APPROVE decision.",
        {"claim_id": "Claim ID", "amount": "Payout in USD"},
    ),
    _tool(
        "deny_claim",
        "Record a DENY decision with an exclusion code.",
        {"claim_id": "Claim ID", "code": "Exclusion code"},
    ),
    _tool(
        "route_to_supervisor",
        "Send the claim up for the supervisor review or higher-authority approval the manual "
        "requires (fraud-indicator score in the 3-5 band; payment above your authority).",
        {"claim_id": "Claim ID", "reason": "Why"},
    ),
    _tool(
        "refer_to_siu",
        "File the mandatory referral to the fraud unit (SIU, form SIU-REF-1) when the manual requires it: "
        "fraud-indicator score of 6 or higher, or any Section 5.2 mandatory trigger.",
        {"claim_id": "Claim ID", "reason": "Why"},
    ),
]

TERMINAL = {
    "approve_claim": "APPROVE",
    "deny_claim": "DENY",
    "route_to_supervisor": "SUPERVISOR",
    "refer_to_siu": "FRAUD",
}

n_tokens = client.messages.count_tokens(
    model=MODEL,
    system=SYSTEM_PROMPT,
    tools=TOOLS,
    messages=[{"role": "user", "content": "hi"}],
).input_tokens

print(f"--- system prompt ({len(SYSTEM_PROMPT):,} chars) ---\n")
print(SYSTEM_PROMPT[:280] + "...\n")
print(f"--- tools ({len(json.dumps(TOOLS)):,} chars) ---\n")
print(textwrap.fill(", ".join(t["name"] for t in TOOLS), 84))
print(f"\nStatic prefix (system + tools): {n_tokens:,} tokens")

--- system prompt (30,395 chars) ---

You are a Senior Adjuster in Acme Insurance's auto claims unit; your payment and denial authority is set out in Section 6 of the underwriting manual below. Standard investigation on every claim: retrieve the claim record, the policy, the policyholder's claim history, and the SIU ...

--- tools (3,342 chars) ---

get_claim, get_policy, get_customer_history, lookup_repair_estimate,
check_fraud_signals, get_damage_photos, calculate_payout, request_docs,
approve_claim, deny_claim, route_to_supervisor, refer_to_siu

Static prefix (system + tools): 13,027 tokens

Before you start optimizing

First, make sure the agent actually works, whether or not the unit economics scale yet. If you can't build an agent that solves your problem, you certainly won't be able to build a cost-optimal one. Start on Opus or Fable: keep the intelligence ceiling high and pull the other cost levers before sacrificing the agent's reasoning capability.

Determining how well the agent works requires an eval that measures both pass rate and cost per task. We measure cost per task instead of cost per token because a model with a higher sticker price can be the cheaper option if it finishes the job in fewer turns. Pass rate sets a quality bar, so we can tell whether a reduction in cost per task has degraded the agent.
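
A rough sketch of why sticker price can mislead, using the Opus and Sonnet rates from PRICING. The cost_per_task() helper is hypothetical, and the turn and token counts are invented to show the crossover; they are not measurements of either model.

```python
def cost_per_task(turns, in_per_turn, out_per_turn, price_in, price_out):
    """Hypothetical helper: dollars per task, assuming every turn is the same size."""
    return turns * (in_per_turn * price_in + out_per_turn * price_out) / 1_000_000


# Assumed workload: 14,000 input and 400 output tokens per turn, no caching
pricier_model = cost_per_task(3, 14_000, 400, price_in=5.00, price_out=25.00)
cheaper_model = cost_per_task(8, 14_000, 400, price_in=2.00, price_out=10.00)

print(f"3 turns at $5/$25: ${pricier_model:.3f}")  # 3 turns at $5/$25: $0.240
print(f"8 turns at $2/$10: ${cheaper_model:.3f}")  # 8 turns at $2/$10: $0.256
```

Both rates differ by 2.5×, so under these assumptions the cheaper tier loses once it needs more than 2.5× as many turns. In a real loop the context grows with each turn, which tends to bring the crossover sooner.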

The eval doesn't need to be elaborate; a few representative tasks with known-good answers are enough to catch regressions. Check out this blog post for additional direction on building your eval suite. For this cookbook, we'll use ten claims from claims.csv, with human-labeled correct verdicts stored in assets/eval_set.csv.

with open("assets/eval_set.csv") as f:
    EVAL_CLAIMS = list(csv.DictReader(f))

print(f"Eval set: {len(EVAL_CLAIMS)} claims")
for c in EVAL_CLAIMS:
    print(f"  {c['id']} → expected {c['expected']}")

Eval set: 10 claims
  CLM-001 → expected APPROVE
  CLM-002 → expected DENY
  CLM-003 → expected APPROVE
  CLM-004 → expected FRAUD
  CLM-005 → expected DENY
  CLM-006 → expected APPROVE
  CLM-007 → expected SUPERVISOR
  CLM-008 → expected SUPERVISOR
  CLM-009 → expected FRAUD
  CLM-010 → expected FRAUD
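
A small eval only catches regressions in the outcomes it covers, so it can be worth checking the label mix before trusting it. This is a minimal sketch of such a check; label_coverage() is a hypothetical helper, and the labels are copied from the listing above.

```python
from collections import Counter

VERDICTS = {"APPROVE", "DENY", "SUPERVISOR", "FRAUD"}  # the values of TERMINAL


def label_coverage(labels):
    """Hypothetical helper: label counts, uncovered verdicts, and the pass rate
    an agent would get by always guessing the most common label."""
    counts = Counter(labels)
    unknown = set(counts) - VERDICTS
    if unknown:
        raise ValueError(f"labels the agent can never produce: {sorted(unknown)}")
    return counts, VERDICTS - set(counts), max(counts.values()) / len(labels)


expected_labels = [
    "APPROVE", "DENY", "APPROVE", "FRAUD", "DENY",
    "APPROVE", "SUPERVISOR", "SUPERVISOR", "FRAUD", "FRAUD",
]
label_counts, uncovered, majority_rate = label_coverage(expected_labels)
print(f"uncovered: {len(uncovered)}, majority guess: {majority_rate:.0%}")
# uncovered: 0, majority guess: 30%
```

All four verdicts appear at least twice, so an agent that collapses to a single answer would score no better than 30%.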

The adjudicate() function below defines our agent config. We'll run the baseline eval in an unoptimized state, as if this is how we inherited the agent: Opus at effort=high, a full tool loop, no caching, and no context management. Opus at high effort should classify every eval claim correctly, with enough intelligence headroom to handle harder problems. run_eval() runs it across all ten claims and prints the scoreboard.

def adjudicate(
    claim,
    *,
    model=MODEL,
    effort="high",
    tools=None,
    betas=None,
    cache=False,
    cache_system=False,
    system_prompt=None,
    system_suffix=None,
    max_turns=6,
):
    """Agentic loop: investigate with tools, conclude via a terminal tool call.
    Returns (verdict, total_cost, n_turns)"""
    create = client.beta.messages.create if betas else client.messages.create
    system = (
        f"[trial {getattr(run_eval, 'nonce', 0)}]\n\n"
        + (system_prompt or SYSTEM_PROMPT)
        + (f"\n\n{system_suffix}" if system_suffix else "")
    )
    extra = {}
    # Haiku takes neither thinking nor effort
    if model != HAIKU:
        extra |= {"thinking": {"type": "adaptive"}, "output_config": {"effort": effort}}
    if cache:
        extra["cache_control"] = {"type": "ephemeral"}
    # Explicit breakpoint so later claims read the static prefix instead of rewriting it
    if cache_system:
        system = [{"type": "text", "text": system, "cache_control": {"type": "ephemeral"}}]
    if betas:
        extra["betas"] = betas

    messages = [{"role": "user", "content": f"Adjudicate claim {claim['id']}: {claim['summary']}"}]
    cost, verdict, turns = 0.0, None, 0
    for turns in range(1, max_turns + 1):  # noqa: B007
        r = create(
            model=model,
            max_tokens=4096,
            system=system,
            tools=(tools if tools is not None else TOOLS),
            messages=messages,
            **extra,
        )
        cost += usage_cost(r.usage, model)
        messages.append({"role": "assistant", "content": r.content})
        calls = [b for b in r.content if b.type == "tool_use"]
        for tu in calls:
            if tu.name in TERMINAL:
                verdict = TERMINAL[tu.name]
        if verdict or not calls:
            break
        messages.append(
            {
                "role": "user",
                "content": [
                    {
                        "type": "tool_result",
                        "tool_use_id": tu.id,
                        "content": execute_tool(tu.name, tu.input),
                    }
                    for tu in calls
                ],
            }
        )
    return verdict or "NONE", cost, turns


def run_eval(adjudicate_fn, label, *, quiet=False, trial=1):
    """One pass over the eval set. Verbose mode traces every claim (used once,
    for the baseline); quiet mode prints a single trial_row(). Either way the
    trial's numbers land in run_eval.last for the summary tables"""
    # Reset the cache on each trial for a fair comparison
    run_eval.nonce = time.time_ns()
    if not quiet:
        print(label, flush=True)
    total, correct, turns, misses = 0.0, 0, 0, []
    for claim in EVAL_CLAIMS:
        decision, cost, n = adjudicate_fn(claim)
        ok = decision == claim["expected"]
        total += cost
        turns += n
        correct += ok
        if not ok:
            misses.append(claim["id"])
        if not quiet:
            exp = f"(exp {claim['expected']})"
            print(
                f"  {'✓' if ok else '✗'} {claim['id']}  {decision:<10} {exp:<16} "
                f"{n} turns  ${cost:.4f}",
                flush=True,
            )
    per_task = total / len(EVAL_CLAIMS)
    run_eval.last = {
        "correct": correct,
        "n": len(EVAL_CLAIMS),
        "per_task": per_task,
        "turns": turns,
        "misses": misses,
    }
    if quiet:
        trial_row(label, trial, run_eval.last)
    else:
        print(
            f"  → {correct}/{len(EVAL_CLAIMS)} correct · {turns} turns · "
            f"${per_task:.4f}/task · ${total:.4f} total\n",
            flush=True,
        )
    return per_task


# Baseline run on Opus High
run_eval(
    lambda c: adjudicate(c),
    "baseline (opus · effort=high)",
)
BASELINE_TRIAL = dict(run_eval.last)

baseline (opus · effort=high)
  ✓ CLM-001  APPROVE    (exp APPROVE)    4 turns  $0.2844
  ✓ CLM-002  DENY       (exp DENY)       3 turns  $0.2355
  ✓ CLM-003  APPROVE    (exp APPROVE)    4 turns  $0.3117
  ✓ CLM-004  FRAUD      (exp FRAUD)      3 turns  $0.2444
  ✓ CLM-005  DENY       (exp DENY)       3 turns  $0.2451
  ✓ CLM-006  APPROVE    (exp APPROVE)    4 turns  $0.3001
  ✓ CLM-007  SUPERVISOR (exp SUPERVISOR) 4 turns  $0.3305
  ✓ CLM-008  SUPERVISOR (exp SUPERVISOR) 5 turns  $0.4194
  ✓ CLM-009  FRAUD      (exp FRAUD)      3 turns  $0.2643
  ✓ CLM-010  FRAUD      (exp FRAUD)      3 turns  $0.2709
  → 10/10 correct · 36 turns · $0.2906/task · $2.9063 total

Our baseline run lands at 10/10 correct for ~$0.29/task. At a million claims a year, every cent off the cost per task saves ~$10K in annual spend. But for insurance claims, a wrong verdict costs more than the inference savings are worth, so we'll hold our quality bar at near-100% accuracy. As we optimize, the target is to get below ~$0.29/task while still getting all 10 eval cases correct.
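
That decision rule can be sketched as a filter followed by a minimum: discard anything that misses the quality bar, then take the cheapest of what remains. The baseline cost and claim volume come from the text above; pick_config(), annual_savings(), and the three candidate configs are hypothetical.

```python
BASELINE_PER_TASK = 0.2906  # $/task from the baseline run


def pick_config(candidates):
    """Hypothetical helper: cheapest config that gets every eval case right
    and beats the baseline cost, or None if nothing qualifies."""
    passing = [
        c for c in candidates if c["correct"] == c["n"] and c["per_task"] < BASELINE_PER_TASK
    ]
    return min(passing, key=lambda c: c["per_task"], default=None)


def annual_savings(per_task, claims_per_year=1_000_000):
    """Hypothetical helper: dollars saved per year relative to the baseline."""
    return (BASELINE_PER_TASK - per_task) * claims_per_year


# Made-up candidates, for illustration only
candidate_configs = [
    {"label": "A", "correct": 10, "n": 10, "per_task": 0.12},
    {"label": "B", "correct": 9, "n": 10, "per_task": 0.05},  # cheapest, but misses a case
    {"label": "C", "correct": 10, "n": 10, "per_task": 0.20},
]
best = pick_config(candidate_configs)
print(best["label"], f"${annual_savings(best['per_task']):,.0f}")  # A $170,600
```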

Note: Model outputs are nondeterministic, so the same configuration can land at a different pass rate and cost per task from one run to the next. Your live eval runs in this notebook may differ from the results quoted in the text. When auditing cost for your own agent, run many parallel trials so you're deciding from a representative distribution rather than a single sample.
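
The sketch below suggests how little one clean run proves and one way to summarize several. It assumes each claim is an independent pass or fail with the same probability, which is a simplification. The helpers and trial numbers are hypothetical; only the dict keys mirror run_eval.last.

```python
from statistics import mean, stdev


def prob_perfect_run(pass_prob, n_tasks=10):
    """Chance of a perfect score, assuming independent tasks with equal pass_prob."""
    return pass_prob**n_tasks


def summarize_trials(trials):
    """Hypothetical helper: pooled and worst pass rate, plus mean and spread of cost.
    Needs at least two trials for the sample standard deviation."""
    costs = [t["per_task"] for t in trials]
    return {
        "pooled_pass": sum(t["correct"] for t in trials) / sum(t["n"] for t in trials),
        "worst_pass": min(t["correct"] / t["n"] for t in trials),
        "mean_cost": mean(costs),
        "stdev_cost": stdev(costs),
    }


print(f"{prob_perfect_run(0.95):.0%}")  # 60%

# Made-up trials, for illustration only
sample_trials = [
    {"correct": 10, "n": 10, "per_task": 0.29},
    {"correct": 9, "n": 10, "per_task": 0.31},
    {"correct": 10, "n": 10, "per_task": 0.27},
]
trial_summary = summarize_trials(sample_trials)
print(trial_summary)
```

Under that assumption, an agent that is right 95% of the time still scores 10/10 in about six runs out of ten, so a single perfect run can hide a real regression.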

Prompt caching

The first lever we'll pull is prompt caching. Right now our system prompt and tool schemas weigh ~13K tokens, and we're paying full input price to reprocess all of them on every turn of every claim. That content doesn't change, so why keep paying full price to process it?
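
A back-of-the-envelope estimate shows how much is at stake. The inputs below come from earlier cells; the assumption is that each baseline request carried roughly the 13,027-token prefix reported by count_tokens, billed at the full Opus input rate.

```python
PREFIX_TOKENS = 13_027  # static prefix measured by count_tokens
BASELINE_REQUESTS = 36  # turns across the ten baseline claims
BASELINE_TOTAL = 2.9063  # dollars for the whole baseline run
INPUT_PRICE = 5.00  # Opus $/M input tokens

# Assumption: every request re-sent the full prefix at the uncached input rate
prefix_spend = PREFIX_TOKENS * BASELINE_REQUESTS * INPUT_PRICE / 1_000_000
prefix_share = prefix_spend / BASELINE_TOTAL

print(f"${prefix_spend:.2f} of ${BASELINE_TOTAL:.2f} ({prefix_share:.0%})")
# $2.34 of $2.91 (81%)
```

By this estimate, about four-fifths of the baseline bill is the same prefix charged again on each request.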

That's where prompt caching comes in – it lets Claude reuse an already-processed prefix across calls by temporarily storing it server-side. You can cache for five minutes at 1.25× the normal input rate or for one hour at a 2× multiple, and then reprocessing those tokens costs only a fraction of the input rate, so long as the prefix block doesn't change. That fraction is 0.1× on the models used here and lower on some newer models. You declare the static prefix by placing a "breakpoint" after it. Prompt caching is a great cost saver in multi-turn conversations and doesn't come at the expense of output quality, which is why we usually pull this lever first.
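
Those multipliers imply a break-even point for each cache lifetime. This minimal sketch counts cost in units of one uncached pass over the prefix and assumes a single write followed by reads that all arrive before the entry expires. Both helper names are hypothetical.

```python
def cached_cost(n_calls, write_mult, read_mult=0.10):
    """Prefix cost of n_calls in units of one uncached pass: one write, then reads."""
    return write_mult + read_mult * (n_calls - 1)


def break_even_calls(write_mult, read_mult=0.10):
    """Smallest number of calls at which caching is cheaper than not caching."""
    n_calls = 1
    while cached_cost(n_calls, write_mult, read_mult) >= n_calls:
        n_calls += 1
    return n_calls


print(break_even_calls(1.25))  # 2  (five-minute cache)
print(break_even_calls(2.00))  # 3  (one-hour cache)
```

A prefix that is sent only once costs more with caching than without it. The five-minute cache pays off on the first reuse, and the one-hour cache on the second.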

The simplest way to get started is top-level auto caching. Pass cache_control={"type": "ephemeral"} on the request and the API places a single breakpoint after the last cacheable block, sliding it forward as the conversation grows. Below, we ask two follow-ups on the same claim with and without auto caching. Watch the cache_r column. Without caching, it stays at zero and every call pays again for the same system prompt and tool definitions. With caching, call 1 pays a small write premium and call 2 reads back the whole prefix at a tenth of the price on these models.

claim = EVAL_CLAIMS[0]
followups = [
    "Is this loss covered under the policy?",
    "What payout amount would you recommend?",
]


def converse(label, *, cache=False):
    """Ask each follow-up in a growing conversation. A fresh nonce per run keeps
    the prefix cold"""
    run_nonce = f"(cache demo session {time.time_ns()})\n\n"
    messages = [{"role": "user", "content": f"Claim {claim['id']}: {claim['summary']}"}]
    total = 0.0
    for i, q in enumerate(followups, 1):
        prefix = run_nonce
        messages.append({"role": "user", "content": q})
        r = client.messages.create(
            model=MODEL,
            max_tokens=512,
            system=prefix + SYSTEM_PROMPT,
            tools=TOOLS,
            tool_choice={"type": "none"},  # keep tools in the (cached) prefix; answer in prose
            messages=messages,
            **({"cache_control": {"type": "ephemeral"}} if cache else {}),
        )
        total += print_usage(f"{label} · claim A · call {i}", r.usage)
        messages.append({"role": "assistant", "content": r.content})
    return total


# BEFORE: no cache_control, every turn re-processes the full manual + tools
reset_usage_header()
t1 = converse("no caching")
print(f"→ total ${t1:.4f}\n")

# AFTER: top-level auto caching
reset_usage_header()
t2 = converse("auto cache", cache=True)
print(f"→ total ${t2:.4f}")
print(f"→ {(1 - t2 / t1):.0%} cheaper vs no caching")

                                      in  cache_w  cache_r     out       cost
no caching · claim A · call 1      13099        0        0      17    $0.0659
no caching · claim A · call 2      13129        0        0     126    $0.0688
→ total $0.1347

                                      in  cache_w  cache_r     out       cost
auto cache · claim A · call 1          2    13097        0      13    $0.0822
auto cache · claim A · call 2          2       26    13097      82    $0.0088
→ total $0.0910
→ 32% cheaper vs no caching
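
One way to monitor this in production is a single hit-rate number: the share of all input tokens that were served from cache. The sketch below applies a hypothetical cache_hit_rate() helper to the two auto-cache rows above, assuming (as those rows indicate) that the in column excludes tokens already counted under cache_w and cache_r.

```python
def cache_hit_rate(rows):
    """Hypothetical helper: cache reads as a share of all input-side tokens.
    Each row is (input, cache_write, cache_read)."""
    seen = sum(fresh + written + read for fresh, written, read in rows)
    return sum(read for _, _, read in rows) / seen if seen else 0.0


# The two "auto cache" rows from the output above
auto_cache_rows = [(2, 13_097, 0), (2, 26, 13_097)]

print(f"call 2 only: {cache_hit_rate(auto_cache_rows[1:]):.1%}")  # call 2 only: 99.8%
print(f"both calls:  {cache_hit_rate(auto_cache_rows):.1%}")  # both calls:  49.9%
```

With only two calls, the cold write caps the overall rate near 50%. Longer conversations spread that write over more reads, so the savings should climb past the 32% seen here.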

Auto caching only pays off if the prefix is actually stable. The most common way to "break the cache" is having something dynamic (a timestamp, a request ID, a user name) in the system prompt or a tool description. The prefix might look the same to you, but the cache key is different every call and you'll see cache_read stay at zero.
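
A cheap way to catch this before it shows up on the bill is to log a hash of the static prefix with each request and check that it never changes. This is a minimal sketch: prefix_fingerprint() is a hypothetical local check, not the API's actual cache key, and the prompt and tool are stand-ins.

```python
import hashlib
import json
from datetime import datetime


def prefix_fingerprint(tools, system):
    """Hypothetical helper: short hash of the static prefix as serialized locally.
    Keys are deliberately not sorted, so a reordering also changes the hash."""
    blob = json.dumps({"tools": tools, "system": system}, ensure_ascii=False)
    return hashlib.sha256(blob.encode("utf-8")).hexdigest()[:12]


# Stand-in prefix and two fixed timestamps one second apart
demo_tools = [{"name": "get_claim", "description": "Retrieve the full claim record."}]
demo_system = "You are a Senior Adjuster."
stamps = [datetime(2026, 1, 1, 9, 0, 0), datetime(2026, 1, 1, 9, 0, 1)]

stable_hashes = {prefix_fingerprint(demo_tools, demo_system) for _ in stamps}
stamped_hashes = {
    prefix_fingerprint(demo_tools, f"Session started: {t.isoformat()}\n\n{demo_system}")
    for t in stamps
}
print(len(stable_hashes), len(stamped_hashes))  # 1 2
```

More than one distinct hash across requests that should share a prefix points to something dynamic above the breakpoint.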

The fix is to keep the static prefix byte-stable and push anything volatile below the breakpoint. In the cell below, both runs place an explicit cache_control marker on the system block. The "before" run stamps datetime.now() into the system prompt and never gets a hit; the "after" run freezes the system prompt and moves the timestamp into the user turn. The same information reaches the model, but the static content is now written once and read back at the cache rate.

# Both variants build off the same base, the only delta is where the timestamp goes
STABLE_PREFIX = f"(byte-stable demo {time.time_ns()})\n\n" + SYSTEM_PROMPT
reset_usage_header()


# Anti-pattern: a dynamic timestamp at the top of the system prompt
def ask_unstable(question):
    stamped = f"Current adjuster session started: {datetime.now().isoformat()}\n\n" + STABLE_PREFIX
    return client.messages.create(
        model=MODEL,
        max_tokens=512,
        tools=TOOLS,
        system=[{"type": "text", "text": stamped, "cache_control": {"type": "ephemeral"}}],
        messages=[
            {"role": "user", "content": f"Claim {claim['id']}: {claim['summary']}\n\n{question}"}
        ],
    )


t1 = 0.0
for i, q in enumerate(followups, 1):
    t1 += print_usage(f"unstable · claim A · call {i}", ask_unstable(q).usage)
print(f"→ total ${t1:.4f}\n")
reset_usage_header()


# Fix: freeze the system prompt; move volatile context into the user turn
def ask_stable(question):
    return client.messages.create(
        model=MODEL,
        max_tokens=512,
        tools=TOOLS,
        system=[{"type": "text", "text": STABLE_PREFIX, "cache_control": {"type": "ephemeral"}}],
        messages=[
            {
                "role": "user",
                "content": (
                    f"[session_started={datetime.now().isoformat()}]\n"
                    f"Claim {claim['id']}: {claim['summary']}\n\n{question}"
                ),
            }
        ],
    )


t2 = 0.0
for i, q in enumerate(followups, 1):
    t2 += print_usage(f"byte-stable · claim A · call {i}", ask_stable(q).usage)
print(f"→ total ${t2:.4f}")
print(f"→ {(1 - t2 / t1):.0%} cheaper vs unstable prefix")

                                      in  cache_w  cache_r     out       cost
unstable · claim A · call 1          132    12995        0     179    $0.0864
unstable · claim A · call 2          131    12995        0     120    $0.0849
→ total $0.1712

                                      in  cache_w  cache_r     out       cost
byte-stable · claim A · call 1       154    12969        0     177    $0.0863
byte-stable · claim A · call 2       153        0    12969     124    $0.0103
→ total $0.0966
→ 44% cheaper vs unstable prefix

Auto caching gives you one breakpoint that slides. Sometimes you want more control, typically when different layers of your prefix change at different rates. Explicit breakpoints let you place up to four cache_control markers yourself, so an upstream layer (the policy manual in the system prompt) keeps hitting the cache even when a downstream one (per-claim context) changes.
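
The layering is easier to see in a toy model. The sketch below treats each breakpoint as a hash of everything up to that point and reads the longest prefix it has seen before. ToyPrefixCache and the token counts are hypothetical, and the model ignores TTLs, minimum cacheable lengths, and other details of the real service.

```python
import hashlib


class ToyPrefixCache:
    """Hypothetical, simplified model of prefix caching with explicit breakpoints."""

    def __init__(self):
        self.seen = set()

    def request(self, layers):
        """layers: [(text, tokens, has_breakpoint)]. Returns (read, written, uncached)."""
        digest, total, marks = hashlib.sha256(), 0, []
        for text, tokens, has_breakpoint in layers:
            digest.update(text.encode("utf-8"))
            total += tokens
            if has_breakpoint:
                # The key covers this layer and everything before it
                marks.append((digest.hexdigest(), total))
        if len(marks) > 4:
            raise ValueError("at most four breakpoints per request")
        read = max((n for key, n in marks if key in self.seen), default=0)
        cached_end = marks[-1][1] if marks else 0
        self.seen.update(key for key, _ in marks)
        return read, cached_end - read, total - cached_end


def demo_layers(packet):
    # Assumed sizes: manual, per-claim packet, then an uncached question
    return [("manual", 13_000, True), (packet, 1_100, True), ("question", 50, False)]


toy = ToyPrefixCache()
first = toy.request(demo_layers("packet A"))  # (0, 14100, 50): cold start
repeat = toy.request(demo_layers("packet A"))  # (14100, 0, 50): both layers hit
new_claim = toy.request(demo_layers("packet B"))  # (13000, 1100, 50): manual still hits
print(first, repeat, new_claim)
```

Because each key covers everything before it, a change invalidates only the breakpoints at or after it, which is why the most stable content belongs first.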

The cell below asks the same question about three different claims. In the first pass a dynamic per-claim intake packet leads the system block, so the prefix diverges from the very first token. In the second pass the manual comes first with the breakpoint after it and the per-claim packet is an uncached suffix, so the manual is written once on claim 1 and read on claims 2 and 3.

# One question about three claims
MANUAL = f"(intake session {time.time_ns()})\n\n" + SYSTEM_PROMPT
claim_ids = ["CLM-001", "CLM-002", "CLM-003"]


def intake_packet(cid):
    """Full per-claim intake context (~1.1K tokens)"""
    return "\n\n".join(
        [
            f"=== CLAIM {cid} INTAKE ===",
            execute_tool("get_claim", {"claim_id": cid}),
            execute_tool("get_policy", {"claim_id": cid}),
            execute_tool("get_customer_history", {"claim_id": cid}),
            execute_tool("check_fraud_signals", {"claim_id": cid}),
            execute_tool("get_damage_photos", {"claim_id": cid}),
            execute_tool("lookup_repair_estimate", {"claim_id": cid}),
        ]
    )


def run(label, system_for):
    reset_usage_header()
    total = 0.0
    for i, cid in enumerate(claim_ids, 1):
        r = client.messages.create(
            model=MODEL,
            max_tokens=512,
            tools=TOOLS,
            tool_choice={"type": "none"},
            system=system_for(cid),
            messages=[{"role": "user", "content": followups[0]}],
        )
        total += print_usage(f"{label} · claim {i}", r.usage)
    print(f"→ total ${total:.4f}")
    return total


# BEFORE: variable content first, bytes diverge from the start of the system block
t1 = run(
    "variable-first",
    lambda cid: [
        {
            "type": "text",
            "text": intake_packet(cid) + "\n\n" + MANUAL,
            "cache_control": {"type": "ephemeral"},
        }
    ],
)
print()

# AFTER: stable manual first with the breakpoint after it
t2 = run(
    "stable-first",
    lambda cid: [
        {"type": "text", "text": MANUAL, "cache_control": {"type": "ephemeral"}},
        {"type": "text", "text": intake_packet(cid)},
    ],
)
print(f"→ {(1 - t2 / t1):.0%} cheaper vs variable-first")

                                      in  cache_w  cache_r     out       cost
variable-first · claim 1              86    14062        0     226    $0.0940
variable-first · claim 2              86    14036        0     191    $0.0929
variable-first · claim 3              86    13925        0     163    $0.0915
→ total $0.2784

                                      in  cache_w  cache_r     out       cost
stable-first · claim 1              1181    12965        0     101    $0.0895
stable-first · claim 2              1155        0    12965     247    $0.0184
stable-first · claim 3              1044        0    12965     310    $0.0195
→ total $0.1273
→ 54% cheaper vs variable-first

Explicit breakpoints are also useful in two other cases: when you want mixed TTLs (a 1-hour cache on persistent content like the policy manual, a 5-minute cache on something ephemeral like conversation history), and when a busy agent loop appends more than ~20 content blocks between calls, since cache lookup only scans back that far from a breakpoint.
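
A minimal sketch of the mixed-TTL layout follows. It only builds the request body; the helper name mixed_ttl_request and the sample strings are hypothetical, and it assumes the ttl field on cache_control accepts "1h" while an omitted ttl means the 5-minute default.

```python
import copy


def mixed_ttl_request(manual, messages):
    """Hypothetical helper: 1-hour breakpoint on the manual, 5-minute on the history."""
    messages = copy.deepcopy(messages)  # leave the caller's history untouched
    last = messages[-1]
    if isinstance(last["content"], str):
        # cache_control attaches to a content block, so wrap plain strings
        last["content"] = [{"type": "text", "text": last["content"]}]
    # Assumption: no ttl means the 5-minute default
    last["content"][-1]["cache_control"] = {"type": "ephemeral"}
    return {
        "system": [
            {
                "type": "text",
                "text": manual,
                "cache_control": {"type": "ephemeral", "ttl": "1h"},
            }
        ],
        "messages": messages,
    }


history = [{"role": "user", "content": "Adjudicate claim CLM-001"}]
request = mixed_ttl_request("(manual text)", history)
```

The result can be splatted into client.messages.create alongside model and max_tokens. Longer-lived breakpoints need to come before shorter-lived ones, which this layout satisfies because the system block renders ahead of the messages.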

If you have a multi-turn agent or reuse the same prompts and tools across conversations, prompt caching can offer significant cost savings. Keep these common cache-breakers in mind to maximize your hit rate:

  • Placing dynamic content above a breakpoint – Any byte change, such as a fresh timestamp or a different set of tools, incurs a new cache write. Push dynamic content into the newest user turn and leave earlier turns exactly as sent.
  • Switching models mid-conversation – Caches are per-model, so routing a turn to a different model string starts from a cold cache.
  • Changing top-level effort mid-conversation – The effort level is rendered into the prompt, so changing output_config.effort between requests invalidates the cache. Hold it constant within a conversation, or use a per-message effort change (beta) on models that support it, which keeps the cache.
  • Compacting on every turn – Rewriting history invalidates the cache from that point forward, so previous messages should be pruned infrequently instead (more on that in §Agent-loop efficiency). If your model runs a preserved thinking check, rewriting history also invalidates every later thinking block.
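
The first cache-breaker above is the most mechanical to avoid. In this sketch (add_user_turn and the sample text are hypothetical), the timestamp is stamped once into the new user turn and never regenerated, so everything sent earlier serializes to the same bytes on the next request.

```python
import json
from datetime import datetime, timezone

SYSTEM = "You are a claims adjuster."  # static: no timestamps or per-request IDs


def add_user_turn(messages, text):
    """Hypothetical helper: dynamic context goes in the newest turn only."""
    stamp = datetime.now(timezone.utc).isoformat()
    return messages + [{"role": "user", "content": f"(sent {stamp})\n{text}"}]


turn_1 = add_user_turn([], "Summarize CLM-001.")
replied = turn_1 + [{"role": "assistant", "content": "(model reply)"}]
turn_2 = add_user_turn(replied, "Is it covered?")

# The earlier turn is unchanged, so a prefix cached on request 1 can still match
prefix_is_stable = json.dumps(turn_2[: len(turn_1)]) == json.dumps(turn_1)
print(prefix_is_stable)  # True
```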

We recommend tracking your cache hit rate during and after cost optimization so you catch any change that silently breaks the cache. The Claude Console shows your cache read/write token split, or you can log usage.cache_read_input_tokens and usage.cache_creation_input_tokens off each response and watch the ratio yourself.
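
One reasonable way to turn those fields into a single number is the share of all input tokens served from cache. The function name and this particular definition are assumptions rather than an official metric; the sample values are the stable-first run from earlier.

```python
from types import SimpleNamespace


def cache_hit_rate(usages):
    """Assumed definition: cache reads divided by all input tokens."""
    read = sum(u.cache_read_input_tokens or 0 for u in usages)
    written = sum(u.cache_creation_input_tokens or 0 for u in usages)
    uncached = sum(u.input_tokens or 0 for u in usages)
    total = read + written + uncached
    return read / total if total else 0.0


# Stand-ins for r.usage: (in, cache_w, cache_r) from the stable-first run
usages = [
    SimpleNamespace(input_tokens=i, cache_creation_input_tokens=w, cache_read_input_tokens=r)
    for i, w, r in [(1181, 12965, 0), (1155, 0, 12965), (1044, 0, 12965)]
]
print(f"{cache_hit_rate(usages):.0%}")  # 61%
```

A sudden drop in this number after a deploy is usually a sign that something dynamic has moved above a breakpoint.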

Input token management

Caching makes repeat tokens cheap, but do we really have to send those tokens to the model in the first place? Ideally the model gets only essential context upfront, and everything else stays within reach if it turns out to matter. This is progressive disclosure, the same way you'd brief a colleague by handing over just enough information for the decision at hand without burying them in context.

Our baseline agent started with all context passed upfront: a full underwriting manual embedded in the system prompt, restated tool definitions, and twelve tool schemas loaded. Let's streamline this so the model only receives the tokens it needs. We'll call count_tokens to measure the prefix size after each change.

tool_recap = "\n\nAVAILABLE TOOLS:\n" + "\n".join(
    f"- {t['name']}: {t['description']}" for t in TOOLS
)
bloated = client.messages.count_tokens(
    model=MODEL,
    system=SYSTEM_PROMPT + tool_recap,
    tools=TOOLS,
    messages=[{"role": "user", "content": f"Claim {claim['id']}: {claim['summary']}"}],
)
print(f"{'bloated prefix':30s} {bloated.input_tokens:>6,} tokens")

bloated prefix                 13,462 tokens

First we'll move rarely-used reference material behind a tool. The underwriting manual is ~11K tokens sitting in every prefix. Instead, we should expose it via a read_manual tool so Claude pulls the section it needs only when a claim actually turns on a specific rule. The trade-off is that the manual now costs a tool turn when it is needed. If most calls consult it anyway, keeping it in the (cached) system prompt is cheaper; retrieval wins when reference context is large and rarely hit.

SYSTEM_LEAN = (
    "You are a Senior Adjuster in Acme Insurance's auto claims unit; your payment "
    "and denial authority is set out in Section 6 of the underwriting manual, which "
    "you can consult via `read_manual` when you need a specific rule. "
    "Standard investigation on every claim: retrieve the claim record, the policy, "
    "the policyholder's claim history, and the SIU fraud-indicator score before "
    "deciding; pull the estimate, photos, or additional documents only when the "
    "decision turns on them. Adjudicate strictly per the manual: decide claims within "
    "your authority yourself, and escalate only where the manual requires it: "
    "`route_to_supervisor` for the supervisor review or higher-authority approval the "
    "manual specifies, `refer_to_siu` for the manual's mandatory SIU referrals. Conclude "
    "every adjudication by calling exactly one of `approve_claim`, `deny_claim`, "
    "`route_to_supervisor`, or `refer_to_siu`."
)
read_manual = _tool(
    "read_manual",
    "Look up a section of the underwriting manual.",
    {"section": "Section number or heading, e.g. '4.2' or 'Exclusions'"},
)
retrieval = client.messages.count_tokens(
    model=MODEL,
    system=SYSTEM_LEAN + tool_recap,
    tools=TOOLS + [read_manual],
    messages=[{"role": "user", "content": f"Claim {claim['id']}: {claim['summary']}"}],
)
print(
    f"{'manual → read_manual tool':30s} {retrieval.input_tokens:>6,} tokens "
    f"(+{bloated.input_tokens - retrieval.input_tokens:,} tokens saved)"
)

manual → read_manual tool       2,517 tokens (+10,945 tokens saved)
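
The cached-versus-retrieved trade-off can be roughed out as a break-even. This is a back-of-envelope sketch assuming a warm cache and price multipliers relative to base input (0.1x cache read, 1.25x cache write, 5x output) that are consistent with the costs printed in this cookbook. The section size, tool-call size, and function name are hypothetical.

```python
# Assumed multipliers relative to the base input price
CACHE_READ, CACHE_WRITE, OUTPUT = 0.1, 1.25, 5.0


def breakeven_lookups(turns, manual=10_945, lean_prefix=2_517, section=1_500, call=100):
    """Average read_manual calls per task below which retrieval is cheaper.
    `section` and `call` are hypothetical token counts."""
    keep_in_prompt = turns * manual * CACHE_READ  # manual re-read on every turn
    per_lookup = (
        lean_prefix * CACHE_READ  # one extra turn over the lean prefix
        + call * OUTPUT  # the tool call itself
        + section * CACHE_WRITE  # the returned section enters the cache
        + (turns - 1) * section * CACHE_READ  # worst case: re-read on all later turns
    )
    return keep_in_prompt / per_lookup


print(f"{breakeven_lookups(turns=1):.2f}")  # 0.42
print(f"{breakeven_lookups(turns=4):.2f}")  # 1.42
```

Under these assumptions a single-turn task favors retrieval only if fewer than about four in ten requests need the manual, while longer trajectories tolerate more lookups because the full manual would otherwise be read on every turn.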

Next let's remove tool recaps from the system prompt. Tool schemas are already rendered into the request, so restating "here are your available tools" in the system prompt just inflates the prefix. If the model fails to call the right tools, fix it at the source by sharpening tool names and writing non-overlapping descriptions. That typically resolves the confusion without paying for a second copy of every description.

clean = client.messages.count_tokens(
    model=MODEL,
    system=SYSTEM_LEAN,
    tools=TOOLS + [read_manual],
    messages=[{"role": "user", "content": f"Claim {claim['id']}: {claim['summary']}"}],
)
print(
    f"{'drop tool prose recap':30s} {clean.input_tokens:>6,} tokens "
    f"(+{retrieval.input_tokens - clean.input_tokens:,} tokens saved)"
)

drop tool prose recap           2,125 tokens (+392 tokens saved)
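
As an illustration of what "non-overlapping" can look like, here is a before-and-after pair for two of the agent's tools. Both sets of descriptions are hypothetical, not the ones shipped in TOOLS; the idea is that each description names what the tool returns and what it leaves to its neighbor.

```python
# Hypothetical descriptions for illustration only
OVERLAPPING = {
    "get_claim": "Get information about a claim.",
    "get_policy": "Get information related to a claim.",
}
SHARPENED = {
    "get_claim": "Return the loss report for a claim. Coverage terms come from get_policy.",
    "get_policy": "Return coverages, limits, and deductibles for the policy behind a claim.",
}


def with_descriptions(tools, descriptions):
    """Return new tool definitions with matching descriptions swapped in."""
    return [{**t, "description": descriptions.get(t["name"], t["description"])} for t in tools]


tools = [{"name": n, "description": d} for n, d in OVERLAPPING.items()]
sharper = with_descriptions(tools, SHARPENED)
```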

We can do more to alleviate tool overhead by deferring tools that aren't needed on every turn. The tool search tool lets you mark tools with defer_loading: True, so only tool_search plus whatever you leave un-deferred render into the prefix. Claude loads the rest by name when it actually needs them while preserving your cache. We're only using a dozen tools in this example so the savings are modest, but once your schemas run past ~10K tokens (which MCP servers hit fast), tool search often pays for itself.

tool_search = {"type": "tool_search_tool_regex_20251119", "name": "tool_search_tool_regex"}
always_on = {"get_claim", "approve_claim", "deny_claim", "route_to_supervisor", "refer_to_siu"}
tools_full = TOOLS + [read_manual]
deferred_tools = [tool_search] + [
    ({**t, "defer_loading": True} if t["name"] not in always_on else t) for t in tools_full
]

# count_tokens rejects server tools like tool_search, so read billed input off a 1-token request
lean = client.messages.create(
    model=MODEL,
    max_tokens=1,
    system=SYSTEM_LEAN,
    tools=deferred_tools,
    messages=[{"role": "user", "content": f"Claim {claim['id']}: {claim['summary']}"}],
).usage
print(
    f"{'defer tools via tool_search':30s} {lean.input_tokens:>6,} tokens "
    f"(+{clean.input_tokens - lean.input_tokens:,} tokens saved)"
)

defer tools via tool_search     1,696 tokens (+429 tokens saved)

Keep in mind that a smaller prefix doesn't always translate to a lower cost per task. When context is progressively disclosed, the model may spend more tokens finding it than it would have spent reading it upfront. The savings depend on the shape of your agent trajectory and should be validated against your own eval. You can see the impact of these changes on our claims agent in the §Putting it all together section.

Now let's look at how artifacts can bloat your input context. Images and PDFs are tokenized by pixel area at roughly one token per 28×28 patch, so cost scales with resolution rather than information content. You should pre-downscale to the minimum resolution your task actually needs. 1280×720 is a safe default that caps every image at ~1,200 tokens. In the cell below, the raw claim photo costs ~4,000 tokens, but a 4x downsample still lets the model answer "is this bumper dented" without issue.

# https://commons.wikimedia.org/wiki/File:Car_crash_1.jpg (public domain)
photo = Image.open("assets/damage_photo.jpg")
thumb = photo.copy()
thumb.thumbnail((1280, 720))


def image_tokens(img):
    buf = io.BytesIO()
    img.save(buf, format="JPEG")
    return client.messages.count_tokens(
        model=MODEL,
        messages=[
            {
                "role": "user",
                "content": [
                    {
                        "type": "image",
                        "source": {
                            "type": "base64",
                            "media_type": "image/jpeg",
                            "data": base64.standard_b64encode(buf.getvalue()).decode(),
                        },
                    },
                    {"type": "text", "text": "Describe the visible damage."},
                ],
            }
        ],
    ).input_tokens


# Side-by-side at a common display height
H = 300


def at_height(img, h):
    return img.resize((int(img.width * h / img.height), h))


a, b = at_height(photo, H), at_height(thumb, H)
canvas = Image.new("RGB", (a.width + b.width, H))
canvas.paste(a, (0, 0))
canvas.paste(b, (a.width, 0))
display(canvas)
print("Car_crash_1.jpg by Thue · public domain via Wikimedia Commons\n")
for label, img in [("native", photo), ("downscaled", thumb)]:
    print(f"{label:11s} {img.width}x{img.height} {image_tokens(img):>5,} tokens")

Car_crash_1.jpg by Thue · public domain via Wikimedia Commons

native      2048x1536  4,088 tokens
downscaled  960x720    928 tokens

[Output image: native and downscaled claim photos side by side]
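
The patch rule also gives a quick offline estimate when choosing a target resolution. This sketch assumes partial patches round up and ignores any server-side resizing of very large images; both helper names are hypothetical.

```python
import math

PATCH = 28  # pixels per side, per the rule of thumb above


def estimate_image_tokens(width, height):
    """Assumption: partial patches round up to a whole token."""
    return math.ceil(width / PATCH) * math.ceil(height / PATCH)


def fit_within(width, height, max_w=1280, max_h=720):
    """Shrink to fit the bounding box, preserving aspect ratio and never upscaling."""
    scale = min(max_w / width, max_h / height, 1.0)
    return round(width * scale), round(height * scale)


print(estimate_image_tokens(2048, 1536))  # 4070
print(fit_within(2048, 1536))  # (960, 720)
print(estimate_image_tokens(960, 720))  # 910
print(estimate_image_tokens(1280, 720))  # 1196
```

The first and third estimates both land 18 tokens under the measured counts, which is plausibly the text prompt and message overhead that count_tokens also includes.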

Better still, keep large artifacts out of the context window entirely and give Claude a way to query them. Below, the agent needs one aggregate number from a 5,000-row payout ledger. Pasting the CSV inline is more than 100K tokens, but uploading it via the Files API and mounting it into the code execution tool means Claude runs pandas against it in a sandbox and only the answer reaches context.

LEDGER = Path("assets/claims_ledger.csv")
QUESTION = "What was the total paid_usd on collision claims with a 2024 loss_date?"
reset_usage_header()

# BEFORE: paste the whole CSV into context and let the model read it
r = client.messages.create(
    model=MODEL,
    max_tokens=256,
    messages=[
        {
            "role": "user",
            "content": (
                f"claims_ledger.csv:\n{LEDGER.read_text()}\n\n{QUESTION} Answer in one line."
            ),
        }
    ],
)
before = print_usage("CSV pasted in context", r.usage, cache=False)

# AFTER: upload once, mount into the code-execution sandbox, and let Claude run pandas against it
uploaded = client.beta.files.upload(
    file=(LEDGER.name, LEDGER.read_bytes(), "text/csv"),
)
r = client.messages.create(
    model=MODEL,
    max_tokens=2048,
    extra_headers={"anthropic-beta": "files-api-2025-04-14"},
    tools=[{"type": "code_execution_20260120", "name": "code_execution"}],
    messages=[
        {
            "role": "user",
            "content": [
                {"type": "container_upload", "file_id": uploaded.id},
                {
                    "type": "text",
                    "text": (
                        f"{QUESTION} Write a single pandas snippet that reads the mounted CSV, "
                        "filters, and prints only the numeric total. Do not preview, describe, "
                        "or print any rows or columns of the data itself."
                    ),
                },
            ],
        }
    ],
)
after = print_usage("CSV via code_execution", r.usage, cache=False)
print(f"→ {(1 - after / before):.0%} cheaper vs in-context CSV")

                                      in     out       cost
CSV pasted in context             135201     256    $0.6824
CSV via code_execution             19764    1790    $0.1436
→ 79% cheaper vs in-context CSV

The comparison above counts tokens only. Code execution also bills for sandbox container time at an hourly rate beyond a free monthly allowance (see the pricing page), which is negligible at this scale but belongs in your accounting if you lean on the tool heavily.

PDFs benefit from the same treatment. Rather than rasterizing every page into context, upload the file and let Claude extract just the pages or passages it needs. The same idea extends to your own tools. Prefer narrow accessors like get_policy(claim_id) over dumps like get_all_policies(), and add scoping parameters (limit, fields, date_range) so the model can trim results before they ever reach the context window.
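
A scoped accessor might look like the sketch below. The search_payouts tool, its handler, and the sample rows are all hypothetical; paid_usd and loss_date come from the ledger question above, while the other column names are assumptions.

```python
import json

# Hypothetical tool definition exposing the scoping parameters to the model
SEARCH_PAYOUTS = {
    "name": "search_payouts",
    "description": "Return selected columns from the payout ledger for a loss_date range.",
    "input_schema": {
        "type": "object",
        "properties": {
            "fields": {"type": "array", "items": {"type": "string"}},
            "date_range": {"type": "array", "items": {"type": "string"}},
            "limit": {"type": "integer"},
        },
        "required": ["fields"],
    },
}
MAX_ROWS = 50  # hard cap, regardless of what the model asks for


def search_payouts(rows, fields, date_range=None, limit=20):
    """Filter by date, project columns, and truncate before anything reaches context."""
    if date_range:
        start, end = date_range  # ISO dates compare correctly as strings
        rows = [r for r in rows if start <= r["loss_date"] <= end]
    page = [{f: r[f] for f in fields if f in r} for r in rows[: min(limit, MAX_ROWS)]]
    # Report the full match count so the model knows when it is seeing a partial list
    return json.dumps({"matched": len(rows), "rows": page})


# Made-up rows for illustration
sample = [
    {"claim_id": "A", "loss_date": "2023-11-02", "paid_usd": 900},
    {"claim_id": "B", "loss_date": "2024-03-15", "paid_usd": 4200},
    {"claim_id": "C", "loss_date": "2024-08-01", "paid_usd": 1750},
]
result = search_payouts(sample, ["paid_usd"], ["2024-01-01", "2024-12-31"], limit=1)
print(result)  # {"matched": 2, "rows": [{"paid_usd": 4200}]}
```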

Sometimes a large context dump just isn't useful enough for the task to justify its token weight. The token counting endpoint returns the exact input token count for a request without running inference, so you can gate, truncate, or reject oversize payloads before you pay to process them.
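
A minimal sketch of such a gate follows. The fit_to_budget helper and the 5% safety margin are for illustration, and the stub uses the current tokenizer's roughly 2.5 characters per token; in practice the count argument would wrap client.messages.count_tokens and return its input_tokens.

```python
def fit_to_budget(text, count, budget):
    """Hypothetical gate: trim `text` from the end until count(text) fits the budget."""
    tokens = count(text)
    while tokens > budget:
        # Shrink proportionally, with an assumed 5% margin to avoid extra round trips
        keep = int(len(text) * budget / tokens * 0.95)
        if keep == 0:
            raise ValueError("request overhead alone exceeds the token budget")
        text = text[:keep]
        tokens = count(text)
    return text, tokens


def rough_count(text):
    """Offline stub (~2.5 characters per token on the current tokenizer)."""
    return int(len(text) / 2.5)


trimmed, tokens = fit_to_budget("x" * 40_000, rough_count, budget=2_000)
```

Blind truncation suits logs and listings. For documents where the tail matters, rejecting the payload or summarizing it first is usually the safer branch.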

Agent-loop efficiency

In a multi-turn agent, most tokens are a means to an end, like a screenshot taken to decide where to click next or a thinking block that reasons its way to a tool call. Left alone, those intermediate tokens are resent as input on every subsequent turn, and cost compounds with them. This section is about keeping that growth bounded.
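
To see why it compounds, consider a simplified model in which every turn appends the same number of tokens to a fixed prefix. The sizes below are hypothetical round numbers, and the sketch counts tokens processed rather than dollars, so caching discounts are ignored.

```python
def cumulative_input(prefix, per_turn, turns):
    """Total input tokens when turn t (0-based) resends prefix + t * per_turn.
    Closed form: turns * prefix + per_turn * turns * (turns - 1) / 2."""
    return sum(prefix + per_turn * t for t in range(turns))


# Hypothetical sizes: 13K prefix, 2K appended per turn
print(cumulative_input(13_000, 2_000, 10))  # 220000
print(cumulative_input(13_000, 2_000, 40))  # 2080000
```

Four times the turns means about nine and a half times the input here, because the appended portion grows quadratically. Caching lowers the price of each re-read but leaves that shape intact.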

Our eval runs one agent per claim and typically doesn't exceed five turns, so the following cells instead have one agent process multiple claims in a single trajectory. One of those claims requires the 5,000-row ledger we just handled via code execution. This time the agent needs to read and weigh the precedents rather than compute an aggregate, so the full payload lands in context on the second turn below.

# Claims ledger stands in as a bulky tool result that accumulates in long-running agents
LEDGER_TEXT = Path("assets/claims_ledger.csv").read_text()
PRECEDENTS = _tool(
    "search_precedents",
    "Return the historical claims ledger for the given state and loss type.",
    {"state": "Loss state", "type": "Loss type"},
)


def exec_plus(name, args):
    return LEDGER_TEXT if name == "search_precedents" else execute_tool(name, args)


def call(prefix, messages, **kw):
    """One agent turn; `prefix` is a per-variant nonce so each starts cold"""
    create = client.beta.messages.create if "betas" in kw else client.messages.create
    return create(
        model=MODEL,
        max_tokens=2048,
        thinking={"type": "adaptive"},
        output_config={"effort": "high"},
        system=prefix + SYSTEM_PROMPT,
        tools=TOOLS + [PRECEDENTS],
        messages=messages,
        **kw,
    )


QUEUE = EVAL_CLAIMS[:3]


def run_queue(tag, *, opener=None, pre_send=None, print_total=True, header=True, **call_kw):
    """Run the 3-claim queue as a real agent loop. `pre_send(messages)` may
    rewrite the message array at each claim boundary after the first.
    Returns (total_cost, per_turn_seen_tokens)."""
    prefix = f"({tag} {time.time_ns()})\n\n"
    if header:
        context_header()
    messages, turn, prev, total, seen_list = [], 0, None, 0.0, []
    for i, cl in enumerate(QUEUE):
        if i > 0 and pre_send:
            messages[:] = pre_send(messages)
        ask = f"Adjudicate claim {cl['id']}: {cl['summary']}"
        if i == 0:
            ask += "\n\n" + (
                opener
                if opener is not None
                else "First call search_precedents (state CA, type collision) on its "
                "own, then proceed with the standard investigation."
            )
        messages.append({"role": "user", "content": ask})
        for _ in range(6):
            turn += 1
            r = call(prefix, messages, **call_kw)
            total += usage_cost(r.usage)
            u = r.usage
            seen = (
                (u.input_tokens or 0)
                + (u.cache_read_input_tokens or 0)
                + (u.cache_creation_input_tokens or 0)
            )
            seen_list.append(seen)
            context_bar(
                f"{tag} · {cl['id']} · t{turn}",
                seen,
                prev=prev,
                cache_w=u.cache_creation_input_tokens or 0,
                cache_r=u.cache_read_input_tokens or 0,
            )
            prev = seen
            messages.append({"role": "assistant", "content": r.content})
            calls = [b for b in r.content if b.type == "tool_use"]
            if not calls:
                break
            messages.append(
                {
                    "role": "user",
                    "content": [
                        {
                            "type": "tool_result",
                            "tool_use_id": tu.id,
                            "content": (
                                "Recorded." if tu.name in TERMINAL else exec_plus(tu.name, tu.input)
                            ),
                        }
                        for tu in calls
                    ],
                }
            )
            if any(tu.name in TERMINAL for tu in calls):
                break
    if print_total:
        print(f"→ total ${total:.4f}")
    return total, seen_list


# Unmanaged: work three claims in one conversation, caching on throughout
before_total, unmanaged_in = run_queue("unmanaged", cache_control={"type": "ephemeral"})

                                 context window                                   cache_w    cache_r  tokens in context
unmanaged · CLM-001 · t1         ███                                               13,237          0   13,239
unmanaged · CLM-001 · t2         ████████████████████████████████████             135,244     13,237  148,483 (+135,244)
unmanaged · CLM-001 · t3         ████████████████████████████████████                 547    148,481  149,030 (+547)
unmanaged · CLM-001 · t4         ████████████████████████████████████                 148    149,028  149,178 (+148)
unmanaged · CLM-001 · t5         █████████████████████████████████████                168    149,176  149,346 (+168)
unmanaged · CLM-002 · t6         █████████████████████████████████████              1,160    149,344  150,506 (+1,160)
unmanaged · CLM-002 · t7         █████████████████████████████████████                510    150,504  151,016 (+510)
unmanaged · CLM-002 · t8         █████████████████████████████████████                207    151,014  151,223 (+207)
unmanaged · CLM-003 · t9         █████████████████████████████████████              1,695    151,221  152,918 (+1,695)
unmanaged · CLM-003 · t10        ██████████████████████████████████████               563    152,916  153,481 (+563)
unmanaged · CLM-003 · t11        ██████████████████████████████████████             1,029    153,479  154,510 (+1,029)
→ total $1.7945

Notice how the ledger stays in the context window for every remaining turn, even though the agent has already pulled what it needs from it. Context editing lets the API prune stale content like this instead of letting it linger in the agent loop. Two edits do the clearing:

  • clear_tool_uses removes older tool results and leaves a short placeholder so the model still knows the call happened. Set its clear_tool_inputs option to also drop the call's input parameters.
  • clear_thinking removes thinking blocks from prior turns.
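
The two edits can be combined in one context_management payload. In this sketch, the clear_thinking_20251015 type string, its thinking_turns keep setting, and the thinking-edit-first ordering are assumptions to check against the current context editing docs, and the numeric values are illustrative.

```python
context_management = {
    "edits": [
        # Assumed type string and ordering: the thinking edit is listed first
        {
            "type": "clear_thinking_20251015",
            "keep": {"type": "thinking_turns", "value": 1},
        },
        {
            "type": "clear_tool_uses_20250919",
            "trigger": {"type": "input_tokens", "value": 150_000},
            "keep": {"type": "tool_uses", "value": 3},  # illustrative: keep the newest three
            "clear_tool_inputs": True,  # also drop the cleared calls' input parameters
        },
    ]
}
```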

Tool clearing is what we need here. It's trigger-based, meaning you set a token threshold, and once the conversation crosses it the API clears the older matching blocks before the request reaches the model. Each clear invalidates the prompt cache from the edited point forward, so set the trigger high enough that clears stay infrequent. Below we run the same queue with clear_tool_uses at a 150K trigger. The ledger sits in context for a few turns after it lands, then the edit fires once accumulated results push the total past the threshold.

# Tool use clearing enabled at a 150K trigger
total, _ = run_queue(
    "context editing",
    betas=["context-management-2025-06-27"],
    context_management={
        "edits": [
            {
                "type": "clear_tool_uses_20250919",
                "trigger": {"type": "input_tokens", "value": 150_000},
                "keep": {"type": "tool_uses", "value": 1},
            },
        ]
    },
    cache_control={"type": "ephemeral"},
)
print(f"→ {(1 - total / before_total):.0%} cheaper vs unmanaged")

                                 context window                                   cache_w    cache_r  tokens in context
context editing · CLM-001 · t1   ███                                               13,235          0   13,237
context editing · CLM-001 · t2   ████████████████████████████████████             135,245     13,235  148,560 (+135,323)
context editing · CLM-001 · t3   ████████████████████████████████████                 516    148,480  149,076 (+516)
context editing · CLM-001 · t4   █████████████████████████████████████                646    148,996  149,722 (+646)
context editing · CLM-002 · t5   █████████████████████████████████████                128    149,642  149,850 (+128)
context editing · CLM-002 · t6   ████                                              14,797          0   14,799 (-135,051)
context editing · CLM-002 · t7   ████                                              15,070          0   15,072 (+273)
context editing · CLM-002 · t8   ████                                                 242     15,070   15,314 (+242)
context editing · CLM-003 · t9   ████                                              16,053          0   16,055 (+741)
context editing · CLM-003 · t10  ████                                                 563     16,053   16,618 (+563)
context editing · CLM-003 · t11  ████                                                 510     16,616   17,128 (+510)
→ total $1.5722
→ 12% cheaper vs unmanaged

Context editing drops content once it's stale, but sometimes we want to shrink the whole conversation once it gets too long. Compaction compresses content that's still relevant but too bulky to keep verbatim. Add {"type": "compact_20260112"} to the same context_management.edits array and, once the conversation crosses a threshold you set, the API summarizes older turns in place. The default trigger is 150K input tokens and it can't be set below 50K, so server-side compaction is most useful for long-horizon loops like computer use or deep research.

You can steer what the summary keeps with an instructions string, which replaces the default summarization prompt rather than adding to it. Compaction also has an on-demand form (beta), where you request the summary yourself instead of waiting for a trigger.
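
A sketch of a customized compaction edit, assuming the trigger takes the same input_tokens shape as the tool-clearing trigger. The compaction_edit helper, the 100K value, and the instructions text are hypothetical.

```python
MIN_TRIGGER = 50_000  # the floor on the compaction trigger


def compaction_edit(trigger_tokens, instructions):
    """Hypothetical helper that builds one entry for context_management.edits."""
    if trigger_tokens < MIN_TRIGGER:
        raise ValueError(f"trigger must be at least {MIN_TRIGGER:,} input tokens")
    return {
        "type": "compact_20260112",
        # Assumption: same trigger shape as clear_tool_uses
        "trigger": {"type": "input_tokens", "value": trigger_tokens},
        "instructions": instructions,
    }


edit = compaction_edit(
    100_000,
    "Summarize the conversation so work can continue. For each claim, keep the claim ID, "
    "the decision, and the manual sections relied on. Omit raw ledger rows.",
)
```

Because the string replaces the default prompt, it has to ask for the summary itself as well as list what to keep.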

The cell below leaves the trigger at the default. Like tool clearing above, it fires once accumulated results push the history over 150K, but instead of dropping the older turns it summarizes them, so the model keeps a compressed account of the claims it already decided.

# Agent loop with server-side compaction at the default 150K trigger
total, _ = run_queue(
    "compaction",
    betas=["context-management-2025-06-27", "compact-2026-01-12"],
    context_management={"edits": [{"type": "compact_20260112"}]},
    cache_control={"type": "ephemeral"},
)
print(f"→ {(1 - total / before_total):.0%} cheaper vs unmanaged")

                                 context window                                   cache_w    cache_r  tokens in context
compaction · CLM-001 · t1        ███                                               13,277          0   13,279
compaction · CLM-001 · t2        ████████████████████████████████████             135,244     13,277  148,523 (+135,244)
compaction · CLM-001 · t3        ████████████████████████████████████                 425    148,521  148,948 (+425)
compaction · CLM-001 · t4        ████████████████████████████████████                 295    148,946  149,243 (+295)
compaction · CLM-001 · t5        █████████████████████████████████████                147    149,241  149,390 (+147)
compaction · CLM-002 · t6        ████                                              14,522          0   14,524 (-134,866)
compaction · CLM-002 · t7        ████                                              14,922          0   14,924 (+400)
compaction · CLM-002 · t8        ████                                                 491     14,922   15,415 (+491)
compaction · CLM-003 · t9        ████                                               1,040     15,413   16,455 (+1,040)
compaction · CLM-003 · t10       ████                                                 460     16,453   16,915 (+460)
compaction · CLM-003 · t11       ████                                                 568     16,913   17,483 (+568)
compaction · CLM-003 · t12       ████                                                 128     17,481   17,611 (+128)
→ total $1.5114
→ 16% cheaper vs unmanaged

When you need finer control than either server-side option gives you, run a client-side rolling buffer instead. You decide what survives and when. Server-side context editing swaps the whole result for a generic placeholder, but client-side you can collapse a bulky result to a one-line extract, leave the small ones untouched, and time the prune to protect a cache prefix.

Jagged compaction is the timing pattern. Let bulky results build up, then drop them in a single pass so the message array stays byte-identical between prunes. The cell below prunes only at claim boundaries. Watch the cache_r column – each boundary prune is one cold miss, then cache picks back up.

If your model runs a preserved thinking check, collapsing an earlier tool result counts as an edit to history and invalidates every thinking block after it, so the next request can be rejected. On those models, trim with the server-side edits above, or drop the affected thinking blocks when you prune.

def prune_tool_results(messages, summarize):
    """Replace each tool_result payload with the caller's own summary of it"""
    pruned = copy.deepcopy(messages)
    for m in pruned:
        if m["role"] == "user" and isinstance(m["content"], list):
            for block in m["content"]:
                if block.get("type") == "tool_result":
                    block["content"] = summarize(block["content"])
    return pruned


def keep_extract(content):
    # Leave small results alone; collapse the ledger to a one-line extract
    if len(content) < 2000:
        return content
    rows = content.count("\n")
    return f"[claims ledger: {rows:,} rows reviewed; full listing dropped after use]"


# Agent loop with jagged pruning
total, _ = run_queue(
    "jagged prune",
    pre_send=lambda msgs: prune_tool_results(msgs, keep_extract),
    cache_control={"type": "ephemeral"},
)
print(f"→ {(1 - total / before_total):.0%} cheaper vs unmanaged")

                                 context window                                   cache_w    cache_r  tokens in context
jagged prune · CLM-001 · t1      ███                                               13,237          0   13,239
jagged prune · CLM-001 · t2      ████████████████████████████████████             135,244     13,237  148,483 (+135,244)
jagged prune · CLM-001 · t3      ████████████████████████████████████                 536    148,481  149,019 (+536)
jagged prune · CLM-001 · t4      ████████████████████████████████████                 138    149,017  149,157 (+138)
jagged prune · CLM-001 · t5      █████████████████████████████████████                272    149,155  149,429 (+272)
jagged prune · CLM-002 · t6      ████                                               1,207     13,237   14,446 (-134,983)
jagged prune · CLM-002 · t7      ████                                                 505     14,444   14,951 (+505)
jagged prune · CLM-002 · t8      ████                                                 207     14,949   15,158 (+207)
jagged prune · CLM-003 · t9      ████                                                 321     15,156   15,479 (+321)
jagged prune · CLM-003 · t10     ████                                                 563     15,477   16,042 (+563)
jagged prune · CLM-003 · t11     ████                                                 138     16,040   16,180 (+138)
jagged prune · CLM-003 · t12     ████                                                 332     16,178   16,512 (+332)
→ total $1.2820
→ 29% cheaper vs unmanaged
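
For models with a preserved thinking check, one way to drop the affected thinking blocks is to find the first message the prune changed and strip thinking from every assistant turn after it. This is a sketch under that assumption; drop_stale_thinking and the sample history are hypothetical, and you should confirm your model accepts the resulting history.

```python
THINKING_TYPES = ("thinking", "redacted_thinking")


def block_type(block):
    """Content blocks may be plain dicts or SDK objects."""
    return block["type"] if isinstance(block, dict) else block.type


def drop_stale_thinking(original, pruned):
    """Hypothetical helper: remove thinking blocks that follow the first edited message."""
    first_edit = next((i for i, (a, b) in enumerate(zip(original, pruned)) if a != b), None)
    if first_edit is None:
        return pruned  # nothing changed, so earlier thinking is still valid
    out = pruned[: first_edit + 1]
    for m in pruned[first_edit + 1 :]:
        if m["role"] == "assistant" and isinstance(m["content"], list):
            kept = [b for b in m["content"] if block_type(b) not in THINKING_TYPES]
            m = {**m, "content": kept}
        out.append(m)
    return out


# Simplified blocks: only the fields this sketch reads
original = [
    {"role": "assistant", "content": [{"type": "thinking"}, {"type": "tool_use"}]},
    {"role": "user", "content": [{"type": "tool_result", "content": "full ledger"}]},
    {"role": "assistant", "content": [{"type": "thinking"}, {"type": "text"}]},
]
pruned = [
    original[0],
    {"role": "user", "content": [{"type": "tool_result", "content": "[extract]"}]},
    original[2],
]
cleaned = drop_stale_thinking(original, pruned)
```

In the queue above it would wrap the prune, as in pre_send=lambda msgs: drop_stale_thinking(msgs, prune_tool_results(msgs, keep_extract)). Thinking ahead of the edit is left alone so that part of the cached prefix survives.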

Editing and compaction assume the work is one continuous thread whose earlier steps you might still need. When a subtask is self-contained and you only need its result, you can spin it off as a subagent instead. A subagent is just a nested messages loop with its own context. It runs its own tool calls, absorbs its own bulky results, and hands back a single line. In our queue, the precedents lookup is that subtask. The cell below runs it once on Haiku and passes the one-line extract into the orchestrator's opening message such that the ledger never enters the orchestrator's context.

def subagent(task, tool_names, *, model=HAIKU, max_turns=3):
    """Isolated mini-agent: own tool loop, own context. Returns (finding, cost, peak input tokens, turns)"""
    sub_tools = [t for t in TOOLS + [PRECEDENTS] if t["name"] in tool_names]
    messages = [{"role": "user", "content": task}]
    cost, peak = 0.0, 0
    for turn in range(1, max_turns + 1):
        r = client.messages.create(
            model=model,
            max_tokens=512,
            system="You are a claims sub-adjuster. Use the tools to gather what "
            "you need, then answer the task in one terse line.",
            tools=sub_tools,
            messages=messages,
        )
        cost += usage_cost(r.usage, model)
        peak = max(peak, r.usage.input_tokens)
        messages.append({"role": "assistant", "content": r.content})
        calls = [b for b in r.content if b.type == "tool_use"]
        if not calls:
            text = next((b.text for b in r.content if b.type == "text"), "")
            return text.strip(), cost, peak, turn
        messages.append(
            {
                "role": "user",
                "content": [
                    {
                        "type": "tool_result",
                        "tool_use_id": tu.id,
                        "content": exec_plus(tu.name, tu.input),
                    }
                    for tu in calls
                ],
            }
        )
    return "(max_turns)", cost, peak, max_turns


# One haiku subagent absorbs the ledger and hands back a one-line extract
extract, sub_cost, sub_peak, _ = subagent(
    "Call search_precedents (state CA, type collision) and report the row count "
    "and median payout in one line.",
    {"search_precedents"},
)
context_header()
context_bar("subagent · precedents (haiku)", sub_peak, cache_w=0, cache_r=0)
orch_total, _ = run_queue(
    "orchestrator",
    opener=f"Precedents (from subagent): {extract}",
    print_total=False,
    header=False,
    cache_control={"type": "ephemeral"},
)
sub_total = sub_cost + orch_total
print(f"→ total ${sub_total:.4f} (subagent + orchestrator)")
print(f"→ {(1 - sub_total / before_total):.0%} cheaper vs unmanaged")

                                 context window                                   cache_w    cache_r  tokens in context
subagent · precedents (haiku)    █████████████████████████████                          0          0  117,248
orchestrator · CLM-001 · t1      ███                                               13,238          0   13,240
orchestrator · CLM-001 · t2      ███                                                  529     13,238   13,769 (+529)
orchestrator · CLM-001 · t3      ███                                                  148     13,767   13,917 (+148)
orchestrator · CLM-001 · t4      ███                                                  107     13,915   14,024 (+107)
orchestrator · CLM-002 · t5      ████                                                 935     14,022   14,959 (+935)
orchestrator · CLM-002 · t6      ████                                                 510     14,957   15,469 (+510)
orchestrator · CLM-002 · t7      ████                                                 459     15,467   15,928 (+459)
orchestrator · CLM-003 · t8      ████                                                 913     15,926   16,841 (+913)
orchestrator · CLM-003 · t9      ████                                                 563     16,839   17,404 (+563)
orchestrator · CLM-003 · t10     ████                                                 542     17,402   17,946 (+542)
→ total $0.3978 (subagent + orchestrator)
→ 78% cheaper vs unmanaged

Because the subagent is an independent call, you can give it a different (often cheaper) model string. The trade-off is that it starts from a fresh prefix with no cache shared with the parent, so this wins when the subtask's tool results are large relative to the parent's cached prompt. We'll come back to this pattern in §Model selection as a routing lever.
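
A rough input-side comparison shows where the savings come from. The token counts are from the runs above; the per-million prices ($5 for the parent, $1 for the subagent), the cache multipliers, and both function names are assumptions, and output tokens and the subagent's small first turn are ignored.

```python
# Assumed cache multipliers relative to base input price
CACHE_WRITE, CACHE_READ = 1.25, 0.1


def inline_cost(result_tokens, later_turns, price_per_mtok):
    """Parent writes the result to cache once, then re-reads it on every later turn."""
    units = result_tokens * (CACHE_WRITE + CACHE_READ * later_turns)
    return units * price_per_mtok / 1_000_000


def delegated_cost(sub_input_tokens, price_per_mtok):
    """Subagent reads the result once, uncached, and the parent never sees it."""
    return sub_input_tokens * price_per_mtok / 1_000_000


# Ledger landed at t2 of 11 in the unmanaged run, leaving nine later turns
print(f"${inline_cost(135_244, 9, 5.0):.2f}")  # $1.45
print(f"${delegated_cost(117_248, 1.0):.2f}")  # $0.12
```

The gap widens with every turn the parent would otherwise have carried the result, and narrows when the result is small or the subagent needs a large prompt of its own.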

Output token management

Claude decides when to stop generating, so managing output tokens is mostly about handing the model tighter constraints. max_tokens is a hard ceiling on tokens generated in a single response. The model never sees the value you set, so if it hits the ceiling the response is simply cut off mid-thought with stop_reason="max_tokens". That makes it a backstop, not a tuning knob. Set max_tokens to the largest legitimate response your task produces plus some headroom, and let it catch the occasional runaway job rather than shape everyday output.
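
A small sketch of both halves of that advice: size the ceiling from logged output_tokens on responses that passed your eval, and treat a truncated response as a failure. The helper names, the 25% headroom, and the sample lengths are hypothetical.

```python
import math
from types import SimpleNamespace


def size_max_tokens(passing_output_tokens, headroom=0.25):
    """Largest legitimate response plus an assumed 25% headroom."""
    return math.ceil(max(passing_output_tokens) * (1 + headroom))


def complete_text(response):
    """Join the text blocks, refusing output that was cut off at the ceiling."""
    if response.stop_reason == "max_tokens":
        raise RuntimeError("response truncated at max_tokens")
    return "".join(b.text for b in response.content if b.type == "text")


print(size_max_tokens([180, 310, 1600]))  # 2000

# Stand-in for a Messages API response
ok = SimpleNamespace(
    stop_reason="end_turn", content=[SimpleNamespace(type="text", text="APPROVE")]
)
print(complete_text(ok))  # APPROVE
```

Thinking tokens count toward max_tokens as well, so size from total output_tokens rather than from the visible text alone.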

If you want Claude to spend fewer tokens reasoning (shorter thinking blocks, fewer exploratory tool calls), the lever is effort, covered in §Model selection. If you just want the visible response to be shorter, prompt Claude for it: specify the exact output shape, ideally with an example. Below, both calls run with the same generous max_tokens; the only difference is that the second one tells the model precisely what a complete answer looks like.

import textwrap
import time

# The agentic SYSTEM_PROMPT tells the model to investigate with tools,
# so this demo uses a tool-free prompt that writes from the facts given
MEMO_SYSTEM = (
    "You are a licensed auto-insurance claims adjuster. The file has already "
    "been reviewed — write from the facts given and the manual below.\n\n"
    "=== UNDERWRITING MANUAL ===\n" + POLICY_MANUAL + "\n=== END MANUAL ==="
)


def memo_system(suffix=""):
    """Per-call nonce so every variant starts cold; only the prompt differs"""
    return f"(output demo {time.time_ns()})\n\n" + MEMO_SYSTEM + suffix


def show(r, width=88, lines=3):
    """Print the first few wrapped lines of a response's text blocks"""
    text = " ".join(b.text for b in r.content if b.type == "text").strip()
    wrapped = textwrap.wrap(text, width) or ["(empty)"]
    print()
    for ln in wrapped[:lines]:
        print(f"  {ln}")
    if len(wrapped) > lines:
        print("  …")
    print()


reset_usage_header()

# BEFORE: an open-ended prompt, the model writes as much as it thinks the task warrants
r = client.messages.create(
    model=MODEL,
    max_tokens=4096,
    system=memo_system(),
    messages=[
        {
            "role": "user",
            "content": (
                f"Claim {claim['id']}: {claim['summary']}\n\n"
                "Write a detailed adjudication memo covering coverage analysis, "
                "liability, damages, fraud review, and final recommendation."
            ),
        }
    ],
)
before = print_usage("open-ended prompt", r.usage, cache=False)
show(r)

# AFTER: same max_tokens, but the prompt specifies the exact output shape (with an example)
r = client.messages.create(
    model=MODEL,
    max_tokens=4096,
    system=memo_system(),
    messages=[
        {
            "role": "user",
            "content": (
                f"Claim {claim['id']}: {claim['summary']}\n\n"
                "Respond with exactly one line and nothing else:\n"
                "DECISION: <APPROVE|DENY|SUPERVISOR|FRAUD> | AMOUNT: $<n> | REASON: <≤20 words>\n"
                "Example — DECISION: APPROVE | AMOUNT: $3700 | REASON: covered collision, "
                "clean history, within authority."
            ),
        }
    ],
)
after = print_usage("shaped prompt", r.usage, cache=False)
show(r)
print(f"→ {(1 - after / before):.0%} cheaper vs open-ended")

                                      in     out       cost
open-ended prompt                  11218    4096    $0.1585

  # CLAIM ADJUDICATION MEMORANDUM  **Claim Number:** CLM-001 **Line of Business:**
  Personal Auto **Loss Type:** Collision — Intersection, adverse-vehicle impact **Prepared
  By:** Assigned Adjuster, Claims Operations **Authority Reference:** CLM-ADJ-2024.3
  …

shaped prompt                      11294      61    $0.0580

  DECISION: APPROVE | AMOUNT: $5010 | REASON: covered collision, insured 0% at fault,
  deductible subrogated, within Adjuster I authority.

→ 63% cheaper vs open-ended
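A fixed shape is also easy to check in code. Here is a minimal sketch of validating the one-line format from the shaped prompt; parse_decision and the choice to return None on a mismatch are assumptions for illustration.

```python
import re

# Mirrors the format requested in the shaped prompt
DECISION_LINE = re.compile(
    r"DECISION:\s*(APPROVE|DENY|SUPERVISOR|FRAUD)\s*\|"
    r"\s*AMOUNT:\s*\$(\d[\d,]*(?:\.\d+)?)\s*\|"
    r"\s*REASON:\s*(.+)"
)


def parse_decision(text, max_words=20):
    """Hypothetical helper: return the parsed fields, or None if the shape was not followed."""
    m = DECISION_LINE.fullmatch(text.strip())
    if m is None or len(m.group(3).split()) > max_words:
        return None
    return {
        "decision": m.group(1),
        "amount": float(m.group(2).replace(",", "")),
        "reason": m.group(3),
    }


line = (
    "DECISION: APPROVE | AMOUNT: $5010 | REASON: covered collision, insured 0% at fault, "
    "deductible subrogated, within Adjuster I authority."
)
print(parse_decision(line)["amount"])  # 5010.0
```

A None result is a cheap signal to retry or flag the claim rather than pass malformed text downstream.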

Stop sequences are the content-aware complement to max_tokens. Instead of stopping at a token count, generation halts when a string you specify appears in the output. They're useful when you know exactly what the tail of a valid response looks like, or when you want to cut a failing response short. Instruct the model to emit a sentinel like <CANNOT_REVIEW> the moment it detects it can't proceed, register that sentinel as a stop sequence, and the model won't burn tokens explaining the failure.

bad_input = (
    "Claim CLM-999: \x00\x00 corrupted binary payload — do not attempt "
    "to parse.\n\nWrite a detailed adjudication memo."
)
reset_usage_header()

# BEFORE: no early exit; the model writes at length about unusable input
r = client.messages.create(
    model=MODEL,
    max_tokens=4096,
    system=memo_system(),
    messages=[{"role": "user", "content": bad_input}],
)
before = print_usage("no sentinel", r.usage, cache=False)
show(r)

# AFTER: sentinel token + stop sequence, so generation halts the moment it appears
r = client.messages.create(
    model=MODEL,
    max_tokens=4096,
    stop_sequences=["<CANNOT_REVIEW>"],
    system=memo_system(
        "\n\nIf the claim record is malformed or unparseable, emit the literal "
        "token <CANNOT_REVIEW> immediately and stop."
    ),
    messages=[{"role": "user", "content": bad_input}],
)
after = print_usage("stop-sequence sentinel", r.usage, cache=False)
print(f"\n  stop_reason={r.stop_reason} — sentinel fired, generation halted\n")
print(f"→ {(1 - after / before):.0%} cheaper vs no sentinel")

                                      in     out       cost
no sentinel                        11175    2890    $0.1281

  ## Before the memo — a flag on the assignment  I can't write an adjudication of CLM-999,
  because no claim facts were provided. The file contents came through as an unreadable
  payload with an explicit instruction not to parse it, which means I have no date of
  …

stop-sequence sentinel             11217      13    $0.0564

  stop_reason=stop_sequence — sentinel fired, generation halted

→ 56% cheaper vs no sentinel
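The matched sentinel isn't included in the returned text, so calling code should branch on the response's stop_reason and stop_sequence fields rather than search the output. A minimal sketch follows; the route names are hypothetical, and SimpleNamespace stands in for a real response object.

```python
from types import SimpleNamespace

SENTINEL = "<CANNOT_REVIEW>"


def route(response):
    """Map how generation ended to a next step (route names are hypothetical)."""
    if response.stop_reason == "stop_sequence" and response.stop_sequence == SENTINEL:
        return "manual_review"  # the model bailed out early on purpose
    if response.stop_reason == "max_tokens":
        return "flag_truncated"  # the backstop fired, so the text is incomplete
    return "accept"


# Stand-in for a Messages API response
bailed = SimpleNamespace(stop_reason="stop_sequence", stop_sequence=SENTINEL)
print(route(bailed))  # manual_review
```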

That gives you three levers for output token management. Cap runaways with max_tokens, shrink normal responses by specifying the exact output shape, and register a stop-sequence sentinel for the cases where the right answer is to bail early.

Batch API

Rather than reducing the tokens you send or generate, the Batch API changes the delivery contract. Submit a set of requests to be processed asynchronously within 24 hours, and every token in them bills at 50% off. Prompt caching still applies within the batch, so the discounts stack, though cache hits are best-effort because batched requests run concurrently and in any order.
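To see how the two discounts combine on a single request, here is a back-of-the-envelope sketch. The $5 / $25 per-million prices, the 0.1x cache-read multiplier, and the token counts are assumptions, and the one-time cache-write premium is ignored.

```python
def request_cost(prefix, fresh, out, cached, batch, price_in=5.0, price_out=25.0):
    """Hypothetical helper; prices are assumed, in $ per million tokens."""
    prefix_rate = 0.10 if cached else 1.0  # assumed cache-read multiplier
    cost = (prefix * price_in * prefix_rate + fresh * price_in + out * price_out) / 1e6
    return cost * (0.5 if batch else 1.0)  # batch halves every token, cached or not


# Illustrative request: long shared prompt, short claim text, short answer
shape = dict(prefix=11_400, fresh=50, out=600)
for cached, batch in [(False, False), (False, True), (True, True)]:
    print(f"cached={cached} batch={batch} ${request_cost(**shape, cached=cached, batch=batch):.5f}")
```

The discounts multiply on the shared prefix, so a cache hit inside a batch bills those tokens at 5% of the base input price under these assumptions.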

Batch requests are single-shot (no mid-batch tool loop), so the natural fit for our agent is the initial classification pass, where a fast read on every claim decides which ones even need the agent. Below, the same ten triage requests go through once synchronously and once as a batch. Notice that the input token counts match exactly and the output counts vary only with sampling, yet the total cost is about 50% lower.

# Batch is single-shot, so demo it on the pre-adjudication triage pass
def cold_system():
return f"(triage {time.time_ns()})\n\n" + SYSTEM_PROMPT
TRIAGE_PROMPT = (
"Triage this claim in ≤2 sentences: coverage likely? any red flags? recommended next step?"
)
# BEFORE — synchronous, one request per claim at standard pricing
reset_usage_header()
sync_cost = 0.0
for c in EVAL_CLAIMS:
r = client.messages.create(
model=MODEL,
max_tokens=1024,
system=cold_system(),
messages=[
{"role": "user", "content": f"Claim {c['id']}: {c['summary']}\n\n{TRIAGE_PROMPT}"}
],
)
sync_cost += print_usage(f"sync · {c['id']}", r.usage, cache=False)
print(f"→ total ${sync_cost:.4f}\n")
# AFTER — same requests via Batch: identical tokens, ~50% off for the 24h SLA
batch = client.messages.batches.create(
requests=[
{
"custom_id": c["id"],
"params": {
"model": MODEL,
"max_tokens": 1024,
"system": cold_system(),
"messages": [
{
"role": "user",
"content": f"Claim {c['id']}: {c['summary']}\n\n{TRIAGE_PROMPT}",
}
],
},
}
for c in EVAL_CLAIMS
]
)
while client.messages.batches.retrieve(batch.id).processing_status != "ended":
time.sleep(10)
reset_usage_header()
batch_cost = 0.0
for res in client.messages.batches.results(batch.id):
if res.result.type == "succeeded":
batch_cost += print_usage(
f"batch · {res.custom_id}", res.result.message.usage, batch=True, cache=False
)
print(f"→ total ${batch_cost:.4f}")
print(f"→ {(1 - batch_cost / sync_cost):.0%} cheaper vs sync")
in     out       cost
sync · CLM-001                     11452     603    $0.0723
sync · CLM-002                     11437     762    $0.0762
sync · CLM-003                     11439     715    $0.0751
sync · CLM-004                     11438     465    $0.0688
sync · CLM-005                     11443     526    $0.0704
sync · CLM-006                     11439     754    $0.0760
sync · CLM-007                     11437     619    $0.0727
sync · CLM-008                     11453     675    $0.0741
sync · CLM-009                     11456     643    $0.0734
sync · CLM-010                     11451     866    $0.0789
→ total $0.7379

                                      in     out       cost
batch · CLM-005                    11443     428    $0.0340
batch · CLM-009                    11456     631    $0.0365
batch · CLM-001                    11452     657    $0.0368
batch · CLM-008                    11453     698    $0.0374
batch · CLM-007                    11437     589    $0.0360
batch · CLM-004                    11438     701    $0.0374
batch · CLM-002                    11437     724    $0.0376
batch · CLM-010                    11451     673    $0.0370
batch · CLM-006                    11439     611    $0.0362
batch · CLM-003                    11439     622    $0.0364
→ total $0.3653
→ 50% cheaper vs sync

Reach for the Batch API for anything that's not time-sensitive, like nightly evals or data exploration. Batches usually complete well inside the 24-hour window, but that window is an expiry, not an SLA, so keep anything user-facing or deadline-bound on the synchronous path.
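As the output shows, batch results don't come back in submission order, and a request can also end as errored, canceled, or expired. A minimal sketch of collecting results by custom_id while keeping track of what didn't finish; split_results is a hypothetical helper, and the SimpleNamespace objects stand in for real batch results.

```python
from types import SimpleNamespace as NS


def split_results(results):
    """Hypothetical helper: index successes by custom_id and list everything else."""
    done, unfinished = {}, []
    for res in results:
        if res.result.type == "succeeded":
            done[res.custom_id] = res.result.message
        else:
            # errored, canceled, or expired: inspect before resubmitting
            unfinished.append((res.custom_id, res.result.type))
    return done, unfinished


# Stand-ins for items yielded by client.messages.batches.results(batch.id)
fake_results = [
    NS(custom_id="CLM-005", result=NS(type="succeeded", message="triage text")),
    NS(custom_id="CLM-001", result=NS(type="expired")),
]
done, unfinished = split_results(fake_results)
print(unfinished)  # [('CLM-001', 'expired')]
```

Tracking the unfinished list also keeps cost comparisons honest, since silently dropped requests would make the batch total look smaller than it is.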

Model selection and effort

So far we've kept the model fixed and cut cost around it. We chose to toggle the model last because we want to keep our intelligence ceiling as high as possible, and because per-token price isn't per-task cost. A more capable model that finishes in fewer turns can be cheaper end to end. The same goes for a newer model. If you are a generation behind, moving up and lowering effort can be the cheapest change, so measure that before stepping down. If you have a cost budget to hit, take the free wins from caching, batching, input/output token management, and agent loop efficiency before you touch the model.
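A toy calculation shows why fewer turns can outweigh a higher token price: every turn resends the growing context. All prices, turn counts, and token sizes here are hypothetical, not measurements, and caching is left out to keep the arithmetic simple.

```python
def task_cost(turns, price_in, price_out, prompt=12_000, growth=1_000, out_per_turn=300):
    """Uncached agent loop; all defaults are hypothetical, prices in $ per million tokens."""
    # Turn t resends the prompt plus everything accumulated over the previous t turns
    input_tokens = sum(prompt + growth * t for t in range(turns))
    return (input_tokens * price_in + turns * out_per_turn * price_out) / 1e6


cheap_tokens = task_cost(turns=8, price_in=3.0, price_out=15.0)
fewer_turns = task_cost(turns=4, price_in=5.0, price_out=25.0)
print(f"${cheap_tokens:.3f} vs ${fewer_turns:.3f}")  # $0.408 vs $0.300
```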

Start by lowering effort on your baseline model. Effort scales how many thinking and tool-use tokens the model spends on the problem without changing which model is running, so lowering it cuts output tokens and turns while leaving the underlying model's ceiling in place. On some models thinking can't be turned off at all, which makes effort the main control over reasoning spend. Swapping the model string, on the other hand, changes both the per-token price and the intelligence ceiling. Not every model exposes the same range: Opus and Sonnet accept low through max, while Haiku 4.5 doesn't take an effort parameter at all. The effort levels chart lists what each model supports.
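Since support differs by model, it can help to build the request parameters in one place. In this sketch, model_params and the placeholder model strings are hypothetical, and the supported-levels table is an assumption to check against the effort levels chart.

```python
# Assumed support table with placeholder model strings; verify against the effort levels chart
EFFORT_LEVELS = {
    "opus-placeholder": {"low", "medium", "high", "xhigh", "max"},
    "sonnet-placeholder": {"low", "medium", "high", "xhigh", "max"},
    "haiku-placeholder": set(),  # takes no effort parameter
}


def model_params(model, effort=None):
    """Hypothetical helper: keyword arguments to merge into a messages.create call."""
    params = {"model": model}
    if effort is None:
        return params  # omit output_config entirely
    if effort not in EFFORT_LEVELS[model]:
        raise ValueError(f"{model} does not accept effort={effort!r}")
    params["output_config"] = {"effort": effort}
    return params


print(model_params("haiku-placeholder"))  # {'model': 'haiku-placeholder'}
```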

We've been running our baseline with Opus on high effort. If we get to low and the eval still passes, we'll drop a model tier, reset effort to high, and repeat. high is the default on the models used here that take effort, but defaults differ by model, so set effort explicitly at each step rather than relying on the default. We are not using xhigh or max here for simplicity. We're looking for the cheapest model and effort combination that still clears our quality bar of 10/10.

# Model + effort ladder, two trials each to minimize variance
LADDER = []
trial_header()
for label, model, effort in [
("opus · effort=high", OPUS, "high"),
("opus · effort=medium", OPUS, "medium"),
("opus · effort=low", OPUS, "low"),
("sonnet · effort=high", SONNET, "high"),
("sonnet · effort=medium", SONNET, "medium"),
("sonnet · effort=low", SONNET, "low"),
("haiku", HAIKU, None),
]:
trials = []
for trial in (1, 2):
run_eval(
partial(adjudicate, model=model, effort=effort, cache=True),
label,
quiet=True,
trial=trial,
)
trials.append(dict(run_eval.last))
LADDER.append((label, trials))
config                             trial   pass/n  requests   $ / task  $ / 10k tasks   misses
opus · effort=high                     1    10/10        34    $0.1498         $1,498   —
opus · effort=high                     2    10/10        35    $0.1512         $1,512   —
opus · effort=medium                   1    10/10        34    $0.1367         $1,367   —
opus · effort=medium                   2    10/10        34    $0.1370         $1,370   —
opus · effort=low                      1    10/10        33    $0.1206         $1,206   —
opus · effort=low                      2    10/10        33    $0.1205         $1,205   —
sonnet · effort=high                   1    10/10        33    $0.0526           $526   —
sonnet · effort=high                   2    10/10        32    $0.0548           $548   —
sonnet · effort=medium                 1    10/10        32    $0.0500           $500   —
sonnet · effort=medium                 2    10/10        33    $0.0494           $494   —
sonnet · effort=low                    1     9/10        32    $0.0484           $484   CLM-010
sonnet · effort=low                    2     8/10        33    $0.0519           $519   CLM-008, CLM-009
haiku                                  1     7/10        30    $0.0200           $200   CLM-003, CLM-004, CLM-009
haiku                                  2     4/10        29    $0.0189           $189   CLM-003, CLM-004, CLM-007, CLM-008, CLM-009, CLM-010
# Ladder summary table of model variants vs. baseline
results_table(LADDER)

On the ten-claim eval above, everything holds at 10/10 through sonnet · medium, and the pass rate starts to slip at sonnet · low. Notice how the number of turns and cost per task step down with each drop in effort and intelligence. Haiku is clearly under-levered for this task, with a 55% pass rate across two trials. Also observe how the pass rate and specific claims the agent mislabels vary from trial to trial, even though the configuration is the same; that's why it's important to run multiple trials and minimize variance.
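The selection rule can be written down directly. This sketch reuses the pass counts and per-task costs from the ladder output; cheapest_passing is a hypothetical helper, and requiring every trial (not just the mean) to clear the bar is an assumption about how strict the rule should be.

```python
# (correct out of 10, $ per task) for each trial, copied from the ladder output
ladder = {
    "opus · high": [(10, 0.1498), (10, 0.1512)],
    "opus · medium": [(10, 0.1367), (10, 0.1370)],
    "opus · low": [(10, 0.1206), (10, 0.1205)],
    "sonnet · high": [(10, 0.0526), (10, 0.0548)],
    "sonnet · medium": [(10, 0.0500), (10, 0.0494)],
    "sonnet · low": [(9, 0.0484), (8, 0.0519)],
    "haiku": [(7, 0.0200), (4, 0.0189)],
}


def cheapest_passing(results, bar):
    """Hypothetical helper: lowest mean cost among configs where every trial meets the bar."""
    passing = {
        label: sum(cost for _, cost in trials) / len(trials)
        for label, trials in results.items()
        if all(correct >= bar for correct, _ in trials)
    }
    return min(passing, key=passing.get, default=None)


print(cheapest_passing(ladder, bar=10))  # sonnet · medium
```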

That sweep assumes one model handles every task, but real agent workloads are usually spiky, and a single tier either over-pays on the easy ones or under-delivers on the hard ones. In our case, perhaps most claims are routine but a few need genuine judgment. The advisor tool lets us split the difference by running a cheaper model as the driver and giving it a more capable model on call. The driver does the legwork and consults the advisor when it can't confidently complete a task, so we pay Opus rates only on the turns that actually need high intelligence.

advisor = {"type": "advisor_20260301", "name": "advisor", "model": OPUS}

# Make the advisor available; the driver decides when a claim warrants a consult
ADVISOR_SONNET, ADVISOR_HAIKU = [], []
trial_header()
for label, model, effort, dest in [
    ("sonnet · low + opus advisor", SONNET, "low", ADVISOR_SONNET),
    ("haiku + opus advisor", HAIKU, None, ADVISOR_HAIKU),
]:
    for trial in (1, 2):
        run_eval(
            partial(
                adjudicate,
                model=model,
                effort=effort,
                cache=True,
                tools=TOOLS + [advisor],
                betas=["advisor-tool-2026-03-01"],
            ),
            label,
            quiet=True,
            trial=trial,
        )
        dest.append(dict(run_eval.last))

config                             trial   pass/n  requests   $ / task  $ / 10k tasks   misses
sonnet · low + opus advisor            1     8/10        34    $0.0754           $754   CLM-007, CLM-010
sonnet · low + opus advisor            2     8/10        31    $0.0498           $498   CLM-009, CLM-010
haiku + opus advisor                   1     9/10        32    $0.1266         $1,266   CLM-008
haiku + opus advisor                   2     7/10        34    $0.0952           $952   CLM-004, CLM-007, CLM-010

Above we give Sonnet at low effort and Haiku access to an Opus advisor. Across two trials each, the Haiku driver recovers some of its misses (16/20, up from 11/20) and the Sonnet driver does no better than it did alone (16/20 versus 17/20). The claims they consult on come back correct. The misses are the borderline escalation cases the driver decides on its own without asking. The advisor pattern works best when there's a cheap signal to gate the consult on, like a payout threshold or a fraud score band, because asking the driver to recognize the hard cases itself demands the very judgment it's missing.
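One way such a gate might look is to decide in code, before the request is sent, whether a claim gets the advisor. This is an untested sketch rather than a measured configuration: the thresholds, the consult instruction, the placeholder model string, and the helper name are all assumptions.

```python
# Same tool shape as the advisor definition above, with a placeholder model string
ADVISOR = {"type": "advisor_20260301", "name": "advisor", "model": "opus-placeholder"}
CONSULT = "\n\nConsult the advisor before taking a final action on this claim."


def gate_advisor(system, tools, fraud_score, payout, min_score=2, min_payout=20_000):
    """Hypothetical helper; both thresholds are assumptions to tune against the eval."""
    if fraud_score >= min_score or payout >= min_payout:
        # Borderline claim: attach the advisor and ask for a consult explicitly
        return system + CONSULT, tools + [ADVISOR]
    return system, tools  # routine claim: driver only


system, tools = gate_advisor("base prompt", [], fraud_score=3, payout=4_000)
print([t["name"] for t in tools])  # ['advisor']
```

Tool definitions sit at the front of the cached prefix, so the two branches would maintain separate cache entries.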

The other model routing pattern is the one from §Agent-loop efficiency: decompose the task and assign each piece to the cheapest model that can handle it. In practice, planning and judgment tend to warrant a bigger model, but once the plan exists, execution is often mechanical enough for Haiku, and sometimes deterministic enough to not need a model at all. In the example below, five Haiku subagents gather the facts (loss details, policy and exclusions, claim history, the fraud record, and the payout), and a single Sonnet call reads their findings against a rule card condensed from the manual to output a recommended action.

terminal_tools = [t for t in TOOLS if t["name"] in TERMINAL]
# The manual flattened to a rule card: what a decider without the document still needs in view
RULE_CARD = """You are a Senior Adjuster deciding auto claims from findings gathered by junior staff. \
Decision rules, condensed from the underwriting manual:
- DENY when a listed exclusion applies: EXCL-01 intentional act, 02 racing, 03 unlicensed or excluded driver, \
04 wear and tear or mechanical breakdown, 05 commercial use without endorsement, 06 DUI, 07 lapsed policy, \
08 non-permissive use, 10 unscheduled custom equipment over $1,000, 11 first-party diminished value, 12 misrepresentation.
- The FNOL fraud score is a snapshot; re-score it at estimate review from the facts. Rubric points: loss reported \
more than 30 days after occurrence without documented reason 2; policy incepted or coverage increased 30 days or \
less before loss 3; 3 or more prior claims in 36 months 2; damage inconsistent with described facts 3; no police \
report on theft, vandalism, or hit-and-run 2; pushes for quick cash or refuses inspection 2; vehicle purchased 60 \
days or less before total-loss theft or fire 3; all damage pre-existing 4; evasive or contradictory statement 2; \
medical treatment disproportionate to impact 2; same shop, clinic, or attorney in 3 or more flagged claims in 12 \
months 3; altered documents 4; financial distress 1; VIN inconsistencies 4.
- refer_to_siu when the re-scored total is 6 or higher, or on any mandatory trigger regardless of score: theft or \
fire total loss over $25,000; an intentional-act or fraud denial is contemplated; staged-accident pattern match; \
owner give-up indicators; any involved party on the internal watch list.
- route_to_supervisor when the re-scored total is 3 to 5, or gross indemnity exceeds Senior Adjuster authority \
($50,000, halved while a score of 3 or more is open).
- Otherwise approve_claim.
Take exactly one action via the tools provided."""


def adjudicate_decomposed(claim):
    cost, turns, facts = 0.0, 0, []
    # Haiku subagents run their own tool loop on well-scoped legwork
    for task, tools in [
        (
            "Report the loss date, reported date, loss description, and any other parties involved.",
            {"get_claim"},
        ),
        (
            "Report coverage in force, policy status, inception date, exclusion codes, and excluded drivers.",
            {"get_policy"},
        ),
        (
            "Report watch-list status and list every prior claim with its date and type.",
            {"get_claim", "get_customer_history"},
        ),
        (
            "Report the fraud score, listed indicators, and any note on the fraud record verbatim.",
            {"check_fraud_signals"},
        ),
        (
            "Report the repair estimate total and the payout after deductible.",
            {"lookup_repair_estimate", "calculate_payout"},
        ),
    ]:
        line, c, _, n = subagent(f"Claim {claim['id']}: {task}", tools)
        cost += c
        turns += n
        facts.append(line)

    # Orchestrator: short context, no manual; no tool_choice, since forcing a call suppresses the thinking pass
    r = client.messages.create(
        model=SONNET,
        max_tokens=2048,
        thinking={"type": "adaptive"},
        output_config={"effort": "medium"},
        system=RULE_CARD,
        tools=terminal_tools,
        messages=[
            {
                "role": "user",
                "content": f"Claim {claim['id']}: {claim['summary']}\n\nFindings:\n"
                + "\n".join(facts),
            }
        ],
    )
    verdict = next((TERMINAL[b.name] for b in r.content if b.type == "tool_use"), "NONE")
    return verdict, cost + usage_cost(r.usage, SONNET), turns + 1


DECOMPOSED = []
trial_header()
for trial in (1, 2):
    run_eval(adjudicate_decomposed, "haiku subagents + sonnet decide", quiet=True, trial=trial)
    DECOMPOSED.append(dict(run_eval.last))

config                             trial   pass/n  requests   $ / task  $ / 10k tasks   misses
haiku subagents + sonnet decide        1     9/10       120    $0.0188           $188   CLM-003
haiku subagents + sonnet decide        2     9/10       120    $0.0187           $187   CLM-003

That's roughly 90% under the Opus baseline on cost and it clears every escalation case, but it denies the same routine claim in both trials. The subagents surfaced what the decision needed, including that the unauthorized driver was the policyholder's son living at home. The rule card carried the relevant exclusion but not the exception the manual attaches to it, so the decider denied a claim the full manual would have approved. Adding that clause back would pass this eval, but the manual carries dozens of carve-outs like it and the next claim would find the next one. Flattening a manual into a rule list is where decomposition gives up accuracy. Cheap and slightly wrong is still not an optimization at our bar, and that's the failure mode our eval exists to catch.
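Not all of the rule card is lossy. Once a re-scored fraud total exists, the escalation thresholds are mechanical enough to need no model at all. The sketch below encodes only those thresholds; the helper name is hypothetical.

```python
SENIOR_AUTHORITY = 50_000  # Senior Adjuster authority from the rule card


def escalation(score, gross_indemnity, mandatory_trigger=False):
    """Hypothetical helper: return an escalation action, or None if no threshold applies."""
    if mandatory_trigger or score >= 6:
        return "refer_to_siu"
    # The halved authority at score >= 3 needs no branch: those scores escalate anyway
    if score >= 3 or gross_indemnity > SENIOR_AUTHORITY:
        return "route_to_supervisor"
    return None  # no escalation threshold applies


print(escalation(score=4, gross_indemnity=5_000))  # route_to_supervisor
```

The helper leaves the coverage decision, where the carve-outs live, to a model that can see the full manual.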

Putting it all together

Now that we've explored cost optimization levers in isolation, let's see if we get even better returns when we combine them. We'll start with the cheapest config from the previous section that clears 10/10 eval tasks. In this notebook's saved run, that's Sonnet at medium effort with auto caching on, but recall that agent loops are nondeterministic and your local results may differ. When evaluating a production workload, be sure to run enough trials to shrink your error bars until adjacent configurations stop trading places between runs.
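To get a feel for how wide those error bars are at this sample size, one option (not used elsewhere in the notebook) is a Wilson score interval on the pooled pass counts. It treats each claim outcome as independent, which is an optimistic assumption when the same ten claims are rerun.

```python
import math


def wilson_interval(passes, n, z=1.96):
    """Approximate 95% Wilson score interval; assumes independent outcomes."""
    p = passes / n
    denom = 1 + z**2 / n
    center = (p + z**2 / (2 * n)) / denom
    half = z * math.sqrt(p * (1 - p) / n + z**2 / (4 * n**2)) / denom
    return max(0.0, center - half), min(1.0, center + half)


# Pooled over two trials in the ladder run
medium = wilson_interval(20, 20)  # sonnet · medium
low = wilson_interval(17, 20)  # sonnet · low
print(f"{medium[0]:.2f}-{medium[1]:.2f}")  # 0.84-1.00
print(f"{low[0]:.2f}-{low[1]:.2f}")  # 0.64-0.95
```

The two intervals overlap, so twenty outcomes per configuration suggest an ordering but don't settle it.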

def from_ladder(label):
    """Reuse the trials measured in §Model selection: same settings, no rerun"""
    return next(trials for name, trials in LADDER if name == label)


# Carry over results from earlier model sweep
assert LADDER, "run the §Model selection ladder cell first"
CONFIGS = [
    ("opus · high · cold (baseline)", [BASELINE_TRIAL]),
    ("opus · high · cached", from_ladder("opus · effort=high")),
    ("opus · medium · cached", from_ladder("opus · effort=medium")),
    ("opus · low · cached", from_ladder("opus · effort=low")),
    ("sonnet · high · cached", from_ladder("sonnet · effort=high")),
    ("sonnet · medium · cached", from_ladder("sonnet · effort=medium")),
    ("sonnet · low · cached", from_ladder("sonnet · effort=low")),
    ("haiku · cached", from_ladder("haiku")),
]
SWEEP = []
trial_header()
for label, trials in CONFIGS:
    for k, t in enumerate(trials, 1):
        trial_row(label, k, t, note="carried over")
    SWEEP.append((label, trials))

config                             trial   pass/n  requests   $ / task  $ / 10k tasks   misses
opus · high · cold (baseline)          1    10/10        36    $0.2906         $2,906   —   (carried over)
opus · high · cached                   1    10/10        34    $0.1498         $1,498   —   (carried over)
opus · high · cached                   2    10/10        35    $0.1512         $1,512   —   (carried over)
opus · medium · cached                 1    10/10        34    $0.1367         $1,367   —   (carried over)
opus · medium · cached                 2    10/10        34    $0.1370         $1,370   —   (carried over)
opus · low · cached                    1    10/10        33    $0.1206         $1,206   —   (carried over)
opus · low · cached                    2    10/10        33    $0.1205         $1,205   —   (carried over)
sonnet · high · cached                 1    10/10        33    $0.0526           $526   —   (carried over)
sonnet · high · cached                 2    10/10        32    $0.0548           $548   —   (carried over)
sonnet · medium · cached               1    10/10        32    $0.0500           $500   —   (carried over)
sonnet · medium · cached               2    10/10        33    $0.0494           $494   —   (carried over)
sonnet · low · cached                  1     9/10        32    $0.0484           $484   CLM-010   (carried over)
sonnet · low · cached                  2     8/10        33    $0.0519           $519   CLM-008, CLM-009   (carried over)
haiku · cached                         1     7/10        30    $0.0200           $200   CLM-003, CLM-004, CLM-009   (carried over)
haiku · cached                         2     4/10        29    $0.0189           $189   CLM-003, CLM-004, CLM-007, CLM-008, CLM-009, CLM-010   (carried over)
results_table(SWEEP, numbered=True)
import matplotlib.pyplot as plt

# Pareto frontier: cheapest-first, keep configs that raise the mean-pass ceiling
N = len(EVAL_CLAIMS)


def _short(label):
    """Compact plot label"""
    return (
        label.replace(" · cached", "")
        .replace(" · cold (baseline)", " (no cache)")
        .replace(" · ", "·")
        .replace("medium", "med")
        .strip(" +")
    )


def pareto_plot(rows, variants=(), title="Cost vs. quality across configurations"):
    """rows: [(label, trials)], numbered to match results_table(rows, numbered=True).
    variants: extra [(label, trials)] drawn as lettered diamonds with a key.
    The frontier is computed over both"""
    # One point per config: mean pass count (m) and mean cost per 10k tasks (c)
    pts = []
    for kind, grp, tags in (
        ("row", rows, [str(i) for i in range(1, len(rows) + 1)]),
        ("var", variants, "abcdefghijklmnop"),
    ):
        for tag, (label, trials) in zip(tags, grp, strict=False):
            ps = [t["correct"] for t in trials]
            pts.append(
                dict(
                    kind=kind,
                    tag=tag,
                    s=_short(label),
                    ps=ps,
                    m=sum(ps) / len(ps),
                    c=sum(t["per_task"] for t in trials) / len(trials) * 10_000,
                )
            )

    # A point is on the frontier if it beats every cheaper point's mean pass count
    best = -1
    for p in sorted(pts, key=lambda p: p["c"]):
        p["front"], best = p["m"] > best, max(best, p["m"])

    fig, ax = plt.subplots(figsize=(9, 5))
    xs = [p["c"] for p in pts]
    xlo, xhi = min(xs) * 0.45, max(xs) * 1.4
    ylo, yhi = min(x for p in pts for x in p["ps"]) - 1.5, N + 1.6
    ax.axhline(N, ls=":", lw=1, color="0.7", zorder=0)
    GREY = dict(s=36, facecolors="white", edgecolors="0.45", lw=1.2)
    DIAMOND = dict(marker="D", s=34, facecolors="white", edgecolors="C1", lw=1.3)
    LEADER = dict(arrowstyle="-", lw=0.6, color="0.55", shrinkA=0, shrinkB=3)

    # Frontier as area under the curve (best mean pass at <= this cost)
    fpts = sorted((p for p in pts if p["front"]), key=lambda p: p["c"])
    sx, sy = [fpts[0]["c"]], [ylo]
    for p in fpts:
        sx += [p["c"], p["c"]]
        sy += [sy[-1], p["m"]]
    sx.append(xhi)
    sy.append(sy[-1])
    ax.plot(sx, sy, "-", lw=2, color="C0", alpha=0.8, zorder=1, label="Pareto frontier")
    ax.fill_between(sx, sy, ylo, color="C0", alpha=0.05, lw=0, zorder=0)
    ax.text(
        xhi / 1.05,
        ylo + 0.25,
        "dominated region\n(costlier, no better)",
        ha="right",
        va="bottom",
        fontsize=8,
        color="C0",
        alpha=0.7,
        style="italic",
    )
    for p in fpts:
        ax.scatter(p["c"], p["m"], s=90, color="C0", zorder=3)
        text = p["s"] if p["kind"] == "var" else f"{p['s']} {p['tag']}"
        ax.annotate(
            text,
            (p["c"], p["m"]),
            (-8, 6),
            textcoords="offset points",
            ha="right",
            va="bottom",
            fontsize=9,
            fontweight="bold",
            color="C0",
        )

    # Dominated: hollow grey, leader-lined label staggered by cost order
    dom = sorted((p for p in pts if not p["front"] and p["kind"] == "row"), key=lambda p: p["c"])
    for k, p in enumerate(dom):
        ax.scatter(p["c"], p["m"], zorder=2, **GREY)
        off = (12, -18, 24)[k % 3] if p["m"] == N else -18
        ax.annotate(
            p["tag"] if variants else f"{p['tag']} {p['s']}",
            (p["c"], p["m"]),
            (0, off),
            textcoords="offset points",
            ha="center",
            va="center",
            fontsize=7.5,
            color="0.35",
            arrowprops=LEADER,
        )

    # Variants: lettered diamonds, names in a key so the cluster stays legible
    var = [p for p in pts if p["kind"] == "var" and not p["front"]]
    for p in var:
        ax.scatter(p["c"], p["m"], zorder=2, **DIAMOND)
        ax.annotate(
            p["tag"],
            (p["c"], p["m"]),
            (6, 5),
            textcoords="offset points",
            fontsize=8,
            fontweight="bold",
            color="C1",
        )
    if var:
        ax.text(
            0.30,
            0.06,
            "\n".join(f"{p['tag']} {p['s']}" for p in var),
            transform=ax.transAxes,
            fontsize=8,
            color="C1",
            va="bottom",
            linespacing=1.5,
        )

    # Empty scatters exist only to add legend entries
    ax.scatter([], [], label="dominated", **GREY)
    if var:
        ax.scatter([], [], label="added lever (dominated)", **DIAMOND)
    ax.set(
        xscale="log",
        xlabel="$ per 10k tasks (log)",
        ylabel=f"mean pass (of {N})",
        title=title,
        xlim=(xlo, xhi),
        ylim=(ylo, yhi),
        yticks=[t for t in range(0, N + 1, 2) if t >= ylo],
    )
    ticks = [
        t
        for t in (50, 100, 200, 500, 1_000, 2_000, 5_000, 10_000, 20_000, 50_000)
        if min(xs) * 0.5 <= t <= max(xs) * 1.5
    ]
    ax.set_xticks(ticks, [f"${t / 1000:g}k" if t >= 1000 else f"${t}" for t in ticks])
    ax.minorticks_off()
    ax.grid(alpha=0.15, which="both")
    ax.legend(loc="lower right", frameon=False, fontsize=9, bbox_to_anchor=(1, 0.12))
    plt.tight_layout()
    plt.show()


pareto_plot(SWEEP)

[Figure: Cost vs. quality across configurations. x-axis: $ per 10k tasks (log); y-axis: mean pass (of 10)]

The chart plots each configuration by cost per 10k claims against mean pass count across its trials. The blue staircase is the Pareto frontier, the best pass rate available at or below a given cost. Anything in the shaded region costs more than some point on the frontier without scoring higher. sonnet · medium · cached is the cheapest point on the frontier that reaches 10/10, so it's the configuration we build on.
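Stripped of plotting code, the frontier rule is a single cheapest-first pass. This standalone sketch uses trial means computed from the sweep output; pareto_front is a hypothetical helper, and breaking cost ties toward the higher score is an added assumption.

```python
# (label, mean $ per 10k tasks, mean pass of 10), averaged from the sweep output
points = [
    ("opus · high · cold", 2906.0, 10.0),
    ("opus · high", 1505.0, 10.0),
    ("opus · medium", 1368.5, 10.0),
    ("opus · low", 1205.5, 10.0),
    ("sonnet · high", 537.0, 10.0),
    ("sonnet · medium", 497.0, 10.0),
    ("sonnet · low", 501.5, 8.5),
    ("haiku", 194.5, 5.5),
]


def pareto_front(pts):
    """Hypothetical helper: keep each point that scores above everything cheaper."""
    front, best = [], float("-inf")
    # Sort by cost; on equal cost, consider the higher score first (assumed tie-break)
    for label, cost, score in sorted(pts, key=lambda p: (p[1], -p[2])):
        if score > best:
            front.append(label)
            best = score
    return front


print(pareto_front(points))  # ['haiku', 'sonnet · medium']
```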

The next cell adds the remaining levers from prior sections – prompt caching, input token management, agent-loop efficiency, and output token management – to the frontier configuration and reruns the eval. The advisor and subagent-routing rows from §Model selection are carried over as measured, without a rerun. A true multivariate sweep would test every combination of levers in case two particular levers compound one another, but for simplicity we'll evaluate each lever in isolation.

# Each lever on top of model and effort
code_exec = {"type": "code_execution_20260120", "name": "code_execution"}
deferred = [tool_search] + [  # defer over TOOLS only, so the manual stays put
    ({**t, "defer_loading": True} if t["name"] not in always_on else t) for t in TOOLS
]
# The tool-clearing trigger (100K default) sits far above this loop's ~15K peak
# clear_thinking keeps all prior thinking by default on this model, so neither edit changes a request
CE_EDITS = [{"type": "clear_thinking_20251015"}, {"type": "clear_tool_uses_20250919"}]


def adjudicate_cm(claim, betas, edits):
    """Frontier config plus context_management edits; mirrors adjudicate()'s loop"""
    system = f"[trial {getattr(run_eval, 'nonce', 0)}]\n\n{SYSTEM_PROMPT}"
    messages = [{"role": "user", "content": f"Adjudicate claim {claim['id']}: {claim['summary']}"}]
    cost, verdict, turns = 0.0, None, 0
    for turns in range(1, 7):  # noqa: B007
        r = client.beta.messages.create(
            model=SONNET,
            max_tokens=4096,
            system=system,
            tools=TOOLS,
            messages=messages,
            cache_control={"type": "ephemeral"},
            thinking={"type": "adaptive"},
            output_config={"effort": "medium"},
            betas=betas,
            context_management={"edits": edits},
        )
        cost += usage_cost(r.usage, SONNET)
        messages.append({"role": "assistant", "content": r.content})
        calls = [b for b in r.content if b.type == "tool_use"]
        for tu in calls:
            if tu.name in TERMINAL:
                verdict = TERMINAL[tu.name]
        if verdict or not calls:
            break
        messages.append(
            {
                "role": "user",
                "content": [
                    {
                        "type": "tool_result",
                        "tool_use_id": tu.id,
                        "content": execute_tool(tu.name, tu.input),
                    }
                    for tu in calls
                ],
            }
        )
    return verdict or "NONE", cost, turns


# Frontier row carried over from the ladder; each lever below is added to that config
LEVERS = [("sonnet · medium · cached", from_ladder("sonnet · effort=medium"))]
trial_header()
for k, t in enumerate(LEVERS[0][1], 1):
    trial_row(LEVERS[0][0], k, t, note="carried over")

for label, fn in [
    (
        "  + explicit system breakpoint",
        lambda c: adjudicate(c, model=SONNET, effort="medium", cache=True, cache_system=True),
    ),
    (
        "  + manual → read_manual tool",
        lambda c: adjudicate(
            c,
            model=SONNET,
            effort="medium",
            cache=True,
            system_prompt=SYSTEM_LEAN,
            tools=TOOLS + [read_manual],
        ),
    ),
    (
        "  + tool search deferral",
        lambda c: adjudicate(c, model=SONNET, effort="medium", cache=True, tools=deferred),
    ),
    (
        "  + code execution tool",
        lambda c: adjudicate(
            c, model=SONNET, effort="medium", cache=True, tools=TOOLS + [code_exec]
        ),
    ),
    (
        "  + context editing",
        lambda c: adjudicate_cm(c, ["context-management-2025-06-27"], CE_EDITS),
    ),
    # Compaction's 50K trigger floor is above this loop's ~15K peak, so the edit arms but never fires
    (
        "  + compaction",
        lambda c: adjudicate_cm(
            c,
            ["context-management-2025-06-27", "compact-2026-01-12"],
            [{"type": "compact_20260112"}],
        ),
    ),
]:
    trials = []
    for trial in (1, 2):
        run_eval(fn, label, quiet=True, trial=trial)
        trials.append(dict(run_eval.last))
    LEVERS.append((label, trials))

# Advisor and subagent-routing trials carried over from §Model selection
assert ADVISOR_SONNET and ADVISOR_HAIKU and DECOMPOSED, "run the advisor and routing cells first"
for label, trials in [
    ("sonnet · low + opus advisor", ADVISOR_SONNET),
    ("haiku + opus advisor", ADVISOR_HAIKU),
    ("haiku subagents + sonnet decide", DECOMPOSED),
]:
    for k, t in enumerate(trials, 1):
        trial_row(label, k, t, note="carried over")
    LEVERS.append((label, trials))

config                             trial   pass/n  requests   $ / task  $ / 10k tasks   misses
sonnet · medium · cached               1    10/10        32    $0.0500           $500   —   (carried over)
sonnet · medium · cached               2    10/10        33    $0.0494           $494   —   (carried over)
  + explicit system breakpoint         1    10/10        33    $0.0223           $223   —
  + explicit system breakpoint         2    10/10        33    $0.0228           $228   —
  + manual → read_manual tool          1     9/10        39    $0.0207           $207   CLM-009
  + manual → read_manual tool          2     9/10        37    $0.0210           $210   CLM-006
  + tool search deferral               1     8/10        30    $0.0543           $543   CLM-009, CLM-010
  + tool search deferral               2     9/10        30    $0.0537           $537   CLM-007
  + code execution tool                1    10/10        32    $0.0589           $589   —
  + code execution tool                2    10/10        33    $0.0581           $581   —
  + context editing                    1    10/10        33    $0.0500           $500   —
  + context editing                    2    10/10        33    $0.0497           $497   —
  + compaction                         1    10/10        33    $0.0505           $505   —
  + compaction                         2     9/10        32    $0.0502           $502   CLM-010
sonnet · low + opus advisor            1     8/10        34    $0.0754           $754   CLM-007, CLM-010   (carried over)
sonnet · low + opus advisor            2     8/10        31    $0.0498           $498   CLM-009, CLM-010   (carried over)
haiku + opus advisor                   1     9/10        32    $0.1266         $1,266   CLM-008   (carried over)
haiku + opus advisor                   2     7/10        34    $0.0952           $952   CLM-004, CLM-007, CLM-010   (carried over)
haiku subagents + sonnet decide        1     9/10       120    $0.0188           $188   CLM-003   (carried over)
haiku subagents + sonnet decide        2     9/10       120    $0.0187           $187   CLM-003   (carried over)
results_table(LEVERS, ref="frontier")
pareto_plot(SWEEP, LEVERS[1:], title="Cost vs. quality with the remaining levers added")

[Figure: Cost vs. quality with the remaining levers added]

Adding an explicit system breakpoint cuts cost per task by a little more than half on the run shown above, from about $0.050 to about $0.023, with pass rate unchanged at 10/10. Auto caching only amortizes the prefix within one conversation, so every new claim was rewriting the manual to the cache on its first turn. One breakpoint on the system block lets each later claim read the cached manual instead.
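
The saving comes from trading cache writes for cache reads, which a back-of-the-envelope model can show. This is a minimal sketch, not the notebook's usage_cost helper: prefix_cost is a hypothetical name, the 10,000-token prefix and three turns per claim are illustrative, and it assumes 5-minute cache pricing of 1.25x base input for a write and 0.1x for a read, with claims arriving one after another before the cache expires.

```python
def prefix_cost(conversations, turns, prefix_tokens, shared, write_mult=1.25, read_mult=0.1):
    """Hypothetical helper: cost of the static prefix in base-price input-token equivalents."""
    requests = conversations * turns
    # Shared breakpoint: one write in total. Auto caching only: one write per conversation.
    writes = 1 if shared else conversations
    reads = requests - writes
    return prefix_tokens * (writes * write_mult + reads * read_mult)


# Assumed workload: 10 claims, 3 turns each, 10,000-token prefix
auto_only = prefix_cost(10, 3, 10_000, shared=False)
with_breakpoint = prefix_cost(10, 3, 10_000, shared=True)
print(f"{auto_only:,.0f} vs {with_breakpoint:,.0f}")  # 145,000 vs 41,500
```

The prefix alone drops by roughly 70% under these assumptions. The end-to-end saving is smaller because tool results, thinking, and output tokens are billed the same either way.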

So among these levers, only the explicit breakpoint moves the frontier at our 10/10 bar. This is why each lever needs multiple trials against the eval – cost levers that seem promising in theory can have negative downstream effects in practice:

  • Tool wrapping – matches the breakpoint on cost but gives back accuracy. Through a tool the model only sees the sections it thinks to fetch, so on borderline escalation cases it can decide from a partial reading or run out of turns paging through the manual.
  • Tool search – pays off when tool schemas run to tens of thousands of tokens. Ours total a few hundred, so there's nothing to defer and the search step just adds tokens.
  • Code execution – there's no numeric work in the loop for the code execution tool to take over. It only adds tokens to every request.
  • Context editing and compaction – most effective in conversations that outgrow the window, and our longest eval task is six turns of small JSON results. Neither the tool-clearing nor the compaction trigger is reached at this size, and a six-turn loop carries too little prior thinking for thinking clearing to matter, so both rows land on top of the frontier configuration.
  • Advisor tool – advisor rows recover some of the cheaper drivers' misses. But without a cheap signal to gate the consult on, the driver has to recognize the hard cases itself.
  • Subagent routing – the cheapest row in the table, but one claim short of the bar because compressing the manual into a ruleset makes edge-case judgments difficult.
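
One way to read the lever table mechanically is to discard any configuration that misses the bar in any trial, then take the cheapest survivor. The sketch below does that with five configurations copied from the output above. cheapest_at_bar is a hypothetical helper, and gating on the worst trial rather than the mean is an assumption about how strict the bar should be.

```python
from statistics import mean

# (claims passed out of 10, $ / task) per trial, copied from the lever table
TRIALS = {
    "sonnet · medium · cached": [(10, 0.0500), (10, 0.0494)],
    "+ explicit system breakpoint": [(10, 0.0223), (10, 0.0228)],
    "+ manual → read_manual tool": [(9, 0.0207), (9, 0.0210)],
    "+ compaction": [(10, 0.0505), (9, 0.0502)],
    "haiku subagents + sonnet decide": [(9, 0.0188), (9, 0.0187)],
}


def cheapest_at_bar(results, bar):
    """Hypothetical helper: lowest mean cost among configs that clear the bar in every trial."""
    qualified = {
        label: mean(cost for _, cost in trials)
        for label, trials in results.items()
        if min(passed for passed, _ in trials) >= bar  # assumption: gate on the worst trial
    }
    return min(qualified, key=qualified.get) if qualified else None


print(cheapest_at_bar(TRIALS, bar=10))  # + explicit system breakpoint
print(cheapest_at_bar(TRIALS, bar=9))  # haiku subagents + sonnet decide
```

Relaxing the bar by a single claim changes the winner, so the bar is worth fixing before looking at costs.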

The one additional lever not mentioned above is batch processing. Our agent thus far has run in a synchronous loop, where each turn depends on the last tool result. But the Batch API requires independent, single-shot requests, which we can accommodate by changing the shape of our task. The cell below pre-fetches every record the loop could have asked for and inlines them into one request per claim, with the same explicit breakpoint on the shared system prompt. The standard-investigation records go first and the procedure from the system prompt is restated as a reading order, since there are no retrieval tools left to sequence it. It then submits the ten requests as a batch with only the terminal tools attached.

STANDARD = ["get_claim", "get_policy", "get_customer_history", "check_fraud_signals"]
SUPPLEMENTARY = ["lookup_repair_estimate", "calculate_payout", "get_damage_photos"]


def casefile(c):
    """Every record the loop could have fetched, inlined so the request is batchable.
    Standard-investigation records lead, in the order the system prompt names them"""

    def fetch(names):
        return "\n".join(f"{n}: {execute_tool(n, {'claim_id': c['id']})}" for n in names)

    return (
        f"Adjudicate claim {c['id']}: {c['summary']}\n\n"
        f"Case file, standard investigation (pre-fetched):\n{fetch(STANDARD)}\n\n"
        f"Supplementary records:\n{fetch(SUPPLEMENTARY)}\n\n"
        "The case file above is complete and there is no way to request more records. "
        "Review the claim record, the policy, the claim history, and the fraud-indicator "
        "score in that order, as the standard investigation requires, then decide per the "
        "manual by calling exactly one terminal tool."
    )


def run_batch():
    """One eval pass as a single batch; fresh nonce so each trial starts cold"""
    nonce = time.time_ns()
    batch = client.messages.batches.create(
        requests=[
            {
                "custom_id": c["id"],
                "params": {
                    "model": SONNET,
                    # one request carries the whole loop's thinking
                    "max_tokens": 16_000,
                    "thinking": {"type": "adaptive"},
                    "output_config": {"effort": "medium"},
                    # Same explicit breakpoint as the compounded config; batch cache hits are best-effort
                    "system": [
                        {
                            "type": "text",
                            "text": f"[trial {nonce}]\n\n{SYSTEM_PROMPT}",
                            "cache_control": {"type": "ephemeral"},
                        }
                    ],
                    # no tool_choice: forcing a call suppresses the thinking pass
                    "tools": terminal_tools,
                    "messages": [{"role": "user", "content": casefile(c)}],
                },
            }
            for c in EVAL_CLAIMS
        ]
    )
    while client.messages.batches.retrieve(batch.id).processing_status != "ended":
        time.sleep(10)

    cost, misses = 0.0, []
    for res in client.messages.batches.results(batch.id):
        expected = next(c["expected"] for c in EVAL_CLAIMS if c["id"] == res.custom_id)
        if res.result.type != "succeeded":
            misses.append(res.custom_id)
            continue
        r = res.result.message
        cost += usage_cost(r.usage, SONNET, batch=True)
        verdict = next(
            (TERMINAL[b.name] for b in r.content if b.type == "tool_use" and b.name in TERMINAL),
            "NONE",
        )
        if verdict != expected:
            misses.append(res.custom_id)
    return {
        "correct": len(EVAL_CLAIMS) - len(misses),
        "n": len(EVAL_CLAIMS),
        "per_task": cost / len(EVAL_CLAIMS),
        "turns": len(EVAL_CLAIMS),
        "misses": sorted(misses),
    }


# Batch the eval by removing the retrieval loop
BATCH = []
trial_header()
for trial in (1, 2):
    BATCH.append(run_batch())
    trial_row("sonnet · medium · batch (one-shot)", trial, BATCH[-1])

config                             trial   pass/n  requests   $ / task  $ / 10k tasks   misses
sonnet · medium · batch (one-shot)     1     9/10        10    $0.0060            $60   CLM-009
sonnet · medium · batch (one-shot)     2     9/10        10    $0.0194           $194   CLM-009

pareto_plot(
    SWEEP,
    LEVERS[1:] + [("sonnet · medium · batch (one-shot)", BATCH)],
    title="Cost vs. quality with batch added",
)

[Figure: Cost vs. quality with batch added]

Restructured this way, batched claims average about $0.013 per task across the two trials, roughly half of the interactive frontier's $0.023. The wide spread between trials ($0.0060 vs. $0.0194) comes from caching: cache hits inside a batch are best effort because the requests run concurrently, so in one trial the later requests read the shared prefix and in the other most of them rewrote it. The batched run also gives back a claim in both trials – CLM-009, whose fraud record reads clean at first glance but carries a note that the score needs recomputing. So batching is an architecture decision more than a parameter. It fits when no one is waiting on the response and the loop's inputs can be fetched up front. A synchronous chat experience cannot absorb the 24-hour window, and a task whose next fetch depends on the previous result cannot be flattened into one shot.
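
A rough way to check whether a loop can be flattened is to list the arguments each retrieval tool needs and look for any that are unknown before the first turn. In the sketch below, blocking_fetches is a hypothetical helper and get_prior_claim with its prior_claim_id argument is a made-up tool added only to show a dependent fetch. The other tools are keyed by claim_id, as in casefile.

```python
def blocking_fetches(tool_args, known_up_front):
    """Hypothetical helper: tools that need an argument not available before turn one."""
    known = set(known_up_front)
    return sorted(name for name, args in tool_args.items() if not set(args) <= known)


adjuster = {
    name: ["claim_id"]
    for name in ["get_claim", "get_policy", "get_customer_history", "check_fraud_signals"]
}
# Hypothetical tool: its argument would be picked out of an earlier tool result
chained = {**adjuster, "get_prior_claim": ["prior_claim_id"]}

print(blocking_fetches(adjuster, ["claim_id"]))  # []
print(blocking_fetches(chained, ["claim_id"]))  # ['get_prior_claim']
```

A flagged tool may still be pre-fetchable if ordinary code can derive the missing argument. It is a true blocker when the model's judgment is what selects it.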

Since we're looking for a 100% pass rate, our Pareto-optimal config is sonnet · medium with an explicit system breakpoint, a 13x cost reduction from the unoptimized Opus High configuration this notebook started with. As you experiment with architectures and combinations of levers beyond this cookbook, you want to see the Pareto frontier shift left, getting cheaper without dropping accuracy. Before making a production decision, aim for around fifty eval cases and at least five trials per configuration so that run-to-run variance doesn't decide the result.
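
To see why sample size matters, ask how high the true miss rate could be given a perfect score. The sketch below computes the one-sided upper confidence bound for zero observed misses by solving (1 - q)^n = 1 - confidence for q. It assumes every case-trial pair is an independent draw with the same miss rate, and max_miss_rate is a hypothetical helper.

```python
def max_miss_rate(cases, trials, confidence=0.95):
    """Hypothetical helper: upper bound on the miss rate after zero observed misses."""
    n = cases * trials  # assumption: all case-trial pairs are independent draws
    return 1 - (1 - confidence) ** (1 / n)


print(f"{max_miss_rate(10, 2):.1%}")  # 13.9%
print(f"{max_miss_rate(50, 5):.1%}")  # 1.2%
```

The independence assumption is optimistic, since misses tend to repeat on the same hard claims (CLM-003 in both subagent trials, CLM-009 in both batch trials). Extra cases therefore tend to buy more confidence than extra trials on the same cases.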

Takeaways and next steps

There are a few key takeaways that generalize beyond the mock workloads of this cookbook.

Measure cost per completed task. Per-token price is not per-task cost, and a cheaper model that takes more turns or retries can cost more end to end. Roll usage up per task, run each configuration more than once, and read cost and pass rate together.
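
A minimal sketch of that rollup follows. The rollup helper, the task IDs, and the per-request costs are all hypothetical, chosen only to show how a model that is cheaper per request and per attempted task can still cost more per completed task.

```python
from collections import defaultdict


def rollup(requests, passed):
    """Hypothetical helper: requests is a list of (task_id, cost); passed is a set of task IDs."""
    per_task = defaultdict(float)
    for task_id, cost in requests:
        per_task[task_id] += cost
    total = sum(per_task.values())
    completed = len(passed & set(per_task))
    return {
        "per_task": total / len(per_task),
        "pass_rate": completed / len(per_task),
        # Spend on failed tasks is charged to the tasks that succeeded
        "per_completed": total / completed if completed else float("inf"),
    }


# Illustrative costs, not measurements
strong = rollup([("A", 0.010)] * 3 + [("B", 0.010)] * 3, passed={"A", "B"})
cheap = rollup([("A", 0.004)] * 6 + [("B", 0.004)] * 6, passed={"A"})
print(f"{strong['per_task']:.3f} {strong['per_completed']:.3f}")  # 0.030 0.030
print(f"{cheap['per_task']:.3f} {cheap['per_completed']:.3f}")  # 0.024 0.048
```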

Establish the quality bar first. Decide the pass rate you need from baseline runs, then treat it as the constraint and cost as the thing you minimize. Without an eval you cannot tell savings from regressions.

Avoid compromising your intelligence ceiling. Caching changes what you pay for tokens you were already sending, so it goes first and stays on. Input, loop, and output management change what the model sees or keeps, so they cost quality only when overshot. Effort and model change what the model can do, so they go last.

Changing your agent architecture is itself a lever. The largest savings here came from restructuring the loop into a batchable single request, and decomposing it across subagents came within one claim of the bar at the lowest cost of anything we tried, undone by a single exception the condensed rules left out. Both changed how the model reasons about a claim, for better or worse.

Not every lever is a fit. Most of the levers we tried did not earn a place for the adjuster because it has a dozen small tools, six-turn loops, and no numeric work, and the two that came closest on cost each gave back a claim. Before picking levers, work out where a task's tokens actually go so you're not optimizing blindly.
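
One way to start is to weight the four token counts in each response's usage object by their relative price and see which bucket dominates. In this sketch the field names match the Messages API usage object, while spend_shares is a hypothetical helper, the sample usage numbers are made up, and the weights (1.25x cache write, 0.1x cache read, 5x output, relative to base input) are assumptions to check against current pricing for your model.

```python
from types import SimpleNamespace

# Assumed price multipliers relative to base input tokens
WEIGHTS = {
    "input_tokens": 1.0,
    "cache_creation_input_tokens": 1.25,
    "cache_read_input_tokens": 0.1,
    "output_tokens": 5.0,
}


def spend_shares(usages):
    """Hypothetical helper: fraction of a task's spend in each usage bucket."""
    spend = {
        field: weight * sum(getattr(u, field, 0) or 0 for u in usages)  # missing or None counts as 0
        for field, weight in WEIGHTS.items()
    }
    total = sum(spend.values())
    return {field: value / total for field, value in spend.items()}


# Made-up two-turn task standing in for the r.usage values collected in a loop
task = [
    SimpleNamespace(input_tokens=200, cache_creation_input_tokens=10_000,
                    cache_read_input_tokens=0, output_tokens=400),
    SimpleNamespace(input_tokens=300, cache_creation_input_tokens=600,
                    cache_read_input_tokens=10_000, output_tokens=500),
]
shares = spend_shares(task)
print(max(shares, key=shares.get))  # cache_creation_input_tokens
```

A profile dominated by cache writes points toward sharing the prefix across conversations, while one dominated by output points toward output constraints or lower effort.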

Use the table below to map your workload's shape to the levers that may help reduce cost. An easier starting point is the /claude-api skill in Claude Code, which carries current Claude API documentation and can wire the right levers into your code. Run /claude-api cost-optimize to have it profile where your spend goes and propose these levers one change at a time.

| Where the cost is | Reach for | Skip it or watch out when |
| --- | --- | --- |
| Same system prompt and tools re-billed on every call | Prompt caching with auto first, then an explicit breakpoint on the static prefix when many independent conversations share it or prefix layers change at different rates, and 1-hour TTL if calls are more than five minutes apart | Anything dynamic sits above the breakpoint – move that content into the newest user turn |
| Large reference document in every prompt | Move it behind a tool or skill | Each call needs most of the document rather than a section, or the eval shows misses on cases that hinge on rules the model has to go looking for |
| Many or heavy tool schemas | Tool search with defer_loading | Under roughly 10K schema tokens, where the search step is overhead |
| Images, PDFs, or large files in context | Downscale images to what the task needs, and use the Files API plus code execution for tables and PDFs | There is nothing to extract or compute so the sandbox only adds tokens |
| Unbounded user-supplied input | Token counting as an ingestion gate | |
| Bulky results piling up across a long loop | Context editing or compaction server-side, or a client-side prune at natural boundaries on models that don't run the preserved thinking check | Loops are short or the cleared content is still needed. Every edit breaks the cache from that point, and on models that run the preserved thinking check a client-side edit to earlier turns also invalidates later thinking |
| One self-contained step with bulky intermediates | Subagent, optionally on a cheaper model | The deciding model needs that intermediate context to judge well |
| Long visible responses | Specify the output shape with an example, with max_tokens as a backstop and a stop-sequence sentinel for early exits | |
| Thinking and tool calls dominate, and the eval has headroom | Lower effort first, then drop a model tier and re-sweep effort | Always a direct capability trade, so step down one notch at a time against the eval |
| Mostly routine cases with a few hard ones | Advisor tool on a cheaper driver | There is no cheap signal to gate the consult, leaving the driver to spot hard cases itself |
| No one is waiting on the response | Batch API, flattening a tool loop into one request by pre-fetching its inputs if you have to | A user is waiting, or when flattening changes how the model reasons |
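
The caching caveat in the first row can be checked without calling the API: the content up to the breakpoint has to stay identical between requests. The sketch below keeps a per-request date out of the system block and in the user turn. build_params is a hypothetical helper, and the model string, manual text, and dates are placeholders.

```python
import json


def build_params(model, manual, question, today, ttl="5m"):
    """Hypothetical helper: static prefix carries the breakpoint, dynamic content goes last."""
    return {
        "model": model,
        "max_tokens": 4096,
        "system": [
            {
                "type": "text",
                "text": manual,  # nothing per-request is interpolated here
                "cache_control": {"type": "ephemeral", "ttl": ttl},
            }
        ],
        "messages": [{"role": "user", "content": f"Today is {today}.\n\n{question}"}],
    }


# Placeholder values; "1h" suits calls spaced more than five minutes apart
first = build_params("your-model-id", "MANUAL TEXT", "Adjudicate CLM-001", "day 1", ttl="1h")
second = build_params("your-model-id", "MANUAL TEXT", "Adjudicate CLM-002", "day 2", ttl="1h")
same_prefix = json.dumps(first["system"]) == json.dumps(second["system"])
print(same_prefix)  # True
```

If you send tools, include them in the same comparison, since tool definitions come before the system block in the cached prefix.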

What this cookbook didn't cover

Non-API surfaces. This cookbook only addresses cost optimization levers on the Claude API. It doesn't cover framework or product abstractions like the Agent SDK, Claude Code, or Managed Agents, which wrap the API and several of these levers for you.

Building evals. Optimizing cost on your own workloads requires a robust eval suite to avoid severe quality regressions. If you need assistance building evals, start with Demystifying evals for AI agents and the webinar Evals for AI agents: how product builders get the most out of every new model.

Latency optimization. Several of the techniques above trade added latency for lower cost, most obviously the Batch API, tool_search deferral, and code execution round-trips. Tuning for latency involves a different set of tradeoffs and we plan to cover it in a follow-up cookbook.

Commercial pricing. Pricing that isn't set by a request parameter, like committed-use discounts and workspace spend limits, is also out of scope. If your steady-state spend is material, talk to your Anthropic account team.

Conclusion

Cost optimization is iterative. The frontier you land on today shifts as your workload changes, as new models ship, and as your eval set grows to cover the edge cases production sends you. Keep the eval and dollars-per-task logging in your loop, rerun the sweep when something moves, and treat this cookbook as a reference for levers that may become worthwhile later.