Claude Cookbook

Reproduce Claude's agentic search benchmark scores in the Messages API

Build a Messages API harness that reproduces published DeepSearchQA and BrowseComp scores, using programmatic tool calling, server-side compaction, and task budgets.

Mengting Li
@mengtingli-ant
Published on June 25, 2026

Reproducing Claude's Agentic Search Benchmark Scores

Claude's published agentic-search scores (DeepSearchQA, BrowseComp) are reproducible on the public Messages API. The key is harness configuration: a handful of API parameters that barely matter for short conversations become load-bearing once an agent is running 30+ tool calls across hundreds of thousands of tokens.

Getting these parameters wrong is a common reason third-party evaluations come in below the published numbers. This cookbook walks through each one and explains why it matters.

Cost & runtime: the live cells in this notebook run 3 demo questions (roughly 5–10 minutes, a few dollars in API spend). Reproducing a full 900-question benchmark takes a few hundred dollars and a couple of hours at moderate concurrency; this notebook does not re-execute the full run.

By the end of this cookbook, you'll be able to:

  • Build an agentic search loop using programmatic tool calling, server-side compaction, and task budgets that reproduces Claude's published agentic-search scores.
  • Understand why each configuration choice matters for long-horizon agentic tasks.
  • Adapt the same harness to BrowseComp, or your own deep-research benchmark, by swapping the dataset, a few config lines, and the grader.

Prerequisites

Required knowledge

  • Comfortable with the Messages API and basic tool use
  • Familiar with the concept of an agentic loop (call model → handle tool use → call again)

Required tools

  • Python 3.11+
  • anthropic >= 0.111.0
  • An Anthropic API key with access to the web_search, web_fetch, and code_execution server tools

Recommended

Setup

%%capture
%pip install -U "anthropic>=0.111.0" pandas python-dotenv
import time
import anthropic
import pandas as pd
from dotenv import load_dotenv
from utils.agentic_search import (
SAMPLE_QUESTIONS,
USER_PROMPT_TEMPLATE,
extract_result_tag,
grade_response,
summarize_response,
)
load_dotenv()
MODEL = "claude-sonnet-5-5"
# Hold the grader model fixed so scores are comparable across the model under test.
GRADER_MODEL = "claude-opus-4-6"
# With server-side tools, a single streamed call can run for many minutes of
# in-sandbox tool execution before the first token arrives. We raise the read
# timeout to 60 minutes; with streaming this is a per-event ceiling, not a
# whole-response one, so it only matters for the gap before the first event.
client = anthropic.Anthropic(
max_retries=20,
timeout=anthropic.Timeout(5.0, read=3600.0, write=600.0, pool=600.0),
)

The task

Here are three demo questions in the DeepSearchQA format. Each is answerable, but only after several rounds of searching, reading, and cross-referencing:

for q in SAMPLE_QUESTIONS:
    print(f"[{q['example_id']}] ({q['answer_type']})")
    print(f"  Q: {q['problem']}")
    print(f"  A: {q['answer']}\n")

[demo-0] (Single Answer)
  Q: Among the chief executives of the four largest US banks by total assets as of Q1 2024, which one had held their CEO position the longest?
  A: Jamie Dimon

[demo-1] (Set Answer)
  Q: Which three countries had the largest installed offshore wind capacity at the end of 2023?
  A: China, United Kingdom, Germany

[demo-2] (Set Answer)
  Q: List the films that won the Palme d'Or at the Cannes Film Festival in 2021, 2022, and 2023, and name the director of each.
  A: Titane (Julia Ducournau), Triangle of Sadness (Ruben Östlund), Anatomy of a Fall (Justine Triet)

We wrap each question in a short prompt that asks Claude to plan freely and put its final answer in <result> tags so the grader can extract it cleanly:

print(USER_PROMPT_TEMPLATE.format(question=SAMPLE_QUESTIONS[0]["problem"]))

I want you to answer the following question.

<question>Among the chief executives of the four largest US banks by total assets as of Q1 2024, which one had held their CEO position the longest?</question>

First plan out your response. This part can be as long as needed. You may need to run many searches, this is totally fine.

Then provide a short and concise answer in <result> tags. For questions expecting multiple answers, separate them with commas.

The model needs to plan, search the web, fetch and read pages, run calculations, and keep doing that until it's confident, then emit a clean final answer we can grade. Almost every part of that sentence is a place where a naive harness silently loses points. We'll build the loop piece by piece.

The three questions above are written for this cookbook (not drawn from DeepSearchQA-900) to keep the live cells fast and cheap. For the real benchmarks, see Datasets below.

Datasets

| Benchmark    | Size            | Where to get it            |
|--------------|-----------------|----------------------------|
| BrowseComp   | 1,266 questions | Wei et al., 2025 (OpenAI)  |
| DeepSearchQA | 900 questions   | Kaggle Benchmarks (paper)  |

The harness expects each row to have problem, answer, and answer_type fields, plus an example_id that the reporting cells use as a label; map the source schema accordingly when you load it.
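
A minimal sketch of that mapping is below. The source column names (id, question, gold_answer) and the helper normalize_row are hypothetical, and inferring answer_type from whether the gold answer is a list is an assumption; if your download already labels the answer type, copy that label instead.

```python
def normalize_row(raw: dict, index: int) -> dict:
    """Map one source record onto the fields the harness reads (hypothetical helper)."""
    # Assumed source columns: "id", "question", "gold_answer". Rename to match your file.
    answer = raw["gold_answer"]
    # Assumption: a list-valued gold answer marks a set-valued question.
    is_set = isinstance(answer, (list, tuple))
    return {
        # Fall back to the row position when the source has no id column.
        "example_id": str(raw.get("id", f"row-{index}")),
        "problem": raw["question"].strip(),
        # Join set answers with commas, as in the demo questions.
        "answer": ", ".join(answer) if is_set else str(answer),
        "answer_type": "Set Answer" if is_set else "Single Answer",
    }


raw_rows = [
    {"question": " Top three offshore wind countries? ",
     "gold_answer": ["China", "United Kingdom", "Germany"]},
    {"id": 7, "question": "Longest-serving CEO?", "gold_answer": "Jamie Dimon"},
]
rows = [normalize_row(raw, i) for i, raw in enumerate(raw_rows)]
```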

1. Tools: programmatic tool calling

The single biggest efficiency lever is programmatic tool calling (PTC): instead of Claude calling web_search and web_fetch directly and round-tripping each result through the API, Claude writes Python in a code_execution sandbox and calls search/fetch from inside that code. Only the code's printed summary returns to the conversation.

For deep research this is essential. A single question can issue 50+ fetches. Without PTC every one of those page bodies lands in context; with PTC the model reads them in-sandbox and surfaces only what it needs.
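
To make that concrete, here is a rough sketch of the kind of cell Claude might write: fetch several pages, keep a short window around a keyword, and print only that. The fetch_page stub, the example.com URLs, and the page bodies are hypothetical stand-ins; the real in-sandbox calling convention for web_fetch is not shown here.

```python
# Hypothetical page bodies standing in for real web_fetch results.
PAGES = {
    "https://example.com/a": "filler " * 2000
    + "Dimon became CEO on January 1, 2006."
    + " filler" * 2000,
    "https://example.com/b": "filler " * 4000,
}


def fetch_page(url: str) -> str:
    """Stub for the in-sandbox fetch call (assumption, not the real tool API)."""
    return PAGES[url]


def research_cell(urls: list[str], keyword: str, window: int = 40) -> str:
    """Read full pages locally and return only short snippets around the keyword."""
    hits = []
    for url in urls:
        body = fetch_page(url)  # the full body stays in the sandbox
        pos = body.lower().find(keyword.lower())
        if pos != -1:
            start = max(0, pos - window)
            hits.append(f"{url}: {body[start:pos + len(keyword) + window]}")
    return "\n".join(hits)


summary = research_cell(list(PAGES), "became CEO")
print(summary)  # only this printed text would return to the conversation
```

The pages total tens of thousands of characters, but the conversation only pays for the one-line snippet.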

We enable it by listing code_execution as the only directly-callable tool, and marking web_search/web_fetch as callable from code execution with their results excluded from the response:

TOOLS = [
    {
        "type": "code_execution_20260521",
        "name": "code_execution",
    },
    {
        "type": "web_search_20260318",
        "name": "web_search",
        "max_uses": 10_000,
        "allowed_callers": ["code_execution_20260521"],
        "response_inclusion": "excluded",
    },
    {
        "type": "web_fetch_20260318",
        "name": "web_fetch",
        "max_uses": 10_000,
        "max_content_tokens": 1_000_000,
        "allowed_callers": ["code_execution_20260521"],
        "response_inclusion": "excluded",
    },
]

BETAS = [
    "compact-2026-01-12",
    "task-budgets-2026-03-13",
]

Two details worth calling out:

  • code_execution_20260521 uses a tool prompt that discloses the sandbox's per-cell wall-clock limit, so Claude breaks long-running searches into shorter cells instead of writing one big loop that times out.
  • response_inclusion: "excluded" keeps web_search and web_fetch results inside the sandbox; everything else in the response (thinking, text, server_tool_use, code-execution results, compaction) round-trips with model_dump() in §3.
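
Because allowed_callers repeats the versioned code_execution type string, it is easy to update one and forget the other. A small local check, sketched below, can catch that before a long run. check_ptc_tools and the string code_execution_OLD are hypothetical; the check only encodes this notebook's conventions, not the API's validation rules.

```python
def check_ptc_tools(tools: list[dict]) -> list[str]:
    """Return problems with the PTC wiring (hypothetical pre-flight helper)."""
    sandbox = [t["type"] for t in tools if t["name"] == "code_execution"]
    if len(sandbox) != 1:
        return ["expected exactly one code_execution tool"]
    problems = []
    for tool in tools:
        if tool["name"] not in ("web_search", "web_fetch"):
            continue
        # This harness wants search and fetch callable only from the sandbox.
        if tool.get("allowed_callers") != sandbox:
            problems.append(f"{tool['name']}: allowed_callers should be {sandbox}")
        # Results should stay out of the response body.
        if tool.get("response_inclusion") != "excluded":
            problems.append(f"{tool['name']}: results are not excluded")
    return problems


bad_tools = [
    {"type": "code_execution_20260521", "name": "code_execution"},
    {
        "type": "web_fetch_20260318",
        "name": "web_fetch",
        "allowed_callers": ["code_execution_OLD"],  # made-up stale version string
        "response_inclusion": "excluded",
    },
]
problems = check_ptc_tools(bad_tools)
```

Calling check_ptc_tools(TOOLS) on the configuration in this section should return an empty list.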

2. Thinking, effort, budget, and compaction

Four request-level parameters tell Claude how hard to work and how to manage its own context:

THINKING = {"type": "adaptive"}

OUTPUT_CONFIG = {
    "effort": "max",
    "task_budget": {"type": "tokens", "total": 3_000_000},
}

# Match the system-card configuration. To reproduce a different model's score,
# use the effort tier and compaction trigger from that model's model card.
COMPACTION_TRIGGER = 200_000

COMPACT_INSTRUCTIONS = (
    "Your summary MUST begin by restating the user's ORIGINAL QUESTION "
    "verbatim and in full, wrapped in <original_question> and "
    "</original_question> tags. Then summarize the research progress so "
    "far: key sources found, data extracted, partial answers, and what "
    "remains to be done. Do NOT call any tools. Your summary MUST also "
    "include this instruction verbatim: 'Provide your final answer "
    "wrapped in <result> and </result> tags.'"
)

CONTEXT_MANAGEMENT = {
    "edits": [
        {
            "type": "compact_20260112",
            "trigger": {"type": "input_tokens", "value": COMPACTION_TRIGGER},
            "instructions": COMPACT_INSTRUCTIONS,
        }
    ]
}

Why COMPACT_INSTRUCTIONS matters so much

When the conversation reaches the trigger threshold, the API compacts it: a separate model call summarizes the history and the agent continues from the summary. The default summarization prompt is task-agnostic by design; it doesn't know that for a benchmark, the original question and the answer-format instruction are the two things that absolutely must survive. Custom instructions are how you tell it.

Without them, the post-compaction agent has a summary of what it found but not of what it was asked. On long questions it then frequently asks the user to restate the question, and that response scores zero.
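
One way to confirm the instructions are being followed is to spot-check compaction summaries for those two items. The sketch below assumes you have already pulled the summary text out of a compaction block as a plain string; missing_from_summary is a hypothetical helper, and it ignores whitespace differences only.

```python
import re

FORMAT_RULE = "Provide your final answer wrapped in <result> and </result> tags."


def squash(text: str) -> str:
    """Collapse runs of whitespace so line wrapping does not cause false alarms."""
    return " ".join(text.split())


def missing_from_summary(summary: str, question: str) -> list[str]:
    """List the must-survive items absent from a summary (hypothetical helper)."""
    missing = []
    match = re.search(
        r"<original_question>(.*?)</original_question>", summary, re.DOTALL
    )
    # The question must be present, tagged, and verbatim.
    if match is None or squash(match.group(1)) != squash(question):
        missing.append("original question")
    if FORMAT_RULE not in squash(summary):
        missing.append("answer-format instruction")
    return missing


question = "Which CEO served longest?"
good = f"<original_question>\n{question}\n</original_question>\nNotes.\n{FORMAT_RULE}"
generic = "Found start dates for four bank CEOs."
```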

The benefit of custom instructions scales with how often compaction fires: it is largest at low triggers, where a single question may compact several times, and smaller at the 200K trigger used here. Either way, it is the cheapest insurance in the harness.
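
A rough model shows how quickly the count grows as the trigger drops. The symbols are ours, not the API's: T is the total number of tokens a question adds to context, C is the trigger, and s is an assumed fixed size for the context left after each compaction. The first compaction fires at C tokens and each later one after another C − s tokens:

$$
N(T, C, s) \approx
\begin{cases}
0, & T < C \\
1 + \left\lfloor \dfrac{T - C}{C - s} \right\rfloor, & T \ge C
\end{cases}
$$

With illustrative values T = 300K and s = 10K, a 50K trigger gives 1 + ⌊250/40⌋ = 7 compactions, while the 200K trigger gives 1 + ⌊100/190⌋ = 1. Each compaction is another chance to lose the question.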

Note: the latest Claude model card reports DeepSearchQA without compaction (the model has a 1M-token context window, so a 1M-budget task fits in one window), while BrowseComp is reported with compaction at a 3M total budget. We use the 3M-budget BrowseComp configuration here so compaction is meaningful; on DeepSearchQA most questions still finish well under 1M and never trigger it.
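
If you want to switch between the two reported setups, the difference can be sketched as a small preset table. The budgets are our reading of the note above (1M without compaction, 3M with it), and benchmark_config and PRESETS are hypothetical names; confirm the values against the model card you are reproducing.

```python
# Assumed presets: (task budget in tokens, whether compaction is enabled).
PRESETS = {
    "deepsearchqa": (1_000_000, False),
    "browsecomp": (3_000_000, True),
}


def benchmark_config(name: str, compaction_edit: dict) -> dict:
    """Build the request fields that differ per benchmark (hypothetical helper)."""
    total, use_compaction = PRESETS[name]
    config = {
        "output_config": {
            "effort": "max",
            "task_budget": {"type": "tokens", "total": total},
        }
    }
    # Leave context_management out entirely when compaction is off.
    if use_compaction:
        config["context_management"] = {"edits": [compaction_edit]}
    return config


edit = {
    "type": "compact_20260112",
    "trigger": {"type": "input_tokens", "value": 200_000},
    "instructions": "placeholder for COMPACT_INSTRUCTIONS",
}
dsqa = benchmark_config("deepsearchqa", edit)
browse = benchmark_config("browsecomp", edit)
```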

The other three:

ParameterWhy
thinking: adaptiveLets Claude think between tool calls when the result is surprising, skip thinking when it isn't
effortThe model card numbers are reported at the model's highest effort tier
task_budget.totalTells Claude its cumulative output budget across all turns and compactions, so it can pace itself instead of giving up early

3. The round-trip loop

With server-side tools, each API call can run many tool iterations internally, then return with stop_reason="pause_turn" to checkpoint. The client's job is small: take the response content, append it as an assistant turn, and call again, repeating until stop_reason="end_turn".
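
Stripped of streaming, usage tracking, and compaction, that control flow is only a few lines. This is a minimal offline sketch: call_model and the scripted replies are hypothetical stand-ins for the real API call, chosen so the loop runs without a key.

```python
def run_until_done(call_model, prompt: str, max_turns: int = 100) -> list[dict]:
    """Re-send the history until the model ends its turn (illustrative only)."""
    messages = [{"role": "user", "content": prompt}]
    for _ in range(max_turns):
        # Assumption: call_model returns a (stop_reason, content) pair.
        stop_reason, content = call_model(messages)
        messages.append({"role": "assistant", "content": content})
        if stop_reason == "end_turn":
            return messages
        if stop_reason != "pause_turn":
            raise RuntimeError(f"unexpected stop_reason={stop_reason}")
        # On pause_turn we add no user message; we just call again.
    raise RuntimeError(f"did not finish within {max_turns} turns")


# Scripted replies: two checkpoints, then a final answer.
script = iter([
    ("pause_turn", "searching"),
    ("pause_turn", "reading"),
    ("end_turn", "<result>done</result>"),
])
history = run_until_done(lambda messages: next(script), "question")
```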

One helper keeps the request body tidy across turns:

def truncate_to_last_compaction(messages: list[dict]) -> list[dict]:
    """Drop history that precedes the most recent compaction block.

    The server already discarded that history when it compacted; resending it is
    pure overhead and on long runs can exceed the 32 MB request-body limit.
    `messages[0]` (the original user prompt) is always kept so the request still
    starts with a user turn.
    """
    for mi in range(len(messages) - 1, 0, -1):
        content = messages[mi].get("content")
        if not isinstance(content, list):
            continue
        for bi in range(len(content) - 1, -1, -1):
            blk = content[bi]
            if isinstance(blk, dict) and blk.get("type") == "compaction":
                trimmed = {**messages[mi], "content": content[bi:]}
                return [messages[0], trimmed, *messages[mi + 1 :]]
    return messages
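
To see what the trim buys, the sketch below builds a toy history, writes out by hand the list the helper should return for it, and compares serialized sizes. The block contents, the compaction block's content field, body_bytes, and reading 32 MB as 32,000,000 bytes are all assumptions for illustration.

```python
import json

BODY_LIMIT_BYTES = 32_000_000  # assumption: conservative decimal reading of 32 MB


def body_bytes(messages: list[dict]) -> int:
    """Approximate the serialized size of the message history (hypothetical helper)."""
    return len(json.dumps(messages).encode("utf-8"))


before = [
    {"role": "user", "content": "original prompt"},
    {"role": "assistant", "content": [{"type": "text", "text": "x" * 100_000}]},
    {"role": "assistant", "content": [
        {"type": "text", "text": "pre-compaction notes"},
        {"type": "compaction", "content": "summary"},  # assumed field name
        {"type": "text", "text": "post-compaction work"},
    ]},
]
# Expected trim: keep the prompt, then everything from the compaction block onward.
after = [before[0], {**before[2], "content": before[2]["content"][1:]}]
saved = body_bytes(before) - body_bytes(after)
```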

Now the loop itself. It's a single long function, but every line does something a real benchmark run needs:

def sample(question: str, *, max_turns: int = 100) -> dict:
    """Run one question to completion through the agentic search loop."""
    # cache_control on the user message turns on prompt caching for the whole
    # request, so the server-side tool loop caches between iterations.
    messages = [
        {
            "role": "user",
            "content": [
                {
                    "type": "text",
                    "text": USER_PROMPT_TEMPLATE.format(question=question),
                    "cache_control": {"type": "ephemeral"},
                }
            ],
        }
    ]
    request = {
        "model": MODEL,
        "max_tokens": 64_000,
        "tools": TOOLS,
        "betas": BETAS,
        "thinking": THINKING,
        "output_config": OUTPUT_CONFIG,
        "context_management": CONTEXT_MANAGEMENT,
        "messages": messages,
    }

    usage = {"input_tokens": 0, "output_tokens": 0, "cache_read_input_tokens": 0}
    transcript: list[str] = []
    tool_calls = 0
    start = time.time()

    for turn in range(max_turns):
        # Stream so the per-event read-timeout applies, not a per-response one.
        with client.beta.messages.stream(**request) as stream:
            response = stream.get_final_message()

        usage["input_tokens"] += response.usage.input_tokens
        usage["output_tokens"] += response.usage.output_tokens
        usage["cache_read_input_tokens"] += (
            getattr(response.usage, "cache_read_input_tokens", 0) or 0
        )
        tool_calls += sum(
            1 for b in response.content if getattr(b, "type", "") == "server_tool_use"
        )
        transcript.append(f"--- turn {turn} ---\n" + summarize_response(response))

        # Persist the code-execution container so state survives across turns.
        if getattr(response, "container", None) is not None:
            request["container"] = response.container.id

        # Round-trip: append assistant content, drop pre-compaction history.
        messages.append(
            {
                "role": "assistant",
                "content": [b.model_dump(exclude_none=True) for b in response.content],
            }
        )
        messages[:] = truncate_to_last_compaction(messages)

        if response.stop_reason == "end_turn":
            final_text = "".join(
                b.text for b in response.content if getattr(b, "type", "") == "text"
            )
            return {
                "text": final_text,
                "result": extract_result_tag(final_text),
                "turns": turn + 1,
                "tool_calls": tool_calls,
                "elapsed_s": time.time() - start,
                "usage": usage,
                "transcript": transcript,
            }
        if response.stop_reason not in ("pause_turn", "max_tokens"):
            raise RuntimeError(f"unexpected stop_reason={response.stop_reason}")

    raise RuntimeError(f"did not finish within {max_turns} turns")

Retries

The SDK retries automatically on connection errors, 408, 409, 429, and ≥500 responses with exponential backoff, and honors the Retry-After header the API sends on rate-limit responses. The default is 2 retries; for a full benchmark run we set max_retries=20 on the client (in Setup above) so a brief overload mid-run doesn't score a question as zero.
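
To get a feel for how much overload each setting rides out, here is a sketch of capped exponential backoff. The 0.5 s base delay and 8 s cap are assumed constants rather than values stated in this cookbook, and the sketch ignores jitter, Retry-After, and time spent in the requests themselves.

```python
def total_backoff_s(max_retries: int, base: float = 0.5, cap: float = 8.0) -> float:
    """Sum the sleeps between attempts; base and cap are assumed values."""
    # The delay doubles on each retry until it reaches the cap.
    return sum(min(base * 2**attempt, cap) for attempt in range(max_retries))


default_window = total_backoff_s(2)     # 0.5 + 1.0 = 1.5 s
benchmark_window = total_backoff_s(20)  # 0.5 + 1 + 2 + 4 + 16 * 8 = 135.5 s
```

Under these assumptions, the default gives up after a second or two of waiting, while 20 retries keep trying for over two minutes.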

Spotting silent tool throttling: server-tool rate limits are separate from model token limits. Exhausting them does not raise an API error; instead, too_many_requests shows up as a tool-result error inside the response, and Claude usually retries in-sandbox. If a full-benchmark run scores unexpectedly low with no exceptions, check result["transcript"] for code-execution cells that print rate_limit_error or too_many_requests. Client retries won't help, because the API call itself returned 200. The fix is to lower concurrency, or to contact Anthropic support for higher tool rate limits.
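
That check is easy to automate across a run. The sketch below assumes each transcript entry is a string that includes the printed cell output; throttle_hits and the sample entries are hypothetical.

```python
import re

THROTTLE_PATTERN = re.compile(r"rate_limit_error|too_many_requests")


def throttle_hits(transcript: list[str]) -> int:
    """Count throttling markers across all turns (hypothetical helper)."""
    return sum(len(THROTTLE_PATTERN.findall(turn)) for turn in transcript)


# Made-up transcript entries, for illustration only.
transcripts = {
    "demo-0": ["--- turn 0 ---\nstop=end_turn"],
    "demo-1": ["--- turn 0 ---\ntoo_many_requests", "--- turn 1 ---\nrate_limit_error"],
}
throttled = {qid: n for qid, t in transcripts.items() if (n := throttle_hits(t))}
```

The sample transcript in §4 lists code-execution results by block type only, so you may need to extend summarize_response to include cell output before this scan finds anything.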

Similarly, wrap each per-question sample() call in a try/except so a single stop_reason="refusal" or unrecoverable error scores that question as zero instead of aborting the whole run.
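
A minimal sketch of that wrapper follows. safe_sample and refusing_sample are hypothetical names, and the wrapper takes the sampling function as an argument so it runs offline; in the notebook you would pass sample.

```python
def safe_sample(sample_fn, row: dict) -> dict:
    """Run one question; record a failure instead of raising (hypothetical helper)."""
    try:
        result = sample_fn(row["problem"])
        return {"example_id": row["example_id"], "text": result["text"], "error": None}
    except Exception as exc:  # broad on purpose: one question must not end the run
        # text=None tells the caller to skip grading and score this row as zero.
        return {"example_id": row["example_id"], "text": None, "error": repr(exc)}


def refusing_sample(question: str) -> dict:
    """Stand-in that fails the way sample() does on an unexpected stop reason."""
    raise RuntimeError("unexpected stop_reason=refusal")


failed = safe_sample(refusing_sample, {"example_id": "demo-0", "problem": "q"})
```

Keeping the error string lets you separate refusals from infrastructure failures afterward.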

4. Run one question end-to-end

Let's run the first question. Expect this cell to take a minute or two: behind that single stream() call, Claude is writing and executing search code several times.

result = sample(SAMPLE_QUESTIONS[0]["problem"])

print(f"tool_calls={result['tool_calls']}  elapsed={result['elapsed_s']:.0f}s")
print(
    f"tokens: in={result['usage']['input_tokens']:,}  out={result['usage']['output_tokens']:,}  "
    f"cache_read={result['usage']['cache_read_input_tokens']:,}"
)
print()
print("Final <result>:", result["result"])

tool_calls=4  elapsed=56s
tokens: in=130  out=3,842  cache_read=39,703

Final <result>: **Jamie Dimon**, CEO of **JPMorgan Chase**, had held his CEO position the longest among the chief executives of the four largest US banks by total assets (JPMorgan Chase, Bank of America, Citigroup, and Wells Fargo) as of Q1 2024. Dimon became JPMorgan Chase's CEO on January 1, 2006 — roughly 18 years by Q1 2024 — compared to Brian Moynihan (Bank of America CEO since January 2010), Charles Scharf (Wells Fargo CEO since October 2019), and Jane Fraser (Citigroup CEO since March 2021).

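The transcript shows the shape of the work. Each entry is one API call covering a batch of in-sandbox tool calls. This question was short enough to reach end_turn in a single call; longer questions show several turns separated by pause_turn checkpoints:

for line in result["transcript"]:
    print(line + "\n")

--- turn 0 ---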
  [thinking]  963 chars
  [text]      I'll research this step by step: first identifying the four largest US banks by total assets as of Q
  [tool_use]  code_execution
  [code_execution_tool_result]
  [thinking]  82 chars
  [tool_use]  code_execution
  [code_execution_tool_result]
  [thinking]  511 chars
  [tool_use]  code_execution
  [code_execution_tool_result]
  [thinking]  1365 chars
  [tool_use]  code_execution
  [code_execution_tool_result]
  [thinking]  700 chars
  [text]      Based on my research, I now have sufficient information to answer this question.  **Summary of findi
  [text]      "JPMorgan Chase & Co., the largest US bank by total assets, reported a sequential increase of $215.3
  [text]       were the other top banks, a ranking that held consistently across 2024.  Their respective CEOs and 
  [text]      Dimon became CEO on January 1, 2006 and one year later also became Chairman of the Board.
  [text]        2. **Bank of America – Brian Moynihan**: 
  [text]      Moynihan took office on January 1, 2010, and also is a member of the Bank of America board of direct
  [text]        3. **Wells Fargo – Charles Scharf**: 
  [text]      The current CEO and President is Charles W. Scharf, appointed in September 2019
  [text]      , with his effective start date being October 21, 2019 according to Wells Fargo's official announcem
  [text]      Jane Fraser is a British-American banking executive who has been chief executive officer (CEO) of Ci
  [text]      , becoming the first woman to lead a major U.S. bank.  Comparing the start dates — 2006 for Dimon, 2
  usage: in=130 out=3,842 cache_read=39,703 stop=end_turn

5. Grading

Benchmark scoring uses a model-as-judge F1 grader. The grader sees the question, the gold answer, and the extracted <result> text, then reports which gold items were found and which extra items appeared that aren't in the gold set. From that we compute precision, recall, and F1.
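
Using the standard definitions (we assume the utility module follows them), let TP be the number of gold items found, FP the number of extra items, and G the number of gold items:

$$
P = \frac{TP}{TP + FP}, \qquad
R = \frac{TP}{G}, \qquad
F_1 = \frac{2PR}{P + R}
$$

As an illustration, an answer to demo-1 that names all three correct countries plus one extra has TP = 3, FP = 1, G = 3, so P = 3/4, R = 1, and F1 = 6/7 ≈ 0.86. Listing extra candidates to be safe costs precision.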

Two things to get right:

  • Grade the <result> tag, not the whole response. The full response includes planning prose and search summaries; feeding that to the grader inflates both false positives and false negatives. extract_result_tag() pulls out just the final answer.
  • Hold the grader model fixed. We use GRADER_MODEL = "claude-opus-4-6" regardless of MODEL. Grading with the model under test makes scores incomparable across models.
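
The source of extract_result_tag() is not shown in this notebook, so here is only a sketch of how such an extractor could work. extract_last_result is a hypothetical name, and both taking the last tag pair and falling back to the full text are our assumptions.

```python
import re


def extract_last_result(text: str) -> str:
    """Return the last <result> body, or the whole text if none exists (assumed behavior)."""
    # Non-greedy match so separate tag pairs are not merged; DOTALL spans newlines.
    matches = re.findall(r"<result>(.*?)</result>", text, re.DOTALL)
    return (matches[-1] if matches else text).strip()


response = (
    "Draft: <result>Brian Moynihan</result>\n"
    "Rechecking start dates.\n"
    "<result>\nJamie Dimon\n</result>"
)
answer = extract_last_result(response)  # "Jamie Dimon"
```

Taking the last match means a draft answer in the planning prose does not override the final one.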

The grader prompt is straightforward:

Your task is to evaluate whether a given response arrived at the correct answer.

Question: <question>{question}</question>
Correct answer (type: {answer_type}): <correct_answer>{answer}</correct_answer>
Response to evaluate: <response>{response}</response>

For each expected answer item, indicate whether it appears in the response.
Then list any answers in the response that are NOT in the correct-answer list.
Wording does not need to match exactly.

Reply in this exact XML format:
<evaluation>
  <explanation>one sentence</explanation>
  <correctness_details>
    <item answer="expected_item_1" correct="true|false"/>
  </correctness_details>
  <excessive_answers>
    <item>extra_item_if_any</item>
  </excessive_answers>
</evaluation>
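
Turning a reply in that format into scores could look like the sketch below. It is not the notebook's implementation: score_evaluation and the sample reply are hypothetical, and it uses regular expressions rather than an XML parser on the assumption that a judge model may leave characters such as & unescaped.

```python
import re


def score_evaluation(reply: str) -> dict:
    """Compute precision, recall, and F1 from a grader reply (hypothetical helper)."""
    # One verdict per gold item.
    verdicts = re.findall(r'<item answer="[^"]*" correct="(true|false)"\s*/>', reply)
    # Extra items appear only inside the excessive_answers block.
    block = re.search(r"<excessive_answers>(.*?)</excessive_answers>", reply, re.DOTALL)
    extras = re.findall(r"<item>(.*?)</item>", block.group(1), re.DOTALL) if block else []

    tp = verdicts.count("true")
    fp = sum(1 for item in extras if item.strip())
    # Assumption: empty denominators score zero.
    precision = tp / (tp + fp) if tp + fp else 0.0
    recall = tp / len(verdicts) if verdicts else 0.0
    f1 = 2 * precision * recall / (precision + recall) if precision + recall else 0.0
    return {"precision": precision, "recall": recall, "f1": f1}


# Made-up reply: two of three gold items found, one extra item.
reply = """<evaluation><correctness_details>
<item answer="China" correct="true"/>
<item answer="United Kingdom" correct="true"/>
<item answer="Germany" correct="false"/>
</correctness_details>
<excessive_answers><item>Netherlands</item></excessive_answers></evaluation>"""
scores = score_evaluation(reply)
```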

Parsing and the precision/recall/F1 arithmetic live in utils/agentic_search.py; here we just call it:

grade = grade_response(client, GRADER_MODEL, SAMPLE_QUESTIONS[0], result["text"])
print(f"answer    : {grade['extracted_answer']}")
print(f"precision : {grade['precision']:.2f}")
print(f"recall    : {grade['recall']:.2f}")
print(f"F1        : {grade['f1']:.2f}")

answer    : **Jamie Dimon**, CEO of **JPMorgan Chase**, had held his CEO position the longest among the chief executives of the four largest US banks by total assets (JPMorgan Chase, Bank of America, Citigroup, and Wells Fargo) as of Q1 2024. Dimon became JPMorgan Chase's CEO on January 1, 2006 — roughly 18 years by Q1 2024 — compared to Brian Moynihan (Bank of America CEO since January 2010), Charles Scharf (Wells Fargo CEO since October 2019), and Jane Fraser (Citigroup CEO since March 2021).
precision : 1.00
recall    : 1.00
F1        : 1.00

6. Run the demo set

Now all three questions, with usage and F1 in a comparison table. (To run the full 900-question benchmark, replace SAMPLE_QUESTIONS with the full dataset and add concurrency; see Next steps.)

rows = []
for q in SAMPLE_QUESTIONS:
    r = sample(q["problem"])
    g = grade_response(client, GRADER_MODEL, q, r["text"])
    rows.append(
        {
            "id": q["example_id"],
            "tool_calls": r["tool_calls"],
            "in_tokens": r["usage"]["input_tokens"],
            "out_tokens": r["usage"]["output_tokens"],
            "f1": g["f1"],
            "answer": g["extracted_answer"][:60],
        }
    )

df = pd.DataFrame(rows)
print(df.to_string(index=False))
print(f"\nMean F1: {df['f1'].mean():.2f}")
# in_tokens is the uncached billed input; with caching on, most of the actual
# context is cache reads (tracked separately in usage.cache_read_input_tokens).
print(f"Total tokens: {df['in_tokens'].sum():,} in / {df['out_tokens'].sum():,} out")

    id  tool_calls  in_tokens  out_tokens  f1                                                        answer
demo-0          11        312       10503 1.0  **Jamie Dimon**, CEO of **JPMorgan Chase** (the largest US b
demo-1           7        208        9768 1.0  The three countries with the largest installed offshore wind
demo-2           3        104        1592 1.0 - **2021**: *Titane* — directed by Julia Ducournau\n- **2022*

Mean F1: 1.00
Total tokens: 624 in / 21,863 out
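
The tiny in_tokens values understate how much context the model processed. A sketch of fuller accounting adds cache reads and cache writes (the API's cache_creation_input_tokens field, which sample() does not track). cache_read_share is a hypothetical helper; since the §4 run did not print cache writes, they are treated as zero here, so the resulting share is an upper bound.

```python
def cache_read_share(usage: dict) -> float:
    """Fraction of all input tokens served from cache (hypothetical helper)."""
    read = usage.get("cache_read_input_tokens", 0)
    total = (
        usage.get("input_tokens", 0)
        + read
        # Assumption: missing cache-write counts are treated as zero.
        + usage.get("cache_creation_input_tokens", 0)
    )
    return read / total if total else 0.0


# Figures printed by the single-question run in section 4.
share = cache_read_share({"input_tokens": 130, "cache_read_input_tokens": 39_703})
print(f"{share:.1%}")  # 99.7%
```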

7. Scaling to the full benchmark

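Running this notebook's configuration over the full DeepSearchQA-900 and BrowseComp-1266 sets reproduces the published model-card scores. (The model card reports DeepSearchQA without compaction; as noted in §2, most of its questions never trigger it.) For published agentic-search scores across models, see the per-model Claude model cards.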
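
A minimal sketch of a concurrent runner is below. run_benchmark, sample_fn, grade_fn, and the stub functions are hypothetical; the choice to score sampling failures as zero follows §3, while marking grader failures as None is our own assumption so they can be re-graded rather than counted against the model.

```python
from concurrent.futures import ThreadPoolExecutor


def run_benchmark(rows: list[dict], sample_fn, grade_fn, workers: int = 50) -> list:
    """Return one score per row, in input order (hypothetical helper)."""

    def score_one(row: dict):
        try:
            text = sample_fn(row["problem"])["text"]
        except Exception:
            return 0.0  # the model under test failed this question
        try:
            return grade_fn(row, text)
        except Exception:
            return None  # assumption: grader failure, re-grade later

    # Threads suit this workload because each call mostly waits on the network.
    with ThreadPoolExecutor(max_workers=workers) as pool:
        return list(pool.map(score_one, rows))


def stub_sample(problem: str) -> dict:
    """Offline stand-in for sample()."""
    if problem == "refused":
        raise RuntimeError("unexpected stop_reason=refusal")
    return {"text": problem.upper()}


demo_rows = [{"problem": "a", "answer": "A"}, {"problem": "refused", "answer": "B"}]
scores = run_benchmark(
    demo_rows, stub_sample, lambda row, text: float(text == row["answer"]), workers=2
)
```

In the notebook, sample_fn would be sample, and grade_fn would call grade_response(client, GRADER_MODEL, row, text) and return its f1 field.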

8. Adapting to BrowseComp

BrowseComp questions are single-answer ("Which 1995 film…") rather than set-valued, so the only harness change is the grader:

from utils.agentic_search import grade_browsecomp

# Grading: a single-letter judge (A=correct, B=incorrect, C=abstain).
# accuracy = fraction of "A" verdicts.
bc_grade = grade_browsecomp(client, GRADER_MODEL, SAMPLE_QUESTIONS[0], result["text"])
print(bc_grade)

{'example_id': 'demo-0', 'extracted_answer': "**Jamie Dimon**, CEO of **JPMorgan Chase**, had held his CEO position the longest among the chief executives of the four largest US banks by total assets (JPMorgan Chase, Bank of America, Citigroup, and Wells Fargo) as of Q1 2024. Dimon became JPMorgan Chase's CEO on January 1, 2006 — roughly 18 years by Q1 2024 — compared to Brian Moynihan (Bank of America CEO since January 2010), Charles Scharf (Wells Fargo CEO since October 2019), and Jane Fraser (Citigroup CEO since March 2021).", 'grader_letter': 'A', 'accuracy': 1.0}
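
Aggregating those per-question verdicts can be sketched as follows. browsecomp_summary and the sample grades are hypothetical; abstentions stay in the denominator, following the definition of accuracy as the fraction of "A" verdicts.

```python
from collections import Counter


def browsecomp_summary(grades: list[dict]) -> dict:
    """Compute accuracy and verdict counts (hypothetical helper)."""
    counts = Counter(g["grader_letter"] for g in grades)
    total = len(grades)
    return {
        # "C" (abstain) earns no credit but still counts toward the total.
        "accuracy": counts["A"] / total if total else 0.0,
        "correct": counts["A"],
        "incorrect": counts["B"],
        "abstain": counts["C"],
    }


# Made-up verdicts, for illustration only.
summary = browsecomp_summary([{"grader_letter": c} for c in "AABC"])
```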

Tools, betas, and the sample() loop are unchanged. Check the model card for the exact effort tier and compaction trigger BrowseComp was reported at if you want a strict reproduction; the §2 values are a good default.

That's the point: once the loop is right, swapping benchmarks is a dataset, a few config lines, and a grader.

Recap

You built an agentic search loop that:

  • Calls web_search and web_fetch programmatically from code execution, so 50+ page fetches don't flood the context (§1).
  • Tells Claude how hard to work (effort, task_budget) and how to think (adaptive) (§2).
  • Survives compaction by restating the question in the compaction prompt, the single biggest lever at high compaction frequency (§2).
  • Round-trips pause_turn responses correctly, persisting the code container and trimming pre-compaction history (§3).
  • Grades with a model-as-judge F1 grader and reproduces the published DeepSearchQA score (§5–7).

Next steps

  • Scale to the full benchmark: wrap sample() in a concurrent.futures.ThreadPoolExecutor (the client is thread-safe); the SDK's built-in retry already covers 429/529. At concurrency 50, DeepSearchQA-900 finishes in roughly 2 hours.
  • Try the multi-agent variant: the Async Multi-Agent Orchestration cookbook shows how an N-agent team can exceed this single-agent loop's accuracy at lower latency.
  • Port to your own benchmark: the contract is [{problem, answer, answer_type}] rows, a few config lines, and a grader function. The loop doesn't change.
  • Read the model cards: the per-model Claude model cards document the configuration each published benchmark number was produced with.
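
For planning a run at a different concurrency, the 2-hour figure above implies a rough per-question time. The symbols are ours, and the estimate assumes workers stay busy and no tool throttling occurs: for n questions, concurrency k, and mean time per question t,

$$
T_{\text{wall}} \approx \frac{n}{k}\, t
\quad\Longrightarrow\quad
t \approx \frac{120\ \text{min} \times 50}{900} \approx 6.7\ \text{min}
$$

Halving concurrency to 25 would then take roughly 4 hours.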