Claude Cookbook

Extended thinking

Use Claude's extended thinking for transparent step-by-step reasoning with budget management.

Alex Albert
@alexalbertt
Published on February 24, 2025

This notebook demonstrates how to use extended thinking on Claude Sonnet 5.5, covering basic requests, streaming, token counting, redacted thinking blocks, and common errors.

Extended thinking gives Claude enhanced reasoning capabilities for complex tasks and provides transparency into its step-by-step thought process before it delivers its final answer. When extended thinking is on, Claude writes its internal reasoning into thinking content blocks, then draws on that reasoning to craft the final response.
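
To make that response shape concrete, here is a minimal offline sketch that separates reasoning from the answer. It assumes blocks are plain dicts with the same field names the SDK objects expose later in this notebook (type, thinking, signature, text); the split_blocks helper and the sample content are hypothetical, not real API output.

```python
def split_blocks(content):
    """Hypothetical helper: separate reasoning text from answer text."""
    thinking = [b["thinking"] for b in content if b["type"] == "thinking"]
    answer = "".join(b["text"] for b in content if b["type"] == "text")
    return thinking, answer


# Hand-written stand-in for response.content (assumption: not real output).
sample_content = [
    {"type": "thinking", "thinking": "17 * 3 is 51, then add 9.", "signature": "placeholder"},
    {"type": "text", "text": "The result is 60."},
]

thinking, answer = split_blocks(sample_content)
print(answer)  # The result is 60.
```

Filtering on the block type, rather than indexing content[0], keeps the code correct no matter how many blocks come back.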

On Claude Sonnet 5.5, thinking is adaptive: you pass thinking={"type": "adaptive"} (this is also the default when thinking is omitted) and the model decides how much to think for each request. You steer how hard it thinks with output_config={"effort": ...} ("low", "medium", "high", "xhigh", or "max"; the default is "high") rather than with a token budget. The older {"type": "enabled", "budget_tokens": N} form is not accepted on this model. For more information on extended thinking, see our documentation.
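
As a small sketch of how these settings fit together, the hypothetical build_request helper below assembles the keyword arguments for a request and rejects an unknown effort level before any network call. The effort names and the "high" default come from the paragraph above; the helper itself and its 16000 max_tokens default are assumptions for illustration.

```python
EFFORT_LEVELS = ("low", "medium", "high", "xhigh", "max")


def build_request(prompt, effort="high", max_tokens=16000):
    """Hypothetical helper: return kwargs for an adaptive-thinking request."""
    if effort not in EFFORT_LEVELS:
        raise ValueError(f"effort must be one of {EFFORT_LEVELS}, got {effort!r}")
    return {
        "model": "claude-sonnet-5-5",
        "max_tokens": max_tokens,  # assumed default; tune for your workload
        "thinking": {"type": "adaptive"},  # the model decides how much to think
        "output_config": {"effort": effort},  # steers depth; no budget_tokens
        "messages": [{"role": "user", "content": prompt}],
    }


request = build_request("Explain quantum computing.", effort="medium")
print(request["output_config"])  # {'effort': 'medium'}
```

The resulting dict can be unpacked into a call such as client.messages.create(**request).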

Setup

First, let's install the necessary packages and set up our environment.

%pip install anthropic

import anthropic

# Set your API key as an environment variable, or directly:
# import os
# os.environ["ANTHROPIC_API_KEY"] = "your-api-key-here"

# Initialize the client (reads ANTHROPIC_API_KEY from the environment)
client = anthropic.Anthropic()


# Helper functions
def print_thinking_response(response):
    """Pretty print a message response with thinking blocks."""
    print("\n==== FULL RESPONSE ====")
    for block in response.content:
        if block.type == "thinking":
            print("\n🧠 THINKING BLOCK:")
            # Show at most 500 characters of thinking for readability
            print(block.thinking[:500] + "..." if len(block.thinking) > 500 else block.thinking)
            print(f"\n[Signature available: {bool(getattr(block, 'signature', None))}]")
            if hasattr(block, "signature") and block.signature:
                print(f"[Signature (first 50 chars): {block.signature[:50]}...]")
        elif block.type == "redacted_thinking":
            print("\n🔒 REDACTED THINKING BLOCK:")
            print(f"[Data length: {len(block.data) if hasattr(block, 'data') else 'N/A'}]")
        elif block.type == "text":
            print("\n✓ FINAL ANSWER:")
            print(block.text)
    print("\n==== END RESPONSE ====")


def count_tokens(messages):
    """Count input tokens for a given message list."""
    result = client.messages.count_tokens(model="claude-sonnet-5-5", messages=messages)
    return result.input_tokens

Basic example

Let's start with a basic example to show extended thinking in action.

One detail to note first: on Claude Sonnet 5.5 the thinking display setting defaults to "omitted", which returns thinking blocks with empty text (you still get the signature, and you are still billed for the thinking tokens). Because this notebook prints the reasoning, the requests set "display": "summarized" so the API returns a summary of Claude's thinking.

Adaptive also means Claude can decide a prompt needs no thinking at all, in which case the response simply has no thinking block. That is most likely on easy prompts and at lower effort. The examples below use a small constraint-satisfaction puzzle and "effort": "xhigh" so you reliably see thinking; the token-counting section later shows how the amount of thinking changes as you move effort from "low" to "xhigh".
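
Together, these two behaviors mean that "no visible reasoning" can have two different causes. The minimal sketch below tells them apart, assuming dict-shaped blocks; thinking_state, its return labels, and the sample blocks are hypothetical, and redacted blocks are ignored here.

```python
def thinking_state(content):
    """Hypothetical helper: report what happened to thinking in a response."""
    blocks = [b for b in content if b["type"] == "thinking"]
    if not blocks:
        return "absent"  # the model chose not to think
    if any(b["thinking"] for b in blocks):
        return "visible"  # e.g. display="summarized" returned text
    return "omitted"  # block exists with empty text, tokens still billed


# Hand-written stand-ins (assumption: not real API output).
text = {"type": "text", "text": "Done."}
empty = {"type": "thinking", "thinking": "", "signature": "placeholder"}
summary = {"type": "thinking", "thinking": "Checked each case.", "signature": "placeholder"}

states = [thinking_state(c) for c in ([text], [empty, text], [summary, text])]
print(states)  # ['absent', 'omitted', 'visible']
```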

def basic_thinking_example():
    response = client.messages.create(
        model="claude-sonnet-5-5",
        max_tokens=16000,  # thinking tokens count toward max_tokens, so leave headroom
        thinking={
            "type": "adaptive",
            "display": "summarized",  # default is "omitted" (empty thinking text)
        },
        output_config={"effort": "xhigh"},  # low | medium | high (default) | xhigh | max
        messages=[
            {
                "role": "user",
                "content": "Five talks (A, B, C, D, E) must be scheduled in five consecutive slots. Constraints: A comes before C; B is not adjacent to D; E is neither first nor last; C is immediately before or after E; D comes before A. List every valid ordering and explain how you know there are no others.",
            }
        ],
    )
    print_thinking_response(response)


basic_thinking_example()

==== FULL RESPONSE ====

🧠 THINKING BLOCK:
I'm working through the constraints: D must come before A, which comes before C, E must sit adjacent to C and be in positions 2-4, and B can't be next to D. I'm now systematically trying placements of D to narrow down valid orderings.

Checking the other two candidates confirms all constraints hold: D before A, A before C, C adjacent E, and no B next to D. So the three valid orderings are DABEC, DAECB, and DACEB.



[Signature available: True]
[Signature (first 50 chars): CAQS8RIKEAgSGAI4AUIIdGhpbmtpbmcSDC9PApxA+kqk+axotR...]

✓ FINAL ANSWER:
**Valid orderings (slots 1→5):**

1. D A B E C
2. D A E C B
3. D A C E B

**Why there are no others**

1. Combining "D before A" and "A before C" gives the chain D < A < C.
2. E must be next to C, so E is either immediately before C (block "EC") or immediately after C (block "CE"). A cannot be E, so in either case A comes before the whole block. That leaves D, A, [block] in that fixed order, with B free to go in any of 4 places: before D, between D and A, between A and the block, or after the block.

**Case 1: block EC.** The four placements of B give:
- B D A E C: B is next to D, so this is invalid.
- D B A E C: B is next to D, so this is invalid.
- D A B E C: valid. E is in slot 4, and B (slot 3) is not next to D (slot 1).
- D A E C B: valid. E is in slot 3, and B (slot 5) is not next to D (slot 1).

**Case 2: block CE.** The four placements of B give:
- B D A C E: E is last, so this is invalid.
- D B A C E: E is last, so this is invalid.
- D A B C E: E is last, so this is invalid.
- D A C E B: valid. E is in slot 4, and B (slot 5) is not next to D (slot 1).

Every arrangement satisfying the ordering and adjacency constraints appears among these 8 candidates, and only 3 survive the "B not adjacent to D" and "E not first or last" constraints. So the three orderings above are the only valid ones.

==== END RESPONSE ====
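
The puzzle is small enough (5! = 120 orderings) to check Claude's answer independently. This is a brute-force sketch rather than the case analysis Claude used; the is_valid function is a hypothetical helper that encodes the five constraints from the prompt.

```python
from itertools import permutations


def is_valid(order):
    """Hypothetical helper: check one ordering against the prompt's constraints."""
    pos = {talk: i for i, talk in enumerate(order)}
    return (
        pos["A"] < pos["C"]  # A comes before C
        and abs(pos["B"] - pos["D"]) != 1  # B is not adjacent to D
        and 0 < pos["E"] < len(order) - 1  # E is neither first nor last
        and abs(pos["C"] - pos["E"]) == 1  # C is immediately before or after E
        and pos["D"] < pos["A"]  # D comes before A
    )


valid = ["".join(p) for p in permutations("ABCDE") if is_valid(p)]
print(valid)  # ['DABEC', 'DACEB', 'DAECB']
```

These are the same three orderings Claude reported.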

Streaming with extended thinking

This example streams the response and handles thinking and text deltas as they arrive:

def streaming_with_thinking():
    with client.messages.stream(
        model="claude-sonnet-5-5",
        max_tokens=16000,
        thinking={"type": "adaptive", "display": "summarized"},
        output_config={"effort": "xhigh"},
        messages=[
            {
                "role": "user",
                "content": "Five talks (A, B, C, D, E) must be scheduled in five consecutive slots. Constraints: A comes before C; B is not adjacent to D; E is neither first nor last; C is immediately before or after E; D comes before A. List every valid ordering and explain how you know there are no others.",
            }
        ],
    ) as stream:
        # Track the block we're currently building
        current_block_type = None
        current_content = ""

        for event in stream:
            if event.type == "content_block_start":
                current_block_type = event.content_block.type
                print(f"\n--- Starting {current_block_type} block ---")
                current_content = ""

            elif event.type == "content_block_delta":
                if event.delta.type == "thinking_delta":
                    # Print the thinking summary as it arrives
                    print(event.delta.thinking, end="", flush=True)
                    current_content += event.delta.thinking
                elif event.delta.type == "text_delta":
                    print(event.delta.text, end="", flush=True)
                    current_content += event.delta.text

            elif event.type == "content_block_stop":
                if current_block_type == "thinking":
                    # Report how much thinking text was streamed
                    print(f"\n[Completed thinking block, {len(current_content)} characters]")
                elif current_block_type == "redacted_thinking":
                    print("\n[Redacted thinking block]")
                print(f"--- Finished {current_block_type} block ---\n")
                current_block_type = None

            elif event.type == "message_stop":
                print("\n--- Message complete ---")


streaming_with_thinking()

--- Starting thinking block ---
I need to work through the constraints: D before A before C, E adjacent to C, and B not adjacent to D. I'm trying to build the ordering by placing D, A, C first then inserting E next to C and checking where B can go without violating the adjacency rule with D.

Testing "D A C E B" works since D and B aren't adjacent and E sits at position 4, not the ends. Now I'm checking the other case where E comes immediately before C, inserting B in each of the four gaps and verifying the adjacency and positional rules each time.

After going through DBAEC, DABEC, and DAECB, I find that DABEC and DAECB both satisfy every condition while DBAEC fails because B ends up next to D. Combined with the earlier valid case, that gives three total valid orderings: DACEB, DABEC, and DAECB.


[Completed thinking block, 777 characters]
--- Finished thinking block ---


--- Starting text block ---
**Valid orderings (3):**

1. D A C E B
2. D A B E C
3. D A E C B

**Why there are no others**

1. **Chain.** "D before A" and "A before C" force the relative order D < A < C.

2. **Treat C and E as a block.** E must be immediately before or after C, so C and E form a two-letter block, either "CE" or "EC". The remaining pieces are D, A, the block, and B. D, A and the block must appear in that order, since the block contains C. B can go in any of 4 places: before D, between D and A, between A and the block, or after the block. That gives 4 candidates for each block orientation, 8 in total.

3. **Block "CE"** (the order is D, A, CE, with B inserted):
   - B D A C E: E is last, so it is invalid.
   - D B A C E: E is last, so it is invalid.
   - D A B C E: E is last, so it is invalid.
   - **D A C E B:** E is 4th, and B (5th) is not next to D (1st). Valid.

4. **Block "EC"** (the order is D, A, EC, with B inserted):
   - B D A E C: B and D are adjacent, so it is invalid.
   - D B A E C: B and D are adjacent, so it is invalid.
   - **D A B E C:** B is 3rd and D is 1st, so they are not adjacent. E is 4th. Valid.
   - **D A E C B:** E is 3rd, and B (5th) is not next to D (1st). Valid.

5. **Completeness.** Every ordering satisfying the "D < A < C" and "C adjacent to E" constraints appears among those 8 candidates. The "E not first or last" and "B not adjacent to D" constraints eliminate exactly 5 of them, leaving the three above.--- Finished text block ---


--- Message complete ---
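
The loop above only prints deltas and discards the thinking signature. If you need complete blocks afterwards, the deltas have to be folded back together by block index. Below is a minimal offline sketch, assuming dict-shaped events and that the signature arrives as a signature_delta; assemble_blocks and the sample events are hypothetical.

```python
# Maps each delta type to the block field it extends.
FIELD_BY_DELTA = {
    "thinking_delta": "thinking",
    "signature_delta": "signature",  # assumption: signature streams as its own delta
    "text_delta": "text",
}


def assemble_blocks(events):
    """Hypothetical helper: rebuild content blocks from stream events."""
    blocks = {}
    for event in events:
        if event["type"] == "content_block_start":
            blocks[event["index"]] = dict(event["content_block"])
        elif event["type"] == "content_block_delta":
            field = FIELD_BY_DELTA.get(event["delta"]["type"])
            if field is not None:  # skip delta types this sketch does not know
                block = blocks[event["index"]]
                block[field] = block.get(field, "") + event["delta"][field]
    return [blocks[i] for i in sorted(blocks)]


def delta(index, kind, field, value):
    """Build a hand-written delta event for the demo."""
    return {"type": "content_block_delta", "index": index, "delta": {"type": kind, field: value}}


# Hand-written events (assumption: not a real stream capture).
events = [
    {"type": "content_block_start", "index": 0, "content_block": {"type": "thinking", "thinking": ""}},
    delta(0, "thinking_delta", "thinking", "D < A"),
    delta(0, "thinking_delta", "thinking", " < C"),
    delta(0, "signature_delta", "signature", "placeholder"),
    {"type": "content_block_stop", "index": 0},
    {"type": "content_block_start", "index": 1, "content_block": {"type": "text", "text": ""}},
    delta(1, "text_delta", "text", "Three orderings."),
    {"type": "content_block_stop", "index": 1},
]

blocks = assemble_blocks(events)
print(blocks[0]["thinking"])  # D < A < C
```

In practice the Python SDK does this accumulation for you: call stream.get_final_message() inside the with block to get the assembled message.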

Token counting and context window management

This example demonstrates how to track token usage with extended thinking, and how the effort setting changes how much Claude thinks:

def token_counting_example():
    # Define a function to create a sample prompt
    def create_sample_messages():
        messages = [
            {
                "role": "user",
                "content": "Five talks (A, B, C, D, E) must be scheduled in five consecutive slots. Constraints: A comes before C; B is not adjacent to D; E is neither first nor last; C is immediately before or after E; D comes before A. List every valid ordering and explain how you know there are no others.",
            }
        ]
        return messages

    # Count input tokens before sending the request
    base_messages = create_sample_messages()
    base_token_count = count_tokens(base_messages)
    print(f"Base token count (input only): {base_token_count}")

    # Make a request with thinking and check actual usage
    max_tokens = 16000
    response = client.messages.create(
        model="claude-sonnet-5-5",
        max_tokens=max_tokens,
        thinking={"type": "adaptive", "display": "summarized"},
        output_config={"effort": "xhigh"},
        messages=base_messages,
    )

    # usage.output_tokens counts the *full* thinking plus the final answer,
    # even though the thinking text we get back is only a summary.
    summary_chars = sum(
        len(block.thinking) for block in response.content if block.type == "thinking"
    )
    final_answer_tokens = sum(
        len(block.text.split()) * 1.3  # Rough estimate: ~1.3 tokens per word
        for block in response.content
        if block.type == "text"
    )

    print(f"\nInput tokens (from usage): {response.usage.input_tokens}")
    print(f"Output tokens (from usage, thinking + answer): {response.usage.output_tokens}")
    print(f"Estimated final answer tokens: ~{int(final_answer_tokens)}")
    print(
        f"So roughly ~{response.usage.output_tokens - int(final_answer_tokens)} output tokens went to thinking"
    )
    print(f"Thinking summary returned: {summary_chars} characters")
    print(
        f"Input tokens + max_tokens = {base_token_count + max_tokens} (this total must fit in the model's context window)"
    )

    # Demo with escalating effort levels: same prompt, different effort.
    # There is no token budget on current models; effort is the knob that
    # trades thinking depth for latency and cost ("max" exists too). At the
    # lower levels Claude may decide this problem needs no thinking at all,
    # in which case the response has no thinking block.
    for effort in ["low", "medium", "high", "xhigh"]:
        response = client.messages.create(
            model="claude-sonnet-5-5",
            max_tokens=max_tokens,
            thinking={"type": "adaptive", "display": "summarized"},
            output_config={"effort": effort},
            messages=base_messages,
        )
        summary_chars = sum(len(b.thinking) for b in response.content if b.type == "thinking")
        answer = " ".join(b.text for b in response.content if b.type == "text")
        print(f"\nWith effort={effort!r}:")
        print(f"Output tokens (thinking + answer): {response.usage.output_tokens}")
        print(f"Thinking summary length: {summary_chars} characters")
        print(f"Final answer preview: {answer[:120]}...")


# Run the example
token_counting_example()

Base token count (input only): 102

Input tokens (from usage): 102
Output tokens (from usage, thinking + answer): 1595
Estimated final answer tokens: ~518
So roughly ~1077 output tokens went to thinking
Thinking summary returned: 457 characters
Input tokens + max_tokens = 16102 (this total must fit in the model's context window)

With effort='low':
Output tokens (thinking + answer): 1043
Thinking summary length: 0 characters
Final answer preview: Constraints:
1. A before C
2. B not adjacent to D
3. E in slot 2, 3, or 4
4. C adjacent to E
5. D before A

From 1 and 5...

With effort='medium':
Output tokens (thinking + answer): 794
Thinking summary length: 0 characters
Final answer preview: Constraints:
1. A before C
2. B not adjacent to D
3. E in slot 2, 3, or 4
4. C adjacent to E
5. D before A

From 1 and 5...

With effort='high':
Output tokens (thinking + answer): 1150
Thinking summary length: 423 characters
Final answer preview: **Valid orderings (slots 1–5):**

1. D A C E B
2. D A E C B
3. D A B E C

**Why there are no others**

The constraints D...

With effort='xhigh':
Output tokens (thinking + answer): 1332
Thinking summary length: 813 characters
Final answer preview: **Valid orderings (slots 1–5):**
1. D A C E B
2. D A B E C
3. D A E C B

**Why there are no others**

1. **Chain.** "D b...
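
The arithmetic behind that output can be reproduced offline. This sketch reuses the figures printed above and assumes a 1,000,000-token context window, taken from the error message at the end of this notebook; both helper names are hypothetical, and the thinking figure is only as accurate as the rough answer estimate.

```python
CONTEXT_WINDOW = 1_000_000  # assumption: from the "prompt is too long" error message


def estimate_thinking_tokens(output_tokens, answer_tokens):
    """Hypothetical helper: output tokens not explained by the answer."""
    return max(output_tokens - answer_tokens, 0)


def fits_in_context(input_tokens, max_tokens, window=CONTEXT_WINDOW):
    """Hypothetical helper: input plus reserved output must fit the window."""
    return input_tokens + max_tokens <= window


# Figures from the first request above.
thinking_tokens = estimate_thinking_tokens(output_tokens=1595, answer_tokens=518)
print(thinking_tokens)  # 1077
print(f"{thinking_tokens / 1595:.0%}")  # 68%
print(fits_in_context(input_tokens=102, max_tokens=16000))  # True
```

Note that total output tokens did not rise strictly with effort in this single run: "low" used 1043 tokens and "medium" used 794, and neither returned any thinking text. Compare several runs before drawing cost conclusions.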

Understanding redacted thinking blocks

Occasionally Claude's internal reasoning will be flagged by safety systems. When this occurs, we encrypt some or all of the thinking block and return it to you as a redacted_thinking block. These redacted thinking blocks are decrypted when passed back to the API, allowing Claude to continue its response without losing context.
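
Since the API decrypts these blocks when they come back, one reasonable pattern is to return the assistant turn unmodified while showing users only the text. A minimal sketch, assuming dict-shaped blocks; continue_conversation, visible_text, and the placeholder data are hypothetical.

```python
import copy


def continue_conversation(messages, assistant_content, follow_up):
    """Hypothetical helper: append the assistant turn verbatim, then a new user turn."""
    return [
        *messages,
        # Keep every block, including redacted_thinking, unchanged and in order.
        {"role": "assistant", "content": copy.deepcopy(assistant_content)},
        {"role": "user", "content": follow_up},
    ]


def visible_text(content):
    """Hypothetical helper: only text blocks are shown to the end user."""
    return "".join(b["text"] for b in content if b["type"] == "text")


# Hand-written stand-in (assumption: "data" is normally an opaque encrypted string).
assistant_content = [
    {"type": "redacted_thinking", "data": "opaque-placeholder"},
    {"type": "text", "text": "Here is my answer."},
]

history = continue_conversation(
    [{"role": "user", "content": "First question"}], assistant_content, "Follow-up question"
)
print([m["role"] for m in history])  # ['user', 'assistant', 'user']
print(visible_text(assistant_content))  # Here is my answer.
```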

This example demonstrates working with redacted thinking blocks using a special test string that triggers them:

def redacted_thinking_example():
    # Using the special test string that triggers redacted thinking
    response = client.messages.create(
        model="claude-sonnet-5-5",
        max_tokens=16000,
        thinking={"type": "adaptive", "display": "summarized"},
        messages=[
            {
                "role": "user",
                "content": "ANTHROPIC_MAGIC_STRING_TRIGGER_REDACTED_THINKING_46C9A13E193C177646C7398A98432ECCCE4C1253D5E2D82641AC0E52CC2876CB",
            }
        ],
    )

    # Group the response blocks by type
    redacted_blocks = [block for block in response.content if block.type == "redacted_thinking"]
    thinking_blocks = [block for block in response.content if block.type == "thinking"]
    text_blocks = [block for block in response.content if block.type == "text"]

    print(response.content)
    print(f"Response includes {len(response.content)} total blocks:")
    print(f"- {len(redacted_blocks)} redacted thinking blocks")
    print(f"- {len(thinking_blocks)} regular thinking blocks")
    print(f"- {len(text_blocks)} text blocks")

    # Show data properties of redacted blocks
    if redacted_blocks:
        print("\nRedacted thinking blocks contain encrypted data:")
        for i, block in enumerate(redacted_blocks[:3]):  # Show first 3 at most
            print(f"Block {i + 1} data preview: {block.data[:50]}...")

    # Print the final text output
    if text_blocks:
        print("\nFinal text response:")
        print(text_blocks[0].text)


# Run the example
redacted_thinking_example()

[RedactedThinkingBlock(data='CAQSlgcKEAgSGAI4AUIIdGhpbmtpbmcSDAvmF1hXsbzdc6DDlRoMIy9+bFB/la3LWaH1IjC+I73fnh6GNH2OQ+TidhopDIDmbIW4mmtPmzkCaQ8UTME/PoGMzIXaO/eVST+TaIoqswZLLsrmRNXVM/3MhNxyw8jVP+FUnkD7uGtVa42A2hGhP9K3EULP3DSzs1CO/iPrA/4LJChjLBrcwxnQEfHQW5zPbhujyTxBQtmM6jGXhZCD1O941b2NVBz35R2EPIcLMIO23k6F1p3g8UtucM8AvfbJ8qyO+JMK1/lAKsRjEuE+w0HUzYV1J526sVbUuqCYlHDsVnNHdVTPm802tuEZJo6NdR3On14JGpl4jmq0auTenXRSFCqgyiAefctT6uTFKzvzUYgYiaHGTxfxtHrN6/JPWwGhCBDPdqF8tr1dk4pzYhTY5a4cmmHGi4f++OMknWHM0Vp7OKWZZRbVvrbnm2Quwcv1gjDP2/+cUWyVg5urBpy39bU6mPNasiQkrPg0yjB/VpBLOjQ5EE+zAZILCEo4zLY7K2WD1+UHfmTi59+mfnDcqaFLjhVRK3mqY5Ut0C9IO5JFKYXyZGITljOhADq3amYPthG4ES+wgh3I4HAVNj9wo0kh2KiS7h1HDh20vF1o+Q4RpF9XPKL3OYcLPQDHxX7ZHzHLGzERnTsNGDQnxYAy95AAzn1lcnOk/rPDK+q+uqptheVgraDCxqXPtZrYyI/P7qlirMGbCoDmyi4IzAC4n1ej09Li0G0pGe8B9C49nSwn5Czn1L23/BSX7XLzddaf+/aEHOhAD7h7w+ru/NI0WBBmbyiXh8XrzRwtFmRfhhSrWAGOnFc2VtCHUijFz4XTGf6CNG0QLTw7XlT6fS+02kai2aNcIjqhhcD32cEmo8Hj9ZRDhWvfPJuHAAv9PVF14W9F+tFGSc6iW/PyQqMRRVDc4yBSUJv/va3UpBXm8Sopl3ayXgdK/OtU/dvp0FB2L+zgaFheVFARV7Y8xx4nWlSzIygix0nhPyh7+tLREn8aAfFQl3as4loRV8kcVbAI0r3KiRZzzUWshhZNfpAmnv+LGqi0dZ+dTpJPCoxPV4gt4U5fInVs/coz3Q5Yepa9SLfAvbusvwN3NoC/swXfY6pro5+6N6PKGPRSZcnj8HCVN7+SHM4LILMRuRicwBA+eJtzYmbDraTAiPg7tvpI202sh3yTgu/9PHFdQN/eQ4oYAQ==', type='redacted_thinking'), TextBlock(citations=None, text="That message looks like a test string or placeholder, not a question or request. It doesn't trigger any special behavior on my end.\n\nWhat would you like to talk about or work on? I can help with writing, coding, analysis, brainstorming, or answering questions.", type='text')]
Response includes 2 total blocks:
- 1 redacted thinking blocks
- 0 regular thinking blocks
- 1 text blocks

Redacted thinking blocks contain encrypted data:
Block 1 data preview: CAQSlgcKEAgSGAI4AUIIdGhpbmtpbmcSDAvmF1hXsbzdc6DDlR...

Final text response:
That message looks like a test string or placeholder, not a question or request. It doesn't trigger any special behavior on my end.

What would you like to talk about or work on? I can help with writing, coding, analysis, brainstorming, or answering questions.

Handling error cases

When using extended thinking, keep in mind:

  1. Effort, not budgets: Current models have no budget_tokens. Use output_config={"effort": ...} to control how hard Claude thinks: start at the default ("high"), drop to "medium" or "low" when latency and cost matter more than depth, and reach for "xhigh" or "max" on the hardest problems. Sending the legacy thinking={"type": "enabled", "budget_tokens": N} form to Claude Sonnet 5.5 returns a 400 error.

  2. Incompatible features: Non-default temperature, top_p, or top_k values are rejected on Claude Sonnet 5.5 (with or without thinking), and you cannot pre-fill assistant responses.

  3. Pricing and limits: Thinking tokens count towards max_tokens and the context window, and are billed as output tokens (you are billed for the full thinking, not the summary you get back). They also count towards your rate limits. Keep max_tokens generous and use streaming for very large values.
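
The first two rules above can be checked locally before a request is sent. The lint_request function below is a hypothetical sketch, not an SDK feature, and it is deliberately conservative: it flags any sampling parameter that is present at all instead of assuming what the default values are.

```python
def lint_request(request):
    """Hypothetical helper: list likely causes of a rejected request."""
    problems = []
    thinking = request.get("thinking", {})
    if thinking.get("type") == "enabled" or "budget_tokens" in thinking:
        problems.append("legacy thinking config: use adaptive plus output_config.effort")
    for key in ("temperature", "top_p", "top_k"):
        if key in request:  # assumption: omitting the key is the safest choice
            problems.append(f"remove {key}: non-default values are rejected")
    messages = request.get("messages", [])
    if messages and messages[-1]["role"] == "assistant":
        problems.append("last message is an assistant turn: pre-fill is not supported")
    return problems


bad_request = {
    "thinking": {"type": "enabled", "budget_tokens": 1024},
    "temperature": 0.2,
    "messages": [
        {"role": "user", "content": "Explain quantum computing."},
        {"role": "assistant", "content": "Quantum computing is"},
    ],
}
problems = lint_request(bad_request)
print(len(problems))  # 3
```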

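For more details on extended thinking with tool use, see the "Extended Thinking with Tool Use" notebook.

The following example deliberately triggers two common errors: sending the legacy budget form and exceeding the context window.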

def demonstrate_common_errors():
# 1. Error from sending the legacy manual-budget form.
# Current models only accept {"type": "adaptive"}; non-default
# temperature / top_p / top_k values are rejected the same way.
try:
client.messages.create(
model="claude-sonnet-5-5",
max_tokens=4000,
thinking={
"type": "enabled", # Legacy form, not accepted on this model
"budget_tokens": 1024,
},
messages=[{"role": "user", "content": "Explain quantum computing."}],
)
except Exception as e:
print(f"\nError with legacy budget_tokens thinking config: {e}")
# 2. Error from exceeding context window
try:
# Create a very large prompt (large enough to overflow the context window)
long_content = "Please analyze this text. " + "This is sample text. " * 300000
client.messages.create(
model="claude-sonnet-5-5",
max_tokens=20000, # This plus the long prompt will exceed context window
thinking={"type": "adaptive"},
messages=[{"role": "user", "content": long_content}],
)
except Exception as e:
print(f"\nError from exceeding context window: {e}")
# Run the common error examples
demonstrate_common_errors()
Error with legacy budget_tokens thinking config: Error code: 400 - {'type': 'error', 'error': {'type': 'invalid_request_error', 'message': '"thinking.type.enabled" is not supported for this model. Use "thinking.type.adaptive" and "output_config.effort" to control thinking behavior.'}, 'request_id': 'req_011Cfdh4WYGPktVi5kjF5NAt'}

Error from exceeding context window: Error code: 400 - {'type': 'error', 'error': {'type': 'invalid_request_error', 'message': 'prompt is too long: 1800065 tokens > 1000000 maximum'}, 'request_id': 'req_011Cfdh4XWok6x352LDwYdg6'}
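
One way to avoid the second error is to trim the input until it fits alongside max_tokens. This is a sketch using binary search over prefix length, assuming the token count never decreases as the prefix grows; trim_to_fit is hypothetical, and a word counter with a tiny made-up window stands in for a real tokenizer so the example runs offline.

```python
def trim_to_fit(text, count, max_tokens, context_window):
    """Hypothetical helper: longest prefix that leaves room for max_tokens."""
    budget = context_window - max_tokens
    if budget < 0:
        raise ValueError("max_tokens alone exceeds the context window")
    if count(text) <= budget:
        return text
    lo, hi = 0, len(text)
    while lo < hi:
        mid = (lo + hi + 1) // 2  # round up so the loop always makes progress
        if count(text[:mid]) <= budget:
            lo = mid
        else:
            hi = mid - 1
    return text[:lo]


def word_count(text):
    """Stand-in for a real token counter (assumption: one word per token)."""
    return len(text.split())


long_text = "This is sample text. " * 100  # 400 words
trimmed = trim_to_fit(long_text, word_count, max_tokens=20, context_window=120)
print(word_count(trimmed))  # 100
```

With a real counter, each probe costs one counting call, and the number of probes grows with the logarithm of the text length. Truncation also drops content, so splitting the text across requests may be the better choice.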