Claude Cookbook

Extended thinking with tool use

Combine extended thinking with tools for transparent reasoning during multi-step workflows.

Alex Albert
@alexalbertt
Published on February 24, 2025

This notebook demonstrates how to use Claude's extended thinking feature with tools on Claude Sonnet 5.5. Extended thinking lets you see Claude's step-by-step reasoning before its final answer, including how it decides which tools to use and how it interprets tool results.

On Claude Sonnet 5.5, thinking is adaptive: you set thinking={"type": "adaptive"}, and output_config={"effort": ...} controls how hard the model thinks. The model may think before its first tool request and again between tool calls, after it reads tool results (interleaved thinking). No beta header is needed for this. Thinking blocks carry a signature and are bound to the conversation so far, so earlier assistant content, including thinking and redacted_thinking blocks, must be passed back unchanged on each follow-up request. For more information on extended thinking, see our documentation.
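
As a rough picture of what an interleaved conversation looks like, here is a minimal offline sketch that builds a history across two tool rounds. The helper append_tool_round is hypothetical, and the block contents, signatures, and IDs are made-up placeholders rather than real API output.

```python
def append_tool_round(history, assistant_content, tool_results):
    """Hypothetical helper: return a new history with one tool round appended."""
    return history + [
        # The assistant turn goes back whole, thinking blocks included
        {"role": "assistant", "content": assistant_content},
        # Tool results are sent in a user turn
        {"role": "user", "content": tool_results},
    ]


history = [{"role": "user", "content": "Should I move dinner indoors?"}]

# Placeholder first turn: Claude thinks, then requests a tool
first_turn = [
    {"type": "thinking", "thinking": "Check the weather.", "signature": "placeholder-1"},
    {"type": "tool_use", "id": "call_1", "name": "weather", "input": {"location": "Paris"}},
]
history = append_tool_round(
    history, first_turn, [{"type": "tool_result", "tool_use_id": "call_1", "content": "Rainy"}]
)

# Placeholder second turn: Claude thinks again after the result (interleaved thinking)
second_turn = [
    {"type": "redacted_thinking", "data": "placeholder-opaque-data"},
    {"type": "tool_use", "id": "call_2", "name": "news", "input": {"topic": "weather"}},
]
history = append_tool_round(
    history, second_turn, [{"type": "tool_result", "tool_use_id": "call_2", "content": "Storm"}]
)

print([message["role"] for message in history])
# ['user', 'assistant', 'user', 'assistant', 'user']
```

The history only grows at the end, so the prefix that each earlier thinking block was bound to stays intact.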

Setup

First, let's install the necessary packages and set up our environment.

%pip install anthropic

import json

import anthropic

# Global variables for model, output limit, and thinking effort
MODEL_NAME = "claude-sonnet-5-5"
MAX_TOKENS = 16000  # thinking tokens count toward max_tokens, so leave headroom
EFFORT = "xhigh"  # how hard Claude thinks: low | medium | high (default) | xhigh | max
# Adaptive thinking may skip thinking entirely on easy requests at lower effort; "xhigh"
# makes these small examples reliably produce thinking blocks you can inspect.

# Every request below passes thinking={"type": "adaptive", "display": "summarized"}.
# "display" defaults to "omitted" on this model, which returns thinking blocks with
# empty text; "summarized" returns a summary of the reasoning so we can print it.

# Set your API key as an environment variable, or set it here by uncommenting both lines
# import os
# os.environ["ANTHROPIC_API_KEY"] = "your_api_key_here"

# Initialize the client
client = anthropic.Anthropic()


# Helper functions
def print_thinking_response(response):
    """Pretty print a message response with thinking blocks."""
    print("\n==== FULL RESPONSE ====")
    for block in response.content:
        if block.type == "thinking":
            print("\n🧠 THINKING BLOCK:")
            # Show truncated thinking for readability
            print(block.thinking[:500] + "..." if len(block.thinking) > 500 else block.thinking)
            print(f"\n[Signature available: {bool(getattr(block, 'signature', None))}]")
            if hasattr(block, "signature") and block.signature:
                print(f"[Signature (first 50 chars): {block.signature[:50]}...]")
        elif block.type == "redacted_thinking":
            print("\n🔒 REDACTED THINKING BLOCK:")
            print(f"[Data length: {len(block.data) if hasattr(block, 'data') else 'N/A'}]")
        elif block.type == "text":
            print("\n✓ FINAL ANSWER:")
            print(block.text)
    print("\n==== END RESPONSE ====")


def count_tokens(messages, tools=None):
    """Count tokens for a given message list with optional tools."""
    if tools:
        response = client.messages.count_tokens(model=MODEL_NAME, messages=messages, tools=tools)
    else:
        response = client.messages.count_tokens(model=MODEL_NAME, messages=messages)
    return response.input_tokens
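
Because thinking tokens count toward max_tokens, a response can run out of room before it reaches a tool call or a final answer, in which case stop_reason is "max_tokens". The loops in this notebook stop on anything other than "tool_use", so it can help to tell truncation apart from a finished answer. A minimal sketch, where next_step and its return labels are hypothetical and SimpleNamespace stands in for a real response object:

```python
from types import SimpleNamespace


def next_step(response):
    """Hypothetical helper: decide what to do based on stop_reason."""
    if response.stop_reason == "tool_use":
        return "run_tools"  # execute the tool_use blocks and continue
    if response.stop_reason == "max_tokens":
        return "retry"  # truncated: raise MAX_TOKENS or lower EFFORT, then resend
    return "done"  # this sketch treats every other stop reason, such as end_turn, as final


# Stand-in responses; a real one would come from client.messages.create(...)
for reason in ("tool_use", "max_tokens", "end_turn"):
    print(reason, "->", next_step(SimpleNamespace(stop_reason=reason)))
# tool_use -> run_tools
# max_tokens -> retry
# end_turn -> done
```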

Single tool calls with thinking

This example combines thinking with a single tool call, using a mock weather tool.

def tool_use_with_thinking():
    # Define a weather tool
    tools = [
        {
            "name": "weather",
            "description": "Get current weather information for a location.",
            "input_schema": {
                "type": "object",
                "properties": {
                    "location": {
                        "type": "string",
                        "description": "The location to get weather for.",
                    }
                },
                "required": ["location"],
            },
        }
    ]

    def weather(location):
        # Mock weather data, keyed by bare city name (the model may pass "Paris, FR")
        location = location.split(",")[0].strip()
        weather_data = {
            "New York": {"temperature": 72, "condition": "Sunny"},
            "London": {"temperature": 62, "condition": "Cloudy"},
            "Tokyo": {"temperature": 80, "condition": "Partly cloudy"},
            "Paris": {"temperature": 65, "condition": "Rainy"},
            "Sydney": {"temperature": 85, "condition": "Clear"},
            "Berlin": {"temperature": 60, "condition": "Foggy"},
        }
        return weather_data.get(location, {"error": f"No weather data available for {location}"})

    # A bare "what's the weather in Paris?" usually goes straight to the tool call with no
    # thinking. Giving Claude a small decision that depends on the result makes it reason first.
    user_message = {
        "role": "user",
        "content": "I'm hosting an outdoor dinner in Paris this evening and deciding whether to move it indoors. Work out what you need to check, use the tool, then give me a recommendation with your reasoning.",
    }

    # Initial request with tool use and thinking
    response = client.messages.create(
        model=MODEL_NAME,
        max_tokens=MAX_TOKENS,
        thinking={"type": "adaptive", "display": "summarized"},
        output_config={"effort": EFFORT},
        tools=tools,
        messages=[user_message],
    )

    # Detailed diagnostic output of initial response
    print("\n=== INITIAL RESPONSE ===")
    print(f"Response ID: {response.id}")
    print(f"Stop reason: {response.stop_reason}")
    print(f"Model: {response.model}")
    print(f"Content blocks: {len(response.content)} blocks")

    for i, block in enumerate(response.content):
        print(f"\nBlock {i + 1}: Type = {block.type}")
        if block.type == "thinking":
            print(f"Thinking content: {block.thinking[:150]}...")
            print(f"Signature available: {bool(getattr(block, 'signature', None))}")
        elif block.type == "text":
            print(f"Text content: {block.text}")
        elif block.type == "tool_use":
            print(f"Tool: {block.name}")
            print(f"Tool input: {block.input}")
            print(f"Tool ID: {block.id}")
    print("=== END INITIAL RESPONSE ===\n")

    # Handle tool use until Claude gives its final answer
    full_conversation = [user_message]
    while response.stop_reason == "tool_use":
        # Keep the whole assistant turn (thinking, redacted_thinking, text and tool_use blocks,
        # in order) for the conversation history. Thinking blocks are signed and bound to the
        # conversation prefix, so pass the turn back exactly as received.
        full_conversation.append({"role": "assistant", "content": response.content})

        # Execute every tool_use block in this turn and answer each one
        tool_results = []
        for tool_use_block in (b for b in response.content if b.type == "tool_use"):
            print("\n=== EXECUTING TOOL ===")
            print(f"Tool name: {tool_use_block.name}")
            print(f"Location to check: {tool_use_block.input['location']}")
            tool_result = weather(tool_use_block.input["location"])
            print(f"Result: {tool_result}")
            print("=== TOOL EXECUTION COMPLETE ===\n")
            tool_results.append(
                {
                    "type": "tool_result",
                    "tool_use_id": tool_use_block.id,
                    "content": json.dumps(tool_result),
                }
            )

        # Add the tool results to the conversation in a single user turn
        full_conversation.append({"role": "user", "content": tool_results})

        # Continue the conversation with the same thinking configuration
        print("\n=== SENDING FOLLOW-UP REQUEST WITH TOOL RESULT ===")
        response = client.messages.create(
            model=MODEL_NAME,
            max_tokens=MAX_TOKENS,
            thinking={"type": "adaptive", "display": "summarized"},
            output_config={"effort": EFFORT},
            tools=tools,
            messages=full_conversation,
        )
        print(f"Follow-up response received. Stop reason: {response.stop_reason}")

    print_thinking_response(response)


# Run the example
tool_use_with_thinking()

=== INITIAL RESPONSE ===
Response ID: msg_011Cfdj5KspNpopEXyAhbhct
Stop reason: tool_use
Model: claude-sonnet-5-5
Content blocks: 3 blocks

Block 1: Type = thinking
Thinking content: I need to check the weather in Paris, so I'll call the weather tool for that.

...
Signature available: True

Block 2: Type = text
Text content: I need to check Paris's current conditions and anything that affects this evening, such as rain, temperature, wind, and how the weather is trending. I'll pull the weather now.

Block 3: Type = tool_use
Tool: weather
Tool input: {'location': 'Paris, France'}
Tool ID: toolu_014FismJG9gGgQfUSw9WVjGs
=== END INITIAL RESPONSE ===


=== EXECUTING TOOL ===
Tool name: weather
Location to check: Paris, France
Result: {'temperature': 65, 'condition': 'Rainy'}
=== TOOL EXECUTION COMPLETE ===


=== SENDING FOLLOW-UP REQUEST WITH TOOL RESULT ===
Follow-up response received. Stop reason: end_turn

==== FULL RESPONSE ====

🧠 THINKING BLOCK:
The data I got back is pretty sparse—just 65°F and rainy, no forecast details or timing. I'll be upfront about those limits while still giving a practical recommendation, like suggesting a covered or indoor option as a safe bet given the current rain.



[Signature available: True]
[Signature (first 50 chars): CAQSzAgKEAgSGAI4AUIIdGhpbmtpbmcSDClkCAxutjspaB5bxx...]

✓ FINAL ANSWER:
**Recommendation: move the dinner indoors.** If you can't, only keep it outside if you have solid covered space.

**What the tool showed**
- The condition in Paris is **rainy**.
- The temperature is **65°F (about 18°C)**. The tool gave no unit, but only Fahrenheit makes sense for 65 in Paris.

**Why I'd move it**
- **Rain is the main problem.** It's raining now, and the tool gave no sign that it will stop by this evening. Wet seating, soggy food, and guests dashing for cover are hard to fix once dinner has started.
- **The temperature won't help.** 65°F is mild now, but it will probably drop after sunset. Rain with a cooler evening feels colder than the number suggests, especially for people sitting still for a couple of hours.
- **Moving late costs more.** Moving indoors now is easy. Moving mid-meal means carrying food, plates, and candles through the rain.

**What I couldn't check**
The tool only gave current conditions. I have no hourly forecast, rain chances, wind, or timing for this evening. If the rain is a passing shower and your dinner is several hours away, the evening could clear up. Look at a radar or hourly forecast, such as Météo-France, to see.

**If you want to stay outside**
Only do it if both of these are true:
1. You have real cover, like a covered terrace, a sturdy awning, or a tent with sides. An umbrella isn't enough.
2. You have an indoor backup you can switch to within about 15 minutes.

You could also decide at a set time, such as 2 hours before guests arrive. Go indoors if it's still raining then.

==== END RESPONSE ====
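
Without the diagnostic printing, the pattern reduces to a short loop. Here is a minimal sketch of a reusable version with a cap on tool rounds, so a model that keeps requesting tools cannot loop forever. The names run_tool_loop, handlers, and max_rounds are hypothetical, and a scripted list of SimpleNamespace objects stands in for the API so the loop runs offline.

```python
import json
from types import SimpleNamespace


def run_tool_loop(create, messages, handlers, max_rounds=5):
    """Hypothetical helper: call `create` until the model stops requesting tools."""
    history = list(messages)
    response = create(messages=history)
    rounds = 0
    while response.stop_reason == "tool_use":
        if rounds == max_rounds:
            raise RuntimeError(f"Still requesting tools after {max_rounds} rounds")
        rounds += 1
        # Replay the assistant turn exactly as received
        history.append({"role": "assistant", "content": response.content})
        # Assumes each tool's schema property names match its handler's parameter names
        results = [
            {
                "type": "tool_result",
                "tool_use_id": block.id,
                "content": json.dumps(handlers[block.name](**block.input)),
            }
            for block in response.content
            if block.type == "tool_use"
        ]
        history.append({"role": "user", "content": results})
        response = create(messages=history)
    return response, history


# Scripted stand-ins for two API responses (placeholder content)
script = iter([
    SimpleNamespace(stop_reason="tool_use", content=[
        SimpleNamespace(type="thinking", thinking="Check Paris.", signature="placeholder"),
        SimpleNamespace(type="tool_use", id="call_1", name="weather", input={"location": "Paris"}),
    ]),
    SimpleNamespace(stop_reason="end_turn", content=[
        SimpleNamespace(type="text", text="Move indoors."),
    ]),
])

final, history = run_tool_loop(
    create=lambda messages: next(script),
    messages=[{"role": "user", "content": "Dinner outside in Paris?"}],
    handlers={"weather": lambda location: {"condition": "Rainy"}},
)
for block in final.content:
    if block.type == "text":
        print(block.text)  # Move indoors.
```

Passing create in as an argument keeps the loop independent of the client; with the real SDK it would wrap client.messages.create with the model, thinking, and tools settings held fixed.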

Multiple tool calls with thinking

This example handles multiple tool calls, using mock weather and news tools, and prints the thinking at each step.

def multiple_tool_calls_with_thinking():
    # Define tools
    tools = [
        {
            "name": "weather",
            "description": "Get current weather information for a location.",
            "input_schema": {
                "type": "object",
                "properties": {
                    "location": {
                        "type": "string",
                        "description": "The location to get weather for.",
                    }
                },
                "required": ["location"],
            },
        },
        {
            "name": "news",
            "description": "Get latest news headlines for a topic.",
            "input_schema": {
                "type": "object",
                "properties": {
                    "topic": {"type": "string", "description": "The topic to get news about."}
                },
                "required": ["topic"],
            },
        },
    ]

    def weather(location):
        # Mock weather data, keyed by bare city name (the model may pass "Paris, FR")
        location = location.split(",")[0].strip()
        weather_data = {
            "New York": {"temperature": 72, "condition": "Sunny"},
            "London": {"temperature": 62, "condition": "Cloudy"},
            "Tokyo": {"temperature": 80, "condition": "Partly cloudy"},
            "Paris": {"temperature": 65, "condition": "Rainy"},
            "Sydney": {"temperature": 85, "condition": "Clear"},
            "Berlin": {"temperature": 60, "condition": "Foggy"},
        }
        return weather_data.get(location, {"error": f"No weather data available for {location}"})

    def news(topic):
        # Mock news data
        news_data = {
            "technology": [
                "New AI breakthrough announced by research lab",
                "Tech company releases latest smartphone model",
                "Quantum computing reaches milestone achievement",
            ],
            "sports": [
                "Local team wins championship game",
                "Star player signs record-breaking contract",
                "Olympic committee announces host city for 2036",
            ],
            "weather": [
                "Storm system developing in the Atlantic",
                "Record temperatures recorded across Europe",
                "Climate scientists release new research findings",
            ],
        }
        # Loose matching so "London tech" or "technology news" resolve to a category
        topic = topic.lower()
        for key, headlines in news_data.items():
            if key in topic or (key == "technology" and "tech" in topic):
                return {"headlines": headlines}
        return {"headlines": ["No news available for this topic"]}

    # Define the prompt once so the first request and the replayed history match exactly
    user_message = {
        "role": "user",
        "content": "I run an outdoor tech meetup in London tomorrow evening and I'm deciding whether to move it indoors and what to open the talk with. Work out which of your tools you need and in what order, use them, then give me a recommendation with your reasoning.",
    }

    # Initial request
    response = client.messages.create(
        model=MODEL_NAME,
        max_tokens=MAX_TOKENS,
        thinking={"type": "adaptive", "display": "summarized"},
        output_config={"effort": EFFORT},
        tools=tools,
        messages=[user_message],
    )

    # Print detailed information about initial response
    print("\n=== INITIAL RESPONSE ===")
    print(f"Response ID: {response.id}")
    print(f"Stop reason: {response.stop_reason}")
    print(f"Model: {response.model}")
    print(f"Content blocks: {len(response.content)} blocks")

    # Print each content block
    for i, block in enumerate(response.content):
        print(f"\nBlock {i + 1}: Type = {block.type}")
        if block.type == "thinking":
            print(f"Thinking content: {block.thinking[:150]}...")
            print(f"Signature available: {bool(getattr(block, 'signature', None))}")
        elif block.type == "text":
            print(f"Text content: {block.text}")
        elif block.type == "tool_use":
            print(f"Tool: {block.name}")
            print(f"Tool input: {block.input}")
            print(f"Tool ID: {block.id}")
    print("=== END INITIAL RESPONSE ===\n")

    # Handle potentially multiple tool calls
    full_conversation = [user_message]

    # Track iteration count for multi-turn tool use
    iteration = 0
    while response.stop_reason == "tool_use":
        iteration += 1
        print(f"\n=== TOOL USE ITERATION {iteration} ===")

        # Keep the whole assistant turn (thinking, text and tool_use blocks, in order)
        # for the conversation history; pass it back exactly as received
        assistant_blocks = response.content

        # Add assistant response with thinking blocks and tool use
        full_conversation.append({"role": "assistant", "content": assistant_blocks})

        # Run every tool_use block in this turn (Claude may call several tools in parallel)
        tool_use_blocks = [block for block in response.content if block.type == "tool_use"]
        if tool_use_blocks:
            tool_results = []
            for tool_use_block in tool_use_blocks:
                print("\n=== EXECUTING TOOL ===")
                print(f"Tool name: {tool_use_block.name}")

                # Execute the appropriate tool
                if tool_use_block.name == "weather":
                    print(f"Location to check: {tool_use_block.input['location']}")
                    tool_result = weather(tool_use_block.input["location"])
                elif tool_use_block.name == "news":
                    print(f"Topic to check: {tool_use_block.input['topic']}")
                    tool_result = news(tool_use_block.input["topic"])
                else:
                    tool_result = {"error": "Unknown tool"}

                print(f"Result: {tool_result}")
                print("=== TOOL EXECUTION COMPLETE ===\n")
                tool_results.append(
                    {
                        "type": "tool_result",
                        "tool_use_id": tool_use_block.id,
                        "content": json.dumps(tool_result),
                    }
                )

            # Add all tool results to the conversation in a single user turn
            full_conversation.append({"role": "user", "content": tool_results})

            # Continue the conversation
            print("\n=== SENDING FOLLOW-UP REQUEST WITH TOOL RESULT ===")
            response = client.messages.create(
                model=MODEL_NAME,
                max_tokens=MAX_TOKENS,
                thinking={"type": "adaptive", "display": "summarized"},
                output_config={"effort": EFFORT},
                tools=tools,
                messages=full_conversation,
            )

            # Print follow-up response details
            print(f"\n=== FOLLOW-UP RESPONSE (ITERATION {iteration}) ===")
            print(f"Response ID: {response.id}")
            print(f"Stop reason: {response.stop_reason}")
            print(f"Content blocks: {len(response.content)} blocks")

            for i, block in enumerate(response.content):
                print(f"\nBlock {i + 1}: Type = {block.type}")
                if block.type == "thinking":
                    print(f"Thinking content preview: {block.thinking[:100]}...")
                elif block.type == "text":
                    print(f"Text content preview: {block.text[:100]}...")
                elif block.type == "tool_use":
                    print(f"Tool: {block.name}")
                    print(f"Tool input preview: {str(block.input)[:100]}")
            print(f"=== END FOLLOW-UP RESPONSE (ITERATION {iteration}) ===\n")

            if response.stop_reason != "tool_use":
                print("\n=== FINAL RESPONSE ===")
                print_thinking_response(response)
                print("=== END FINAL RESPONSE ===")
        else:
            print("No tool_use block found in response.")
            break


# Run the example
multiple_tool_calls_with_thinking()

=== INITIAL RESPONSE ===
Response ID: msg_011Cfdj62iENiRCj8mRZbo5x
Stop reason: tool_use
Model: claude-sonnet-5-5
Content blocks: 4 blocks

Block 1: Type = thinking
Thinking content: London weather and outdoor tech news are unrelated requests, so I can fetch both at once.

...
Signature available: True

Block 2: Type = text
Text content: I'll check two things: the London weather, which decides indoors or outdoors, and current outdoor tech news, which could give you an opening for the talk. Neither depends on the other, so I'll run both now.

Block 3: Type = tool_use
Tool: weather
Tool input: {'location': 'London'}
Tool ID: toolu_016w2JwNyoLzMzEVbLpH62xJ

Block 4: Type = tool_use
Tool: news
Tool input: {'topic': 'outdoor tech'}
Tool ID: toolu_01VbrLTn6hoqbSCzFdsJSTYm
=== END INITIAL RESPONSE ===


=== TOOL USE ITERATION 1 ===

=== EXECUTING TOOL ===
Tool name: weather
Location to check: London
Result: {'temperature': 62, 'condition': 'Cloudy'}
=== TOOL EXECUTION COMPLETE ===


=== EXECUTING TOOL ===
Tool name: news
Topic to check: outdoor tech
Result: {'headlines': ['New AI breakthrough announced by research lab', 'Tech company releases latest smartphone model', 'Quantum computing reaches milestone achievement']}
=== TOOL EXECUTION COMPLETE ===


=== SENDING FOLLOW-UP REQUEST WITH TOOL RESULT ===

=== FOLLOW-UP RESPONSE (ITERATION 1) ===
Response ID: msg_011Cfdj6FH2q2v5mcsXVFXim
Stop reason: end_turn
Content blocks: 2 blocks

Block 1: Type = thinking
Thinking content preview: This weather data I have is current conditions, 62°F and cloudy, not actually a forecast for tomorro...

Block 2: Type = text
Text content preview: ## What the tools returned
- **Weather (London):** 62°F (about 17°C) and cloudy.
- **News ("outdoor ...
=== END FOLLOW-UP RESPONSE (ITERATION 1) ===


=== FINAL RESPONSE ===

==== FULL RESPONSE ====

🧠 THINKING BLOCK:
This weather data I have is current conditions, 62°F and cloudy, not actually a forecast for tomorrow evening, so I should be upfront about that limitation rather than pretend it's predictive. I'll give my recommendation but flag that the info is approximate.



[Signature available: True]
[Signature (first 50 chars): CAQSpgcKEAgSGAI4AUIIdGhpbmtpbmcSDGBMkNBxX+VByEIp0x...]

✓ FINAL ANSWER:
## What the tools returned
- **Weather (London):** 62°F (about 17°C) and cloudy.
- **News ("outdoor tech"):** The headlines were about a new AI breakthrough, a new smartphone release, and a quantum computing milestone. None of them is specific to outdoor tech.

## Limits of this data
- **The weather is a current reading, not a forecast for tomorrow evening.** It doesn't show rain chances, wind, or how much the temperature drops after sunset. That matters because London evenings are usually several degrees cooler than the daytime reading.
- **The news results are general tech headlines.** They don't connect to an outdoor theme.

## Recommendation on moving indoors
**Keep it outdoors, but only if you have a cover or a fallback, and check an hourly forecast tomorrow morning.**
- 62°F and cloudy is comfortable. Cloud also helps if people are looking at laptops or phone screens, because there's no glare.
- The evening will be cooler, so tell attendees to bring a layer.
- I can't see rain risk. Check the Met Office or BBC Weather hourly forecast tomorrow morning. If rain is likely during your event window, or if you have no cover for equipment, move indoors or have a booked backup space.
- Because it's a tech meetup, think about power, Wi-Fi, and keeping the AV kit dry. Those are good reasons to go indoors even in marginal weather.

## Recommendation on the opening
Of the three headlines, **quantum computing reaching a milestone** or **the new AI breakthrough** would grab attention most easily. I only have the headlines, with no details, so I'd check the full stories before citing specifics.

Here are two ways to tie it to an outdoor setting:
1. **Use the weather itself as the hook.** For example: "We're sitting under a cloudy London sky, and forecasting this exact sky is one of the hardest computing problems around." You can then lead into AI or quantum computing as the tools that might improve weather prediction. That fits the venue and the headlines.
2. **Open with a question to the audience.** For example: "What's one piece of tech you'd trust to work outdoors in British weather?" It gets people talking and suits an outdoor crowd, and it doesn't depend on weak news material.

I'd go with option 1 if you're outside, because it uses the setting. If you move indoors, option 2 works just as well.

==== END RESPONSE ====
=== END FINAL RESPONSE ===
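
In this run Claude requested both tools in one turn, and each tool_use block got its own tool_result in a single user turn. As the number of tools grows, a lookup table can replace the if/elif chain. A minimal sketch, where answer_tool_calls and the placeholder blocks are hypothetical; it marks failures with the tool_result is_error field, which the example above does not use.

```python
import json
from types import SimpleNamespace


def answer_tool_calls(content, handlers):
    """Hypothetical helper: build one user turn answering every tool_use block in order."""
    results = []
    for block in content:
        if block.type != "tool_use":
            continue  # thinking and text blocks need no result
        result = {"type": "tool_result", "tool_use_id": block.id}
        handler = handlers.get(block.name)
        if handler is None:
            result.update(content=f"Unknown tool: {block.name}", is_error=True)
        else:
            try:
                # Assumes schema property names match the handler's parameter names
                result["content"] = json.dumps(handler(**block.input))
            except Exception as exc:
                # Report the failure so this tool_use ID still gets an answer
                result.update(content=f"{type(exc).__name__}: {exc}", is_error=True)
        results.append(result)
    return {"role": "user", "content": results}


handlers = {
    "weather": lambda location: {"temperature": 62, "condition": "Cloudy"},
    "news": lambda topic: {"headlines": ["Quantum computing reaches milestone achievement"]},
}

# Placeholder assistant turn with two known tools and one unknown tool
content = [
    SimpleNamespace(type="thinking", thinking="Fetch both.", signature="placeholder"),
    SimpleNamespace(type="tool_use", id="call_1", name="weather", input={"location": "London"}),
    SimpleNamespace(type="tool_use", id="call_2", name="news", input={"topic": "tech"}),
    SimpleNamespace(type="tool_use", id="call_3", name="maps", input={}),
]

turn = answer_tool_calls(content, handlers)
print([(r["tool_use_id"], r.get("is_error", False)) for r in turn["content"]])
# [('call_1', False), ('call_2', False), ('call_3', True)]
```

Catching the exception means one failing tool does not prevent the other results from reaching Claude.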

Preserving thinking blocks

When working with extended thinking and tools, follow these rules:

  1. Pass thinking blocks back unchanged, with their signatures. Each thinking block carries a cryptographic signature over the full (unsummarized) reasoning. When you send tool results, include the previous assistant turn exactly as you received it: thinking / redacted_thinking / text / tool_use blocks, in order. A block whose signature doesn't verify is rejected with a 400.

  2. Don't edit earlier turns. On Claude Sonnet 5.5 a thinking block is also bound to the conversation prefix that produced it (the system prompt, the tools array, and every earlier message). If you replay a thinking block after changing any of that, the block no longer matches its conversation. Accounts created on or after August 31, 2026 get a 400 for this by default; older accounts can opt in with the thinking-binding-controls-2026-08-01 beta header and thinking.block_binding.prefix_mismatch_behavior set to "error" (reject the request) or "drop_block" (drop the stale block and report it in input_transformations). The example below uses the beta header so the behavior is the same on any account.

  3. Don't silently drop thinking blocks either. The API accepts a replayed turn without its thinking blocks, but Claude then continues the task without the reasoning it did before the tool call. Keep them.

  4. Handle both thinking and redacted_thinking blocks. Both must be preserved in the conversation history, even though the content of redacted blocks is not human readable.
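
One way to catch violations of these rules before sending a request is a client-side check: record a hash of the prefix and a copy of the assistant turn when the response arrives, then compare before replaying. This is a minimal sketch, not how the API verifies signatures. All helper names are hypothetical, and it assumes the system prompt, tools, messages, and blocks are plain JSON-serializable values.

```python
import copy
import hashlib
import json


def prefix_fingerprint(system, tools, messages):
    """Hypothetical helper: hash the system prompt, tools, and earlier messages."""
    payload = json.dumps({"system": system, "tools": tools, "messages": messages}, sort_keys=True)
    return hashlib.sha256(payload.encode("utf-8")).hexdigest()


def record_turn(prefix, assistant_turn):
    """Hypothetical helper: snapshot the prefix hash and the turn as received."""
    return {"fingerprint": prefix_fingerprint(**prefix), "turn": copy.deepcopy(assistant_turn)}


def replay_problems(recorded, prefix, replayed_turn):
    """Hypothetical helper: list differences between the snapshot and what is about to be sent."""
    problems = []
    if prefix_fingerprint(**prefix) != recorded["fingerprint"]:
        problems.append("prefix changed")  # rule 2
    if replayed_turn != recorded["turn"]:
        problems.append("assistant turn changed")  # rules 1, 3, and 4
    return problems


prefix = {"system": None, "tools": [], "messages": [{"role": "user", "content": "Cycle today?"}]}
# Placeholder assistant turn
turn = [
    {"type": "thinking", "thinking": "Check Berlin.", "signature": "placeholder"},
    {"type": "tool_use", "id": "call_1", "name": "weather", "input": {"location": "Berlin"}},
]
recorded = record_turn(prefix, turn)

edited = {**prefix, "messages": [{"role": "user", "content": "Cycle today? Thanks!"}]}
print(replay_problems(recorded, prefix, turn))      # []
print(replay_problems(recorded, edited, turn))      # ['prefix changed']
print(replay_problems(recorded, prefix, turn[1:]))  # ['assistant turn changed']
```

The last case is the one a local check helps with most, since the API accepts a turn with its thinking blocks removed and raises no error.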

For more details on extended thinking without tools, see the main "Extended Thinking" notebook.

def thinking_block_preservation_example():
    # Define a simple weather tool
    tools = [
        {
            "name": "weather",
            "description": "Get current weather information for a location.",
            "input_schema": {
                "type": "object",
                "properties": {
                    "location": {
                        "type": "string",
                        "description": "The location to get weather for.",
                    }
                },
                "required": ["location"],
            },
        }
    ]

    def weather(location):
        # Mock weather data, keyed by bare city name (the model may pass "Paris, FR")
        location = location.split(",")[0].strip()
        weather_data = {
            "New York": {"temperature": 72, "condition": "Sunny"},
            "London": {"temperature": 62, "condition": "Cloudy"},
            "Tokyo": {"temperature": 80, "condition": "Partly cloudy"},
            "Paris": {"temperature": 65, "condition": "Rainy"},
            "Sydney": {"temperature": 85, "condition": "Clear"},
            "Berlin": {"temperature": 60, "condition": "Foggy"},
        }
        return weather_data.get(location, {"error": f"No weather data available for {location}"})

    question = "I'm about to cycle across Berlin to a meeting I can't be late for. Work out what you need to check, use the tool, then tell me whether to leave extra time and why."

    # Opt in to strict prefix binding so this demo behaves the same on every account
    # (accounts created on or after 2026-08-31 get this behavior by default).
    betas = ["thinking-binding-controls-2026-08-01"]
    strict_thinking = {
        "type": "adaptive",
        "display": "summarized",
        "block_binding": {"prefix_mismatch_behavior": "error"},
    }

    # Initial request with tool use and thinking. Adaptive thinking occasionally skips
    # thinking even here, so try up to three times until we have a thinking block to work with.
    for _ in range(3):
        response = client.beta.messages.create(
            model=MODEL_NAME,
            max_tokens=MAX_TOKENS,
            thinking=strict_thinking,
            output_config={"effort": EFFORT},
            tools=tools,
            betas=betas,
            messages=[{"role": "user", "content": question}],
        )
        thinking_blocks = [b for b in response.content if b.type == "thinking"]
        tool_use_blocks = [b for b in response.content if b.type == "tool_use"]
        if thinking_blocks and tool_use_blocks:
            break

    print("\n=== INITIAL RESPONSE ===")
    print("Response contains:")
    print(f"- {len(thinking_blocks)} thinking blocks")
    print(f"- {len(tool_use_blocks)} tool use blocks")

    if not (thinking_blocks and tool_use_blocks):
        print("\nClaude answered without a thinking block or without calling the tool this time;")
        print("re-run the cell to see the preservation checks below.")
        return

    # Execute every tool call, so each tool_use block in the replayed turn has a result
    tool_results = []
    for tool_block in tool_use_blocks:
        print(f"\nTool called: {tool_block.name}")
        print(f"Location to check: {tool_block.input['location']}")
        tool_result = weather(tool_block.input["location"])
        print(f"Tool result: {tool_result}")
        tool_results.append(
            {
                "type": "tool_result",
                "tool_use_id": tool_block.id,
                "content": json.dumps(tool_result),
            }
        )
    tool_result_turn = {"role": "user", "content": tool_results}

    def follow_up(label, messages, thinking=strict_thinking):
        """Send a follow-up request; return the response, or None if it is rejected with a 400."""
        try:
            result = client.beta.messages.create(
                model=MODEL_NAME,
                max_tokens=MAX_TOKENS,
                thinking=thinking,
                output_config={"effort": EFFORT},
                tools=tools,
                betas=betas,
                messages=messages,
            )
            print(f"SUCCESS ({label}): stop_reason={result.stop_reason}")
            return result
        except anthropic.BadRequestError as e:
            print(f"ERROR ({label}): {e}")
            return None

    # TEST 1: tamper with the thinking block's signature -> rejected
    print("\n=== TEST 1: modified signature ===")
    tampered_turn = []
    for block in response.content:
        block_dict = block.model_dump()
        if block_dict["type"] == "thinking":
            block_dict["signature"] = block_dict["signature"][:-4] + "AAAA"
        tampered_turn.append(block_dict)
    follow_up(
        "tampered signature",
        [
            {"role": "user", "content": question},
            {"role": "assistant", "content": tampered_turn},
            tool_result_turn,
        ],
    )
    print("Thinking blocks must be passed back byte-for-byte, signature included.")

    # TEST 2: replay the thinking block unchanged but edit the earlier user message.
    # The block is bound to the original prefix, so with prefix_mismatch_behavior="error"
    # the request is rejected.
    print("\n=== TEST 2: edited earlier turn, prefix_mismatch_behavior='error' ===")
    edited_history = [
        {"role": "user", "content": question + " Thanks!"},  # <- not what Claude saw
        {"role": "assistant", "content": response.content},
        tool_result_turn,
    ]
    follow_up("edited prefix", edited_history)

    # TEST 3: same edited history, but with "drop_block" the API drops the stale thinking block,
    # reports it in input_transformations, and Claude continues without that reasoning.
    print("\n=== TEST 3: edited earlier turn, prefix_mismatch_behavior='drop_block' ===")
    lenient = {**strict_thinking, "block_binding": {"prefix_mismatch_behavior": "drop_block"}}
    dropped = follow_up("edited prefix, drop_block", edited_history, thinking=lenient)
    if dropped is not None:
        print(f"input_transformations: {dropped.to_dict().get('input_transformations')}")

    # TEST 4: the correct approach. Replay every block from the first response, in order and
    # unchanged, on top of an unchanged prefix.
    print("\n=== TEST 4: WITH thinking block, unchanged history (correct approach) ===")
    complete_response = follow_up(
        "full replay",
        [
            {"role": "user", "content": question},
            {"role": "assistant", "content": response.content},
            tool_result_turn,
        ],
    )
    if complete_response is not None:
        second_thinking = [b for b in complete_response.content if b.type == "thinking"]
        second_text = [b for b in complete_response.content if b.type == "text"]
        print("\nSecond response contains:")
        print(f"- {len(second_thinking)} thinking blocks")
        print(f"- {len(second_text)} text blocks")
        if second_text:
            print(f"\nFinal answer: {second_text[0].text}")

    print(
        "\nNote: with adaptive thinking Claude may or may not think again after a tool result,"
    )
    print(
        "so the second response can contain thinking blocks. Either way, pass every earlier block back unchanged."
    )


# Run the example
thinking_block_preservation_example()

=== INITIAL RESPONSE ===
Response contains:
- 1 thinking blocks
- 1 tool use blocks

Tool called: weather
Location to check: Berlin
Tool result: {'temperature': 60, 'condition': 'Foggy'}

=== TEST 1: modified signature ===
ERROR (tampered signature): Error code: 400 - {'type': 'error', 'error': {'type': 'invalid_request_error', 'message': 'messages.1.content.0: Invalid `signature` in `thinking` block'}, 'request_id': 'req_011Cfdj789gkiDGRiGuVqr8n'}
Thinking blocks must be passed back byte-for-byte, signature included.

=== TEST 2: edited earlier turn, prefix_mismatch_behavior='error' ===
ERROR (edited prefix): Error code: 400 - {'type': 'error', 'error': {'type': 'invalid_request_error', 'message': 'messages.1.content.0: Invalid `signature` in `thinking` block. The block is bound to a different conversation. Remove the block, or set `thinking.block_binding.prefix_mismatch_behavior` to "drop_block". Content before this block differs from when it was created, first at `messages.0.content.0`.'}, 'request_id': 'req_011Cfdj78tLJjd4YRHAKCFck'}

=== TEST 3: edited earlier turn, prefix_mismatch_behavior='drop_block' ===
SUCCESS (edited prefix, drop_block): stop_reason=end_turn
input_transformations: [{'type': 'thinking_dropped', 'path': 'messages.1.content.0', 'reason': 'prefix_binding_mismatch'}]

=== TEST 4: WITH thinking block, unchanged history (correct approach) ===
SUCCESS (full replay): stop_reason=end_turn

Second response contains:
- 1 thinking blocks
- 1 text blocks

Final answer: **Yes, leave extra time. I'd add about 10–15 minutes, or more if your route is long or goes through busy areas.**

The tool reports Berlin as **foggy at 60 degrees**. It gave no unit, but 60 is only a plausible temperature in °F, which is about 16°C. That's mild, so cold isn't the problem.

**Why the fog matters**
- **Visibility:** You'll see junctions, tram tracks, turning vehicles and pedestrians later, and drivers will see you later too. You'll probably ride more slowly and cautiously, especially on shared roads and at crossings.
- **Damp surfaces:** Fog often leaves roads, cobbles, tram rails and painted road markings slick. Berlin has plenty of all of these, so braking and cornering need more care.
- **Delays at junctions:** Slower traffic and more cautious road users tend to add stops and waiting time across a whole cross-city ride.

**What I couldn't check**
- The report had no wind, rain or forecast data, so I can't say whether conditions will improve or get worse during your ride.
- I only have a city-wide reading. Fog can be thicker near the Spree, parks or open areas like Tempelhofer Feld.

**Before you go**
- Switch on front and rear lights, even if it's daytime.
- Wear something light-coloured or reflective.
- Brake earlier than usual, and take extra care on tram tracks and cobbles.
- Check the BVG or S-Bahn status now. If the ride looks too tight, you'll know your fallback.

If the meeting is critical, aim to arrive 10 minutes early. That leaves room for a slow ride or a wrong turn.

Note: with adaptive thinking Claude may or may not think again after a tool result,
so the second response can contain thinking blocks. Either way, pass every earlier block back unchanged.
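
With "drop_block", a prefix mismatch produces a successful response instead of an error, so it may be worth logging when reasoning was discarded. A minimal sketch that reads the report from a response dictionary; dropped_thinking_paths is a hypothetical helper, and the entry shape is assumed from the TEST 3 output rather than from a full schema.

```python
def dropped_thinking_paths(response_dict):
    """Hypothetical helper: return the paths of thinking blocks the API reported dropping."""
    # Treat a missing or null field as "nothing was transformed"
    transformations = response_dict.get("input_transformations") or []
    # Entry shape ("type" and "path" keys) is assumed from the TEST 3 output
    return [t["path"] for t in transformations if t.get("type") == "thinking_dropped"]


# Stand-in for dropped.to_dict(), reduced to the relevant field
example = {
    "input_transformations": [
        {
            "type": "thinking_dropped",
            "path": "messages.1.content.0",
            "reason": "prefix_binding_mismatch",
        }
    ]
}

print(dropped_thinking_paths(example))  # ['messages.1.content.0']
print(dropped_thinking_paths({}))       # []
```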

Conclusion

This notebook shows how to combine Claude's extended thinking feature with tool use. Key benefits include:

  1. Transparency into Claude's thinking process when using tools
  2. Visibility into how Claude decides when to use tools versus internal knowledge
  3. Better understanding of multi-step tasks that involve multiple tool calls
  4. Insight into how Claude interprets tool results and incorporates them into responses
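
To make use of that visibility, you might pair each tool call with the thinking that preceded it in the same assistant turn. A minimal sketch, assuming the history holds plain dictionaries (for example from block.model_dump()) and that "display" was set to "summarized"; reasoning_trace and the sample history are hypothetical.

```python
def reasoning_trace(history):
    """Hypothetical helper: list (preceding thinking, tool name, tool input) per tool call."""
    trace = []
    for message in history:
        if message["role"] != "assistant" or isinstance(message["content"], str):
            continue  # only assistant turns with block content are relevant
        latest = None  # stays None if Claude skipped thinking in this turn
        for block in message["content"]:
            if block["type"] == "thinking":
                latest = block["thinking"]
            elif block["type"] == "redacted_thinking":
                latest = "[redacted]"  # the content is not human readable
            elif block["type"] == "tool_use":
                trace.append((latest, block["name"], block["input"]))
    return trace


# Placeholder history with two parallel tool calls after one thinking block
history = [
    {"role": "user", "content": "Move the meetup indoors?"},
    {
        "role": "assistant",
        "content": [
            {"type": "thinking", "thinking": "Fetch both.", "signature": "placeholder"},
            {"type": "tool_use", "id": "call_1", "name": "weather", "input": {"location": "London"}},
            {"type": "tool_use", "id": "call_2", "name": "news", "input": {"topic": "tech"}},
        ],
    },
]

for thought, tool, tool_input in reasoning_trace(history):
    print(thought, "->", tool, tool_input)
# Fetch both. -> weather {'location': 'London'}
# Fetch both. -> news {'topic': 'tech'}
```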

When using extended thinking with tools, keep in mind:

  • Pick an effort level that fits the task ("high" is the default; "low" and "medium" trade depth for speed and cost; "xhigh" and "max" are for the hardest problems). Current models have no separate thinking-token budget; thinking tokens count toward max_tokens
  • Set "display": "summarized" if you want to read the thinking; the default ("omitted") returns empty thinking text
  • Always preserve thinking blocks and their signatures when passing tool results
  • Include both normal and redacted thinking blocks in the conversation history
  • Ensure that system prompts, tools, and thinking configurations match between calls
  • Claude may think again between tool calls (interleaved thinking), so handle thinking blocks in any assistant turn and pass them all back unchanged
  • Tool use and thinking together can increase token usage and response time
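
One way to keep the system prompt, tools, and thinking configuration identical between calls is to bind them once and vary only messages. A minimal sketch, where make_sender is a hypothetical helper and fake_create stands in for client.messages.create so the example runs offline:

```python
import copy
from functools import partial

EFFORT_LEVELS = ("low", "medium", "high", "xhigh", "max")


def make_sender(create, model, tools, system=None, effort="high", max_tokens=16000):
    """Hypothetical helper: fix every request setting except `messages`."""
    if effort not in EFFORT_LEVELS:
        raise ValueError(f"effort must be one of {EFFORT_LEVELS}")
    fixed = {
        "model": model,
        "max_tokens": max_tokens,
        "thinking": {"type": "adaptive", "display": "summarized"},
        "output_config": {"effort": effort},
        # Deep copy so later edits to the caller's list cannot change the bound prefix
        "tools": copy.deepcopy(tools),
    }
    if system is not None:
        fixed["system"] = system
    return partial(create, **fixed)


def fake_create(**kwargs):
    """Hypothetical stand-in for client.messages.create: echoes its arguments."""
    return kwargs


tools = [{"name": "weather"}]  # abbreviated tool definition
send = make_sender(fake_create, "claude-sonnet-5-5", tools, effort="xhigh")

first = send(messages=[{"role": "user", "content": "Hi"}])
tools.append({"name": "news"})  # does not affect the settings already bound
second = send(messages=[{"role": "user", "content": "Hi again"}])
print(second["tools"])  # [{'name': 'weather'}]
```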