Claude Cookbook

Finetuning Claude 3 Haiku on Bedrock

Step-by-step guide to finetuning Claude 3 Haiku on Amazon Bedrock for custom tasks.

David Hershey
@davidhershey
Published on August 19, 2024

In this notebook, we'll walk you through finetuning Claude 3 Haiku on Amazon Bedrock.

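What You'll Need

  • An AWS account with access to Amazon Bedrock.
  • An S3 bucket you control, for the training data and the job output.
  • The ARN of an AWS service role for the finetuning job.
  • A dataset in JSONL format (a sample is included).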

Install Dependencies

%pip install boto3
import boto3

Prep a Dataset

Your dataset for Bedrock finetuning must be a JSONL file (i.e., a file with one JSON object per line).

Each line in the JSONL file should be a JSON object with the following structure:

{
  "system": "<optional_system_message>",
  "messages": [
    {"role": "user", "content": "user message"},
    {"role": "assistant", "content": "assistant response"},
    ...
  ]
}

  • The system field is optional.
  • There must be at least two messages.
  • The first message must be from the "user".
  • The last message must be from the "assistant".
  • User and assistant messages must alternate.
  • No extraneous keys are allowed.
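
You can check these rules locally before paying for a training job. Here's a minimal sketch that encodes only the rules listed above. The helpers validate_record and validate_lines are hypothetical names, not part of boto3, and the sketch assumes "no extraneous keys" applies both to the record and to each message. Bedrock may enforce further limits that this does not cover.

```python
import json

TOP_LEVEL_KEYS = {"system", "messages"}  # "system" is optional
MESSAGE_KEYS = {"role", "content"}  # assumption: messages allow only these keys


def validate_record(record):
    """Hypothetical helper: return a list of rule violations (empty if none)."""
    if not isinstance(record, dict):
        return ["record must be a JSON object"]

    errors = []
    extra = set(record) - TOP_LEVEL_KEYS
    if extra:
        errors.append(f"extraneous keys: {sorted(extra)}")

    messages = record.get("messages")
    if not isinstance(messages, list) or len(messages) < 2:
        errors.append("there must be at least two messages")
        return errors

    for i, message in enumerate(messages):
        if not isinstance(message, dict) or set(message) != MESSAGE_KEYS:
            errors.append(f"message {i} must have exactly 'role' and 'content'")
            continue
        # Even positions belong to the user and odd positions to the assistant,
        # which covers both "first is user" and "roles alternate".
        expected = "user" if i % 2 == 0 else "assistant"
        if message["role"] != expected:
            errors.append(f"message {i} should be from the {expected}")

    last = messages[-1]
    if not isinstance(last, dict) or last.get("role") != "assistant":
        errors.append("the last message must be from the assistant")
    return errors


def validate_lines(lines):
    """Hypothetical helper: map 1-based line numbers to their violations."""
    problems = {}
    for number, line in enumerate(lines, start=1):
        try:
            errors = validate_record(json.loads(line))
        except json.JSONDecodeError as exc:
            errors = [f"invalid JSON: {exc}"]
        if errors:
            problems[number] = errors
    return problems
```

Pass an open file to validate_lines; an empty dictionary means every line satisfied the rules above.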

Sample Dataset - JSON Mode

We've included a sample dataset that teaches a model to respond to all questions with JSON. Let's load it and print the first record:

import json

sample_dataset = []
dataset_path = "datasets/json_mode_dataset.jsonl"
with open(dataset_path) as f:
    for line in f:
        sample_dataset.append(json.loads(line))

print(json.dumps(sample_dataset[0], indent=2))
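
To build a similar dataset of your own, one option is to serialize question and answer pairs into the same format. This is a minimal sketch, not how the sample dataset was produced: pairs_to_jsonl and the example pair are hypothetical, and it assumes single-turn examples with string content. The system prompt is the one this notebook uses at inference time.

```python
import json


def pairs_to_jsonl(pairs, system=None):
    """Hypothetical helper: turn (question, answer) pairs into JSONL text."""
    lines = []
    for question, answer in pairs:
        record = {}
        if system is not None:  # the system field is optional
            record["system"] = system
        record["messages"] = [
            {"role": "user", "content": question},
            # The assistant turn is a string that itself contains JSON.
            {"role": "assistant", "content": json.dumps(answer)},
        ]
        # No indent argument, so each record stays on a single line.
        lines.append(json.dumps(record))
    return "".join(line + "\n" for line in lines)


# Hypothetical example data, for illustration only.
example_pairs = [("What is 2 + 2?", {"answer": 4})]
jsonl_text = pairs_to_jsonl(example_pairs, system="JSON Mode: Enabled")
print(jsonl_text, end="")
```

Note the two calls to json.dumps: the inner one produces the text the model should learn to emit, and the outer one produces the JSONL line.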

Upload your dataset to S3

Your finetuning dataset must be stored in S3. For this demo, we'll upload the sample dataset to an S3 bucket you control:

bucket_name = "YOUR_BUCKET_NAME"
s3_path = "json_mode_dataset.jsonl"
s3 = boto3.client("s3")
s3.upload_file(dataset_path, bucket_name, s3_path)
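
If you want to confirm the upload before launching a job, a minimal sketch is to compare the object's size in S3 with the local file. The helper verify_upload is hypothetical; it assumes s3 is a boto3 S3 client with permission to read the object, and it treats matching sizes as a sanity check rather than proof of identical content.

```python
import os


def verify_upload(s3, local_path, bucket, key):
    """Hypothetical helper: check the uploaded size and return the S3 URI."""
    # head_object fetches metadata only and raises if the object is missing.
    remote_size = s3.head_object(Bucket=bucket, Key=key)["ContentLength"]
    local_size = os.path.getsize(local_path)
    if remote_size != local_size:
        raise ValueError(
            f"size mismatch: {local_size} bytes locally, {remote_size} bytes in S3"
        )
    return f"s3://{bucket}/{key}"
```

Calling verify_upload(s3, dataset_path, bucket_name, s3_path) returns the same URI that the finetuning job uses for its training data.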

Launch Bedrock Finetuning Job

Now that you have your dataset ready, you can launch a finetuning job using boto3. First we'll configure a few parameters for the job:

# Configuration
job_name = "anthropic-finetuning-cookbook-training"
custom_model_name = "anthropic_finetuning_cookbook"
role = "YOUR_AWS_SERVICE_ROLE_ARN"
output_path = f"s3://{bucket_name}/finetuning_example_results/"
base_model_id = (
"arn:aws:bedrock:us-east-1::foundation-model/anthropic.claude-haiku-4-5-20251001-v1:0:200k"
)
# Hyperparameters
epoch_count = 5
batch_size = 4
learning_rate_multiplier = 1.0
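
To get a feel for how these values interact, here's a rough estimate of the number of training steps. It assumes the conventional definitions (one epoch is one pass over the data, one step processes one batch, and a final partial batch is kept); Bedrock may count steps differently. The helper estimate_steps and the dataset size are hypothetical.

```python
import math


def estimate_steps(num_examples, batch_size, epoch_count):
    """Hypothetical helper: approximate the total number of training steps."""
    # Assumption: a final partial batch still counts as one step.
    steps_per_epoch = math.ceil(num_examples / batch_size)
    return steps_per_epoch * epoch_count


# Hypothetical dataset of 1,000 examples with the settings above.
print(estimate_steps(num_examples=1000, batch_size=4, epoch_count=5))  # 1250
```

Under these assumptions, the learning rate multiplier changes the size of each update but not the number of steps.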

Then we can launch the job with boto3:

# "bedrock" manages jobs and models; "bedrock-runtime" invokes models.
# Use the same region as the base model ARN.
bedrock = boto3.client(service_name="bedrock", region_name="us-east-1")
bedrock_runtime = boto3.client(service_name="bedrock-runtime", region_name="us-east-1")

bedrock.create_model_customization_job(
    customizationType="FINE_TUNING",
    jobName=job_name,
    customModelName=custom_model_name,
    roleArn=role,
    baseModelIdentifier=base_model_id,
    # Hyperparameter values are passed as strings
    hyperParameters={
        "epochCount": f"{epoch_count}",
        "batchSize": f"{batch_size}",
        "learningRateMultiplier": f"{learning_rate_multiplier}",
    },
    trainingDataConfig={"s3Uri": f"s3://{bucket_name}/{s3_path}"},
    outputDataConfig={"s3Uri": output_path},
)

You can check the status of your job while it's training:

# Check the job status
status = bedrock.get_model_customization_job(jobIdentifier=job_name)["status"]
print(status)
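
Rather than rerunning that check by hand, you could poll until the job finishes. Here's a minimal sketch: wait_for_job, the polling interval, and the timeout are hypothetical choices, and it assumes the Completed, Failed, and Stopped status values and the outputModelArn and failureMessage fields from the boto3 response, so confirm them against the current documentation.

```python
import time


def wait_for_job(bedrock, job_identifier, poll_seconds=60, timeout_seconds=24 * 3600):
    """Hypothetical helper: block until the job ends; return the custom model ARN."""
    deadline = time.monotonic() + timeout_seconds
    while True:
        job = bedrock.get_model_customization_job(jobIdentifier=job_identifier)
        status = job["status"]
        # Assumed terminal states: Completed, Failed, Stopped.
        if status == "Completed":
            return job["outputModelArn"]
        if status in ("Failed", "Stopped"):
            reason = job.get("failureMessage", "no failure message")
            raise RuntimeError(f"job ended with status {status}: {reason}")
        if time.monotonic() >= deadline:
            raise TimeoutError(f"job still {status} after {timeout_seconds} seconds")
        time.sleep(poll_seconds)
```

Call it as wait_for_job(bedrock, job_name). A timeout only stops the polling; the job itself keeps running in Bedrock.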

Use your finetuned model!

To use your finetuned model, you'll need to host it with Provisioned Throughput in Amazon Bedrock. Once the Provisioned Throughput is ready, you can invoke your model via the Bedrock API by passing its ARN as the model ID.
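
One way to set up Provisioned Throughput from code is sketched here. The helper provision_model is hypothetical, and the sketch assumes one model unit with no commitment term is available for your model and account, that bedrock is a client created with boto3.client("bedrock"), and that InService and Failed are the relevant status values. Provisioned Throughput is billed until you delete it, so check pricing first.

```python
import time


def provision_model(bedrock, custom_model_arn, name, poll_seconds=60):
    """Hypothetical helper: create Provisioned Throughput and wait until it is usable."""
    # Assumption: one model unit, and no commitmentDuration (no commitment term).
    arn = bedrock.create_provisioned_model_throughput(
        modelUnits=1,
        provisionedModelName=name,
        modelId=custom_model_arn,
    )["provisionedModelArn"]

    while True:
        info = bedrock.get_provisioned_model_throughput(provisionedModelId=arn)
        if info["status"] == "InService":
            return arn
        if info["status"] == "Failed":
            raise RuntimeError(info.get("failureMessage", "provisioning failed"))
        time.sleep(poll_seconds)
```

The custom model ARN is the outputModelArn of the completed job, and the ARN this helper returns is the value to use for provisioned_throughput_arn: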

provisioned_throughput_arn = "YOUR_PROVISIONED_THROUGHPUT_ARN"

# The runtime client must be in the same region as the Provisioned Throughput
bedrock_runtime = boto3.client("bedrock-runtime", region_name="us-east-1")

body = json.dumps(
    {
        "anthropic_version": "bedrock-2023-05-31",
        "max_tokens": 1000,
        "system": "JSON Mode: Enabled",
        "messages": [
            {
                "role": "user",
                "content": [{"type": "text", "text": "What is a large language model?"}],
            }
        ],
    }
)
response = bedrock_runtime.invoke_model(modelId=provisioned_throughput_arn, body=body)

# The response body is a stream of JSON bytes; decode it and print the first text block
response_body = json.loads(response["body"].read().decode("utf-8"))
print(response_body["content"][0]["text"])
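
Since the sample dataset teaches the model to answer in JSON, a quick check is whether the reply actually parses. This is a minimal sketch: parse_json_reply and the sample response are hypothetical, and it assumes the response has the shape read above, a content list of text blocks.

```python
import json


def parse_json_reply(response_body):
    """Hypothetical helper: return (True, value) if the reply is JSON, else (False, text)."""
    # Join all text blocks in case the reply spans more than one.
    text = "".join(
        block["text"] for block in response_body["content"] if block.get("type") == "text"
    )
    try:
        return True, json.loads(text)
    except json.JSONDecodeError:
        return False, text


# Hypothetical response, for illustration only (not real model output).
sample_response = {"content": [{"type": "text", "text": '{"answer": "example"}'}]}
print(parse_json_reply(sample_response))  # (True, {'answer': 'example'})
```

Running this over a set of held-out questions gives a rough measure of how often the finetuned model replies in valid JSON. A reply cut off by max_tokens will usually fail to parse as well.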