Claude Cookbook

Latency Optimization on the Claude API

Find the fastest agent configuration that still meets your accuracy bar by testing each of the Claude API's latency levers on a real eval.

Ben Lehrburger
@benlehrburger-ant
Owen Zhang
@owenz-ant
Published on November 2, 2026

Optimizing LLM workloads is a balancing act between quality, cost, and latency. Most of our cookbooks cover output quality, and the cost optimization cookbook covers spend. This one is about making your Claude-powered experience as fast as possible.

You might need lower latency to deliver a real-time product experience, like a call center voice agent. You might have time-sensitive dependencies, like a fraud check that has to clear before payment authorization times out. Or the result might lose value the longer it takes, like an earnings call summary that traders need before the market reacts.

Whatever the use case, we measure latency in three ways. Time to first token (TTFT) is how long it takes to see any response from the model. Time to last token (TTLT) is how long it takes to get the complete response. Output tokens per second (OTPS) is the rate at which the response is generated between the two. This cookbook covers how to improve all three through the following levers:

  1. Input token management: send fewer tokens on each call, then stop reprocessing the same prefix with prompt caching, pre-warm the cache, and avoid resending the conversation with message threads
  2. Agent loop efficiency: compact in the background so no turn waits on it, hand independent work to subagents, and make fewer round trips
  3. Output token management: prompt for shorter answers or use structured outputs
  4. Model, effort, and thinking: speed up output with fast mode, tune effort per request or per turn, or choose a different model and whether it thinks
  5. Limiting the longest task: bound the slowest tasks with limits enforced by your code or the API
  6. User experience design: stream outputs and show loading states to minimize perceived wait time while the model is working
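
To make the three measures concrete, here is a minimal sketch of how they relate for a single streamed call. The helper stream_metrics() and the clock readings are hypothetical and only illustrate the definitions; they aren't part of this cookbook's code or results.

```python
def stream_metrics(sent, first, last, output_tokens):
    """Hypothetical helper. sent, first, last: clock readings in seconds, taken when the
    request went out, when the first token arrived, and when the last token arrived"""
    ttft = first - sent  # time to first token
    ttlt = last - sent  # time to last token
    otps = output_tokens / (last - first)  # generation rate between the two
    return {"TTFT": ttft, "TTLT": ttlt, "OTPS": otps}


# Made-up readings for illustration
metrics = stream_metrics(sent=10.0, first=10.5, last=14.5, output_tokens=400)
print(metrics)  # {'TTFT': 0.5, 'TTLT': 4.5, 'OTPS': 100.0}
```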

It's relatively easy to make a fast agent, but harder to make a fast agent that maintains your desired behavior. So first we'll cover how to build an eval that measures latency and establishes a quality bar to hillclimb against.

Prerequisites

Note: Running this cookbook top to bottom costs ~$20 in API credits. We recommend running cells live only when you want to experiment with the inputs. Latency changes with service conditions, so results may not replicate from run to run. §Limitations lists other variables, beyond the API levers, that affect latency.

To run this notebook, you will need:

  • An Anthropic API key to call the Claude API
  • Python 3.11 or later with the anthropic (2.2.0 or later), matplotlib, numpy, and python-dotenv packages
  • This cookbook's folder from the cookbooks repo: desk_agent/ (tasks, simulated tools, and graders), results/ (the logged runs), latency_stats.py (statistics, tables, and charts), and assets/ (the mock data)

Setup

Start the notebook from this cookbook's folder, latency_optimization/, because it reads assets/, results/, and desk_agent/ by relative path. Create a .env file in this directory containing ANTHROPIC_API_KEY=your-anthropic-api-key, then install and import the dependencies.

%%capture
%pip install --upgrade "anthropic>=2.2.0" matplotlib numpy python-dotenv

import base64
import csv
import io
import json
import random
import statistics
import threading
import time
from concurrent.futures import ThreadPoolExecutor
from dataclasses import dataclass, replace
from pathlib import Path

import anthropic
import desk_agent  # the tasks, simulated tools, and graders, in the folder beside this notebook
import httpx2  # the SDK's HTTP library
import matplotlib.pyplot as plt
from dotenv import load_dotenv
from IPython.display import display
from latency_stats import (
    Sweep,
    curve_chart,
    frontier_chart,
    in_words,
    rank_row,
    show,
    show_task,
    speed_chart,
    table,
)

load_dotenv()
# Retries are off so that timed_stream() can retry outside the timing.
client = anthropic.Anthropic(max_retries=0)

Now define the models and their prices. The table below lists the input, cache, and output rates and the fast mode multiplier at the time of writing (October 16, 2026). BASE is our baseline: Opus 5.5 at its default medium effort. We start from Opus 5.5 because it gets most tasks right, and there's no point speeding up a configuration that can't do the work in the first place. The levers we work through then focus on bringing its latency down.

OPUS, SONNET, HAIKU = "claude-opus-5-5", "claude-sonnet-5-5", "claude-haiku-5-5"
MODELS = (OPUS, SONNET, HAIKU)
NAME = {OPUS: "Opus 5.5", SONNET: "Sonnet 5.5", HAIKU: "Haiku 5.5"}
# $ per million tokens on October 16, 2026, from https://platform.claude.com/docs/en/about-claude/pricing
PRICE = {
    OPUS: {"input_tokens": 4.00, "cache_write": 5.00, "cache_read": 0.20, "output_tokens": 20.00},
    SONNET: {"input_tokens": 2.00, "cache_write": 2.50, "cache_read": 0.10, "output_tokens": 10.00},
    HAIKU: {"input_tokens": 0.10, "cache_write": 0.125, "cache_read": 0.01, "output_tokens": 0.50},
}
FAST_PRICE = 2.0  # fast mode multiplies every rate by this
EFFORTS = ("low", "medium", "high")
JOBS = {"letter": "letter", "quote": "quote", "prescreen": "pre-screen"}
PLAIN = {"loop": "plain", "commentary": "free"}
LOOPS = {
    "baseline loop": PLAIN,
    "prefetch": PLAIN | {"loop": "prefetch"},
    "bigger pages": PLAIN | {"loop": "big_pages"},
    "no commentary": PLAIN | {"commentary": "none"},
    "prefetch + bigger pages": PLAIN | {"loop": "prefetch+big_pages"},
}


@dataclass(frozen=True)
class Config:
    """One setting: what the request asks for, and what the agent loop does around it"""

    model: str = OPUS
    effort: str = "medium"
    thinking: str = "adaptive"  # or "disabled" (Haiku 5.5) or "between_tools" (Sonnet 5.5)
    speed: str = "standard"  # or "fast", on Opus 5.5 only
    loop: str = "plain"  # or "prefetch", "big_pages", "prefetch+big_pages"
    commentary: str = "free"  # or "none": the system prompt asks for no text around tool calls

    def kwargs(self):
        """The request parameters this setting fixes"""
        thinking = {"type": self.thinking}
        if self.thinking == "adaptive":
            thinking["display"] = "omitted"
        kw = {"model": self.model, "thinking": thinking, "output_config": {"effort": self.effort}}
        if self.speed == "fast":
            kw |= {"speed": "fast", "betas": ["fast-mode-2026-02-01"]}
        return kw

    def dollars(self, tokens):
        """tokens: the four counts in PRICE, for one call or summed over a task"""
        usd = sum(tokens[kind] * rate for kind, rate in PRICE[self.model].items()) / 1e6
        return usd * (FAST_PRICE if self.speed == "fast" else 1)

    def with_loop(self, name):
        """A copy of this setting with the loop and commentary of LOOPS[name]"""
        return replace(self, **LOOPS[name])

    @property
    def loop_name(self):
        return next(name for name in LOOPS if self == self.with_loop(name))

    @property
    def name(self):
        name = f"{NAME[self.model]} · {self.effort}"
        name += " · thinking off" if self.thinking == "disabled" else ""
        name += " · between tools" if self.thinking == "between_tools" else ""
        name += " · fast mode" if self.speed == "fast" else ""
        return name + (f" + {self.loop_name}" if self.loop_name != "baseline loop" else "")

    @property
    def order(self):
        """The key that tables sort settings by: the largest model and the highest effort first"""
        model, effort = MODELS.index(self.model), -EFFORTS.index(self.effort)
        loop = list(LOOPS).index(self.loop_name)
        return (model, self.thinking != "adaptive", self.speed == "fast", effort, loop)


BASE = Config()  # the baseline: Opus 5.5 at medium, its default effort, on the baseline loop

Measuring latency

We use the following equation to calculate how long a task takes and where that time is being spent:

TTLT ≈ calls × TTFT + output tokens ÷ OTPS + additional client- or server-side latency

In other words, it's the wait before each model call starts responding (multiplied by the number of calls), plus the time it takes to write out every output token, plus any time spent outside the model, such as tool lookups or network hops. The sum is TTLT, or seconds per task, and we lower it by working on each term.
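
A small sketch of the equation shows how differently two levers can move the total. The helper estimate_ttlt() and all of its inputs are hypothetical, chosen for round numbers rather than taken from the sweep.

```python
def estimate_ttlt(calls, ttft, output_tokens, otps, other=0.0):
    """Hypothetical helper: the equation above, term by term, in seconds"""
    return calls * ttft + output_tokens / otps + other


# Made-up inputs: 0.5s to first token, 160 output tokens per second, no time outside the model
scenarios = {
    "starting point": estimate_ttlt(calls=4, ttft=0.5, output_tokens=800, otps=160),
    "one fewer call": estimate_ttlt(calls=3, ttft=0.5, output_tokens=800, otps=160),
    "half the output": estimate_ttlt(calls=4, ttft=0.5, output_tokens=400, otps=160),
}
print(scenarios)  # {'starting point': 7.0, 'one fewer call': 6.5, 'half the output': 4.5}
```

With these inputs, writing output is the largest term, so halving it saves five times as much as dropping a call. A workload with many short calls would tilt the other way.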

Percentiles: The median (p50) is the time that half of all tasks finish within, and p90 is the time that 90% of tasks finish within. We track both to see what latency looks like for a typical user and for a user with a slow task. When a lever moves one more than the other, prioritize the one your users feel more. A person on a call notices the long silences, while someone waiting on a finished result feels the typical wait. For rarer stalls, put a limit on the longest task.
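
The two percentiles can disagree about which configuration is faster. This sketch uses a nearest-rank percentile, which is an assumption (latency_stats.py may compute percentiles differently), on two made-up sets of task times.

```python
import math


def nearest_rank(seconds, p):
    """Hypothetical helper: the smallest time that at least p% of tasks finish within"""
    ordered = sorted(seconds)
    rank = max(1, math.ceil(p * len(ordered) / 100))
    return ordered[rank - 1]


# Made-up seconds per task for two configurations
steady = [4, 5, 5, 5, 6, 6, 6, 7, 7, 8]
spiky = [3, 3, 4, 4, 4, 5, 5, 6, 12, 15]
print(nearest_rank(steady, 50), nearest_rank(steady, 90))  # 6 7
print(nearest_rank(spiky, 50), nearest_rank(spiky, 90))  # 4 12
```

The spiky configuration wins on p50 and loses on p90, so the right pick depends on which wait your users feel.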

Timing: We record latency using timed_stream(), as seen in the next cell. It starts a clock just before sending the request and records three moments as the reply streams in: the first thinking text, the first answer text (TTFT), and the end of the reply (TTLT). OTPS is estimated separately, by fitting the equation above to the recorded sweep, in §Model, effort, and thinking.

MAX_TOKENS = 16_000  # per model call: thinking, text, and tool calls
TIME_LIMIT = 60  # seconds for a whole task in run_task(), which stops it there


def timed_stream(deadline=None, **request):
    """One streamed request. Returns (message, marks): the seconds until the first thinking text ("thinking")
    and the first answer text ("text"), each left out if none came, and until the end of the reply ("done").
    deadline: a time.perf_counter() reading. At the deadline the reply is cut off and TimeoutError raised, with no
    retry. A connection that goes completely silent can run past it: it ends once no data has arrived for as long as
    was left when the request was sent"""
    api = client.beta.messages if "betas" in request else client.messages
    for tries_left in (2, 1, 0):
        marks = {}
        start = time.perf_counter()
        if deadline is not None:
            if start >= deadline:
                raise TimeoutError
            request["timeout"] = deadline - start
        try:
            with api.stream(**request) as stream:
                # At the deadline the watchdog closes the connection, which stops the loop below with an error
                watchdog = None
                if deadline is not None:
                    left = max(0.0, deadline - time.perf_counter())
                    watchdog = threading.Timer(left, stream.close)
                    watchdog.start()
                try:
                    for event in stream:
                        if event.type == "content_block_delta":
                            kind = event.delta.type.removesuffix("_delta")
                            if kind == "text" or (kind == "thinking" and event.delta.thinking):
                                marks.setdefault(kind, time.perf_counter() - start)
                    message = stream.get_final_message()
                finally:
                    if watchdog:
                        watchdog.cancel()
            if deadline is not None and time.perf_counter() >= deadline:
                raise TimeoutError  # the watchdog may have cut the reply short
            return message, {**marks, "done": time.perf_counter() - start}
        except Exception as e:
            timed_out = isinstance(e, (anthropic.APITimeoutError, httpx2.TimeoutException))
            if deadline is not None and (timed_out or time.perf_counter() >= deadline):
                raise TimeoutError from None
            retry = (anthropic.APIStatusError, anthropic.APIConnectionError, httpx2.TransportError)
            if not isinstance(e, retry):
                raise
            # Retry everything except a request the API rejects (400 to 428)
            if not tries_left or 400 <= getattr(e, "status_code", 500) < 429:
                raise
            if deadline is not None and time.perf_counter() + 10 >= deadline:
                raise TimeoutError from None  # no time left to wait and try again
            time.sleep(10)


def token_counts(usage):
    """A reply's token counts, under the names the price table and the sweep's log use"""
    details = getattr(usage, "output_tokens_details", None)
    return {
        "input_tokens": usage.input_tokens,
        "cache_write": usage.cache_creation_input_tokens or 0,
        "cache_read": usage.cache_read_input_tokens or 0,
        "output_tokens": usage.output_tokens,
        "thinking_tokens": details.thinking_tokens if details else 0,
    }


def cached(block):
    """A copy of a content block with a cache breakpoint on it"""
    return {**block, "cache_control": {"type": "ephemeral"}}


def single_request(content, cfg=BASE, *, system, cache=False, max_tokens=MAX_TOKENS, **more):
    """A request with one user message. cache=True puts a cache breakpoint at the end of the system prompt"""
    system = [cached({"type": "text", "text": system})] if cache else system
    messages = [{"role": "user", "content": content}]
    return cfg.kwargs() | {"max_tokens": max_tokens, "system": system, "messages": messages} | more


def timed(request):
    """Sends one request. Returns its seconds and token counts, under the headings the demos' tables print"""
    message, marks = timed_stream(**request)
    counts = token_counts(message.usage)
    return {
        # the first thinking or answer text to arrive
        "first thing on screen, s": min(marks.values()),
        "first answer text, s": marks.get("text", marks["done"]),
        "done, s": marks["done"],  # TTLT
        "cache read, tokens": counts["cache_read"],
        "cache write, tokens": counts["cache_write"],
        "output tokens": counts["output_tokens"],
        "of which thinking": counts["thinking_tokens"],
    }


def compare(variants, repeats=3):
    """variants: {label: a function with no arguments that returns a dict of numbers, such as timed()'s}.
    Calls each one `repeats` times. Returns {label: the median of each number}"""
    runs = {label: [] for label in variants}
    for _ in range(repeats):  # alternating, so a change in load hits every variant
        for label, run in variants.items():
            runs[label].append(run())
    return {
        label: {k: statistics.median(r[k] for r in got) for k in got[0]}
        for label, got in runs.items()
    }


def show_medians(found, *columns):
    """Prints what compare() returns, one row for each variant"""
    show({"": label} | {k: medians[k] for k in columns} for label, medians in found.items())
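
The helpers above record seconds and token counts but not OTPS. One way to estimate it from logged tasks is a least-squares fit of the latency equation, sketched here with the time outside the model assumed to be zero. The helper fit_ttft_otps() is hypothetical, the fit used on the recorded sweep may differ, and the tasks are synthetic so the answer is known in advance.

```python
def fit_ttft_otps(logged):
    """Hypothetical helper. logged: (calls, output tokens, seconds) for each task.
    Fits seconds = calls * ttft + tokens * per_token by least squares, with no constant term"""
    cc = sum(c * c for c, t, s in logged)
    ct = sum(c * t for c, t, s in logged)
    tt = sum(t * t for c, t, s in logged)
    cs = sum(c * s for c, t, s in logged)
    ts = sum(t * s for c, t, s in logged)
    det = cc * tt - ct * ct  # zero if tokens are always proportional to calls
    ttft = (cs * tt - ts * ct) / det
    per_token = (cc * ts - ct * cs) / det
    return ttft, 1 / per_token  # OTPS is the inverse of seconds per token


# Synthetic tasks built from a TTFT of 0.5s and 200 tokens per second
shapes = [(2, 300), (3, 640), (4, 900), (5, 700)]
synthetic = [(c, t, c * 0.5 + t / 200) for c, t in shapes]
fit_ttft, fit_otps = fit_ttft_otps(synthetic)
print(f"TTFT {fit_ttft:.2f}s, OTPS {fit_otps:.0f}")  # TTFT 0.50s, OTPS 200
```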

Our example use case

For this cookbook, the running example is a desk agent at Acme Insurance, a fictional insurer. The agent takes a claim, looks up what it needs with tools, and records its answer. Acme runs the agent in two products:

  • The phone line is a voice agent that people call. It's conversational, and until the agent responds the caller sits in silence, so it needs near-real-time latency. Here Acme optimizes for TTFT.
  • The chat agent answers in a chat window. The app can show that the agent is working while it thinks, and the user expects a full result, so a slightly longer wait is acceptable. Here Acme optimizes for TTLT.

Both run the same agent on a 154-task set in desk_agent/. We measure the effect of each lever with live demo cells you can rerun and with a recorded sweep, which runs those tasks under 33 different configurations of Claude Opus 5.5, Claude Sonnet 5.5, and Claude Haiku 5.5. The next cell loads the mock data and the pieces the demos share.

POLICY_MANUAL = Path("desk_agent/_gen/policy_manual.md").read_text()  # the cost cookbook's manual
LEDGER_ROWS = Path("assets/claims_ledger.csv").read_text().splitlines()
with open("assets/claims.csv") as f:
    CLAIMS = {r["id"]: r for r in csv.DictReader(f)}
with open("assets/prior_claims.csv") as f:
    PRIORS = list(csv.DictReader(f))

MANUAL = "=== UNDERWRITING MANUAL ===\n" + POLICY_MANUAL + "\n=== END MANUAL ==="
MEMO_SYSTEM = (
    "You are a licensed auto-insurance claims adjuster. The file has already been reviewed. "
    f"Write from the facts given and the manual below.\n\n{MANUAL}"
)
QUESTION = "Which section covers rental reimbursement?"
TWO_LINES = "DECISION: <APPROVE|DENY|SUPERVISOR|SIU>\nWHY: <one sentence>"


def ledger_system(tag, ledger_rows=None):
    """A tag, MEMO_SYSTEM, then the first ledger_rows lines of the paid-claims ledger (all of it by default).
    A tag nobody has sent before makes a prefix the cache has never seen"""
    paid = "\n".join(LEDGER_ROWS[:ledger_rows])
    return f"({tag})\n\n{MEMO_SYSTEM}\n\n=== PAID CLAIMS ===\n{paid}"


def claim_record(cid):
    """What is on file for one claim: the record, the shop's estimate, and the policyholder's prior claims"""
    claim, estimate = CLAIMS[cid], Path(f"assets/estimates/{cid}.txt").read_text()
    priors = [json.dumps(p) for p in PRIORS if p["policyholder_id"] == claim["policyholder_id"]]
    return (
        f"CLAIM RECORD\n{json.dumps(claim, indent=1)}\n\nESTIMATE\n{estimate}\n"
        "PRIOR CLAIMS\n" + ("\n".join(priors) or "none")
    )


print(
    f"{len(CLAIMS)} claims · manual {len(POLICY_MANUAL):,} characters · ledger {len(LEDGER_ROWS) - 1:,} rows"
)
10 claims · manual 29,526 characters · ledger 5,050 rows

The agent starts with an underwriting manual in its system prompt and a one-line request, and every task offers it the same eight simulated tools. Five look things up and three record an answer, which is the output we grade.

Each task is one of three jobs. A letter fills the right customer-letter template from the decision on file: one or two lookups, then visible output. A quote works a claim through the manual's settlement worksheet and records the verdict and amount, which takes paging through an estimate, pricing parts, and reasoning over rules. A pre-screen finds the prior claims that count under the fraud rubric and scores the claim, searching a ledger page by page.

Within each job, tasks are sorted into difficulty levels by how much work they take, from easiest to hardest. §Putting it all together uses them to show accuracy on each job's hardest tasks.

TASKS = desk_agent.load_items("final")
print(f"{len(TASKS)} tasks")
print("tools: " + ", ".join(t["name"] for t in desk_agent.tool_specs()))
154 tasks
tools: get_claim, get_estimate, lookup_parts, search_ledger, get_template, submit_quote, submit_prescreen, submit_letter

Before you start

Before we dive into the latency optimization methods, we need to make sure we have a robust eval that shows how each lever changes overall performance, since several levers below trade capability or cost for speed. Our eval scores the 154 tasks above on accuracy, TTFT, TTLT, and cost per task.

The winning configuration has to be both accurate and fast, so we need to know what "good enough" looks like. Acme will tolerate one wrong answer in twenty, meaning at least 95% of tasks must be right. Each product has its own latency requirement: the phone line can't tolerate long silences, so it's judged on p90 TTFT, while the chat agent accepts longer sessions for hard cases, so it's judged on p50 TTLT. These targets are Acme's; your target configuration will depend on your own product, users, and tolerance for errors.
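
That selection rule can be sketched as a filter on accuracy followed by a minimum on the product's wait. The helper fastest_passing(), the setting names, and their numbers are all made up for illustration; only the 95% bar and the two measures come from Acme's targets.

```python
def fastest_passing(results, wait, bar=0.95):
    """Hypothetical helper: the setting with the lowest `wait` among those at or above the bar"""
    passing = [r for r in results if r["correct"] >= bar]
    return min(passing, key=lambda r: r[wait], default=None)  # None if nothing clears the bar


# Made-up settings, not results from the sweep
candidates = [
    {"name": "A", "correct": 0.99, "TTFT p90": 0.70, "TTLT p50": 6.0},
    {"name": "B", "correct": 0.96, "TTFT p90": 0.55, "TTLT p50": 6.5},
    {"name": "C", "correct": 0.97, "TTFT p90": 0.65, "TTLT p50": 4.0},
    {"name": "D", "correct": 0.90, "TTFT p90": 0.30, "TTLT p50": 2.0},
]
print(fastest_passing(candidates, "TTFT p90")["name"])  # B, for the phone line
print(fastest_passing(candidates, "TTLT p50")["name"])  # C, for the chat agent
```

D is the fastest on both measures but misses the accuracy bar, and the two products end up on different settings.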

We'll start from a simple agent loop with no latency levers. The next cell defines baseline_task(), which sends the conversation to the model, runs the lookups it asks for one after another, and sends the results back, until the model records an answer. A task is correct when every field it records matches the answer key.

def baseline_task(task, cfg):
    """Runs one task until it records an answer or gives up, with no latency lever applied. cfg sets the
    model, effort, and thinking. Returns its id, type, grade, and a row per model call"""
    prompt = desk_agent.system_prompt()
    tools = desk_agent.tool_specs()
    first = desk_agent.first_turn(task)
    history = [{"role": "user", "content": [{"type": "text", "text": first}]}]
    calls, recorder, nudged = [], None, False
    while True:  # no cap on calls yet
        start = time.perf_counter()
        m = client.messages.create(
            **cfg.kwargs(), max_tokens=MAX_TOKENS, system=prompt, tools=tools, messages=history
        )
        marks = {"done": time.perf_counter() - start}
        history.append({"role": "assistant", "content": m.content})  # thinking blocks included
        uses = [b for b in m.content if b.type == "tool_use"]
        calls.append(
            {"secs": marks["done"], "tools": [b.name for b in uses], **token_counts(m.usage)}
        )
        if m.stop_reason in ("max_tokens", "refusal"):  # counts as wrong
            break
        recorder = next((b for b in uses if desk_agent.is_terminal(b.name)), None)
        if recorder or (nudged and not uses):
            break
        if not uses:  # one reminder, then the task ends with nothing recorded
            nudged = True
            reminder = {"type": "text", "text": desk_agent.NUDGE_MESSAGE}
            history.append({"role": "user", "content": [reminder]})
            continue
        results = [desk_agent.call_tool(task, b.name, b.input) for b in uses]  # one after another
        blocks = [
            {"type": "tool_result", "tool_use_id": b.id, "content": r}
            | ({"is_error": True} if r.startswith("ERROR: ") else {})
            for b, r in zip(uses, results, strict=True)
        ]
        history.append({"role": "user", "content": blocks})  # one message, in call order
    recorded = {"name": recorder.name, "args": recorder.input} if recorder else None
    correct = bool(desk_agent.grade(task, recorded)["correct"])
    return {"task": task["id"], "type": task["type"], "correct": correct, "calls": calls}
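
The grading itself lives in desk_agent.grade(), which isn't shown here. A minimal sketch of an all-or-nothing field check on the same {"name", "args"} shape follows. The helper fields_match(), the answer key layout, and the field names and values are hypothetical, and the real grader removes harmless differences of form before comparing and accepts a quote's amount within 50 cents.

```python
def fields_match(recorded, key):
    """Hypothetical stand-in for a grader: correct only if the right tool recorded the answer
    and every field in the key has the expected value"""
    if recorded is None or recorded["name"] != key["name"]:
        return False  # nothing recorded, or recorded with the wrong tool
    return all(recorded["args"].get(field) == value for field, value in key["args"].items())


# Made-up answer key and answers
answer_key = {"name": "submit_quote", "args": {"verdict": "APPROVE", "amount": 1250}}
right = {"name": "submit_quote", "args": {"verdict": "APPROVE", "amount": 1250}}
wrong_amount = {"name": "submit_quote", "args": {"verdict": "APPROVE", "amount": 1200}}
print([fields_match(r, answer_key) for r in (right, wrong_amount, None)])  # [True, False, False]
```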

We'll run the baseline on all 154 tasks using Opus 5.5 at medium, its default effort, and repeat it three times to average out run-to-run variance. The tools are simulated and every call gets the same fixed network time, so our timings isolate the model. Your backend services and network will add latency of their own, which is out of scope here and covered in §Limitations. A task's seconds are the sum of its calls' TTLTs. For the first visible token, we start from the time the task's first call returned its first token (a thinking token counts) and add the time that call spent thinking, estimated as its thinking tokens divided by its output speed.
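
Those two per-task measures come down to a sum and a small adjustment. The sketch below assumes hypothetical helpers, task_seconds() and first_visible(), and made-up timings.

```python
def task_seconds(call_ttlts):
    """Hypothetical helper: a task's seconds are the sum of its calls' TTLTs"""
    return sum(call_ttlts)


def first_visible(first_token_s, thinking_tokens, otps):
    """Hypothetical helper: the first call's first token, plus its estimated thinking time"""
    return first_token_s + thinking_tokens / otps


# Made-up timings
print(task_seconds([1.0, 1.5, 2.5]))  # 5.0
print(first_visible(0.5, thinking_tokens=0, otps=125))  # 0.5
print(first_visible(0.5, thinking_tokens=250, otps=125))  # 2.5
```

When the first call doesn't think, the first visible token is just its first token. When it does, thinking can dominate the wait a caller hears.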

The next cell shows how time and tokens accumulate in one example task from our eval set.

# One task from the baseline's run, a quote.
# To run one live: show_task(baseline_task(TASKS[0], BASE), BASE)
examples = [json.loads(line) for line in open("results/examples.jsonl")]
show_task(next(row for row in examples if row["type"] == "quote"), BASE)
call             wait                                 tools called   input tokens   output tokens   of which thinking
Q1-002, call 1   1.0s                      get_claim, get_estimate         15,872             108                   0
Q1-002, call 2   1.5s   lookup_parts, search_ledger, search_ledger         16,712             194                   0
Q1-002, call 3   2.6s                                 submit_quote         17,152             335                 254
→ correct, 5.1s waiting on the model, $0.212
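
As a quick check, the task's cost can be rebuilt from the token counts in the table and the Opus 5.5 rates in PRICE. Nothing is cached in the baseline, and thinking tokens are already included in the output count. The variable names below are only for this sketch.

```python
# (input tokens, output tokens) for each call of Q1-002, from the table above
example_calls = [(15_872, 108), (16_712, 194), (17_152, 335)]
input_rate, output_rate = 4.00, 20.00  # Opus 5.5, $ per million tokens

input_usd = sum(i for i, o in example_calls) * input_rate / 1e6
output_usd = sum(o for i, o in example_calls) * output_rate / 1e6
task_usd = input_usd + output_usd
print(f"${task_usd:.3f}, {input_usd / task_usd:.0%} of it input")  # $0.212, 94% of it input
```

Most of the cost is input, because every call resends the tools, the manual, and the conversation so far.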

Now we'll do the same for the full eval suite by loading the logged runs from results/baseline.jsonl. The output shows latency, cost, and accuracy averaged across the three rounds.

BASELINE = Sweep("results/baseline.jsonl", Config)
display(BASELINE.results_table([BASE]))
for metric in ("p50", "p90"):
    each = ", ".join(f"{seconds:.1f}s" for seconds in BASELINE.stat(BASE, metric)[:, 0])
    print(f"{metric} is the average of the three rounds: {each}")
setting             correct    p50     p90   calls / task   output tokens / task   $ / task
Opus 5.5 · medium     99.0%   6.1s   11.3s            3.5                    861    $0.2512
p50 is the average of the three rounds: 6.0s, 5.9s, 6.4s
p90 is the average of the three rounds: 10.6s, 11.2s, 12.2s

And these are the resulting p50 and p90 waits that Acme's products have to beat.

from latency_stats import to_beat
MEASURES = {"Phone line": "first token p90", "Chat agent": "p50"}
display(to_beat(BASELINE, BASE, MEASURES))
product                                    wait     p50     p90   optimizes for
Phone line   seconds to the first visible token   0.56s   0.70s             p90
Chat agent                     seconds per task    6.1s   11.3s             p50

So every latency optimization we make from here on has to keep accuracy at 95% or better while beating the phone line's p90 TTFT and the chat agent's p50 TTLT. Latency is noisy (the baseline's p90 TTLT alone varied by 1.6 seconds between rounds), so we'll only call a change significant when a bootstrap test puts it at p < 0.05. With our objectives defined, let's start hillclimbing.
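
One common way to run such a test is a paired percentile bootstrap, sketched below: resample tasks with replacement, recompute the ratio of the two medians each time, and check whether the middle 95% of ratios excludes 1, which roughly corresponds to a two-sided p < 0.05. The helper p50_ratio_interval() and the timings are hypothetical, and the test in latency_stats.py may resample differently (for example, across rounds as well as tasks).

```python
import random
import statistics


def p50_ratio_interval(old, new, draws=2000, seed=0):
    """Hypothetical helper. old, new: seconds for the same tasks, in the same order.
    Returns an approximate 95% interval for median(new) / median(old)"""
    rng = random.Random(seed)
    ratios = []
    for _ in range(draws):
        picks = [rng.randrange(len(old)) for _ in old]  # the same tasks for both settings
        ratios.append(
            statistics.median(new[i] for i in picks) / statistics.median(old[i] for i in picks)
        )
    ratios.sort()
    return ratios[int(0.025 * draws)], ratios[int(0.975 * draws) - 1]


# Synthetic timings: the new setting takes 60% to 80% as long on every task
synth = random.Random(1)
old_secs = [synth.uniform(4, 12) for _ in range(154)]
new_secs = [s * synth.uniform(0.6, 0.8) for s in old_secs]
low, high = p50_ratio_interval(old_secs, new_secs)
print("significant" if high < 1 or low > 1 else "within noise")  # significant
```

Resampling the same task indices for both settings keeps the comparison paired, so a draw full of hard tasks slows both sides alike.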

Input token management

TTFT grows with the number of input tokens the model has to process before it responds, so one simple lever is to send fewer of them. When all of your input tokens are necessary, the next best option is to keep them server-side with prompt caching or message threads, so they aren't reprocessed or resent on every call.

Sending fewer tokens

To see how much time a longer prompt adds, the cell below asks each model for a one-token reply to prompts of about 17,000 tokens (the size of our tasks' prompts), 100,000 tokens, and 200,000 tokens. Each prompt is new and nothing is cached. We'll run each prompt three times and plot the fastest, which leaves out moments when the service was busy.

def read_prompt(model, ledger_rows):
    """A one-token reply to a prompt nobody has sent before, with no caching, so its seconds go to reading the
    prompt, plus a fixed overhead. Returns the prompt's tokens and the seconds"""
    paid = "\n".join((LEDGER_ROWS * 2)[:ledger_rows])
    system = f"(length {time.time_ns()})\n\n{MEMO_SYSTEM}\n\n=== PAID CLAIMS ===\n{paid}"
    request = single_request(QUESTION, Config(model, "low"), system=system, max_tokens=1)
    message, marks = timed_stream(**request)
    return message.usage.input_tokens, marks["done"]


# Ledger rows for about 17,000 prompt tokens (our tasks' size), 100,000, and 200,000
LENGTHS = (220, 3318, 7057)
runs = {(model, rows): [] for model in MODELS for rows in LENGTHS}
for repeat in range(3):
    order = list(runs)
    random.Random(repeat).shuffle(order)
    for model, rows in order:
        runs[model, rows].append(read_prompt(model, rows))

# Each point is its fastest run
CURVE = [
    {"model": NAME[model], "prompt tokens": got[0][0], "s": min(s for _, s in got)}
    for (model, rows), got in runs.items()
]
show(CURVE, places=2)
curve_chart(CURVE)
model        prompt tokens      s
Opus 5.5            17,066   0.52
Opus 5.5           100,002   0.74
Opus 5.5           199,994   0.96
Sonnet 5.5          17,066   0.44
Sonnet 5.5         100,002   0.74
Sonnet 5.5         199,994   0.94
Haiku 5.5           17,066   0.50
Haiku 5.5          100,002   0.76
Haiku 5.5          199,994   1.02

[Chart: fastest seconds to a one-token reply against prompt tokens, for each model]

Going from the desk agent's 17,000-token prompt to 200,000 tokens added about half a second on every model, or roughly a quarter of a second per 100,000 tokens. That's a large share of the phone line's 0.70-second p90 TTFT, but a small part of the chat agent's 6.1-second p50, where most of the time goes to writing output. So for a near-real-time product, trimming the prompt can be a significant latency lever.
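
The quarter-second figure can be checked from the shortest and longest prompts in the table. This sketch assumes the time grows linearly between those two points, which the middle point only roughly supports.

```python
short_tokens, long_tokens = 17_066, 199_994
# Seconds at the shortest and longest prompt, from the table above
endpoints = {"Opus 5.5": (0.52, 0.96), "Sonnet 5.5": (0.44, 0.94), "Haiku 5.5": (0.50, 1.02)}

# Assumes a straight line between the two points
per_100k = {
    model: round((slow - fast) / (long_tokens - short_tokens) * 100_000, 2)
    for model, (fast, slow) in endpoints.items()
}
print(per_100k)  # {'Opus 5.5': 0.24, 'Sonnet 5.5': 0.27, 'Haiku 5.5': 0.28}
```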

There are three approaches to sending fewer tokens:

  • Trim it. Remove the parts of the prompt the task doesn't use. For images, resize them to the resolution the task needs, because a larger image costs more tokens and takes longer to process. In a long conversation, context editing clears old tool results or thinking blocks the model no longer needs, and on the 5.5 models it leaves earlier thinking valid. If you use prompt caching, each clear restarts the cache at that point, so the next call reads everything after it cold.
  • Defer it. Keep context out of the prompt until the model needs it, also known as progressive disclosure. With tool search, tools marked defer_loading stay out of the prompt until the model's search loads the ones it needs, which tends to pay off once tool definitions run past about 10,000 tokens. Skills do the same for instructions, where parts of a system prompt move behind a skill and load only when a task calls for them.
  • Make access efficient. Give the model a narrower way to reach large context. A tool that returns the pages or fields a task needs keeps the rest of a long document out of the context. For tabular data, a CSV mounted into the code execution tool lets the model query it in a sandbox, so only the code and its output reach the context.
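
The third approach can be sketched as a tool handler that returns one page of matching rows and only the requested columns. The handler ledger_page(), the columns, and the rows are hypothetical; this is not the desk agent's search_ledger tool.

```python
import csv
import io
import json

# Made-up ledger with hypothetical columns
SAMPLE_LEDGER = """claim_id,policyholder_id,amount,notes
C1,P1,1200,long free-text note
C2,P2,300,long free-text note
C3,P1,450,long free-text note
C4,P1,900,long free-text note
"""


def ledger_page(text, policyholder_id, fields, page=1, size=2):
    """Hypothetical tool handler: one page of a policyholder's rows, with only the given fields"""
    rows = csv.DictReader(io.StringIO(text))
    matches = [r for r in rows if r["policyholder_id"] == policyholder_id]
    start = (page - 1) * size
    picked = [{f: r[f] for f in fields} for r in matches[start : start + size]]
    # "more" tells the model whether another page is worth a call
    return json.dumps({"rows": picked, "more": start + size < len(matches)})


print(ledger_page(SAMPLE_LEDGER, "P1", ["claim_id", "amount"]))
```

Only the returned string enters the context, so other policyholders' rows and unused columns cost no tokens.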

Each of these can add an extra call or more tokens downstream, so let your eval decide what your input shape should be.
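
A rough break-even shows why. This sketch takes about 0.25 seconds per 100,000 prompt tokens and the baseline's 0.56-second p50 to the first visible token as the price of one extra call. It assumes no caching and ignores any extra output, and the helper net_seconds() and its scenarios are hypothetical.

```python
def net_seconds(removed_tokens, calls, extra_calls, ttft=0.56, per_100k=0.25):
    """Hypothetical helper: change in seconds per task from keeping tokens out of every call.
    Negative is faster. Assumes no caching and no change in output tokens"""
    saved = calls * removed_tokens * per_100k / 100_000
    return extra_calls * ttft - saved


# Made-up scenarios: four calls per task, and one extra call to fetch what was deferred
for removed in (10_000, 100_000):
    print(f"{removed:,} tokens deferred: {net_seconds(removed, calls=4, extra_calls=1):+.2f}s")
# 10,000 tokens deferred: +0.46s
# 100,000 tokens deferred: -0.44s
```

Under these assumptions, deferring a small block slows the tasks that end up needing it, while deferring a large one pays for the extra call.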

Prompt caching

Our agent resends the same tools, system prompt, and conversation history on every call, and the model has to reprocess all of that content before it can start outputting tokens. Prompt caching stores the content that the model has already seen so later calls don't need to reprocess it, which makes caching a great lever for cutting TTFT. The prefix is the part at the start of the prompt that repeats from call to call, including the tools, system prompt, and prior messages, and it ends at a cache breakpoint, the marker for how much of the prompt to cache. The simplest way to start is with automatic caching: add a single top-level cache_control to your request, which places the breakpoint for you.

To add caching to the baseline, we use explicit cache breakpoints instead. This lets you place up to four breakpoints yourself, where each marks the end of a prefix that can be cached. Using more than one lets you match the parts of your prompt that change at different rates, so if a later part changes, the calls can still read the earlier ones from the cache. We'll use three of them here, with a cache_control marker on the system prompt, the first user turn, and the newest user turn. These are the lines that do it:

system = [{"type": "text", "text": prompt, "cache_control": {"type": "ephemeral"}}]
...
messages = list(history)
for k in {0, len(messages) - 1}:
    *before, last = messages[k]["content"]
    messages[k] = {"role": "user", "content": [*before, {**last, "cache_control": {"type": "ephemeral"}}]}
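
Wrapped in a function, those lines can be tried without calling the API. The names with_breakpoints() and count_breakpoints() and the sample conversation are hypothetical; the placement logic is the same as above.

```python
def with_breakpoints(prompt, history):
    """Hypothetical wrapper: marks the system prompt, the first user turn, and the newest user turn"""
    mark = {"cache_control": {"type": "ephemeral"}}
    system = [{"type": "text", "text": prompt, **mark}]
    messages = list(history)  # a new list, so history itself never carries a marker
    for k in {0, len(messages) - 1}:  # a set, so one turn is marked once when both indices match
        *earlier, last = messages[k]["content"]
        messages[k] = {"role": "user", "content": [*earlier, {**last, **mark}]}
    return system, messages


def count_breakpoints(system, messages):
    """Hypothetical helper: how many content blocks carry cache_control"""
    blocks = system + [b for m in messages for b in m["content"]]
    return sum("cache_control" in b for b in blocks)


# Made-up conversation that ends on a user turn
sample = [
    {"role": "user", "content": [{"type": "text", "text": "Quote this claim"}]},
    {"role": "assistant", "content": [{"type": "text", "text": "Which claim?"}]},
    {"role": "user", "content": [{"type": "text", "text": "The open one"}]},
]
print(count_breakpoints(*with_breakpoints("manual", sample[:1])))  # 2 on the first call
print(count_breakpoints(*with_breakpoints("manual", sample)))  # 3 on later calls
```

Marking copies matters: if the markers were written into history, each call would leave one behind and a long task would pass the limit of four.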

Each request then sends system and messages instead of prompt and history. The next cell runs our eval with and without caching on all 154 tasks.

@dataclass(frozen=True)
class CachingConfig(Config):
    """A Config that also says whether the requests were cached, to tell the two baselines apart"""

    caching: str = "on"  # or "off"

    @property
    def name(self):
        return super().name + (" · caching" if self.caching == "on" else " · no caching")


BOTH = Sweep(["results/baseline.jsonl", "results/sweep.jsonl"], CachingConfig)
no_caching = CachingConfig(caching="off")
display(BOTH.results_table([CachingConfig()], base=no_caching, waits=tuple(MEASURES.values())))
# The baseline caches from here on. Every setting in the sweep ran with caching on
SWEEP = Sweep("results/sweep.jsonl", Config)
setting                          correct   correct vs first row, points   first token p90   first token p90 vs first row    p50       p50 vs first row   calls / task   output tokens / task   $ / task
Opus 5.5 · medium · no caching     99.0%                                            0.70s                                  6.1s                                   3.5                    861    $0.2512
Opus 5.5 · medium · caching        98.4%            -0.6 (-1.6 to +0.4)             0.69s           ×0.98 (0.94 to 1.01)   6.2s   ×1.01 (0.96 to 1.06)            3.5                    856    $0.0377

Caching cut the cost per task by 85% and didn't significantly change either product's wait or accuracy. The phone line's p90 TTFT went from 0.70 to 0.69 seconds and the chat agent's p50 TTLT from 6.1 to 6.2 seconds, both within run-to-run noise. Even if that small rise in p50 were real, we'd accept it to bring the cost per task from $0.25 down to $0.04, so caching stays on from here as the new baseline to beat. Our tasks are short and average 3.5 calls on prompts of about 17,000 tokens, so there's little prefix for a cache read to skip.
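
The cost drop follows from the gap between the input and cache-read rates. This sketch prices only the repeated prefix at the Opus 5.5 rates in PRICE, assuming a fixed 17,000-token prefix and four calls. The helper prefix_usd() is hypothetical and ignores output and the conversation that grows after the prefix.

```python
def prefix_usd(tokens, calls, cache):
    """Hypothetical helper: dollars spent on a fixed prefix across a task's calls.
    cache: "off", "cold" (the first call writes it), or "warm" (an earlier request wrote it)"""
    read_input, write, read = 4.00, 5.00, 0.20  # Opus 5.5, $ per million tokens
    rate = {
        "off": calls * read_input,
        "cold": write + (calls - 1) * read,
        "warm": calls * read,
    }[cache]
    return tokens * rate / 1e6


for state in ("off", "cold", "warm"):
    print(f"{state}: ${prefix_usd(17_000, 4, state):.4f}")
# off: $0.2720
# cold: $0.0952
# warm: $0.0136
```

At these rates a cache write costs more than plain input, so a prefix sent only once is cheaper uncached, and the second call already pays the write back.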

The TTFT savings grow with the size of the prefix and the number of calls that reuse it, so on longer-horizon tasks with more turns they add up. The cell below times a two-turn conversation on a new system prompt of about 146,000 tokens, with no caching and then with the top-level cache_control added. The second turn resends the whole prompt and the first turn, which is where caching offers bigger latency wins. On that turn, usage.cache_read_input_tokens shows whether the cache was read. We run it on Haiku 5.5 at low effort, which keeps a prompt this long cheap to rerun, and report the median of five runs.

TURNS = (QUESTION, "What are its standard daily and aggregate limits?")


def long_system():
    """A system prompt of about 146,000 tokens that the cache has never seen"""
    return ledger_system(f"caching demo {time.time_ns()}")


def run_turns(system, cfg, cache):
    """Asks TURNS in one conversation. cache: turn on automatic caching. Returns the seconds until each
    answer began, and the tokens written to the cache and read from it"""
    history, calls = [], []
    for turn in TURNS:
        history.append({"role": "user", "content": turn})
        request = cfg.kwargs() | {"max_tokens": MAX_TOKENS, "system": system, "messages": history}
        if cache:
            request["cache_control"] = {"type": "ephemeral"}  # the one line that turns caching on
        m, marks = timed_stream(**request)
        history.append({"role": "assistant", "content": m.content})  # thinking blocks included
        calls.append(marks | token_counts(m.usage))
    waits = {f"turn {n}, s": c.get("text", c["done"]) for n, c in enumerate(calls, 1)}
    return waits | {
        "cache write, tokens": sum(c["cache_write"] for c in calls),
        "cache read, tokens": sum(c["cache_read"] for c in calls),
    }


cfg = Config(HAIKU, "low")
found = compare(
    {
        "BEFORE: no caching": lambda: run_turns(long_system(), cfg, cache=False),
        "AFTER: caching": lambda: run_turns(long_system(), cfg, cache=True),
    },
    repeats=5,
)
before, after = found.values()
show_medians(found, *before)
saved = before["turn 2, s"] - after["turn 2, s"]
print(f"\n→ {saved:.1f}s faster with {after['cache read, tokens']:,} tokens read from cache")
                     turn 1   turn 2   cache write, tokens   cache read, tokens
BEFORE: no caching     1.6s     1.7s                     0                    0
AFTER: caching         1.2s     0.5s               146,605              146,312

→ 1.2s faster with 146,312 tokens read from cache

These savings last only while the prefix stays identical. A dynamic field at the top of the system prompt, such as a timestamp or a request ID, changes the prefix on every request, so it never matches what's been written to cache. Put static content first, mark its end with an explicit breakpoint, and put whatever varies after it, in the newest user turn. Automatic caching alone won't do when requests share only that static part, because it puts its breakpoint on the last block.
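
Here's a minimal sketch of that layout, with a timestamp as the field that varies. The helper build_request, its arguments, and the max_tokens value are hypothetical. It only builds the request and doesn't send it.

```python
from datetime import datetime, timezone


def build_request(model, static_system, question, now=None):
    """Hypothetical helper: the static prefix first, and whatever varies in the newest user turn"""
    now = now or datetime.now(timezone.utc)
    return {
        "model": model,
        "max_tokens": 1024,  # assumption: a placeholder limit
        # The explicit breakpoint ends the part that every request shares
        "system": [{"type": "text", "text": static_system, "cache_control": {"type": "ephemeral"}}],
        # The timestamp comes after the breakpoint, so it can't change the cached prefix
        "messages": [{"role": "user", "content": f"Current time: {now.isoformat()}\n\n{question}"}],
    }
```

Two requests built this way at different times have identical system blocks, so the second can read what the first wrote.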

The same goes for the conversation. Editing an earlier turn restarts the cache from that point, and on recent models that support preserved thinking it can also get the request rejected. Changing the tools, thinking, effort, or model invalidates some or all of the cache too. So only append to messages, add any new instructions as a mid-conversation system message, and keep the model and its settings fixed. If cache reads drop to zero and you can't see why, cache diagnostics shows what changed.
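
You can also catch many of these changes before a request leaves your code. The sketch below compares a request with the one before it. The helper cache_breakers is hypothetical, and it assumes effort is set under an output_config field. It's a local sanity check and doesn't replace cache diagnostics.

```python
import copy

# Assumption: effort is set under output_config. Adjust the fields to match your requests
SETTINGS = ("model", "tools", "system", "thinking", "output_config")


def cache_breakers(previous, current):
    """Hypothetical helper: the fields of current that differ from the prefix previous sent"""
    changed = [field for field in SETTINGS if previous.get(field) != current.get(field)]
    sent = previous["messages"]
    if current["messages"][: len(sent)] != sent:  # anything but an append edits the prefix
        changed.append("messages")
    return changed


request = {"model": "some-model", "messages": [{"role": "user", "content": "Hi"}]}
previous = copy.deepcopy(request)  # a snapshot, since the history is mutated in place
request["messages"].append({"role": "assistant", "content": "Hello"})
print(cache_breakers(previous, request))  # []
```

If you move explicit cache_control markers between messages, strip them before comparing, or this check will report them as edits.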

Pre-warming

A cache entry lives five minutes by default and is refreshed each time it's read, so the first request after more than five idle minutes pays for a cold prefix. Pre-warming moves that cost off the user's path. At startup, or on a timer inside the cache's lifetime, you send the shared prefix with an explicit breakpoint on its last block and max_tokens: 0 so the model writes nothing. Use the same model, thinking configuration, and effort as the traffic that follows.

In the caching example above, the first turn is still slow because it reads all 146,000 tokens of the prompt cold. The cell below reruns that conversation with caching on, once as is and once after a pre-warm.

def prewarm(system, cfg):
    """Writes system into the cache ahead of real traffic, and returns it. cfg: that traffic's setting.
    max_tokens=0 generates nothing and can't stream"""
    request = single_request("warmup", cfg, system=system, cache=True, max_tokens=0)
    client.with_options(max_retries=2).messages.create(**request)
    return system


found = compare(
    {
        "BEFORE: no pre-warm": lambda: run_turns(long_system(), cfg, cache=True),
        "AFTER: pre-warmed": lambda: run_turns(prewarm(long_system(), cfg), cfg, cache=True),
    },
    repeats=5,
)
before, after = found.values()
show_medians(found, *before)
saved = before["turn 1, s"] - after["turn 1, s"]
more = after["cache read, tokens"] - before["cache read, tokens"]
print(f"\n→ {saved:.1f}s faster with {more:,} more tokens read from cache")

                      turn 1   turn 2   cache write, tokens   cache read, tokens
BEFORE: no pre-warm     1.0s     0.5s               146,615              146,312
AFTER: pre-warmed       0.8s     0.6s                   308              292,609

→ 0.2s faster with 146,297 more tokens read from cache

Pre-warming cut the first answer's wait from 1.0 to 0.8 seconds on this 146,000-token prompt. The saving grows with prompt length, because a cold read takes longer the more tokens it has to process, as we measured in §Sending fewer tokens. We'd pre-warm when the prefix is long and traffic comes in bursts, with quiet spells longer than the cache lives. For those spells a one-hour cache is the alternative to a timer, and where steady traffic already keeps the cache warm, a pre-warm only adds a billed request.
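
One way to avoid those wasted requests is a timer that fires only after a quiet spell. Here's a minimal sketch that assumes the default five-minute lifetime. The KeepWarm class, the 30-second margin, and the 10-second check interval are hypothetical, and send is any function that makes your pre-warm request.

```python
import threading
import time


class KeepWarm:
    """Hypothetical helper: pre-warms only when real traffic hasn't refreshed the cache lately"""

    def __init__(self, send, ttl=300.0, margin=30.0, clock=time.monotonic):
        self.send, self.clock = send, clock
        self.quiet = ttl - margin  # assumption: 30 seconds leaves the pre-warm time to land
        self.last_use = None

    def touch(self):
        """Call on every real request that shares the prefix, since each read refreshes the entry"""
        self.last_use = self.clock()

    def tick(self):
        """Pre-warms at startup or after a quiet spell. Returns whether it sent a request"""
        if self.last_use is not None and self.clock() - self.last_use < self.quiet:
            return False
        self.send()
        self.touch()
        return True

    def start(self, every=10.0):
        """Checks on a background thread. Set the returned event to stop it"""
        stop = threading.Event()

        def loop():
            while not stop.is_set():
                self.tick()
                stop.wait(every)  # keep this shorter than the margin

        threading.Thread(target=loop, daemon=True).start()
        return stop
```

Under steady traffic, touch keeps resetting the clock and the timer never sends anything.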

Message threads

Prompt caching saves the model from reprocessing the prefix, but every call still uploads the whole conversation for the API to validate and tokenize again. Message threads keep the conversation on the server so you don't have to resend it. The first call sends everything as usual and creates the thread. Each later call sends its new messages with the ID of the previous response and leaves out the system prompt, tools, and earlier turns. Here's how you'd implement it:

first = {"system": system, "messages": history, "thread": {"type": "create"}}
...
later = {"messages": [new_message], "thread": {"type": "continue", "previous_message_id": previous.id}}

A thread saves you from resending the conversation, which matters more as it fills up with images, documents, or hundreds of tool results. The cell below opens a conversation with scanned pages of Acme's claims ledger and asks a few questions about them, with and without a thread. The first call on a thread uploads the full conversation, so we report the median TTFT of the later calls, taken from the fastest of three runs. We keep cache_control on every request because threads don't cache the prompt for us.

THREADS = "message-threads-2026-08-12"
LOST = ("thread_not_found", "thread_already_continued", "thread_continue_in_flight")
PAGES = (4, 8, 16)
cfg = Config(HAIKU, "low", thinking="disabled")


def scan(rows):
    """An image block of one page of the paid claims ledger, as a 300 dpi scan of about 1 MB"""
    page = plt.figure(figsize=(8.5, 11))
    page.text(0.05, 0.96, "\n".join(rows), family="monospace", size=7, va="top", parse_math=False)
    jpeg = io.BytesIO()
    page.savefig(jpeg, format="jpg", dpi=300, pil_kwargs={"quality": 90})
    plt.close(page)
    data = base64.b64encode(jpeg.getvalue()).decode()
    return {"type": "image", "source": {"type": "base64", "media_type": "image/jpeg", "data": data}}


SCANS = [scan(LEDGER_ROWS[80 * n : 80 * (n + 1)]) for n in range(max(PAGES))]
PAID_CLAIMS = [row.split(",")[0] for row in LEDGER_ROWS[10:290:40]]
TOKENS = {
    pages: client.messages.count_tokens(
        model=cfg.model, system=MEMO_SYSTEM, messages=[{"role": "user", "content": SCANS[:pages]}]
    ).input_tokens
    for pages in PAGES
}


def run_claims(pages, thread):
    """Opens a conversation with that many scanned pages, then asks about each of PAID_CLAIMS, with caching on. thread: create a
    thread on the first call and send each later call only its new message. Returns, over the calls after the first,
    the median seconds until the answer began and the median size of the request's JSON"""
    system = f"(threads {time.time_ns()})\n\n{MEMO_SYSTEM}"
    fixed = cfg.kwargs() | {"max_tokens": MAX_TOKENS, "cache_control": {"type": "ephemeral"}}
    history = [
        {"role": "user", "content": SCANS[:pages]},
        {"role": "assistant", "content": "I have the pages."},
    ]
    previous, calls = None, []
    for claim in PAID_CLAIMS:
        history.append({"role": "user", "content": f"What was paid on {claim}?"})
        whole = fixed | {"system": system, "messages": history}
        if thread:
            whole["thread"] = {"type": "create"}
        request = whole
        if thread and previous:  # the thread holds the system prompt and the earlier messages
            request = fixed | {"messages": history[-1:]}
            request["thread"] = {"type": "continue", "previous_message_id": previous}
        start, lost = time.perf_counter(), 0.0
        try:
            m, marks = timed_stream(betas=[THREADS], **request)
        except (anthropic.NotFoundError, anthropic.BadRequestError) as e:
            details = e.body.get("error", {}).get("details") if isinstance(e.body, dict) else None
            if (details or {}).get("error_code") not in LOST:
                raise
            # The thread can't be continued, so resend the conversation on a new one. The failed call's time counts
            request, lost = whole, time.perf_counter() - start
            m, marks = timed_stream(betas=[THREADS], **request)
        calls.append(
            {
                "TTFT, s": lost + marks.get("text", marks["done"]),
                "bytes": len(json.dumps(request, default=lambda block: block.to_dict())),
            }
        )
        history.append({"role": "assistant", "content": m.content})
        previous = m.id
    ttft, size = (statistics.median(c[k] for c in calls[1:]) for k in ("TTFT, s", "bytes"))
    return {
        "TTFT, s": ttft,
        "request": f"{size / 1e6:.1f} MB" if size >= 1e6 else f"{size / 1e3:.1f} KB",
    }


runs = {(pages, thread): [] for pages in PAGES for thread in (False, True)}
for repeat in range(3):
    order = list(runs)
    random.Random(repeat).shuffle(order)
    for pages, thread in order:
        runs[pages, thread].append(run_claims(pages, thread))
show(
    [
        {"": "AFTER: caching + thread" if thread else "BEFORE: caching", "pages": pages}
        | {"prompt tokens": TOKENS[pages]}
        | min(repeats, key=lambda run: run["TTFT, s"])
        for (pages, thread), repeats in runs.items()
    ],
    places=2,
)

                          pages   prompt tokens    TTFT   request
BEFORE: caching               4          30,165   0.61s    5.6 MB
AFTER: caching + thread       4          30,165   0.40s    0.3 KB
BEFORE: caching               8          49,209   0.82s   11.2 MB
AFTER: caching + thread       8          49,209   0.48s    0.3 KB
BEFORE: caching              16          87,297   1.27s   22.3 MB
AFTER: caching + thread      16          87,297   0.63s    0.3 KB

With 16 pages, the thread halved TTFT by cutting each request from 22 MB to 0.3 KB, and the savings grew with the number of pages. The thread saves upload time, not tokens: Claude still reads the full conversation on every call, so our cost is the same with and without threads. We'd use a thread on any long or heavy multi-turn conversation, but our desk agent's typical tasks are a few calls of plain text, so there's little payload for a thread to save.
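
If only some of your conversations get heavy, you could start a thread once the payload is worth it. This sketch assumes a thread can be created on any call that sends the whole conversation, as the demo's fallback does. The helper next_request and the 1 MB cutoff are hypothetical.

```python
import json

HEAVY = 1_000_000  # bytes. Assumption: tune this cutoff on your own traffic


def next_request(fixed, system, history, thread=None, heavy=HEAVY):
    """Hypothetical helper. fixed: the settings every call sends, without system or tools.
    thread: None, or (the previous response's ID, how many messages the thread holds)"""
    if thread:
        previous, held = thread
        # Only the messages the server doesn't have yet
        follow = {"type": "continue", "previous_message_id": previous}
        return fixed | {"messages": history[held:], "thread": follow}
    whole = fixed | {"system": system, "messages": history}
    if len(json.dumps(whole)) >= heavy:  # assumes the blocks are plain dicts
        whole["thread"] = {"type": "create"}
    return whole
```

After a call that creates or continues a thread, append the reply to history and pass (reply.id, len(history)) as thread on the next call.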

Agent loop efficiency

Latency also depends on how many times an agent calls the model. This is the calls × TTFT term in our equation: an agent that takes five calls to answer pays five TTFTs, plus the tool waits in between. The levers in this section aim to make fewer calls and parallelize the calls that need to stay.
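
As a rough sketch of how much the call count matters, assume the calls run one after another with the same TTFT and OTPS, and one tool wait between each pair of calls. The helper task_seconds and all the numbers are hypothetical, not measurements.

```python
def task_seconds(calls, ttft, output_tokens, otps, tool_wait):
    """Hypothetical estimate of a sequential agent loop's total wait, in seconds"""
    waiting = calls * ttft  # one TTFT per call
    writing = output_tokens / otps  # output tokens summed over all the calls
    tools = (calls - 1) * tool_wait  # assumption: one tool wait between consecutive calls
    return waiting + writing + tools


# Illustrative values only: the same output, in five calls or in three
for calls in (5, 3):
    print(calls, f"{task_seconds(calls, 0.7, 800, 100, 0.5):.1f}s")  # 5 13.5s, then 3 11.1s
```

Under these assumptions, each call you remove saves one TTFT and one tool wait, however long the output is.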

Background compaction

On long multi-turn tasks, the conversation can eventually outgrow the model's context window. To keep going, the earlier turns have to be condensed into a summary that takes their place. The API's compaction writes that summary for you. Writing it takes time, and the ways to trigger it differ in whether a user has to wait for it. At a token threshold, the request that crosses it writes the summary first, which adds that wait to the turn. On demand, a separate request returns the summary, and if you send that request in the background, no turn waits for it at all.

Our desk agent's tasks never get long enough to reach a threshold, so we'll use a separate chat example with ten claims, each pasting in about 8K tokens. We'll run it three ways: with no compaction, with compaction at a 50K-token threshold (the lowest the API accepts), and with background compaction once the prompt passes 50K tokens.

# Helpers shared by this demo and the per-turn effort demo in Model, effort, and thinking
SESSION_SYSTEM = (
    "You are a Senior Adjuster in Acme Insurance's auto claims unit, working a queue of claims "
    "in one session. Apply the underwriting manual below. For each claim reply in exactly two "
    f"lines and nothing else:\n{TWO_LINES}\n\n{MANUAL}"
)


def new_session():
    """A system prompt that no earlier session has cached, and an empty history"""
    return f"(session {time.time_ns()})\n\n" + SESSION_SYSTEM, []


def claim_file(i):
    cid = list(CLAIMS)[i]
    comparables = "\n".join([LEDGER_ROWS[0], *LEDGER_ROWS[1 + i * 270 : 1 + (i + 1) * 270]])
    return f"{claim_record(cid)}\n\nCOMPARABLE PAID CLAIMS\n{comparables}\n\nDecide claim {cid}."


def session_request(system, messages, **more):
    """What every request on a conversation shares. Two cache breakpoints: one at the end of the system prompt,
    and one the API places at the end of the history, asked for by the top-level cache_control"""
    return BASE.kwargs() | {
        "max_tokens": MAX_TOKENS,
        "system": [cached({"type": "text", "text": system})],
        "messages": messages,
        "cache_control": {"type": "ephemeral"},
        **more,
    }


def send_turn(label, system, history, **more):
    """Sends the conversation's next request and appends the reply to history as returned, thinking included.
    Returns its row of the session's table"""
    m, marks = timed_stream(**session_request(system, history, **more))
    history.append({"role": "assistant", "content": m.content})
    # A request that compacts before it answers makes two passes, and usage.iterations lists each
    parts = [token_counts(u) for u in getattr(m.usage, "iterations", None) or [m.usage]]
    sizes = [t["input_tokens"] + t["cache_read"] + t["cache_write"] for t in parts]
    return {
        "": label,
        "wait s": marks["done"],
        "prompt tokens": max(sizes),
        "cache read, tokens": parts[-1]["cache_read"],
        "cache write, tokens": parts[-1]["cache_write"],
        "output tokens": m.usage.output_tokens,
    }


# The compaction demo: one conversation of ten claims, run three ways
COMPACT_BETA = "compact-2026-09-04"  # compaction on demand
THRESHOLD_BETA = "compact-2026-01-12"  # compaction at a token threshold
COMPACT_AT = 50_000  # prompt tokens. Also the lowest threshold the API accepts
PAUSE = 4.0  # seconds between turns, standing in for the person reading. Not counted as waiting


def summarize(system, messages):
    """Compaction on demand. Model, system, thinking, effort, and cache_control match the conversation's,
    so the request reads the conversation's cached prefix"""
    extra = {"betas": [COMPACT_BETA], "compaction": {"type": "summarize"}}
    request = session_request(system, messages, **extra)
    return client.with_options(max_retries=2).beta.messages.create(**request)


def run_session(mode):
    """Ten claims in one conversation. mode: "none", "threshold" (compact inside the request that crosses it),
    or "background" (ask for a summary between turns, swap it in when ready). Returns one row for each turn"""
    system, history = new_session()
    extra = {}
    if mode == "threshold":
        trigger = {"type": "input_tokens", "value": COMPACT_AT}
        edits = [{"type": "compact_20260112", "trigger": trigger}]
        extra = {"betas": [THRESHOLD_BETA], "context_management": {"edits": edits}}
    if mode == "background":
        extra = {"betas": [COMPACT_BETA]}  # needed once the history holds a summary
    rows = []
    pending, held = None, 0  # the summary on its way, and how many messages it covers
    with ThreadPoolExecutor(max_workers=1) as pool:
        for i in range(len(CLAIMS)):
            if pending and pending.done():
                summary, pending = pending.result(), None
                if summary.stop_reason == "compaction":
                    # Replace exactly the messages the summary covers. Later turns stay after it
                    history[:held] = [{"role": "assistant", "content": summary.content}]
            history.append({"role": "user", "content": claim_file(i)})
            row = send_turn(f"turn {i + 1}", system, history, **extra)
            rows.append(row)
            last = i + 1 == len(CLAIMS)
            if mode == "background" and not (pending or last) and row["prompt tokens"] > COMPACT_AT:
                pending, held = pool.submit(summarize, system, list(history)), len(history)
            time.sleep(0 if last else PAUSE)
    return rows


SESSIONS = {
    "no compaction": run_session("none"),
    "BEFORE: at a threshold": run_session("threshold"),
    "AFTER: in the background": run_session("background"),
}
summary = [
    {
        "": label,
        "median wait s": statistics.median(r["wait s"] for r in rows),
        "longest wait s": max(r["wait s"] for r in rows),
        "largest prompt, tokens": max(r["prompt tokens"] for r in rows),
    }
    for label, rows in SESSIONS.items()
]
show(summary)
_, before, after = (row["longest wait s"] for row in summary)
print(f"\n→ longest wait: {before:.1f}s compacting at a threshold, {after:.1f}s in the background")

                           median wait   longest wait   largest prompt, tokens
no compaction                     3.3s           5.4s                   95,881
BEFORE: at a threshold            4.1s          21.4s                   55,674
AFTER: in the background          3.3s           4.9s                   69,755

→ longest wait: 21.4s compacting at a threshold, 4.9s in the background

Compacting at a threshold left one turn waiting 21.4 seconds while the summary was written. In the background, the longest wait was 4.9 seconds, in line with the 5.4 seconds with no compaction. The tradeoff is a bigger prompt, about 70,000 tokens at its peak against 56,000 at a threshold, because the turns sent while the summary was being written still carried the full history. If your conversations run long enough to compact and someone waits on every turn, we'd compact in the background and ask for the summary early enough that those turns still fit in the context window.
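
To put a number on "early enough", work backward from the context window. This is a conservative sketch that assumes you know roughly how many tokens a turn adds at most, how long a summary takes, and how quickly turns can arrive. The helper background_trigger and all the values are hypothetical.

```python
import math


def background_trigger(window, max_tokens, turn_tokens, summary_s, turn_s):
    """Hypothetical helper: the largest prompt size at which to ask for the summary.
    turn_tokens: the most a turn adds. turn_s: the shortest time from one turn to the next"""
    in_flight = math.ceil(summary_s / turn_s)  # turns that can go out before the summary is ready
    # One more turn, because the prompt that crosses the trigger can overshoot it by up to a turn
    return window - max_tokens - (in_flight + 1) * turn_tokens


# Illustrative values only. Use your model's window and your own measurements
print(background_trigger(200_000, 16_000, 10_000, summary_s=20, turn_s=7))  # 144000
```

Any trigger at or below that value leaves room for the in-flight turns and their replies. A lower one also keeps prompts smaller, at the price of compacting more often.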

Subagents

When a task splits into independent pieces, each piece can go to a subagent. With the Messages API, a subagent is just another request with its own messages array. It sees the context you give it and returns its answer to the main agent. Sent together, the pieces run in parallel and the task waits for the slowest one. If you're building on the Agent SDK or Claude Managed Agents, both have their own subagent support.

In the cell below, Opus 5.5 is the main agent deciding a claim, and it needs three facts from the claim record first. In the first run it looks them up itself, one turn at a time in its own conversation. In the second it hands them to three faster, cheaper Haiku 5.5 subagents and decides from their answers. Only Opus gets the underwriting manual, since the subagents just look up facts. Every request runs at low effort, and we'll check their answers to ensure accuracy doesn't degrade.

# Three facts the manual's fraud score (§5.1) turns on. Each is a lookup in the claim record
QUESTIONS = [
    "How many days passed between the loss and the report, and is a reason for the delay on file?",
    "How many prior claims fell in the 36 months before the loss date?",
    "Was a police report filed?",
]
CLAIM = claim_record("CLM-008")
ONE_LINE = "Answer in one terse line."
DECIDE = f"Decide the claim from these findings. Reply in exactly two lines:\n{TWO_LINES}"
ANSWER = "SUPERVISOR"  # the manual's fraud score comes to 4, and 3 to 5 means supervisor review
ORCHESTRATOR, SUBAGENT = Config(OPUS, "low"), Config(HAIKU, "low")
BEFORE, AFTER = "BEFORE: Opus 5.5 answers in turn", "AFTER: Haiku 5.5 subagents side by side"
GRADES = {BEFORE: [], AFTER: []}  # whether each decision matched ANSWER


def reply(cfg, system, messages):
    """Sends one conversation and adds the reply to it. Returns the seconds"""
    message, marks = timed_stream(**cfg.kwargs(), max_tokens=8192, system=system, messages=messages)
    messages.append({"role": "assistant", "content": message.content})
    return marks["done"]


def text(messages):
    """The text of the conversation's last reply"""
    return "".join(b.text for b in messages[-1]["content"] if b.type == "text")


def decide(messages, label):
    """The orchestrator, which has the manual, decides from the conversation so far. Returns the seconds"""
    messages.append({"role": "user", "content": DECIDE})
    secs = reply(ORCHESTRATOR, MEMO_SYSTEM, messages)
    GRADES[label].append(f"DECISION: {ANSWER}" in text(messages))
    return secs


def one_agent():
    """The orchestrator answers each question in turn in its own conversation, then decides. Returns the
    seconds"""
    messages, secs = [], 0.0
    for i, question in enumerate(QUESTIONS):
        ask = f"{question} {ONE_LINE}"
        messages.append({"role": "user", "content": f"{CLAIM}\n\n{ask}" if i == 0 else ask})
        secs += reply(ORCHESTRATOR, MEMO_SYSTEM, messages)
    decision = decide(messages, BEFORE)
    return {"answers, s": secs, "decision, s": decision, "total, s": secs + decision}


def subagent(question):
    """One subagent: a request with its own messages array and no manual. Returns its seconds and answer"""
    messages = [{"role": "user", "content": f"{CLAIM}\n\n{question} {ONE_LINE}"}]
    return reply(SUBAGENT, "You are a claims assistant.", messages), text(messages)


def with_subagents():
    """Subagents answer the questions side by side, then the orchestrator decides from their answers. Returns
    the seconds"""
    with ThreadPoolExecutor(max_workers=len(QUESTIONS)) as pool:
        found = list(pool.map(subagent, QUESTIONS))
    findings = "\n".join(f"{q}\n{answer}" for q, (_, answer) in zip(QUESTIONS, found, strict=True))
    messages = [{"role": "user", "content": f"{CLAIM}\n\nSubagents' findings:\n{findings}"}]
    secs = max(s for s, _ in found)
    decision = decide(messages, AFTER)
    return {"answers, s": secs, "decision, s": decision, "total, s": secs + decision}


found = compare({BEFORE: one_agent, AFTER: with_subagents}, repeats=5)
for label, medians in found.items():
    medians["decisions right"] = f"{sum(GRADES[label])}/{len(GRADES[label])}"
show_medians(found, "answers, s", "decision, s", "total, s", "decisions right")
before, after = (medians["total, s"] for medians in found.values())
print(f"\n→ with subagents the task waits ×{after / before:.2f} as long")

                                          answers   decision   total   decisions right
BEFORE: Opus 5.5 answers in turn             6.8s       3.1s    9.5s               5/5
AFTER: Haiku 5.5 subagents side by side      1.5s       4.2s    5.7s               5/5

→ with subagents the task waits ×0.60 as long

With subagents the task took 5.7 seconds instead of 9.5, and all five decisions were correct. The three answers came back in 1.5 seconds instead of 6.8 because they ran in parallel on a faster model, which more than made up for a slower decision (4.2 seconds against 3.1). So when a task splits into independent lookups or checks, hand them to small subagents and give each one only the context it needs. We chose Haiku 5.5 for speed, which suits simple lookups like these. Subtasks that need more judgment may call for a larger model, but we'd still expect a speedup, because the subagents would still run in parallel.

If your subagents start with the same long context, such as a shared document, and you launch them all at once, each one reads the document uncached, because the cache entry isn't ready until the first response begins. To fix that, pre-warm the shared context, or send one subagent first and the rest once its reply starts streaming.
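
Here's a minimal sketch of the second option. The helper staggered is hypothetical, and it assumes stream is your own function that sends one subagent's request and yields its text as it arrives.

```python
import threading
from concurrent.futures import ThreadPoolExecutor


def staggered(stream, questions):
    """Hypothetical helper: sends the first question alone, and the rest once its reply begins.
    Assumption: stream(question) yields strings. Returns the answers in the order asked"""
    started = threading.Event()

    def lead(question):
        parts = []
        try:
            for chunk in stream(question):
                started.set()  # the response has begun, so the shared prefix should be cached
                parts.append(chunk)
        finally:
            started.set()  # don't leave the others waiting if the first request fails
        return "".join(parts)

    def follow(question):
        return "".join(stream(question))

    with ThreadPoolExecutor(max_workers=len(questions)) as pool:
        first = pool.submit(lead, questions[0])
        started.wait()
        rest = [pool.submit(follow, question) for question in questions[1:]]
        return [future.result() for future in (first, *rest)]
```

The later subagents start one TTFT behind, but their own prefix reads come from cache. If the model thinks before it answers, have stream yield an empty string on the first event so they don't also wait out the thinking.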

Prefetch and bigger pages

Sometimes your code knows which tool call the model will make first. When it does, your code can make that call itself, outside the agent loop, and put the result in the first user turn. Every desk agent task starts with get_claim for the claim the request names, and a quote also needs get_estimate for page 1 of that claim's estimate. Prefetch runs those lookups up front, which saves the model a round trip. Bigger pages doubles the estimate lines or ledger rows each lookup returns, so tasks that page through results need fewer lookups. Both make the opposite trade from §Sending fewer tokens, adding input tokens to make fewer calls and pay fewer TTFTs.
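
As a sketch of the prefetch idea, and not the desk agent's own code, the function below runs those lookups and writes their results into the first user turn. The name prefetched_turn, the tool arguments (claim_id, page), and the wording of the note are assumptions.

```python
import json


def prefetched_turn(request, claim_id, is_quote, get_claim, get_estimate):
    """Hypothetical helper: the first user turn, with the predictable lookups already done"""
    # Assumption: the tools take claim_id and page, and return text
    lookups = [("get_claim", get_claim, {"claim_id": claim_id})]
    if is_quote:
        lookups.append(("get_estimate", get_estimate, {"claim_id": claim_id, "page": 1}))
    results = [f"{name} {json.dumps(args)}\n{tool(**args)}" for name, tool, args in lookups]
    # Naming each call and its arguments tells the model what it doesn't need to ask for again
    note = "These lookups have already been run for you:\n\n" + "\n\n".join(results)
    return {"role": "user", "content": f"{request}\n\n{note}"}
```

The tools stay in the request, since the model may still need another claim or a later page.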

These lines replace the baseline's setup of tools and the first turn:

prefetch, big_pages = "prefetch" in cfg.loop, "big_pages" in cfg.loop
...
tools = desk_agent.tool_specs(big_pages=big_pages)
first = desk_agent.first_turn(task, prefetch=prefetch, big_pages=big_pages)

And the table below shows prefetching and bigger pages each applied to our baseline eval.

LEVERS = ("prefetch", "bigger pages")
SWEEP.results_table([BASE.with_loop(name) for name in LEVERS])

setting                            correct   correct vs first row, points    p50       p50 vs first row     p90       p90 vs first row   calls / task   output tokens / task   $ / task
Opus 5.5 · medium                    98.4%                                  6.2s                          11.8s                                   3.5                    856    $0.0377
Opus 5.5 · medium + prefetch         99.4%            +1.0 (+0.0 to +2.1)   5.3s   ×0.87 (0.82 to 0.90)   12.1s   ×1.02 (0.90 to 1.08)            2.4                    846    $0.0340
Opus 5.5 · medium + bigger pages     98.5%            +0.2 (-1.4 to +1.6)   5.5s   ×0.90 (0.85 to 0.94)   11.4s   ×0.96 (0.86 to 1.01)            3.3                    829    $0.0373

Prefetch saved about one call per task and cut p50 by 13%. Bigger pages saved fewer calls and cut p50 by 10%. Neither lever changed p90 or accuracy significantly. Given those wins on p50 latency, we recommend prefetching whatever lookup your task always does first, such as pulling the order a refund request refers to, and returning bigger pages where tasks page through long results.

Programmatic tool calling

In a normal tool loop, the model is sampled again after every round of tool calls. It asks for a call, your code runs it, and the result goes back into the conversation before the model can ask for the next one. A job that pages through 20 results one after another pays for 20 of those round trips, each with its own TTFT. The model also reads every result in full, even when all it needs is their total.

With programmatic tool calling, the model writes one script that makes all the tool calls from a code execution container. The model isn't sampled between those calls and reads only what the script prints (see the cookbook). The tradeoff is a fixed overhead for starting the container and writing the script, and every call the script makes still goes out to your code and back. Programmatic tool calling pays off on jobs with many calls or large results. Skip it when the model needs to read each result before choosing the next call, or when a job makes only a few calls with small results.

In the demo below, the model adds up a year of insurance payouts from a tool that returns them one page at a time. With direct calls, the model has to ask for each page in turn. With a script, code fetches the pages and the model reads only the total.

PAGE = 20
PAID = [row | {"paid_usd": float(row["paid_usd"])} for row in csv.DictReader(LEDGER_ROWS)]
LIST_CLAIMS = {
    "name": "list_paid_claims",
    "description": (
        f"One page of the claims paid in a state on one year's losses, {PAGE} to a page, the most the "
        "API returns. For the next page, pass the last page's next_cursor. Returns JSON: "
        '{"rows": [{"claim_id": str, "loss_date": "YYYY-MM-DD", "type": str, "paid_usd": float}], '
        '"next_cursor": str or null}. next_cursor is null on the last page.'
    ),
    "input_schema": {
        "type": "object",
        "properties": {
            "state": {"type": "string", "description": "Two letters"},
            "year": {"type": "integer"},
            "cursor": {"type": "string"},
        },
        "required": ["state", "year"],
    },
}


def list_paid_claims(state, year, cursor=None):
    """The simulated API. A cursor is the last claim of the page before, so no page can be asked for ahead of time"""
    rows = [r for r in PAID if (r["state"], r["loss_date"][:4]) == (state, str(year))]
    claim_ids = [r["claim_id"] for r in rows]
    if cursor and cursor not in claim_ids:
        return "ERROR: unknown cursor"
    start = claim_ids.index(cursor) + 1 if cursor else 0
    page = [{k: v for k, v in r.items() if k != "state"} for r in rows[start : start + PAGE]]
    more = start + PAGE < len(rows)
    return json.dumps({"rows": page, "next_cursor": page[-1]["claim_id"] if more else None})


REPORT = (
    "A regulator wants our Texas payouts on 2022 losses: the total paid, and the claim type we paid "
    "the most on."
)
REPORT_SYSTEM = (
    "You are an analyst in Acme Insurance's auto claims unit. Answer from the paid-claims API, using "
    "every matching claim. End with exactly two lines:\n"
    "TOTAL: <dollars and cents>\nTOP TYPE: <claim type>"
)
REPORT_KEY = "TOTAL: 2110804.91\nTOP TYPE: collision"  # worked out from the ledger
SCRIPTS = "code_execution_20260120"


def run_report(cfg, scripted):
    """Answers REPORT with the one tool, which the model calls directly or (scripted) from a script it writes"""
    tools, extra = [LIST_CLAIMS], {"cache_control": {"type": "ephemeral"}}
    if scripted:  # the pages go to the script, so the prompt doesn't grow: nothing to cache
        sandbox = {"type": SCRIPTS, "name": "code_execution"}
        tools, extra = [sandbox, LIST_CLAIMS | {"allowed_callers": [SCRIPTS]}], {}
    request = cfg.kwargs() | {"max_tokens": MAX_TOKENS, "system": REPORT_SYSTEM, "tools": tools}
    history, secs, tokens = [{"role": "user", "content": REPORT}], [], 0
    while len(secs) < 40:
        m, marks = timed_stream(**request, messages=history, **extra)
        secs.append(marks["done"])
        tokens += m.usage.output_tokens
        history.append({"role": "assistant", "content": m.content})
        if m.container:
            extra["container"] = m.container.id  # a paused script resumes only in its own container
        # A script's calls come back as tool_use too, and their results must be the whole message
        results = [
            {"type": "tool_result", "tool_use_id": b.id, "content": list_paid_claims(**b.input)}
            for b in m.content
            if b.type == "tool_use"
        ]
        if results:
            history.append({"role": "user", "content": results})
        elif m.stop_reason != "pause_turn":
            break
    answer = next((b.text for b in reversed(m.content) if b.type == "text"), "")
    reply = answer.replace("$", "").replace(",", "")
    return {
        "fetching pages, s": sum(secs[:-1]),
        "answering, s": secs[-1],
        "total, s": sum(secs),
        "output tokens": tokens,
        "correct": reply.rstrip().endswith(REPORT_KEY),
    }


before, after = run_report(BASE, scripted=False), run_report(BASE, scripted=True)
show([{"": "BEFORE: direct calls"} | before, {"": "AFTER: from a script"} | after])
saved, fewer = (before[k] - after[k] for k in ("total, s", "output tokens"))
print(f"\n→ {saved:.1f}s faster from a script, with {fewer:,} fewer output tokens")

                       fetching pages   answering   total   output tokens   correct
BEFORE: direct calls            17.3s       29.6s   46.8s           5,262      True
AFTER: from a script            26.8s        9.2s   36.0s             816      True

→ 10.8s faster from a script, with 4,446 fewer output tokens

Fetching the pages took 9.5 seconds longer from the script, but answering took 20.4 seconds less, so the whole job finished about 11 seconds sooner. Fetching was slower because those requests include writing the script. Answering was faster because the script added up the payouts in code and printed the total, so the model only had to report it. With direct calls, the model had to add up every payout from every page itself, which took about 4,400 more output tokens.
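
The model writes its own script on each run, so the code below is only a sketch of the work such a script does. The name payout_report is hypothetical, and the tool is passed in as a plain function, which may not be how the container exposes it.

```python
import json
from collections import defaultdict


def payout_report(fetch, state, year):
    """Hypothetical sketch: follows the cursor to the last page and keeps only the totals.
    Assumption: fetch behaves like list_paid_claims, and at least one claim matches"""
    cents, cursor = defaultdict(int), None
    while True:
        page = json.loads(fetch(state, year, cursor))
        for row in page["rows"]:
            cents[row["type"]] += round(row["paid_usd"] * 100)  # whole cents avoid float drift
        cursor = page["next_cursor"]
        if cursor is None:
            break
    total = sum(cents.values())
    top = max(cents, key=cents.get)
    return f"TOTAL: {total // 100}.{total % 100:02d}\nTOP TYPE: {top}"
```

Printing that result puts two lines in front of the model, however many pages the loop read.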

Programmatic tool calling helps most when a job ends in a sum, a filter, or a count, which code does better than the model. Our desk agent tasks take only a few calls with small results, so we left programmatic tool calling out of the final sweep.

Output token management

With input tokens and turns settled, the other variables in our latency formula concern output. The model writes output tokens one at a time, so every token it doesn't write shortens TTLT, thinking included. If your application needs only a decision and a one-line reason, every paragraph of explanation around that is time the user shouldn't need to wait on.
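
For a single call, a rough version of that relationship follows from the definitions of the three metrics. It assumes OTPS is steady and that TTFT is measured to the first generated token, thinking included. The symbols N and ΔN are introduced here for illustration.

```latex
% N: output tokens. Assumes a constant OTPS
\mathrm{TTLT} \approx \mathrm{TTFT} + \frac{N_{\text{thinking}} + N_{\text{answer}}}{\mathrm{OTPS}},
\qquad
\Delta\mathrm{TTLT} \approx \frac{\Delta N}{\mathrm{OTPS}}
```

At a hypothetical 100 tokens per second, cutting 500 tokens of either kind saves about 500 / 100 = 5 seconds.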

Prompting for shorter answers

While it may sound trivial, you can simply ask Claude to emit fewer tokens. Outlining the output shape you want, ideally with an example, keeps the model from over-narrating its way to the answer. The cell below asks the model to decide the same claim twice. The first time it can answer however it likes. The second time it has to reply in exactly two lines, a decision and a one-sentence reason.

question = claim_record("CLM-008") + "\n\nWrite up your decision on this claim."
shaped = f"{MEMO_SYSTEM}\n\nRespond in exactly two lines and nothing else:\n{TWO_LINES}"
found = compare(
    {
        "BEFORE: free-form": lambda: timed(single_request(question, system=MEMO_SYSTEM)),
        "AFTER: two lines asked for": lambda: timed(single_request(question, system=shaped)),
    }
)
show_medians(found, "done, s", "output tokens", "of which thinking")
before, after = found.values()
saved = before["done, s"] - after["done, s"]
fewer = before["of which thinking"] - after["of which thinking"]
print(f"\n→ asking for two lines: {saved:.1f}s sooner, with {fewer:,.0f} fewer thinking tokens")

                              done   output tokens   of which thinking
BEFORE: free-form            46.4s           4,913               2,083
AFTER: two lines asked for    4.9s             433                 296

→ asking for two lines: 41.5s sooner, with 1,787 fewer thinking tokens

Asking for two lines cut the decision from 46.4 seconds to 4.9. The model thought less too, about 300 tokens instead of 2,100, so asking for a shorter answer also shortened the reasoning. If your task requires deep reasoning but only a brief output, use structured outputs for the answer and use effort to set how much the model thinks. We recommend asking for a shape wherever the model writes more than anyone reads.
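
A prompt only asks for a shape, so it's worth checking that the reply has it. This is a minimal sketch for TWO_LINES, which asks for a DECISION: line with one of the four labels below, followed by a WHY: line. The parse_two_lines helper is hypothetical.

```python
import re

# The line format and the set of decision labels from TWO_LINES
TWO_LINE_REPLY = re.compile(r"DECISION: (APPROVE|DENY|SUPERVISOR|SIU)\nWHY: (.+)")


def parse_two_lines(text):
    """Returns (decision, reason), or None if the reply isn't exactly those two lines"""
    match = TWO_LINE_REPLY.fullmatch(text.strip())
    return match.groups() if match else None


print(parse_two_lines("DECISION: DENY\nWHY: The loss is excluded."))
# ('DENY', 'The loss is excluded.')
```

A None result means a retry, which costs a full extra call, so track how often it happens.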

No commentary

We can also prompt the agent not to narrate between tool calls. The table below compares the baseline with a version that adds this instruction to the system prompt:

Write no text outside your tool calls: no plans, notes, summaries or explanations. Nobody reads that text, and the customer waits while you write it. Fill in the recorder call's arguments exactly as the manual asks.

SWEEP.results_table([BASE.with_loop("no commentary")])
setting                             correct   correct vs first row, points    p50       p50 vs first row     p90       p90 vs first row   calls / task   output tokens / task   $ / task
Opus 5.5 · medium                     98.4%                                  6.2s                          11.8s                                   3.5                    856    $0.0377
Opus 5.5 · medium + no commentary     99.5%            +1.2 (+0.1 to +2.3)   6.0s   ×0.97 (0.93 to 1.02)   12.0s   ×1.01 (0.92 to 1.08)            3.5                    836    $0.0376

The no-commentary instruction changed neither p50 nor p90 significantly for our use case. It had little to cut, because Opus 5.5 wrote about the same amount with or without it (836 output tokens per task, compared with 856). Accuracy rose by a significant 1.2 points, which may come from the instruction's last sentence about filling in the recorder's arguments rather than from cutting commentary. This configuration is still worth testing when nobody reads the text your agent writes between tool calls, but check accuracy on each model you'd run it with, because commentary can help keep the model on track on long-horizon tasks.

Structured outputs

Structured outputs enforce a shape rather than ask for one, by constraining the response to a JSON schema sent in output_config.format. The reply is then only the JSON, so there's no preamble to generate and no retry for output that fails to parse. The first request with a new schema takes longer, because the API has to turn the schema into rules that limit what the model can write. Those rules stay cached for 24 hours after their last use. Our desk agent already answers by using a custom tool that constrains model output like structured outputs, so a schema would save it nothing. If a free-text answer would come with a preamble or need parsing, send a schema instead, and keep it stable, because a changed or rarely used schema pays that first-request wait again.
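
A request for a decision and a one-line reason might look like the sketch below. The schema's fields, the decision labels, the max_tokens value, and both helper functions are assumptions for illustration, and the reply at the end is a stand-in rather than a real API response.

```python
import json
from types import SimpleNamespace

# Defined once at module level so every request sends the same schema
DECISION_SCHEMA = {
    "type": "object",
    "properties": {
        # Assumption: these field names and labels
        "decision": {"type": "string", "enum": ["APPROVE", "DENY", "SIU", "SUPERVISOR"]},
        "why": {"type": "string"},
    },
    "required": ["decision", "why"],
    "additionalProperties": False,
}


def decision_request(model, claim):
    """Builds the keyword arguments for a Messages API request (hypothetical helper)"""
    return {
        "model": model,
        "max_tokens": 16_000,
        "messages": [{"role": "user", "content": claim}],
        "output_config": {"format": {"type": "json_schema", "schema": DECISION_SCHEMA}},
    }


def read_decision(content):
    """Parses the JSON in the reply's text blocks, skipping any thinking blocks"""
    return json.loads("".join(b.text for b in content if b.type == "text"))


# A stand-in for message.content
reply = [SimpleNamespace(type="text", text='{"decision": "SIU", "why": "Dates conflict."}')]
print(read_decision(reply)["decision"])  # SIU
```

Building the schema per request, for example with an enum that changes by claim, would give up the cached rules.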

Model, effort, and thinking

How many tokens a call writes also depends on how much the model thinks, and how fast they arrive depends on the model and its speed. The levers here change how much the model reasons or which model does the reasoning. That sets your application's intelligence ceiling, which is the hardest problem it can still handle. A lower effort or a smaller model may pass every task in your eval and still fail a harder request that shows up later. That's why these levers come after the ones that leave the model alone. The exception is fast mode, which serves the same Opus 5.5, just faster.

Fast mode

Fast mode runs Opus 5.5 with a faster inference configuration, which gives up to 2.5 times the OTPS at two times the sticker price. The tables below compare fast mode with standard Opus 5.5 across effort levels.

for effort in reversed(EFFORTS):
    standard = Config(effort=effort)
    display(SWEEP.results_table([replace(standard, speed="fast")], base=standard, rounds=True))
setting                       correct   correct vs first row, points    p50       p50 vs first row   p50 ratio in each round     p90       p90 vs first row   p90 ratio in each round   calls / task   output tokens / task   $ / task
Opus 5.5 · high                 99.4%                                  6.6s                                                    13.2s                                                             3.5                    943    $0.0399
Opus 5.5 · high · fast mode     99.2%            -0.2 (-1.2 to +1.0)   2.9s   ×0.44 (0.42 to 0.47)            0.47 0.51 0.36    5.4s   ×0.41 (0.35 to 0.45)            0.39 0.47 0.37            3.5                    961    $0.0804
setting                         correct   correct vs first row, points    p50       p50 vs first row   p50 ratio in each round     p90       p90 vs first row   p90 ratio in each round   calls / task   output tokens / task   $ / task
Opus 5.5 · medium                 98.4%                                  6.2s                                                    11.8s                                                             3.5                    856    $0.0377
Opus 5.5 · medium · fast mode     99.2%            +0.8 (-0.6 to +2.1)   2.8s   ×0.45 (0.43 to 0.47)            0.47 0.51 0.38    5.0s   ×0.42 (0.37 to 0.46)            0.46 0.45 0.36            3.5                    869    $0.0766
setting                      correct   correct vs first row, points    p50       p50 vs first row   p50 ratio in each round     p90       p90 vs first row   p90 ratio in each round   calls / task   output tokens / task   $ / task
Opus 5.5 · low                 98.1%                                  5.3s                                                    11.8s                                                             3.4                    755    $0.0348
Opus 5.5 · low · fast mode     97.7%            -0.4 (-1.9 to +1.0)   2.5s   ×0.47 (0.45 to 0.49)            0.50 0.54 0.38    5.0s   ×0.42 (0.38 to 0.48)            0.44 0.47 0.36            3.4                    764    $0.0699

At every effort, fast mode cut p50 and p90 by 53% to 59%. Accuracy didn't change significantly, but the cost per task about doubled ($0.0766, compared with $0.0377 at medium). If seconds are worth twice the standard price and the task needs Opus-5.5-level intelligence, then fast mode fits. If your tasks are made of many short calls, fast mode might not be worth it because its gain is mostly in OTPS rather than TTFT.
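
A back-of-the-envelope model shows why the shape of your calls matters. This sketch assumes each call costs a fixed time plus its output tokens divided by OTPS, and that fast mode raises only OTPS, by the full 2.5 times. The fixed time, the standard OTPS, and both workloads are made-up numbers.

```python
def task_seconds(calls, tokens_per_call, fixed_s, otps):
    """Estimates a task's seconds as fixed time plus generation time, per call"""
    return calls * (fixed_s + tokens_per_call / otps)


FIXED_S, OTPS = 0.5, 150  # assumptions: seconds per call, tokens per second
SPEEDUP = 2.5  # the upper bound quoted for fast mode

for label, calls, tokens in [("10 short calls", 10, 30), ("1 long call", 1, 3_000)]:
    standard_s = task_seconds(calls, tokens, FIXED_S, OTPS)
    fast_s = task_seconds(calls, tokens, FIXED_S, OTPS * SPEEDUP)
    print(f"{label}: {standard_s:.1f}s -> {fast_s:.1f}s")
# 10 short calls: 7.0s -> 5.8s
# 1 long call: 20.5s -> 8.5s
```

Under these assumptions the short calls get about 17% faster and the long call about 59% faster, for the same doubled price.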

Effort

Effort sets how thorough the model is. In terms of tokens, that means how much it spends on thinking, text, and tool calls. With adaptive thinking, the model itself decides how much to think and effort steers it. Lower effort trades some capability for fewer tokens and calls, which shortens a call's TTLT and leaves OTPS about where it was. Note that available effort levels and defaults vary from model to model and generation to generation; for Opus 5.5 in the table below, the default is medium.

ON_BASELINE_LOOP = SWEEP.pick(**LOOPS["baseline loop"])
table([SWEEP.result_row(Config(effort=effort), BASE, "medium") for effort in reversed(EFFORTS)])
setting             correct   correct vs medium, points    p50          p50 vs medium     p90          p90 vs medium   calls / task   output tokens / task   $ / task
Opus 5.5 · high       99.4%         +1.0 (+0.0 to +2.1)   6.6s   ×1.07 (1.03 to 1.12)   13.2s   ×1.12 (1.04 to 1.24)            3.5                    943    $0.0399
Opus 5.5 · medium     98.4%                               6.2s                          11.8s                                   3.5                    856    $0.0377
Opus 5.5 · low        98.1%         -0.2 (-1.3 to +0.8)   5.3s   ×0.87 (0.83 to 0.91)   11.8s   ×1.00 (0.87 to 1.06)            3.4                    755    $0.0348

At low, Opus 5.5's p50 fell by a significant 13%, with no significant change in p90 or accuracy. At high, p50 rose 7% and p90 12%, both significant, and accuracy didn't change significantly. Those results suggest that Opus 5.5 at medium effort might be more than our eval tasks need, and we could win back latency by reducing effort. In general, start at the model's default, step down until your eval shows accuracy slipping, and raise effort only when the gain justifies the extra wait. We'll do this empirically in §Putting it all together.
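
The step-down rule can be sketched as a short loop. The accuracy_at callback, which would run your eval at one effort level, and the one-point tolerance are assumptions. For simplicity it compares point estimates, where a real decision should also look at confidence intervals.

```python
EFFORT_LEVELS = ["low", "medium", "high"]  # lowest first; varies by model


def lowest_passing_effort(accuracy_at, default="medium", max_drop=1.0):
    """Steps down from the default until accuracy falls more than max_drop points"""
    baseline, chosen = accuracy_at(default), default
    for effort in reversed(EFFORT_LEVELS[: EFFORT_LEVELS.index(default)]):
        if baseline - accuracy_at(effort) > max_drop:
            break  # this level slips too far, so keep the one above it
        chosen = effort
    return chosen


# Opus 5.5's accuracy at each effort, from the table
measured = {"high": 99.4, "medium": 98.4, "low": 98.1}
print(lowest_passing_effort(measured.__getitem__))  # low
```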

Per-turn effort

You can also change effort within a conversation, say from low to high when a hard problem comes in. On the 5.5 models, use the per-message form, which preserves your prompt cache: append a system message with empty content and the new effort level. Changing the top-level output_config.effort would instead invalidate cached messages, so be sure to use the following syntax:

{"role": "system", "content": [], "output_config": {"effort": "high"}}

The per-message form works on all 5.5 models with adaptive thinking, but not with Haiku 5.5's thinking off or Sonnet 5.5's between_tools (see §Thinking off). In the cell below, Opus 5.5 decides four claims in one conversation at high effort. Only the fourth claim is hard, so if we match effort to difficulty, the first three can run at low, with a message raising effort to high for the fourth.

EFFORT_BETA = "mid-conversation-output-config-2026-07-01"
# Three routine claims, then one we want more care on
SESSION = ("CLM-001", "CLM-004", "CLM-005", "CLM-008")
KEY = {"CLM-001": "APPROVE", "CLM-004": "SIU", "CLM-005": "DENY", "CLM-008": "SUPERVISOR"}
BEFORE, AFTER = "BEFORE: high on every claim", "AFTER: low, then high for the last claim"
GRADES = {BEFORE: [], AFTER: []}  # whether each decision matched KEY


def work_session(label):
    """Decides the SESSION claims in one conversation on Opus 5.5. Returns the seconds"""
    system, history = new_session()
    effort = "high" if label == BEFORE else "low"
    secs = []
    for n, cid in enumerate(SESSION, 1):
        if label == AFTER and n == len(SESSION):
            # Raise effort in a message, which keeps the cache
            history.append({"role": "system", "content": [], "output_config": {"effort": "high"}})
        history.append({"role": "user", "content": claim_file(list(CLAIMS).index(cid))})
        extra = {"betas": [EFFORT_BETA], "output_config": {"effort": effort}}
        secs.append(send_turn(cid, system, history, **extra)["wait s"])
        answer = "".join(b.text for b in history[-1]["content"] if b.type == "text")
        GRADES[label].append(f"DECISION: {KEY[cid]}" in answer)
    return {
        "first three claims, s": sum(secs[:-1]),
        "last claim, s": secs[-1],
        "total, s": sum(secs),
    }


found = compare(
    {BEFORE: lambda: work_session(BEFORE), AFTER: lambda: work_session(AFTER)}, repeats=5
)
for label, medians in found.items():
    medians["decisions right"] = f"{sum(GRADES[label])}/{len(GRADES[label])}"
show_medians(found, "first three claims, s", "last claim, s", "total, s", "decisions right")
before, after = (medians["total, s"] for medians in found.values())
print(f"\n→ {before - after:.1f}s sooner with low effort on the routine claims")

                                           first three claims   last claim   total   decisions right
BEFORE: high on every claim                             12.6s         4.3s   17.3s             20/20
AFTER: low, then high for the last claim                 9.3s         3.7s   13.0s             20/20

→ 4.3s sooner with low effort on the routine claims

Running the three routine claims at low saved 3.3 seconds, and the conversation finished 4.3 seconds sooner while preserving 100% accuracy. So run routine turns at low and raise effort in a message only for the turns that need it. In production, something has to decide which turns those are, such as the task type or a classifier. How much you save depends on your mix of turns, so measure it on your own conversations.
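
Routing by task type could look like this minimal sketch. The task types and the add_turn helper are hypothetical, and it assumes the conversation's top-level effort is low and never changes.

```python
ROUTINE_TYPES = {"glass", "towing"}  # hypothetical task types that run at low


def add_turn(history, text, task_type, current_effort):
    """Appends a user turn, preceded by an effort message only when effort changes"""
    wanted = "low" if task_type in ROUTINE_TYPES else "high"
    if wanted != current_effort:
        history.append({"role": "system", "content": [], "output_config": {"effort": wanted}})
    history.append({"role": "user", "content": text})
    return wanted


history, effort = [], "low"  # matches the top-level output_config.effort
for text, task_type in [("claim A", "glass"), ("claim B", "injury")]:
    effort = add_turn(history, text, task_type, effort)
    history.append({"role": "assistant", "content": "..."})  # stand-in for the reply

print([m["role"] for m in history])
# ['user', 'assistant', 'system', 'user', 'assistant']
```

Unknown task types fall through to high here, which errs toward accuracy over speed.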

Model

A smaller model, like Sonnet or Haiku, usually writes output tokens faster, which shortens tasks where most of the time goes to writing output. That's true of our desk agent, where output tokens add more to a task's seconds than the fixed cost of each call. The next cell measures how fast each model writes by comparing every call's seconds with its output tokens. How much longer a call takes for each extra token gives OTPS, and what's left over is the fixed time every call takes, roughly TTFT plus network time.

# The three models at medium effort and standard speed
MEDIUM = [
    cfg
    for cfg in ON_BASELINE_LOOP
    if cfg.effort == "medium" and cfg.thinking == "adaptive" and cfg.speed == "standard"
]
rows = []
for setting in MEDIUM:
    a, b = SWEEP.fit(setting)  # a call's seconds = a + b per 100 output tokens
    calls = SWEEP.value(setting, "calls")
    out = SWEEP.value(setting, "output_tokens")
    rows.append(
        {
            "setting": setting.name,
            "output tokens per second": round(100 / b),
            "calls / task": calls,
            "output tokens / task": round(out),
            # what calls and tokens each add to the average task's seconds
            "from calls, s": calls * a,
            "from tokens, s": out * b / 100,
        }
    )
display(table(rows))
speed_chart(SWEEP, MEDIUM)

setting               output tokens per second   calls / task   output tokens / task   from calls   from tokens
Opus 5.5 · medium                          153            3.5                    856         1.9s          5.6s
Sonnet 5.5 · medium                        236            3.3                    870         1.0s          3.7s
Haiku 5.5 · medium                         581            3.9                  2,492         1.2s          4.3s

[Output image: each call's seconds against its output tokens, for the three models at medium effort]

Haiku 5.5 is the fastest model in the current lineup, writing 581 tokens a second against Sonnet 5.5's 236 and Opus 5.5's 153. But faster tokens don't always mean a faster task. Notice how Haiku 5.5's calls stretch much further right in the chart, because it writes more tokens to finish the same task: 2,492 per task, compared with 856 on Opus 5.5. Smaller models write faster, but that doesn't make them more efficient.
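
To get the same two numbers from your own call logs, fit a line to seconds against output tokens. This sketch uses ordinary least squares, which is an assumption about the method rather than a copy of SWEEP.fit, and the four calls are made-up data.

```python
from statistics import mean


def fit_calls(tokens, secs):
    """Fits seconds = a + b per 100 output tokens by least squares. Returns (a, b)"""
    xs = [t / 100 for t in tokens]
    x_bar, y_bar = mean(xs), mean(secs)
    covariance = sum((x - x_bar) * (y - y_bar) for x, y in zip(xs, secs))
    b = covariance / sum((x - x_bar) ** 2 for x in xs)
    return y_bar - b * x_bar, b


# Made-up calls: output tokens and seconds for each
a, b = fit_calls([100, 300, 500, 900], [1.0, 2.0, 3.0, 5.0])
print(f"fixed time {a:.1f}s, {100 / b:.0f} output tokens per second")
# fixed time 0.5s, 200 output tokens per second
```

The fit needs calls of varied lengths, since calls that are all the same size can't separate the slope from the fixed time.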

The table below compares Sonnet 5.5 and Haiku 5.5 at high, medium, and low against the Opus 5.5 baseline. Watch accuracy and output tokens as well as the seconds.

SMALLER = [cfg for cfg in ON_BASELINE_LOOP if cfg.model != OPUS and cfg.thinking == "adaptive"]
SWEEP.results_table(SMALLER, rounds=True)
setting               correct   correct vs first row, points    p50       p50 vs first row   p50 ratio in each round     p90       p90 vs first row   p90 ratio in each round   calls / task   output tokens / task   $ / task
Opus 5.5 · medium       98.4%                                  6.2s                                                    11.8s                                                             3.5                    856    $0.0377
Sonnet 5.5 · high       97.5%            -0.8 (-2.5 to +0.8)   4.0s   ×0.65 (0.61 to 0.69)            0.64 0.68 0.64    8.7s   ×0.74 (0.67 to 0.83)            0.76 0.69 0.78            3.4                  1,008    $0.0201
Sonnet 5.5 · medium     94.4%            -3.9 (-6.4 to -1.3)   3.5s   ×0.57 (0.53 to 0.62)            0.56 0.58 0.57    8.1s   ×0.69 (0.59 to 0.74)            0.63 0.68 0.76            3.3                    870    $0.0184
Sonnet 5.5 · low        95.3%            -3.1 (-5.2 to -1.0)   3.4s   ×0.55 (0.51 to 0.59)            0.53 0.57 0.55    7.9s   ×0.67 (0.58 to 0.71)            0.61 0.68 0.71            3.3                    827    $0.0178
Haiku 5.5 · high        97.5%            -0.9 (-2.1 to +0.2)   4.9s   ×0.79 (0.75 to 0.85)            0.83 0.72 0.81   15.7s   ×1.33 (1.10 to 1.47)            1.51 1.09 1.44            4.0                  3,441    $0.0028
Haiku 5.5 · medium      96.0%            -2.4 (-4.8 to +0.0)   4.0s   ×0.64 (0.60 to 0.69)            0.69 0.60 0.64   12.2s   ×1.03 (0.81 to 1.13)            1.10 0.88 1.14            3.9                  2,492    $0.0023
Haiku 5.5 · low         90.4%           -8.0 (-11.0 to -5.3)   3.6s   ×0.58 (0.55 to 0.62)            0.64 0.53 0.58    9.8s   ×0.82 (0.68 to 0.94)            0.98 0.66 0.87            3.8                  2,017    $0.0020

At medium, the same effort as the Opus 5.5 baseline, Sonnet cut the median task time by 2.7 seconds and Haiku by 2.2. Sonnet beat Haiku because it wrote far fewer output tokens, even though Haiku emitted its tokens faster. That's even more apparent at p90, where Haiku at high took 3.9 seconds longer than Opus. Both Sonnet and Haiku were less accurate at medium, however, by 3.9 and 2.4 points respectively (Haiku's interval just reaches zero), so the time they save comes out of quality. And while cost per task falls steadily with model size, by about 2x on Sonnet and 16x on Haiku, accuracy and latency don't. Haiku at high scored 2.2 points higher than Sonnet at low but took 7.8 seconds longer at p90.

The lesson here is to compare settings on your eval rather than by model size and sticker price alone, as we do in §Putting it all together. For speed, we recommend moving only jobs that need little reasoning to a smaller model.
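
That comparison can be sketched as picking the fastest setting that clears an accuracy bar. The rows come from the table of smaller models, while the bars and the fastest_passing helper are hypothetical.

```python
# (setting, % correct, p50 s, p90 s), from the table
SETTINGS = [
    ("Opus 5.5 · medium", 98.4, 6.2, 11.8),
    ("Sonnet 5.5 · high", 97.5, 4.0, 8.7),
    ("Sonnet 5.5 · medium", 94.4, 3.5, 8.1),
    ("Sonnet 5.5 · low", 95.3, 3.4, 7.9),
    ("Haiku 5.5 · high", 97.5, 4.9, 15.7),
    ("Haiku 5.5 · medium", 96.0, 4.0, 12.2),
    ("Haiku 5.5 · low", 90.4, 3.6, 9.8),
]
COLUMN = {"p50": 2, "p90": 3}


def fastest_passing(bar, metric):
    """Returns the quickest setting at or above the accuracy bar, or None"""
    passing = [row for row in SETTINGS if row[1] >= bar]
    return min(passing, key=lambda row: row[COLUMN[metric]])[0] if passing else None


print(fastest_passing(97, "p50"))  # Sonnet 5.5 · high
print(fastest_passing(98, "p50"))  # Opus 5.5 · medium
```

Moving the bar by one point changes the model, so set the bar before you look at the seconds.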

Thinking off

Thinking is the reasoning a model writes before and between its answers and tool calls. It's a large part of what makes a model capable, so turning it off is for when speed matters more than accuracy. Haiku 5.5 is the only one of the three models that accepts thinking: {"type": "disabled"}, and Sonnet 5.5's lowest thinking setting is thinking: {"type": "between_tools"}, which turns off up-front thinking. Both work only at high effort or below.
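
Those rules fit in a small lookup, sketched here. The family keys and the least_thinking helper are hypothetical, and it assumes Opus 5.5 stays on adaptive thinking, where effort is the way to make it think less.

```python
# Hypothetical keys; the values are the settings described for each model
LOWEST_THINKING = {"haiku": "disabled", "sonnet": "between_tools", "opus": "adaptive"}
HIGH_OR_BELOW = {"low", "medium", "high"}


def least_thinking(family, effort):
    """Returns the thinking parameter that thinks least for this model family"""
    kind = LOWEST_THINKING[family]
    if kind != "adaptive" and effort not in HIGH_OR_BELOW:
        raise ValueError(f"{kind} works only at high effort or below")
    return {"type": kind}


print(least_thinking("sonnet", "high"))  # {'type': 'between_tools'}
```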

We ran Haiku 5.5 with thinking off at all three effort levels, and the cell below compares each against Haiku 5.5 at high with thinking on.

# Against Haiku 5.5 at high with thinking on, not the Opus 5.5 baseline
THINKING_ON = Config(HAIKU, "high")
THINKING_OFF = [cfg for cfg in ON_BASELINE_LOOP if cfg.thinking == "disabled"]
SWEEP.results_table(THINKING_OFF, base=THINKING_ON, rounds=True)
setting                             correct   correct vs first row, points    p50       p50 vs first row   p50 ratio in each round     p90       p90 vs first row   p90 ratio in each round   calls / task   output tokens / task   $ / task
Haiku 5.5 · high                      97.5%                                  4.9s                                                    15.7s                                                             4.0                  3,441    $0.0028
Haiku 5.5 · high · thinking off       73.5%         -24.0 (-27.8 to -20.2)   3.7s   ×0.76 (0.71 to 0.79)            0.75 0.77 0.76    8.9s   ×0.56 (0.50 to 0.61)            0.56 0.56 0.57            3.8                  1,962    $0.0020
Haiku 5.5 · medium · thinking off     70.9%         -26.6 (-30.7 to -22.5)   3.4s   ×0.71 (0.67 to 0.74)            0.72 0.70 0.69    7.7s   ×0.49 (0.46 to 0.55)            0.47 0.48 0.52            3.8                  1,739    $0.0019
Haiku 5.5 · low · thinking off        72.0%         -25.5 (-29.7 to -21.0)   3.3s   ×0.67 (0.62 to 0.69)            0.70 0.68 0.63    7.6s   ×0.48 (0.44 to 0.53)            0.45 0.51 0.49            3.8                  1,574    $0.0017

At high, turning thinking off cut Haiku 5.5's p50 by 1.2 seconds and its p90 by 6.8, but accuracy fell 24 points. Lowering effort saved a little more time, and accuracy stayed just as low. The speed gains cost roughly one answer in four, so for your own agents, we recommend keeping thinking off only if your eval shows accuracy holding.

Sonnet 5.5's between_tools works differently from turning thinking off. It skips the thinking before a reply's first output and keeps a lighter amount between tool calls. That saves time only when a reply would otherwise open with a long think. Our desk agent's replies always start with a lookup, which leaves nothing to skip. But it makes a bigger difference when we prompt for a long written reply. The cell below asks Sonnet 5.5 at high to write up its decision on a claim, once with adaptive thinking and once with between_tools, and checks whether each decision is right.

MEMO_DECISION = (
    claim_record("CLM-008") + "\n\nWrite an adjudication memo covering coverage analysis, damages, "
    "fraud review, authority, and a final recommendation. End the memo with exactly these two "
    f"lines:\n{TWO_LINES}"
)
MEMO_GRADES = {"adaptive": [], "between_tools": []}


def sonnet_memo(thinking):
    """Streams the memo on Sonnet 5.5 at high effort. Returns its seconds and token counts"""
    cfg = Config(SONNET, "high", thinking=thinking)
    message, marks = timed_stream(**single_request(MEMO_DECISION, cfg, system=MEMO_SYSTEM))
    text = "".join(b.text for b in message.content if b.type == "text")
    decision = text.rpartition("DECISION:")[2].partition("WHY")[0]
    MEMO_GRADES[thinking].append("SUPERVISOR" in decision)
    counts = token_counts(message.usage)
    return {
        "first thing on screen, s": min(marks.values()),
        "done, s": marks["done"],
        "output tokens": counts["output_tokens"],
        "of which thinking": counts["thinking_tokens"],
    }


found = compare(
    {
        "BEFORE: adaptive thinking": lambda: sonnet_memo("adaptive"),
        "AFTER: between_tools": lambda: sonnet_memo("between_tools"),
    },
    repeats=5,
)
for medians, grades in zip(found.values(), MEMO_GRADES.values(), strict=True):
    medians["decisions right"] = f"{sum(grades)}/{len(grades)}"
show_medians(found, *next(iter(found.values())))
before, after = found.values()
print(
    f"\n→ text on screen {before['first thing on screen, s'] - after['first thing on screen, s']:.1f}s sooner "
    f"with between_tools, and done {before['done, s'] - after['done, s']:.1f}s sooner"
)

                            first thing on screen    done   output tokens   of which thinking   decisions right
BEFORE: adaptive thinking                   15.8s   33.9s           4,633               1,944               5/5
AFTER: between_tools                         0.5s   23.2s           3,217                   0               3/5

→ text on screen 15.2s sooner with between_tools, and done 10.7s sooner

With adaptive thinking, Sonnet 5.5 thought for about 1,900 tokens before writing, which left the user waiting 15.8 seconds for the first text. between_tools put text on screen in half a second and emitted its last token 10.7 seconds sooner. Yet speed came at the cost of accuracy again, with just three out of five decisions correct. So you can use Sonnet 5.5 with between_tools to cut TTFT and TTLT on reasoning-heavy tasks that a user waits on, but be sure to check accuracy on your evals.

Limiting the longest task

The levers so far shorten p50 and p90 latency, but none of them bounds p99. Our application needs levers that mitigate the most extreme wait times, which are often caused by erroneous trajectories like a call that stalls, a reply that runs on, or a loop that keeps looking things up. Limits come in two kinds: a stop is enforced from outside the model, by your code or by the API, while a signal is a count the model can see and pace itself to. You can count tokens, calls, or seconds to know when a task has gone on too long, using the following mechanisms:

Limit                        Kind                 What it counts
max_tokens                   Stop, by the API     Tokens
A task budget                Signal               Tokens
A turn cap                   Stop, by your code   Calls
A last-call message          Signal               Calls
A timeout                    Stop, by your code   Seconds
A clock shown to the model   Signal               Seconds

Stops and signals work best together. A stop alone cuts the task off with no answer, and a signal alone won't help if a call stalls. With both, the model sees the limit coming and answers before the stop has to act. Pick the limit that matches the problem: seconds when a user is waiting, calls when loops are the risk, and tokens when replies run long.

Tokens: max_tokens and a task budget

max_tokens is a hard cap on how many tokens the model can emit in a single reply. The model doesn't see it, so a lower cap doesn't necessarily make it write less. The cap covers tool calls as well as text, and thinking too whenever it's on, so a low cap can end a request before any answer is written. Set it high enough that real answers don't reach it, and catch stop_reason: "max_tokens" the way you'd catch an error.
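
A request that hits the cap still succeeds, so your code has to turn it into an error. One minimal sketch follows, where TruncatedReply and create_complete are hypothetical names and create stands for a callable such as client.messages.create.

```python
from types import SimpleNamespace


class TruncatedReply(Exception):
    """Raised when a reply ended because it reached max_tokens (hypothetical)"""


def create_complete(create, **request):
    """Sends one request and raises if the reply was cut off"""
    message = create(**request)
    if message.stop_reason == "max_tokens":
        raise TruncatedReply(f"reply reached max_tokens={request['max_tokens']}")
    return message


def cut_off(**request):
    """Stand-in for the API that always hits the cap"""
    return SimpleNamespace(stop_reason="max_tokens")


try:
    create_complete(cut_off, max_tokens=16_000)
except TruncatedReply as error:
    print(error)  # reply reached max_tokens=16000
```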

A task budget, the API's limit on a whole agent loop's tokens, is a signal and isn't deterministically enforced. It's one allowance of tokens shared by every request in the loop, counting thinking, tool calls, tool results, and text. The model paces its work to the remaining budget, and too tight a budget can make it stop early or skip steps. A budget limits seconds only indirectly, so when your limit is in seconds, the clock below is a better fit.

Calls: a turn cap and a last-call message

A cap on model calls is a crude stop for a loop that never records an answer. These lines stop the loop at TURN_CAP, 16 calls, and tell the model after its 15th call that its next is its last:

while len(calls) < desk_agent.TURN_CAP:
    ...
    if len(calls) == desk_agent.TURN_CAP - 1:
        results = [f"{r}\n\n{desk_agent.TURN_CAP_MESSAGE}" for r in results]

Without the message, the cap would end the task mid-lookup with no answer, but with it the model spends its last call recording its best answer.
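
The cap and the message together can be run end to end with a stand-in model. This is a simplified sketch rather than the desk agent's loop: the message wording, the record_answer tool name, the action format, and the one tool call per turn are all assumptions.

```python
TURN_CAP = 16
LAST_CALL = "Your next call is your last. Record your best answer now."  # assumed wording


def run_loop(call_model, run_tool):
    """Returns (answer, calls made). The answer is None if the cap fired first"""
    results, calls = [], 0
    while calls < TURN_CAP:
        action = call_model(results)
        calls += 1
        if action["tool"] == "record_answer":  # hypothetical answer tool
            return action["input"], calls
        results = [run_tool(action)]
        if calls == TURN_CAP - 1:  # the signal, one call before the stop
            results = [f"{r}\n\n{LAST_CALL}" for r in results]
    return None, calls


def looping_model(results):
    """Stand-in model that keeps looking things up until it sees the message"""
    if any(LAST_CALL in r for r in results):
        return {"tool": "record_answer", "input": "SUPERVISOR"}
    return {"tool": "lookup", "input": "CLM-008"}


print(run_loop(looping_model, lambda action: "nothing new"))  # ('SUPERVISOR', 16)
```

A model that ignores the message still stops at 16 calls, so the caller has to handle the None case.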

Seconds: a timeout and a clock

The model has no clock of its own, so it can't innately tell the difference between one second and ten minutes. If your task needs to complete in some amount of time, add the elapsed time against that limit to the end of the newest user message before each request. The model will pace its work to finish inside that limit and usually finishes well before it. The code snippet below adds a clock to our baseline, measured against a 60-second TIME_LIMIT:

def add_clock(message, seconds):
    """Adds the elapsed time, against the limit, to the end of a user message"""
    clock, last = f"elapsed {seconds:.0f}s / {TIME_LIMIT}s", message["content"][-1]
    if last["type"] == "tool_result":
        last["content"] += f"\n\n{clock}"
    else:
        message["content"].append({"type": "text", "text": clock})


task_start = time.perf_counter()
while True:
    add_clock(history[-1], time.perf_counter() - task_start)  # the newest message only
    ...

Each earlier clock stays where it is, so the cached prefix still matches on the next request. In case the model doesn't respect the clock, also define a timeout in code. Set each stop above what your healthy tasks need, so it only catches runaway ones, and decide what the user sees when one fires, such as a partial answer, a retry, or a handoff. Before you set any of these stops, count how often each would have fired on your recorded tasks, since each of those tasks would have ended with no answer. The next cell does that for the sweep.

rows = []
for model, name in NAME.items():
    runs = [line for (cfg, _), got in SWEEP.rows.items() if cfg.model == model for line in got]
    outputs = [tokens for line in runs for tokens in line["call_output_tokens"]]
    rows.append(
        {
            "model": name,
            "task runs": len(runs),
            f"over {TIME_LIMIT}s": sum(line["secs"] > TIME_LIMIT for line in runs),
            "most calls in a task": max(len(line["call_secs"]) for line in runs),
            f"calls at {MAX_TOKENS:,} output tokens": sum(t >= MAX_TOKENS for t in outputs),
        }
    )
show(rows)

model        task runs   over 60s   most calls in a task   calls at 16,000 output tokens
Opus 5.5         6,893          0                      5                               0
Sonnet 5.5       2,760          0                      5                               0
Haiku 5.5        5,519          0                      8                               1

In the sweep, a 60-second timeout wouldn't have ended any of the 15,172 task runs, no task took more than 8 of its 16 calls, and only 1 call reached MAX_TOKENS. The stops cost almost nothing while capping how long any user waits, so run_task() in §Putting it all together keeps all three, plus the last-call message. We didn't proceed with a task budget or a clock because our tasks are short and take few calls, which leaves the model little to pace.
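
A timeout on the whole task, rather than on one request, means giving each call only the time that's left. This sketch is not run_task() itself. It assumes a hypothetical step callable that makes one model call, returns an answer or None, and raises TimeoutError when its timeout runs out.

```python
import time

HANDOFF = "Connecting you to a person."  # assumed fallback for when the stop fires


def run_with_deadline(step, limit_s=60, now=time.perf_counter):
    """Runs steps until one answers or the task's time limit passes"""
    start = now()
    while True:
        remaining = limit_s - (now() - start)
        if remaining <= 0:
            return HANDOFF
        try:
            answer = step(timeout=remaining)  # a stalled call can't outlast the task
        except TimeoutError:
            return HANDOFF
        if answer is not None:
            return answer


# A fake clock that reads 0s, 10s, then 70s, and a step that never answers
ticks = iter([0, 10, 70])
print(run_with_deadline(lambda timeout: None, now=lambda: next(ticks)))
# Connecting you to a person.
```

If step wraps the Python SDK, it would need to translate anthropic.APITimeoutError, and the client's automatic retries can stretch a call past its timeout unless you lower max_retries.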

User experience design

No matter how good a model or harness is, there's always some wait. In user-facing applications, how long that wait feels matters just as much as how long it is. The levers in this section put something on screen sooner, which shortens the perceived wait even when the total time stays the same.

Streaming

Streaming sends the reply as it's generated, so the user starts reading at its first token instead of waiting for the whole reply. The API delivers the reply as a series of events, each carrying the next piece of text or tool input, and your application shows each piece as it arrives. Turning it on takes one change, streaming each request instead of calling create(). In the Python SDK it looks like this:

with client.messages.stream(**request) as stream:
    for text in stream.text_stream:
        print(text, end="", flush=True)  # show each piece as it arrives
    message = stream.get_final_message()

Streaming can also save time in an agent loop. A reply's tool calls arrive one after another, and each finishes streaming before the reply does, so your loop can start each tool as soon as its call arrives instead of waiting for the whole reply. Fine-grained tool streaming goes a step further and streams each tool's input as it's written, though the input may not be valid JSON until it's complete. Your application should stream whenever a user watches the reply arrive and start tools early when replies carry several tool calls.
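
Starting tools early might look like the sketch below, which reads stream events as plain dictionaries and launches each tool when its content block closes. The start_tools_early helper, the run_tool callable, and the sample events are assumptions for illustration, and the SDK yields event objects with attributes rather than dictionaries.

```python
import json
from concurrent.futures import ThreadPoolExecutor


def start_tools_early(events, run_tool):
    """Starts each tool as soon as its call finishes streaming. Returns results by call id"""
    open_calls, futures = {}, {}
    with ThreadPoolExecutor() as pool:
        for event in events:
            kind, index = event["type"], event.get("index")
            if kind == "content_block_start" and event["content_block"]["type"] == "tool_use":
                open_calls[index] = (event["content_block"], [])
            elif kind == "content_block_delta" and index in open_calls:
                open_calls[index][1].append(event["delta"]["partial_json"])
            elif kind == "content_block_stop" and index in open_calls:
                block, pieces = open_calls.pop(index)
                tool_input = json.loads("".join(pieces) or "{}")  # complete only at the stop
                # Runs in the background while later events keep arriving
                futures[block["id"]] = pool.submit(run_tool, block["name"], tool_input)
    return {call_id: future.result() for call_id, future in futures.items()}


# Made-up events for one tool call whose input arrives in two pieces
EVENTS = [
    {"type": "content_block_start", "index": 0,
     "content_block": {"type": "tool_use", "id": "call_1", "name": "lookup", "input": {}}},
    {"type": "content_block_delta", "index": 0,
     "delta": {"type": "input_json_delta", "partial_json": '{"claim": '}},
    {"type": "content_block_delta", "index": 0,
     "delta": {"type": "input_json_delta", "partial_json": '"CLM-008"}'}},
    {"type": "content_block_stop", "index": 0},
    {"type": "message_stop"},
]
print(start_tools_early(EVENTS, lambda name, args: f"{name} {args['claim']}"))
# {'call_1': 'lookup CLM-008'}
```

Early starts are safest for read-only tools, since a stream that fails partway can't undo a tool that has already run.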

UI during thinking state

Streaming only helps once output tokens are being emitted. With thinking on, the model thinks before it writes its answer, and by default the API doesn't send that thinking to the client. The display field defaults to "omitted", which is also our baseline's setting. With it, nothing reaches the screen until the model finishes thinking. But if you set display to "summarized", then the API streams a readable summary of thinking as it goes, so the user sees the model working instead of a blank screen.

In an agent loop, the short progress updates that Opus 5.5 and Sonnet 5.5 write between tool calls arrive as thinking, so an interface left on the default also goes quiet while the agent works. Setting display to "updates" (in beta, with the thinking-display-updates-2026-08-18 header) keeps the reasoning hidden and returns those notes as readable text. Without any API setting, your interface can also show which tool is running, such as "Searching the ledger…", which keeps the screen from going quiet. Sonnet 5.5's between_tools removes the empty screen another way, by skipping the up-front thinking instead of showing it, as discussed in §Thinking off.
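
One way to combine these is to sort stream events into thinking text, status lines, and answer text, as in this minimal sketch. The tool name, the status wording, the screen_updates helper, and the sample events are hypothetical, and events are shown as plain dictionaries.

```python
STATUS = {"search_ledger": "Searching the ledger…"}  # hypothetical tool name


def screen_updates(events):
    """Yields (kind, text) for everything worth showing while a reply streams"""
    for event in events:
        if event["type"] == "content_block_start":
            block = event["content_block"]
            if block["type"] == "tool_use":
                yield "status", STATUS.get(block["name"], "Working…")
        elif event["type"] == "content_block_delta":
            delta = event["delta"]
            if delta["type"] == "thinking_delta" and delta["thinking"]:
                yield "thinking", delta["thinking"]  # skips empty thinking text
            elif delta["type"] == "text_delta":
                yield "text", delta["text"]


# Made-up events: a thinking summary, then a tool call
SAMPLE = [
    {"type": "content_block_delta",
     "delta": {"type": "thinking_delta", "thinking": "Checking coverage"}},
    {"type": "content_block_start",
     "content_block": {"type": "tool_use", "name": "search_ledger"}},
]
for kind, text in screen_updates(SAMPLE):
    print(kind, text)
# thinking Checking coverage
# status Searching the ledger…
```

Keeping the three kinds separate lets the interface style thinking and status lines differently from the answer.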

The cell below streams one memo, outside the agent loop, with the thinking omitted and then summarized. Watch the first thing on screen column.

MEMO = (
    claim_record("CLM-008") + "\n\nWrite an adjudication memo covering coverage analysis, damages, "
    "fraud review, authority, and a final recommendation."
)


def memo(display):
    thinking = {"type": "adaptive", "display": display}
    return timed(single_request(MEMO, system=MEMO_SYSTEM, thinking=thinking))


found = compare(
    {
        "BEFORE: thinking omitted": lambda: memo("omitted"),
        "AFTER: thinking summarized": lambda: memo("summarized"),
    },
    repeats=5,
)
show_medians(found, "first thing on screen, s", "first answer text, s", "done, s", "output tokens")
before, after = found.values()
print(
    f"\n→ the screen stays empty for {before['done, s']:.1f}s without streaming, "
    f"{before['first thing on screen, s']:.1f}s streaming with the thinking omitted, "
    f"and {after['first thing on screen, s']:.1f}s with it summarized"
)

                             first thing on screen   first answer text    done   output tokens
BEFORE: thinking omitted                     26.3s               26.3s   64.5s           6,923
AFTER: thinking summarized                    4.2s               25.1s   58.2s           6,339

→ the screen stays empty for 64.5s without streaming, 26.3s streaming with the thinking omitted, and 4.2s with it summarized

The summary put text on screen 22.1 seconds sooner. Showing the thinking shouldn't change how long the model takes to answer, and the small differences in answer and finish time are within run-to-run variance. For an agent that someone follows on screen, we recommend showing something while it thinks, whether a summary of the thinking, the "updates" display, or a status line naming the current tool.

Putting it all together

Now that we've covered the different levers, let's decide which ones cut latency most for Acme's phone line (p90 TTFT) and chat agent (p50 TTLT). Testing every combination would blow past a reasonable budget, so we'll narrow the field first. Based on what the earlier sections showed, we'll sort the levers into those that have no negative impact on cost or accuracy, those that don't fit our use case, and those that need further testing. Then we'll shortlist what's left and run every combination, letting each product pick the fastest setting that clears its quality bar.
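
The two measures read different parts of the same set of runs: the phone line cares about a slow start, and the chat agent cares about a typical finish. A minimal sketch of both, assuming one TTFT and one TTLT per task and a nearest-rank percentile (our harness may compute percentiles differently); the timings and the percentile helper are hypothetical.

```python
import math


def percentile(values, p):
    """Nearest-rank percentile: the smallest value with at least p% of values at or below it"""
    ordered = sorted(values)
    rank = max(math.ceil(p * len(ordered) / 100), 1)
    return ordered[rank - 1]


# Made-up (TTFT, TTLT) pairs in seconds, one per task
tasks = [
    (0.5, 2.0), (0.5, 2.1), (0.6, 2.4), (0.6, 2.5), (0.6, 2.8),
    (0.6, 3.0), (0.7, 3.3), (0.7, 4.0), (0.9, 6.0), (2.5, 9.0),
]
phone_line = percentile([ttft for ttft, _ in tasks], 90)  # p90 TTFT
chat_agent = percentile([ttlt for _, ttlt in tasks], 50)  # p50 TTLT
print(phone_line, chat_agent)  # 0.9 2.8
```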

Clear wins (these help latency and cost without any tradeoff):

Lever                                  Why it stays on
Prompt caching                         Cut cost by 85% with no impact on latency or accuracy
Streaming, UI during thinking          Get something on screen sooner without changing task time
Turn cap, last-call message, timeout   Bound the worst case at almost no cost
Structured answers                     Responses go through an answer tool with fixed fields

Ruled out (these don't fit our product's shape, degrade latency, or result in accuracy below the quality bar):

Lever                        Why it's ruled out
Sending fewer input tokens   Most of our prompt is the policy manual the tasks need
Pre-warming                  Our prompt is too short for this to matter
Message threads              Our tasks take too few calls for the per-call saving to add up
Background compaction        Each task is one short conversation that stays below a compaction threshold
Subagents                    Our tasks are a few lookups in a row rather than independent pieces
Programmatic tool calling    Our tasks take few calls with small results
No commentary                Our agent writes almost nothing between tool calls
Per-turn effort              Each task is one job at one difficulty
between_tools                Our replies open with a lookup, so there's no up-front thinking to skip
Thinking off                 Failed the accuracy bar at every effort

Needs testing (these sped things up on their own, but it's not yet clear how they'll interact with each other):

Lever          Why it needs testing
Prefetch       Cut task time on the baseline but slowed the first token
Bigger pages   Cut task time on the baseline, only measured there
Model          Smaller models wrote faster but sometimes wrote more
Effort         Lower effort was faster, with accuracy costs that varied by model
Fast mode      Much faster on Opus 5.5 but twice the price

We'll apply the clear wins as our new baseline and run a multivariate test with the levers that need testing. That's prefetch and bigger pages, each on or off, crossed with eight model settings: Haiku 5.5 at medium and high, Sonnet 5.5 at every effort, and Opus 5.5 with fast mode at every effort. Opus 5.5 at standard speed is left out because it was too slow for either product, and Haiku 5.5 at low because, at 90.4%, it was too far below the 95% bar for a loop change to close the gap. That makes 32 settings, each run on all 154 tasks for three rounds with the loop below.
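
Counting the grid before running it is a cheap way to check the budget. This is a sketch of that count, with plain tuples standing in for our Config objects (the tuple layout is an assumption for illustration).

```python
from itertools import product

EFFORTS = ("low", "medium", "high")

# Hypothetical layout: (model, effort, fast mode)
model_settings = (
    [("Haiku 5.5", effort, False) for effort in ("medium", "high")]
    + [("Sonnet 5.5", effort, False) for effort in EFFORTS]
    + [("Opus 5.5", effort, True) for effort in EFFORTS]
)

# Cross each model setting with prefetch off/on and bigger pages off/on
grid = list(product(model_settings, (False, True), (False, True)))
task_runs = len(grid) * 154 * 3  # 154 tasks, three rounds

print(len(model_settings), len(grid), task_runs)  # 8 32 14784
```

Each extra on/off lever would double that total, which is why the ruled-out levers stay out of the grid.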

def run_task(task, cfg):
    """Runs one task until it records an answer, gives up, or runs out of time. Returns its id, type, grade, and a row
    per model call that finished"""
    prefetch, big_pages = "prefetch" in cfg.loop, "big_pages" in cfg.loop
    prompt = desk_agent.system_prompt(no_commentary=cfg.commentary == "none")
    system = [cached({"type": "text", "text": prompt})]
    tools = desk_agent.tool_specs(big_pages=big_pages)
    first = desk_agent.first_turn(task, prefetch=prefetch, big_pages=big_pages)
    history = [{"role": "user", "content": [{"type": "text", "text": first}]}]
    calls, recorder, nudged = [], None, False
    deadline = time.perf_counter() + TIME_LIMIT

    while len(calls) < desk_agent.TURN_CAP:
        # Cache breakpoints on the first user turn and the newest one. They go on a copy, so the
        # history we keep never carries an old breakpoint
        messages = list(history)
        for k in {0, len(messages) - 1}:
            *before, last = messages[k]["content"]
            messages[k] = {"role": "user", "content": [*before, cached(last)]}
        try:
            m, marks = timed_stream(
                **cfg.kwargs(),
                max_tokens=MAX_TOKENS,
                system=system,
                tools=tools,
                messages=messages,
                deadline=deadline,
            )
        except TimeoutError:  # past TIME_LIMIT: nothing recorded, so it counts as wrong
            break
        history.append({"role": "assistant", "content": m.content})  # thinking blocks included
        uses = [b for b in m.content if b.type == "tool_use"]
        calls.append(
            {"secs": marks["done"], "tools": [b.name for b in uses], **token_counts(m.usage)}
        )
        if m.stop_reason in ("max_tokens", "refusal"):  # counts as wrong
            break
        recorder = next((b for b in uses if desk_agent.is_terminal(b.name)), None)
        if recorder or (nudged and not uses):
            break
        if not uses:  # one reminder, then the task ends with nothing recorded
            nudged = True
            reminder = {"type": "text", "text": desk_agent.NUDGE_MESSAGE}
            history.append({"role": "user", "content": [reminder]})
            continue
        with ThreadPoolExecutor(max_workers=8) as pool:  # one turn's lookups run side by side
            results = list(
                pool.map(
                    lambda b: desk_agent.call_tool(task, b.name, b.input, big_pages=big_pages), uses
                )
            )
        if len(calls) == desk_agent.TURN_CAP - 1:
            results = [f"{r}\n\n{desk_agent.TURN_CAP_MESSAGE}" for r in results]
        blocks = [
            {"type": "tool_result", "tool_use_id": b.id, "content": r}
            | ({"is_error": True} if r.startswith("ERROR: ") else {})
            for b, r in zip(uses, results, strict=True)
        ]
        history.append({"role": "user", "content": blocks})  # one message, in call order

    recorded = {"name": recorder.name, "args": recorder.input} if recorder else None
    correct = bool(desk_agent.grade(task, recorded)["correct"])
    return {"task": task["id"], "type": task["type"], "correct": correct, "calls": calls}


# Haiku 5.5 at low fell short of the bar on the baseline loop, so it's left out
RACE = Sweep(
    "results/race.jsonl",
    Config,
    keep=lambda line: (line["model"], line["effort"]) != (HAIKU, "low"),
    stop=TIME_LIMIT,
)
rows = [
    {
        "setting": cfg.name,
        "correct": f"{RACE.value(cfg, 'correct'):.1%}",
        "first token p90": f"{RACE.value(cfg, 'first token p90'):.2f}s",
        "p50": f"{RACE.value(cfg, 'p50'):.1f}s",
        "p90": f"{RACE.value(cfg, 'p90'):.1f}s",
        "$ / task": f"${RACE.value(cfg, 'usd'):.4f}",
    }
    for cfg in RACE.settings
]
display(table(rows))

setting                                                   correct   first token p90    p50     p90   $ / task
Opus 5.5 · high · fast mode                                100.0%             0.73s   3.7s    7.1s    $0.0804
Opus 5.5 · high · fast mode + prefetch                      98.1%             1.19s   2.8s    6.1s    $0.0712
Opus 5.5 · high · fast mode + bigger pages                  98.7%             0.72s   3.6s    6.4s    $0.0776
Opus 5.5 · high · fast mode + prefetch + bigger pages       99.4%             1.15s   2.7s    5.5s    $0.0678
Opus 5.5 · medium · fast mode                               99.2%             0.77s   3.6s    6.7s    $0.0761
Opus 5.5 · medium · fast mode + prefetch                    99.0%             1.03s   2.6s    5.9s    $0.0664
Opus 5.5 · medium · fast mode + bigger pages                98.4%             0.70s   3.3s    5.9s    $0.0729
Opus 5.5 · medium · fast mode + prefetch + bigger pages     97.9%             1.13s   2.4s    5.2s    $0.0641
Opus 5.5 · low · fast mode                                  98.8%             0.65s   2.9s    6.0s    $0.0689
Opus 5.5 · low · fast mode + prefetch                       97.7%             0.92s   2.4s    5.7s    $0.0591
Opus 5.5 · low · fast mode + bigger pages                   97.5%             0.65s   2.8s    5.3s    $0.0653
Opus 5.5 · low · fast mode + prefetch + bigger pages        96.9%             0.95s   2.3s    5.1s    $0.0557
Sonnet 5.5 · high                                           97.9%             0.71s   5.4s   13.2s    $0.0205
Sonnet 5.5 · high + prefetch                                98.1%             1.69s   4.9s   15.0s    $0.0196
Sonnet 5.5 · high + bigger pages                            97.7%             0.69s   5.0s   13.2s    $0.0193
Sonnet 5.5 · high + prefetch + bigger pages                 97.5%             1.78s   4.4s   14.1s    $0.0179
Sonnet 5.5 · medium                                         94.8%             0.71s   4.7s   11.1s    $0.0186
Sonnet 5.5 · medium + prefetch                              97.1%             1.23s   3.9s   10.6s    $0.0162
Sonnet 5.5 · medium + bigger pages                          95.9%             0.65s   4.4s   11.1s    $0.0175
Sonnet 5.5 · medium + prefetch + bigger pages               94.7%             1.04s   3.7s    9.8s    $0.0150
Sonnet 5.5 · low                                            94.4%             0.68s   4.6s   10.6s    $0.0180
Sonnet 5.5 · low + prefetch                                 94.9%             0.92s   3.6s   10.7s    $0.0155
Sonnet 5.5 · low + bigger pages                             94.8%             0.73s   4.3s   10.6s    $0.0170
Sonnet 5.5 · low + prefetch + bigger pages                  93.8%             0.85s   3.5s    9.3s    $0.0144
Haiku 5.5 · high                                            96.0%             0.82s   9.0s   31.6s    $0.0028
Haiku 5.5 · high + prefetch                                 95.9%             3.39s   8.8s   31.9s    $0.0025
Haiku 5.5 · high + bigger pages                             96.1%             0.82s   9.7s   33.1s    $0.0029
Haiku 5.5 · high + prefetch + bigger pages                  95.6%             3.40s   8.6s   32.3s    $0.0024
Haiku 5.5 · medium                                          96.2%             0.82s   7.5s   24.1s    $0.0023
Haiku 5.5 · medium + prefetch                               96.4%             2.60s   7.1s   25.5s    $0.0020
Haiku 5.5 · medium + bigger pages                           94.5%             0.84s   7.6s   24.0s    $0.0023
Haiku 5.5 · medium + prefetch + bigger pages                96.2%             2.61s   7.0s   22.8s    $0.0019
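
One detail in run_task is worth isolating: the cache breakpoints go on a copy of the history. The API allows up to four breakpoints per request, so markers left on old turns would pile up and hit that cap within a few calls. Here is a standalone sketch of the same pattern, assuming cached adds an ephemeral cache_control marker; with_breakpoints and count are hypothetical helpers.

```python
def cached(block):
    """Assumed behavior of the notebook's helper: a copy of the block with a cache marker"""
    return {**block, "cache_control": {"type": "ephemeral"}}


def with_breakpoints(history):
    """Hypothetical helper: marks the first and newest turns, leaving history untouched"""
    messages = list(history)  # shallow copy; marked turns are replaced, not mutated
    for k in {0, len(messages) - 1}:  # a set, so a one-message history is marked once
        *before, last = messages[k]["content"]
        messages[k] = {**messages[k], "content": [*before, cached(last)]}
    return messages


def count(messages):
    """Hypothetical helper: how many blocks carry a breakpoint"""
    return sum("cache_control" in block for m in messages for block in m["content"])


history = [{"role": "user", "content": [{"type": "text", "text": "task"}]}]
per_call = []
for _ in range(4):
    per_call.append(count(with_breakpoints(history)))
    history.append({"role": "assistant", "content": [{"type": "text", "text": "lookup"}]})
    history.append({"role": "user", "content": [{"type": "text", "text": "result"}]})

print(per_call, count(history))  # [1, 2, 2, 2] 0
```

With the system prompt's marker added, each request carries at most three breakpoints however long the task runs.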

25 of the 32 settings cleared the 95% bar, but no single setting was fastest on every measure. Let's now isolate each product's measure, p50 TTLT for the chat agent and p90 TTFT for the phone line, to see which setting fits each. The fastest setting that meets the quality bar wins.

@dataclass(frozen=True)
class Bounds:
    """What a product fixes before it looks at any result"""

    bar: float  # the share of tasks it needs right
    metric: str  # the wait its users feel: "p50", "p90", "first token p50", or "first token p90"

    def outside(self, cfg):
        """Why the setting is out, in words. Empty if it meets the bar"""
        return "under the bar" if RACE.value(cfg, "correct") < self.bar else ""


PRODUCTS = {name: Bounds(bar=0.95, metric=metric) for name, metric in MEASURES.items()}
SETTINGS = list(RACE.settings)


def report(name, shown=8):
    """One product: the settings that meet its bar, fastest first at its metric, and the chart"""
    bounds = PRODUCTS[name]
    print(f"{name}: quality bar {bounds.bar:.0%}, ranked by {in_words(bounds.metric)}")
    inside = [cfg for cfg in SETTINGS if not bounds.outside(cfg)]
    inside.sort(key=lambda cfg: RACE.value(cfg, bounds.metric))
    pick = inside[0]
    rows = []
    for cfg in inside[:shown]:
        tied = cfg != pick and RACE.versus(cfg, pick, bounds.metric).verdict == "not significant"
        rows.append(rank_row(RACE, cfg, bounds, "" if cfg == pick else "yes" if tied else "no"))
    display(table(rows))
    title = f"{name}: every setting, by {in_words(bounds.metric)}"
    frontier_chart(RACE, SETTINGS, bounds, pick, title)


report("Chat agent")

Chat agent: quality bar 95%, ranked by p50 seconds per task

setting                                                   correct (hardest level)    p50    p90   $ / task   tied with the fastest
Opus 5.5 · low · fast mode + prefetch + bigger pages                96.9% (90.3%)   2.3s   5.1s    $0.0557
Opus 5.5 · low · fast mode + prefetch                               97.7% (90.3%)   2.4s   5.7s    $0.0591                     yes
Opus 5.5 · medium · fast mode + prefetch + bigger pages             97.9% (94.4%)   2.4s   5.2s    $0.0641                     yes
Opus 5.5 · medium · fast mode + prefetch                            99.0% (96.3%)   2.6s   5.9s    $0.0664                      no
Opus 5.5 · high · fast mode + prefetch + bigger pages               99.4% (98.1%)   2.7s   5.5s    $0.0678                      no
Opus 5.5 · low · fast mode + bigger pages                           97.5% (90.7%)   2.8s   5.3s    $0.0653                      no
Opus 5.5 · high · fast mode + prefetch                              98.1% (90.4%)   2.8s   6.1s    $0.0712                      no
Opus 5.5 · low · fast mode                                          98.8% (94.4%)   2.9s   6.0s    $0.0689                      no

[Chart: Chat agent: every setting, by p50 seconds per task]
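
The "tied with the fastest" column marks settings whose gap to the pick is not significant. One common way to make that call is a paired bootstrap over tasks, sketched below. This is a stand-in technique, not necessarily what RACE.versus uses, and the tied helper and timings are hypothetical.

```python
import random
from statistics import median


def tied(a, b, resamples=2000, seed=0):
    """True if a 95% bootstrap interval for the p50 gap includes zero.

    a[i] and b[i] are two settings' seconds on the same task
    """
    rng = random.Random(seed)
    n = len(a)
    gaps = []
    for _ in range(resamples):
        # Draw tasks with replacement and score both settings on the same draw
        drawn = [rng.randrange(n) for _ in range(n)]
        gaps.append(median(a[i] for i in drawn) - median(b[i] for i in drawn))
    gaps.sort()
    low, high = gaps[int(0.025 * resamples)], gaps[int(0.975 * resamples) - 1]
    return low <= 0 <= high


# Made-up timings for 20 tasks
fastest = [2.0 + 0.1 * i for i in range(20)]
jittered = [s + (0.05 if i % 2 else -0.05) for i, s in enumerate(fastest)]
slower = [s + 1.0 for s in fastest]
print(tied(jittered, fastest), tied(slower, fastest))  # True False
```

Resampling by task keeps hard tasks paired with hard tasks, so differences in task difficulty don't drown out the difference between settings.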

The chat agent

  • Our pick: Opus 5.5 at low with fast mode, prefetch, and bigger pages, with a p50 TTLT of 2.3 seconds at 96.9% accuracy and $0.056 per task.
  • If cost is a constraint: Sonnet 5.5 at medium with prefetch costs about a third as much, but it gives up about 1.6 seconds at p50 with 97.1% accuracy.
  • Across models, most of the p50 speed gain came from prefetch. On Opus 5.5 at low with fast mode, prefetch cut p50 by about half a second by saving the agent's first lookup. On a task of only a few calls that's a large share of the wait.
report("Phone line")
Phone line: quality bar 95%, ranked by p90 seconds to the first visible token

setting                                        correct (hardest level)   first token p90    p50     p90   $ / task   tied with the fastest
Opus 5.5 · low · fast mode                               98.8% (94.4%)             0.65s   2.9s    6.0s    $0.0689
Opus 5.5 · low · fast mode + bigger pages                97.5% (90.7%)             0.65s   2.8s    5.3s    $0.0653                     yes
Sonnet 5.5 · medium + bigger pages                       95.9% (92.6%)             0.65s   4.4s   11.1s    $0.0175                     yes
Sonnet 5.5 · high + bigger pages                         97.7% (98.1%)             0.69s   5.0s   13.2s    $0.0193                     yes
Opus 5.5 · medium · fast mode + bigger pages             98.4% (96.3%)             0.70s   3.3s    5.9s    $0.0729                     yes
Sonnet 5.5 · high                                        97.9% (98.1%)             0.71s   5.4s   13.2s    $0.0205                      no
Opus 5.5 · high · fast mode + bigger pages               98.7% (94.4%)             0.72s   3.6s    6.4s    $0.0776                     yes
Opus 5.5 · high · fast mode                            100.0% (100.0%)             0.73s   3.7s    7.1s    $0.0804                      no

[Chart: Phone line: every setting, by p90 seconds to the first visible token]

The phone line

  • Our pick: Opus 5.5 at low with fast mode, with a p90 TTFT of 0.65 seconds at 98.8% accuracy and $0.069 per task.
  • If cost is a constraint: Sonnet 5.5 at medium with bigger pages is just as fast at about a quarter of the price and 95.9% accuracy. Its p90 TTLT is 5.1 seconds longer, though, so a caller waits longer for the full answer.
  • For the phone line, the first token comes down to whether the first call thinks. Anything that makes it think, like prefetching the claim or choosing Haiku 5.5, pushes TTFT back. Without prefetch, model size and effort barely matter (every Opus 5.5 and Sonnet 5.5 setting lands between 0.65 and 0.77 seconds at p90), and bigger pages have little effect on TTFT.
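
Both cost-constrained alternatives follow from the same rule as the main picks, with a price cap added next to the quality bar. The sketch below applies it to six rows copied from the sweep table; the pick helper and the $0.02 cap are assumptions for illustration.

```python
# Six rows from the sweep table: setting, correct, first token p90, p50, $ / task
FIELDS = ("setting", "correct", "first token p90", "p50", "usd")
ROWS = [
    dict(zip(FIELDS, row))
    for row in [
        ("Opus low fast", 0.988, 0.65, 2.9, 0.0689),
        ("Opus low fast + prefetch + bigger pages", 0.969, 0.95, 2.3, 0.0557),
        ("Sonnet medium + prefetch", 0.971, 1.23, 3.9, 0.0162),
        ("Sonnet medium + bigger pages", 0.959, 0.65, 4.4, 0.0175),
        ("Sonnet low + prefetch + bigger pages", 0.938, 0.85, 3.5, 0.0144),
        ("Haiku medium + prefetch + bigger pages", 0.962, 2.61, 7.0, 0.0019),
    ]
]


def pick(metric, bar=0.95, max_usd=float("inf")):
    """Hypothetical helper: the fastest setting that meets the bar and the price cap"""
    allowed = [r for r in ROWS if r["correct"] >= bar and r["usd"] <= max_usd]
    return min(allowed, key=lambda r: r[metric])["setting"]


print(pick("p50"))  # Opus low fast + prefetch + bigger pages
print(pick("p50", max_usd=0.02))  # Sonnet medium + prefetch
print(pick("first token p90", max_usd=0.02))  # Sonnet medium + bigger pages
```

Sonnet 5.5 at low with both loop changes is cheaper and faster at p50 than the capped chat pick, but at 93.8% it never gets past the bar.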

Takeaways and next steps

Our two products ended up on the same model, effort, and speed, Opus 5.5 at low with fast mode, but on different loops, because one is judged on its first token and the other on the whole task. The key lessons to apply to your own latency experimentation are:

  1. Start with an eval and a quality bar. Some of the fastest settings fail on accuracy, so build an eval on your own tasks, decide the lowest quality you'll accept up front, and rerun it on every change.

  2. Design for perceived latency. Optimize for the wait your users actually feel, depending on your product shape. Some notice how long it takes for anything to appear, while others notice how long the full answer takes, and speeding up one can slow down the other.

  3. Fix the loop before the model. Fewer round trips save time without touching the model's reasoning, and they usually cut cost too. A smaller model or lower effort trades some accuracy for its speed.

  4. Output is usually where the time goes. Ask for less of it, since a shorter answer often means shorter thinking too. When a task needs deep reasoning but only a brief answer, use structured outputs and set effort separately. Fast mode or a smaller model writes output faster, but a model that writes faster can still finish later if it has to write more.
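
The last two lessons can be checked with back-of-the-envelope arithmetic. This is a simplified model, assuming each call pays a fixed startup wait and then generates its tokens (thinking included) at a steady rate, with tools answering instantly; the task_seconds helper and every number are hypothetical.

```python
def task_seconds(tokens_per_call, startup, otps):
    """Simplified task time: each call waits `startup` seconds, then writes at `otps` tokens/s"""
    return sum(startup + tokens / otps for tokens in tokens_per_call)


# Made-up numbers
baseline = task_seconds([100, 100, 200], startup=0.5, otps=100)
one_less_call = task_seconds([100, 200], startup=0.5, otps=100)  # first lookup prefetched
fast_but_wordy = task_seconds([300, 300, 600], startup=0.5, otps=200)  # 2x speed, 3x tokens

print(baseline, one_less_call, fast_but_wordy)  # 5.5 4.0 7.5
```

Dropping a call removes both its startup wait and its tokens, while doubling output speed loses ground once the model writes more than twice as much.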

The table below starts from the outcome you want and lists the levers that move it. Use it as a cheat sheet when deciding which levers to pull first.

If you want…                   Try
A faster first token           Send fewer input tokens, cache a static prefix with prompt caching, pre-warm it for bursty traffic, and use message threads on long or image-heavy conversations; keep the first call from thinking with lower effort, between_tools on Sonnet 5.5, or thinking off on Haiku 5.5
Fewer calls to wait through    Prefetch the lookup every task starts with and return bigger pages for long results; use programmatic tool calling when a run of calls ends in a sum, a filter, or a count, and subagents on a smaller model for independent lookups
Less output to wait for        Ask for a short output shape or use structured outputs, and lower effort overall or on routine turns; ask for no commentary if your agent writes text between tool calls
Faster output once it starts   Turn on fast mode for Opus 5.5, or move jobs that need little reasoning to a smaller model as long as it doesn't result in the model writing more
A shorter worst case           Cap the loop with a timeout and a turn cap and each call with max_tokens, and give the model a task budget or the elapsed time, per §Limiting the longest task
A wait that feels shorter      Stream replies and show a thinking summary, progress updates, or the running tool while the model works; compact in the background so long conversations don't stall on a summary

Limitations

A few caveats apply before you carry our results over to your own agent:

  • The best levers depend on your specific use case. Our workload is synthetic and its tools answer instantly. Real lookups add waits that our figures leave out, and those waits open up different opportunities to cut latency.

  • Latency is nondeterministic. Most demos report the median of a few runs, and results between models moved from round to round. Whether a lever helped or hurt is more reliable than exactly how much. Running more trials helps reduce noise but can become cost-prohibitive.

  • We focused our testing on the 5.5 models and the Messages API. Output speed, thinking, and settings like fast mode can change between model generations, and the API levers in this cookbook may change as the platform evolves. The Agent SDK, Claude Code, and other frameworks also have their own levers that we don't cover here.

  • Other factors affect your latency too. Some are things no lever here changes, like traffic load, time of day, rate limits, and your network and client. Latency also depends on whether you call the Claude API directly or through a cloud platform, and in which region.
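
One way to limit both noise and drift from load or time of day is to run the before and after versions in back-to-back pairs, then look at how often the lever won as well as by how much. A minimal sketch, assuming each callable runs once and returns its seconds; the paired helper and the timings are hypothetical.

```python
from statistics import median


def paired(before, after, repeats=5):
    """Returns (pairs the lever won, median seconds saved)"""
    saved = []
    for i in range(repeats):
        # Alternate which side goes first so neither always gets the earlier slot
        if i % 2:
            a, b = after(), before()
        else:
            b, a = before(), after()
        saved.append(b - a)
    return sum(s > 0 for s in saved), median(saved)


# Made-up timings, replayed in order in place of real requests
before = iter([5.0, 7.0, 5.5, 9.0, 6.0]).__next__
after = iter([4.0, 6.5, 3.5, 9.5, 4.5]).__next__
wins, seconds_saved = paired(before, after)
print(wins, seconds_saved)  # 4 1.0
```

Here the saving swings from -0.5 to 2.0 seconds, while the direction holds in four of five pairs.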

Conclusion

There's no universally fastest configuration. Acme's phone line and chat agent started from the same agent and the same levers, and they still landed on different configurations because their users feel different waits. Your numbers will most likely differ from ours, but the method and best practices carry over. Set a quality bar and build an eval that holds you to it. Find which terms of the latency equation matter most to your users. Then test combinations of levers that could help, and ship the fastest setting that clears the bar.

Optimizing latency is also never finished. Your traffic and tasks will change, and new models and API features will open up levers this cookbook doesn't cover. Rerun your eval frequently and check whether today's pick is still the fastest.
