Claude Cookbook

Budgets: cap what a session can spend

Set an enforced list-cost budget on a Managed Agents session, watch spend accumulate through session.usage events, catch the budget_reached pause, and raise, lower, or remove the cap with sessions.update.

CJ Avilla
@cj-ant
Published on July 23, 2026

An unattended agent has no natural stopping point on cost. A research task with web search can drift into another hundred fetches. A coding loop can retry a flaky test until morning. Without a ceiling you find out from the invoice.

A session budget is an enforced spend cap on a single session. You set a maximum list cost when you create the session. The platform tracks the token cost of every thread in that session at public list prices, and when the running total reaches the cap the session goes idle with the stop reason budget_reached. Its files, tool state, and conversation stay intact. Raise the cap and the work continues from where it stopped.

This notebook walks through:

  • setting a budget on sessions.create
  • reading usage.list_cost and the session.usage snapshot the stream delivers as the turn ends
  • the budget_reached stop and what a paused session keeps
  • raising, lowering, and removing the cap with sessions.update

1. Set up the client

Budgets ride the standard managed-agents-2026-04-01 beta header. The budget parameter and the cost fields on session.usage need anthropic>=0.121.0.

%%capture
%pip install -qU "anthropic>=0.121.0" python-dotenv

import os

import anthropic
from dotenv import load_dotenv

load_dotenv()

BETAS = ["managed-agents-2026-04-01"]
MODEL = os.environ.get("COOKBOOK_MODEL", "claude-sonnet-5-5")
client = anthropic.Anthropic()

2. Build an agent with room to overspend

The agent for this walkthrough writes a competitive landscape brief. It has web search and web fetch, and nothing in its prompt bounds how many sources it reads. That open-endedness is what a budget is for.

env = client.beta.environments.create(
    name="budget-demo",
    config={"type": "anthropic_cloud", "networking": {"type": "unrestricted"}},
    betas=BETAS,
)

analyst = client.beta.agents.create(
    name="market_analyst",
    description="Writes sourced competitive landscape briefs.",
    # Tells Anthropic which cookbook this agent came from. Safe to remove.
    metadata={"anthropic_cookbook": "claude-cookbooks/cma-cap-session-spend"},
    model={"id": MODEL},
    system="""You write competitive landscape briefs for product teams.
Given a market, use web search and web fetch to find the notable vendors, their
positioning, and recent moves. Read primary sources rather than aggregators.
Write the brief to /mnt/session/outputs/brief.md with a Sources section listing every
URL you relied on. Keep researching until you are confident the brief is complete.""",
    tools=[
        {
            "type": "agent_toolset_20260401",
            "configs": [{"name": "web_search"}, {"name": "web_fetch"}],
        }
    ],
    betas=BETAS,
)
print(f"{analyst.name}: {analyst.id} v{analyst.version}")

market_analyst: agent_staging_014U3BWzuiSNDwfzubN38hnz v1

3. Create the session with a budget

The budget field on sessions.create sets the cap:

{"type": "limit", "max_list_cost": {"currency": "USD", "amount": "10"}}

A few properties worth knowing before you pick a number:

  • amount is an integer string in the currency's minor units: "50" is fifty cents, "2500" is $25.00. It stays a string, and fractional cents are rejected, so no float rounding is ever applied. USD is the only accepted currency, and every cost amount the API returns (usage.list_cost included) uses the same encoding.
  • The cap counts model token cost at public list price, summed across every thread in the session, including subagent threads. List price applies regardless of any negotiated discount, so with a discount the cap fires before your actual charge reaches the same amount. You can reproduce the tracked number from session.usage plus the public rate card.
  • Every model the session can run needs a public list price. If one does not, create fails with model_not_budgetable.
  • Omit budget and the session is uncapped. A budget can only be attached at creation: a session created without one can never gain one later, so decide up front.
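
It is easy to be off by a factor of 100 when writing minor-unit amounts by hand. Here is a minimal sketch that builds the budget payload from a dollar string. budget_from_dollars is a hypothetical helper, not an SDK function, and rejecting non-positive caps is an assumption of this sketch rather than a rule stated here.

```python
from decimal import Decimal


def budget_from_dollars(dollars: str) -> dict:
    """Hypothetical helper: turn a dollar string like "25.00" into a budget payload."""
    cents = Decimal(dollars) * 100  # Decimal keeps the conversion exact
    if cents != cents.to_integral_value():
        raise ValueError(f"fractional cents are not accepted: {dollars}")
    if cents <= 0:  # assumption: a zero or negative cap is a caller mistake
        raise ValueError(f"cap must be positive: {dollars}")
    return {
        "type": "limit",
        "max_list_cost": {"currency": "USD", "amount": str(int(cents))},
    }


print(budget_from_dollars("0.10")["max_list_cost"]["amount"])  # 10
print(budget_from_dollars("25")["max_list_cost"]["amount"])  # 2500
```

Taking a string instead of a float keeps binary rounding out of the path from your config to the request.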

The cap here is ten cents, deliberately low so the stop shows up in a couple of minutes. The usd helper renders minor-unit amounts as dollars for every printout below.

from decimal import Decimal


def usd(money) -> str:
    """Render an integer minor-unit amount ("50" = fifty cents) as dollars."""
    return f"${Decimal(money.amount) / 100:.2f}"


session = client.beta.sessions.create(
    agent=analyst.id,
    environment_id=env.id,
    title="Landscape brief: observability platforms",
    budget={
        "type": "limit",
        "max_list_cost": {"currency": "USD", "amount": "10"},
    },
    initial_events=[
        {
            "type": "user.message",
            "content": [
                {
                    "type": "text",
                    "text": "Write a competitive landscape brief on the observability "
                    "platform market: the main vendors, how each positions itself, "
                    "and any notable moves in the last year.",
                }
            ],
        }
    ],
    betas=BETAS,
)
print(session.id, session.status)
print("budget:", usd(session.budget.max_list_cost))

sesn_staging_01ELJgA2vqTR6EmjX8viwHZi running
budget: $0.10

4. Watch spend accumulate

Alongside the usual agent.message and agent.tool_use events, the stream delivers a session.usage snapshot each time the session settles into idle. It holds the cumulative token counts, the tracked list_cost, and the configured budget, so the moment the turn ends you know what it cost without a second call to sessions.retrieve.

The loop exits on session.status_idle. With a budget in play there are two stop reasons that end the turn: end_turn when the agent finishes and budget_reached when the cap fires first.

stop_reason = None
with client.beta.sessions.events.stream(session.id, betas=BETAS) as stream:
    for ev in stream:
        if ev.type == "agent.tool_use":
            print(f"[{ev.name}] {str(ev.input)[:80]}")
        elif ev.type == "session.usage":
            print(f"  usage: {usd(ev.usage.list_cost)} of {usd(ev.budget.max_list_cost)}")
        elif ev.type == "session.status_idle":
            stop_reason = ev.stop_reason.type
            print(f"[idle] stop_reason={stop_reason}")
            break

assert stop_reason == "budget_reached", (
    f"expected budget_reached, got {stop_reason}: lower the cap in step 3 "
    "or give the agent a bigger task"
)

[repl] {'script': '\nlet queries = [\n  "Datadog positioning observability platform 202
[web_search] {'query': 'Datadog positioning observability platform 2025'}
[web_search] {'query': 'New Relic observability platform positioning 2025'}
[web_search] {'query': 'Dynatrace observability platform AI 2025'}
[web_search] {'query': 'Splunk Cisco observability 2025'}
[web_search] {'query': 'Grafana Labs observability platform 2025 announcement'}
[web_search] {'query': 'Elastic observability 2025'}
[web_search] {'query': 'Honeycomb observability 2025'}
[web_search] {'query': 'Chronosphere observability 2025 acquisition'}
[web_search] {'query': 'Datadog acquisition 2024 2025'}
[web_search] {'query': 'Grafana Labs acquisition 2024 2025'}

  usage: $0.12 of $0.10
[idle] stop_reason=budget_reached
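
The demo asserts on budget_reached, but a real caller has to handle either outcome. One way to structure that is sketched here. run_until_idle and next_action are hypothetical helpers, and the SimpleNamespace events are stand-ins that mimic only the fields the streaming loop reads.

```python
from types import SimpleNamespace as NS


def run_until_idle(events):
    """Hypothetical helper: return (stop_reason, latest list cost in cents)."""
    cost = None
    for ev in events:
        if ev.type == "session.usage":
            cost = int(ev.usage.list_cost.amount)  # cumulative, so keep the latest
        elif ev.type == "session.status_idle":
            return ev.stop_reason.type, cost
    return None, cost  # the stream ended without an idle event


def next_action(stop_reason):
    """Hypothetical policy: map a stop reason to what the caller does next."""
    if stop_reason == "end_turn":
        return "collect output"
    if stop_reason == "budget_reached":
        return "review spend"
    return "investigate"


# Stand-in events, not real SDK objects.
fake_events = [
    NS(type="agent.tool_use"),
    NS(type="session.usage", usage=NS(list_cost=NS(amount="12"))),
    NS(type="session.status_idle", stop_reason=NS(type="budget_reached")),
]
reason, cents = run_until_idle(fake_events)
print(reason, cents, next_action(reason))  # budget_reached 12 review spend
```

Because run_until_idle accepts any iterable of events, you should be able to pass it the stream object from the with block in place of fake_events.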

5. Inspect the paused session

budget_reached is a pause, not a failure. The session sits in idle, its usage reflects everything spent so far, and the container still holds whatever the agent wrote before the cap. Nothing needs to be rerun.

The cap is enforced between model requests, so the recorded list_cost can land slightly past max_list_cost: the request that crosses the line finishes, then the session pauses. Size your cap with that one-request margin in mind.
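
A toy model makes the margin concrete. This sketch is not the platform's enforcement code: it assumes a single thread issuing one request at a time, and both run_requests and the per-request costs are made up for illustration.

```python
def run_requests(costs, cap, spent=0):
    """Toy model: check the cap before each request, never during one.

    Returns (stop_reason, cents spent, requests still to run).
    """
    for i, cost in enumerate(costs):
        if spent >= cap:
            return "budget_reached", spent, costs[i:]
        spent += cost  # a request that has started always finishes
    return "end_turn", spent, []


# Made-up request costs in cents, against a 10-cent cap.
reason, spent, remaining = run_requests([3, 4, 5, 6], cap=10)
print(reason, spent, remaining)  # budget_reached 12 [6]

# Raising the cap runs only the remaining work; nothing is repeated.
print(run_requests(remaining, cap=500, spent=spent))  # ('end_turn', 18, [])
```

In this model the overshoot is always smaller than the cost of the request that crossed the line. Retrieving the real session shows the same pattern.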

paused = client.beta.sessions.retrieve(session.id, betas=BETAS)
print("status:      ", paused.status)
print("list cost:   ", usd(paused.usage.list_cost))
print("cap:         ", usd(paused.budget.max_list_cost))
print("tokens:       in", paused.usage.input_tokens, "out", paused.usage.output_tokens)
print("active secs: ", round(paused.usage.active_seconds, 1))

status:       idle
list cost:    $0.12
cap:          $0.10
tokens:       in 471 out 606
active secs:  13.7
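
To cross-check list_cost against the rate card, multiply each usage counter by its list price and sum. The sketch below shows only the arithmetic: the rates are the list prices for claude-sonnet-5-5, this notebook's default model, estimate_cents is a hypothetical helper, and it assumes the session ran a single model.

```python
from decimal import Decimal

# Claude Sonnet 5.5 list prices in dollars per million tokens, from the public rate card.
SONNET_5_5_RATES = {
    "input_tokens": Decimal("2.00"),
    "output_tokens": Decimal("10.00"),
}


def estimate_cents(counts: dict, rates: dict) -> Decimal:
    """Hypothetical helper: price each token counter and return the total in cents."""
    total = sum((Decimal(n) * rates[name] for name, n in counts.items()), Decimal(0))
    return total * 100 / 1_000_000


estimate = estimate_cents({"input_tokens": 471, "output_tokens": 606}, SONNET_5_5_RATES)
print(f"{estimate:.2f} cents")  # 0.70 cents
```

At these rates, the two counters printed for the paused session come to well under $0.12. That suggests a faithful reconciliation needs every billable counter session.usage exposes, not just these two.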

The event log shows how far the agent got: the tool calls it made and, if it had begun narrating, its last message. An agent deep in research may have written nothing yet when the cap fires, so treat the message as optional.

events = list(client.beta.sessions.events.list(session.id, limit=1000, betas=BETAS))
tool_calls = [ev for ev in events if ev.type == "agent.tool_use"]
messages = [ev for ev in events if ev.type == "agent.message"]

print(f"tool calls before the cap: {len(tool_calls)}")
if messages:
    last = messages[-1]
    print("".join(b.text for b in last.content if b.type == "text")[:600])
else:
    print("(no agent.message yet: the agent was still gathering sources when the cap fired)")

tool calls before the cap: 11
(no agent.message yet: the agent was still gathering sources when the cap fired)

6. Raise the cap and let it finish

sessions.update accepts the same budget shape. Raising max_list_cost above the consumed cost lifts the pause and the session resumes the interrupted turn on its own, from the state it stopped in.

Setting the cap at or below what the session has already spent is rejected with a 400: max_list_cost must stay above the consumed list cost, so an update can never wedge a session against its own history. The first call demonstrates the rejection; the second raises the cap for real. No follow-up message is needed after the raise: the session moves back to running by itself.

try:
    client.beta.sessions.update(
        session.id,
        budget={"type": "limit", "max_list_cost": {"currency": "USD", "amount": "1"}},
        betas=BETAS,
    )
except anthropic.BadRequestError as e:
    print("lower rejected:", e.message)

client.beta.sessions.update(
    session.id,
    budget={"type": "limit", "max_list_cost": {"currency": "USD", "amount": "500"}},
    betas=BETAS,
)
print("cap raised to $5.00")

lower rejected: Error code: 400 - {'type': 'error', 'error': {'type': 'invalid_request_error', 'message': "`budget.max_list_cost` must be greater than the session's consumed list cost"}, 'request_id': 'req_staging_011CdiPi8iPJKWdiuurZuDkB'}

cap raised to $5.00

with client.beta.sessions.events.stream(session.id, betas=BETAS) as stream:
    for ev in stream:
        if ev.type == "session.status_running":
            print("[resumed]")
        elif ev.type == "agent.tool_use":
            print(f"[{ev.name}]")
        elif ev.type == "session.status_idle":
            print(f"[idle] stop_reason={ev.stop_reason.type}")
            break

done = client.beta.sessions.retrieve(session.id, betas=BETAS)
print("final list cost:", usd(done.usage.list_cost), "of cap", usd(done.budget.max_list_cost))

[resumed]

[repl]
[web_search]
[web_search]
[web_search]
[web_search]
[web_search]
[web_search]
[web_search]
[web_search]
[web_search]
[web_search]

[repl]
[web_fetch]
[web_fetch]
[web_fetch]
[web_fetch]
[web_fetch]
[web_fetch]
[web_fetch]
[web_fetch]

[repl]
[web_fetch]

[web_fetch]
[web_fetch]

[web_fetch]

[web_fetch]
[web_fetch]

[web_fetch]
[web_fetch]

[repl]
[web_search]

[web_search]

[web_search]

[web_search]

[web_search]

[web_search]

[web_search]

[web_search]

[web_search]

[web_search]

[repl]
[web_search]

[web_search]

[web_search]

[web_search]

[web_search]

[web_search]

[web_search]

[web_search]

[web_search]

[web_search]

[repl]
[web_search]

[web_search]

[repl]
[web_search]

[web_search]

[repl]
[web_search]

[web_search]

[web_search]

[web_search]

[web_search]

[web_search]

[web_search]

[web_search]

[repl]
[web_search]

[web_search]

[web_search]

[web_search]

[web_search]

[repl]
[web_search]

[web_search]

[bash]

[repl]
[web_search]

[repl]
[web_search]

[repl]
[web_search]

[web_search]

[web_search]

[web_search]

[web_search]

[web_search]

[web_search]

[web_search]

[web_search]

[web_search]

[repl]
[web_search]

[web_search]

[web_search]

[web_search]

[web_search]

[web_search]

[web_search]

[web_search]

[web_search]

[web_search]

[repl]
[web_fetch]

[web_fetch]

[web_fetch]

[web_fetch]

[repl]
[web_fetch]

[web_fetch]
[web_fetch]

[write]

[write]

[bash]

[idle] stop_reason=end_turn

final list cost: $1.83 of cap $5.00
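
When the new cap is computed rather than hard-coded, it is safer to base it on the consumed cost than on the old cap. This session paused at $0.12 against a $0.10 cap, so "old cap plus one cent" would have been rejected. A minimal sketch, where raised_budget is a hypothetical helper:

```python
def raised_budget(consumed_amount: str, headroom_cents: int) -> dict:
    """Hypothetical helper: a budget strictly above the consumed list cost.

    consumed_amount uses the API's encoding, an integer string in cents.
    """
    if headroom_cents < 1:
        raise ValueError("the new cap must be greater than the consumed list cost")
    new_cap = int(consumed_amount) + headroom_cents
    return {
        "type": "limit",
        "max_list_cost": {"currency": "USD", "amount": str(new_cap)},
    }


print(raised_budget("12", 488)["max_list_cost"]["amount"])  # 500
```

In this notebook you would pass paused.usage.list_cost.amount as consumed_amount and hand the result to sessions.update as budget.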

7. Read the brief

The agent picked the task back up with its context intact and finished writing the brief. Recover the file's contents from the write tool calls in the event log.

brief = ""
for ev in client.beta.sessions.events.list(session.id, limit=1000, betas=BETAS):
    if (
        ev.type == "agent.tool_use"
        and ev.name == "write"
        and ev.input.get("file_path", "").endswith("brief.md")
    ):
        brief = ev.input["content"]  # keep the last write, in case of revisions

print(brief[:1500] + ("\n..." if len(brief) > 1500 else ""))

# Competitive Landscape Brief: Observability Platform Market

*Scope: commercial platforms for metrics, logs, traces, and related telemetry (APM, infrastructure monitoring, log management, digital experience monitoring) used by engineering, IT operations, and SRE teams. Window for "recent moves": roughly the last twelve months of vendor activity found in primary sources (mid‑2025 through mid‑2026).*

## 1. Market shape

Observability has consolidated into a market with a handful of large, broad "full platform" vendors (Datadog, Splunk/Cisco, Dynatrace, New Relic, Elastic, Grafana Labs), a tier of cost‑ and scale‑focused challengers (Chronosphere, Coralogix, Honeycomb, SolarWinds, LogicMonitor, Sumo Logic), hyperscaler-native tooling bundled into the cloud platforms (AWS CloudWatch, Azure Monitor, Google Cloud Observability), and an open standard — OpenTelemetry — that now sits underneath almost every vendor's ingestion layer and was elevated to CNCF "graduated" status, cementing it as the de facto instrumentation standard (CNCF, announcement). Gartner's 2025 Magic Quadrant for Observability Platforms evaluated 20 vendors (AWS, Apica, BMC Helix, Chronosphere, Coralogix, Datadog, Dynatrace, Elastic, Grafana Labs, Honeycomb, IBM, ITRS, LogicMonitor, Microsoft, New Relic, Oracle, ScienceLogic, SolarWinds, Splunk, Sumo Logic), naming Datadog, Splunk, Dynatrace, New Relic, Elastic, Grafana Labs, Chronosphere, and IBM as Leaders (Gartner, 7 July 2025; corroborated by Datadog, Splunk
...

8. Remove the budget

Passing budget=None on update clears the cap, so the session is uncapped from that point on. Omitting budget entirely leaves the current cap in place. These are two different requests: None explicitly removes the cap, while leaving the parameter out preserves it.

Removal is permanent for the same reason attachment is create-only: once a session has no budget, it can't gain one. Raise and lower the cap as often as you like, but treat removing it as a one-way door.

uncapped = client.beta.sessions.update(session.id, budget=None, betas=BETAS)
print("budget:", uncapped.budget)

budget: None
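
A wrapper that defaults budget to None would silently remove the cap on every call. One way to guard against that is a sentinel default plus an explicit opt-in for removal. KEEP, update_kwargs, and allow_removal are hypothetical names introduced for this sketch, not part of the SDK.

```python
KEEP = object()  # hypothetical sentinel meaning "leave the current cap alone"


def update_kwargs(budget=KEEP, *, allow_removal: bool = False) -> dict:
    """Hypothetical helper: keyword arguments for a budget update."""
    if budget is KEEP:
        return {}  # omit the parameter, which preserves the cap
    if budget is None and not allow_removal:
        raise ValueError("removing a budget is permanent; pass allow_removal=True")
    return {"budget": budget}


print(update_kwargs())  # {}
print(update_kwargs(None, allow_removal=True))  # {'budget': None}
```

Unpack the result into the call, as in client.beta.sessions.update(session.id, **update_kwargs(...), betas=BETAS), so removal only happens when someone asked for it by name.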

9. Clean up

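from utilities import wait_for_idle_status  # local helper module, not part of the anthropic SDK

# Make sure the session has settled before archiving it and its environment.
wait_for_idle_status(client, session.id)
client.beta.sessions.archive(session.id, betas=BETAS)
client.beta.environments.archive(env.id, betas=BETAS)
print("archived")

archived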

Where budgets fit

A budget is a per-session control. It bounds one run, not an org, a workspace, or a day of traffic, so it composes with the spend limits you already set at those levels rather than replacing them. Reach for it whenever a session runs without a human watching: cron-driven deployments, webhook-triggered agents, long multiagent jobs where the coordinator's fan-out is data-dependent.
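
Because the cap is per session, total exposure still scales with how many sessions you start. A rough back-of-envelope sketch, assuming no cap is raised and each session overshoots by at most one request; worst_case_cents is a hypothetical helper and every number is made up:

```python
def worst_case_cents(sessions: int, cap_cents: int, max_request_cents: int) -> int:
    """Hypothetical estimate: every session hits its cap and overshoots by one request."""
    return sessions * (cap_cents + max_request_cents)


# Made-up scenario: an hourly cron job, $5.00 cap, requests costing up to $0.25.
daily = worst_case_cents(sessions=24, cap_cents=500, max_request_cents=25)
print(f"${daily // 100}.{daily % 100:02d} per day at list price")  # $126.00 per day at list price
```

Comparing that figure with your workspace or org limit shows which control would bind first.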

For fleets you are not streaming, subscribe to the session.budget_reached webhook instead of holding a connection open. It fires once when a session hits its cap, and the payload names the session so a supervisor process can decide whether to raise the cap or let the session stay paused. The webhook pattern is covered in CMA_operate_in_production.ipynb.
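
The supervisor's decision can be a small policy: grant more budget in fixed steps up to a hard ceiling, then leave the session paused. This is a sketch under stated assumptions. on_budget_reached, its callbacks, and the step and ceiling values are all hypothetical, and it assumes you have already verified the webhook and extracted the session ID from its payload.

```python
def on_budget_reached(session_id, get_consumed_cents, set_cap_cents,
                      step_cents=200, ceiling_cents=1000):
    """Hypothetical supervisor policy. Returns the new cap, or None if left paused."""
    consumed = get_consumed_cents(session_id)
    new_cap = min(consumed + step_cents, ceiling_cents)
    if new_cap <= consumed:
        return None  # at or past the ceiling: leave the session paused
    set_cap_cents(session_id, new_cap)
    return new_cap


# In-memory stand-ins for the API calls, with made-up session IDs.
consumed_by_session = {"sesn_a": 512, "sesn_b": 1003}
caps = {}
for sid in consumed_by_session:
    result = on_budget_reached(sid, consumed_by_session.__getitem__, caps.__setitem__)
    print(sid, result)
print(caps)  # {'sesn_a': 712}
```

In production, get_consumed_cents would read usage.list_cost.amount from sessions.retrieve, and set_cap_cents would call sessions.update with the new max_list_cost. Injecting them keeps the policy testable without a live session.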