Claude Cookbook

Advisor: let a working agent consult a stronger model mid-turn

Add an advisor entry to a Managed Agents roster so a mid-tier working model can consult a more capable model inside a turn. Then read each consultation off the event stream, price it from the advisor thread's usage, and handle advice that is delivered redacted.

CJ Avilla
@cj-ant
Published on July 23, 2026

Running every turn on your most capable model is the safe choice and the expensive one. Running on a mid-tier model is cheap until the agent hits the one decision in the task that needed more judgment, and by the time you notice, it has already committed. The usual fix is to build your own escalation: detect the hard case, package the context, call a bigger model, and splice the answer back in.
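
A minimal sketch of that do-it-yourself loop, with no API calls. The keyword detector, the message shape, and both model functions are hypothetical stand-ins chosen only to show the four steps.

```python
from typing import Callable

Message = dict[str, str]
Model = Callable[[list[Message]], str]

# Hypothetical detector: a keyword list standing in for a real difficulty signal.
HARD_TOPICS = ("idempotency", "pagination", "versioning")


def run_turn(history: list[Message], worker: Model, stronger: Model) -> str:
    # Package the context: copy it so the caller's history is not mutated.
    context = list(history)
    # Detect the hard case from the latest message.
    if any(topic in history[-1]["content"].lower() for topic in HARD_TOPICS):
        # Call the bigger model, then splice its answer back into the context.
        guidance = stronger(context)
        context.append({"role": "user", "content": f"Reviewer guidance: {guidance}"})
    return worker(context)


# Hypothetical stub models.
def stub_worker(context: list[Message]) -> str:
    return f"draft from {len(context)} message(s)"


def stub_stronger(context: list[Message]) -> str:
    return "store the key before calling the processor"


easy = run_turn([{"role": "user", "content": "Rename this field"}], stub_worker, stub_stronger)
hard = run_turn([{"role": "user", "content": "Design idempotency"}], stub_worker, stub_stronger)
print(easy)  # draft from 1 message(s)
print(hard)  # draft from 2 message(s)
```

The weak spot is the detector: it runs outside the working model and, in this form, only fires before the turn starts.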

An advisor does that inside the session. You name a second, more capable model in the agent's multiagent roster as an {"type": "advisor", "model": ...} entry. The primary thread then has an advisor tool it can call mid-turn: the platform puts the conversation so far in front of the advisor model, returns its guidance to the working model, and sampling continues. Each consultation runs as a short-lived platform thread with its own token usage, so you can see when it happened and price exactly what it cost.
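
A toy model of that flow may help fix the moving parts. ToySession, the canned guidance, and the word-count "tokens" are hypothetical; this is a sketch of the behavior described, not how the platform is implemented.

```python
from dataclasses import dataclass, field


@dataclass
class ToySession:
    """Hypothetical stand-in for a session whose roster has an advisor entry."""

    conversation: list[str] = field(default_factory=list)
    advisor_threads: list[dict] = field(default_factory=list)

    def advisor_tool(self) -> str:
        # No arguments: the advisor reads the conversation up to this call.
        seen = list(self.conversation)
        guidance = f"reviewed {len(seen)} messages; persist the idempotency key first"
        # Each call records its own short-lived thread with separate usage.
        # Assumption: word counts stand in for real token counts.
        self.advisor_threads.append(
            {
                "status": "terminated",
                "input_tokens": sum(len(m.split()) for m in seen),
                "output_tokens": len(guidance.split()),
            }
        )
        # The guidance lands in the working model's context and the turn goes on.
        self.conversation.append(f"advisor: {guidance}")
        return guidance


toy = ToySession(conversation=["user: design refunds", "worker: drafting endpoints"])
toy.advisor_tool()
print(toy.advisor_threads)
```

Because usage is recorded per consultation, each one can be priced on its own afterward.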

This notebook walks through:

  • adding an advisor entry to an agent
  • telling the working model when to consult
  • reading a consultation off the event stream and its cost off the thread
  • what changes when the advisor's output comes back redacted

1. Set up the client

The advisor entry lives in the multiagent block, under the standard managed-agents-2026-04-01 beta header. The typed roster shape needs anthropic>=0.121.0.

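%%capture
%pip install -qU "anthropic>=0.121.0" python-dotenv

import os

import anthropic
from dotenv import load_dotenv

load_dotenv()  # load variables such as ANTHROPIC_API_KEY from a local .env file

BETAS = ["managed-agents-2026-04-01"]

# Either model can be overridden through the environment. The recorded outputs in this
# notebook show claude-opus-5 as the advisor.
WORKER_MODEL = os.environ.get("COOKBOOK_MODEL", "claude-sonnet-5-5")
ADVISOR_MODEL = os.environ.get("COOKBOOK_ADVISOR_MODEL", "claude-opus-5-5")

client = anthropic.Anthropic()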
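
Since %%capture hides pip's output, a failed upgrade is silent. One possible guard is sketched here; meets_minimum is a hypothetical helper, and it assumes version strings start with X.Y.Z.

```python
import re
from importlib.metadata import PackageNotFoundError, version

MINIMUM = (0, 121, 0)  # needed for the typed roster shape


def meets_minimum(installed: str, minimum: tuple[int, int, int] = MINIMUM) -> bool:
    """Hypothetical helper. Assumes a leading X.Y.Z; pre-release suffixes are ignored."""
    match = re.match(r"(\d+)\.(\d+)\.(\d+)", installed)
    if match is None:
        return False
    # Compare integers: as strings, "0.99.0" would sort after "0.121.0".
    return tuple(int(part) for part in match.groups()) >= minimum


try:
    sdk_version = version("anthropic")
except PackageNotFoundError:
    sdk_version = None

if sdk_version is None or not meets_minimum(sdk_version):
    print(f"anthropic>=0.121.0 required, found {sdk_version}")
```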

2. Give a Sonnet agent an Opus advisor

You declare the advisor in the roster, not as a tool definition and not as an agent you create separately. The entry goes in multiagent.agents alongside any specialists, and a roster that holds nothing but the advisor entry is valid: the agent consults but spawns no subagents. A few rules the server enforces at save time:

  • At most one advisor entry per roster.
  • The model must be permitted as an advisor, and the pairing of the agent's own model with it must be one the platform allows. An ineligible pairing is a 400 on agents.create, not a runtime surprise.
  • The entry occupies the name anthropic.advisor in the roster, so no specialist can use that name.
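
The first and third rules can be checked locally before calling agents.create. A minimal sketch, assuming you already know the names of the specialists behind the roster ids; roster_problems, specialist_names, and the model names are hypothetical.

```python
RESERVED_NAME = "anthropic.advisor"


def roster_problems(roster: list, specialist_names: list[str]) -> list[str]:
    """Hypothetical pre-flight check; the server remains the source of truth."""
    problems = []
    # Roster entries may be bare id strings or dicts; only dicts can be advisor entries.
    advisors = [e for e in roster if isinstance(e, dict) and e.get("type") == "advisor"]
    if len(advisors) > 1:
        problems.append("more than one advisor entry")
    # Assumption: specialist_names was resolved from the roster ids by the caller.
    if advisors and RESERVED_NAME in specialist_names:
        problems.append(f"a specialist uses the reserved name {RESERVED_NAME}")
    return problems


# "model-a" and "model-b" are placeholder names.
advisor_only = [{"type": "advisor", "model": "model-a"}]
two_advisors = advisor_only + [{"type": "advisor", "model": "model-b"}]
print(roster_problems(advisor_only, []))  # []
print(roster_problems(two_advisors, []))  # ['more than one advisor entry']
```

Model eligibility and pairing are platform policy, so this sketch leaves them to the 400 from agents.create.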

At runtime the platform surfaces the entry to the working model as an advisor tool. The tool takes no input, because the advisor reads the whole conversation up to the call rather than a query the working model writes. That leaves one thing for you to control: when the model reaches for the tool. Set that consultation policy in the system prompt.

SYSTEM = """You are a backend engineer designing HTTP APIs.
You have an advisor: a more capable model that can review your conversation so far and
send back guidance. Consult it with the advisor tool before you commit to any decision
that would be expensive to reverse once clients depend on it: identifier and idempotency
schemes, pagination contracts, error semantics, versioning. Do routine drafting yourself.
When you consult, act on the guidance you get back and say what you changed.
Write your final design to /mnt/session/outputs/design.md."""

designer = client.beta.agents.create(
    name="api_designer",
    description="Designs HTTP APIs, escalating irreversible decisions to an advisor.",
    # Tells Anthropic which cookbook this agent came from. Safe to remove.
    metadata={"anthropic_cookbook": "claude-cookbooks/cma-consult-an-advisor"},
    model={"id": WORKER_MODEL},
    system=SYSTEM,
    tools=[{"type": "agent_toolset_20260401"}],
    multiagent={
        "type": "coordinator",
        "agents": [
            {"type": "advisor", "model": ADVISOR_MODEL},
        ],
    },
    betas=BETAS,
)
print(f"{designer.name}: {designer.id} v{designer.version}")
print("roster:", [entry.to_dict() for entry in designer.multiagent.agents])

api_designer: agent_staging_018FvRjvrM6ASGuXXcDTAvdH v1
roster: [{'model': 'claude-opus-5', 'type': 'advisor'}]

3. Hand it a task with a hard call inside

An idempotency scheme for a money-moving endpoint is the kind of decision the prompt told the agent to escalate: cheap to write, expensive to change after clients ship against it. The rest of the design is routine, so a well-calibrated agent consults on that and drafts the remainder itself.

Consultation spend is bounded only by the consulting turn: advisor tokens bill in addition to the working model's, and there is no per-consultation cap. The session carries a budget so an over-eager escalation habit pauses at a known ceiling instead of running up the bill (the mechanics are in CMA_cap_session_spend.ipynb).

env = client.beta.environments.create(
    name="advisor-demo",
    config={"type": "anthropic_cloud", "networking": {"type": "unrestricted"}},
    betas=BETAS,
)

session = client.beta.sessions.create(
    agent=designer.id,
    environment_id=env.id,
    title="Design: refunds API",
    budget={"type": "limit", "max_list_cost": {"currency": "USD", "amount": "500"}},
    initial_events=[
        {
            "type": "user.message",
            "content": [
                {
                    "type": "text",
                    "text": "Design the REST surface for a refunds resource on a payments "
                    "API: create, retrieve, list. Refund creation is retried by mobile "
                    "clients on flaky networks, and a double refund costs real money. "
                    "Cover the request/response shapes, idempotency, pagination on list, "
                    "and error codes.",
                }
            ],
        }
    ],
    betas=BETAS,
)
print(session.id, session.status)

sesn_staging_013TqQwzrbUZDX1KJW2b9KnC running
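
The budget amount is easy to misread. Assuming max_list_cost uses the same minor-unit convention as usage.list_cost in step 5, "500" means $5.00, not $500. A sketch of a hypothetical usd_budget helper that builds the block from dollars under that assumption:

```python
from decimal import Decimal


def usd_budget(dollars: str) -> dict:
    """Hypothetical helper. Assumes the amount is an integer string of US cents."""
    # Decimal avoids the rounding surprises of binary floats on money values.
    cents = Decimal(dollars) * 100
    if cents <= 0 or cents != cents.to_integral_value():
        raise ValueError("budget must be a positive whole number of cents")
    return {
        "type": "limit",
        "max_list_cost": {"currency": "USD", "amount": str(int(cents))},
    }


print(usd_budget("5.00")["max_list_cost"]["amount"])  # 500
```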

4. Watch a consultation on the primary stream

A consultation is not an agent.tool_use event. It surfaces as a thread lifecycle on the primary stream, with agent_name set to anthropic.advisor:

session.thread_created            agent_name: anthropic.advisor
session.thread_status_running     agent_name: anthropic.advisor
agent.thread_message_received     from_agent_name: anthropic.advisor, content: [{type: "text", ...}]
session.thread_status_idle        agent_name: anthropic.advisor
session.thread_status_terminated  agent_name: anthropic.advisor

The consulting (primary) thread keeps its running status the whole time. The advice is delivered at the point of the call and sampling continues, so from the outside the primary thread's output pauses, an advisor thread appears and disappears, and the output resumes with the guidance folded in. Each consultation is a fresh thread that terminates itself once it delivers.
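
To audit a recorded event log, you could group advisor events into consultations and compare each against that lifecycle. A minimal sketch, assuming events are plain dicts and consultations do not interleave; group_consultations and the sample log are hypothetical.

```python
ADVISOR = "anthropic.advisor"
LIFECYCLE = [
    "session.thread_created",
    "session.thread_status_running",
    "agent.thread_message_received",
    "session.thread_status_idle",
    "session.thread_status_terminated",
]


def group_consultations(events: list[dict]) -> list[list[str]]:
    """Hypothetical helper. Assumes one consultation at a time on the primary stream."""
    groups: list[list[str]] = []
    for ev in events:
        # Thread events use agent_name; the delivery event uses from_agent_name.
        if ADVISOR not in (ev.get("agent_name"), ev.get("from_agent_name")):
            continue
        if ev["type"] == LIFECYCLE[0]:
            groups.append([])  # every consultation starts a fresh thread
        if groups:
            groups[-1].append(ev["type"])
    return groups


# Hypothetical log: one finished consultation, then one that has only just started.
log = [
    {"type": "agent.message"},
    {"type": "session.thread_created", "agent_name": ADVISOR},
    {"type": "session.thread_status_running", "agent_name": ADVISOR},
    {"type": "agent.thread_message_received", "from_agent_name": ADVISOR},
    {"type": "session.thread_status_idle", "agent_name": ADVISOR},
    {"type": "session.thread_status_terminated", "agent_name": ADVISOR},
    {"type": "session.thread_created", "agent_name": ADVISOR},
]
# Ignore order: the delivery is not guaranteed to arrive before idle and terminated.
complete = [set(group) == set(LIFECYCLE) for group in group_consultations(log)]
print(complete)  # [True, False]
```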

def advice_text(content):
    """Render an advisor delivery: joined text, or a marker for the redacted arm."""
    if any(block.type == "redacted" for block in content):
        return "[redacted advice: content withheld by the advisor model's policy]"
    return "".join(block.text for block in content if block.type == "text")


consultations = 0
with client.beta.sessions.events.stream(session.id, betas=BETAS) as stream:
    for ev in stream:
        if ev.type == "session.thread_created" and ev.agent_name == "anthropic.advisor":
            consultations += 1
            print(f"\n--- consulting advisor #{consultations} ({ev.session_thread_id}) ---")
        elif (
            ev.type == "agent.thread_message_received" and ev.from_agent_name == "anthropic.advisor"
        ):
            print(advice_text(ev.content)[:800])
            print("--- advice received, primary thread resumes ---\n")
        elif ev.type == "agent.message":
            print("".join(b.text for b in ev.content if b.type == "text"), end="")
        elif ev.type == "session.status_idle":
            print(f"\n[idle] stop_reason={ev.stop_reason.type}")
            break

print(f"\nconsultations this turn: {consultations}")

--- consulting advisor #1 (sthr_staging_01PnQEQPc1nLxUK4S2vcVbCL) ---

[redacted advice: content withheld by the advisor model's policy]
--- advice received, primary thread resumes ---


Incorporated the advisor's feedback directly into the design — the most consequential changes were:

- **Idempotency became a stored resource with a claim→execute→finalize lifecycle**, not a simple header check. This closes the "processor succeeded but our server died before recording it" window, which a naive check-then-execute design leaves open.
- **Added a second, independent safety layer**: a server-side invariant (`sum(active refunds) + new_amount <= captured_amount`) enforced under a row lock, so the system is safe even if a client reuses/loses its idempotency key.
- **Made refund creation explicitly asynchronous** (`201` + `status: pending`, terminal states `succeeded|failed|canceled`) instead of implying synchronous success.
- **Added a recovery path** (`GET /refunds?idempotency_key=...`) for clients that lose the response to a request that actually succeeded — critical for flaky mobile networks.
- **Switched list pagination to opaque cursor-based** instead of offset, since refunds are append-heavy and offset pagination skips/duplicates rows under concurrent inserts.
- **Made the retry policy part of the documented contract** (which codes are safe to retry, and that retries must reuse the same idempotency key), not just implicit.
- **Resolved the nesting question**: creation under `/payments/{id}/refunds` for natural scoping and clean 404s; retrieve/list stay top-level at `/refunds`.

Full design written below.
The design is written to `/mnt/session/outputs/design.md`.

**Summary of the approach:**

- **Endpoints:** `POST /v1/payments/{payment_id}/refunds` (create, scoped to parent), `GET /v1/refunds/{id}` (retrieve), `GET /v1/refunds` (list) — top-level for retrieve/list per advisor guidance.
- **Idempotency — the centerpiece:** `Idempotency-Key` header is required and persisted as its own resource with a **claim → execute → finalize** lifecycle (claim written in the same transaction as the pending refund), so a crash after the processor succeeds but before we record it can't produce a silent duplicate on retry. Replay rules are explicit: same key+body replays the original response, same key+different body is a `422`, same key still in-flight is a `409`.
- **Second safety net, independent of the header:** a server-enforced invariant (`sum(active refunds) + new_amount <= captured_amount`) under a row lock, protecting against buggy clients that regenerate keys or omit them.
- **Async-first status model:** `201` means "accepted," not "money moved" — `pending → succeeded|failed|canceled`.
- **Recovery path:** `GET /v1/refunds?idempotency_key=...` so a client that lost the response never needs to guess by retrying a write.
- **Pagination:** opaque cursor on `(created_at DESC, id DESC)`, not offset, since refunds are append-only and growing.
- **Errors:** one envelope (`type`, `code`, `message`, `param`, `request_id`), plus an explicit table of which codes are safe to retry with the same key — documented as part of the API contract, not left to client guesswork.

All of this reflects the advisor's review — the biggest change from my initial draft was moving idempotency from "check a header" to "a durably-claimed resource," and adding the amount-conservation invariant as a belt-and-suspenders check that holds even when the idempotency layer is bypassed.
[idle] stop_reason=end_turn

consultations this turn: 1
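
To make the escalated decision concrete, here is a rough in-memory sketch of the claim, execute, finalize lifecycle and replay rules the agent summarized. IdempotencyStore, the body fingerprint, and the response payloads are hypothetical; a real version would persist the claim in the same transaction as the pending refund.

```python
import hashlib
import json
from typing import Callable


class IdempotencyStore:
    """Hypothetical single-threaded store; not durable and not concurrency-safe."""

    def __init__(self) -> None:
        self._records: dict[str, dict] = {}

    def handle(self, key: str, body: dict, execute: Callable[[dict], dict]) -> tuple[int, dict]:
        # Assumption: a hash of the canonical JSON body identifies "the same request".
        fingerprint = hashlib.sha256(json.dumps(body, sort_keys=True).encode()).hexdigest()
        record = self._records.get(key)
        if record is not None:
            if record["fingerprint"] != fingerprint:
                return 422, {"code": "key_reused"}  # same key, different body
            if record["response"] is None:
                return 409, {"code": "in_flight"}  # claimed but not finalized
            return record["response"]  # same key and body: replay
        # Claim before executing, so a crash leaves the key held rather than free.
        record = self._records[key] = {"fingerprint": fingerprint, "response": None}
        result = execute(body)
        record["response"] = (201, result)  # finalize
        return record["response"]


calls = []


def refund(body: dict) -> dict:
    calls.append(body)
    return {"status": "pending"}


store = IdempotencyStore()
first = store.handle("k1", {"amount": 100}, refund)
retry = store.handle("k1", {"amount": 100}, refund)
print(first == retry, len(calls))  # True 1
```

If execute raises, the claim stays unfinalized and retries get a 409 instead of issuing a second refund.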

5. Price the consultations

Because every consultation is a real session thread, its cost is reported on that thread rather than folded into the primary thread's numbers. Pull each advisor thread by the id from its session.thread_created event and read its usage. The token counts are there, and so is usage.list_cost: the thread's tokens priced at the advisor model's public list price, as an integer string in minor units of USD ("131" is $1.31). The cost comes off the API instead of a rate card you maintain. Advisor tokens are billed in addition to the primary thread's, and they are already counted in the session-level usage aggregate, which carries a list_cost of its own.

A completed consultation is a terminated thread. It stays retrievable, but its agent is not the usual snapshotted agent: no Agent resource backs a platform advisor, so the thread carries the roster entry itself, {"type": "advisor", "model": ...}. That agent.type of "advisor" is the reliable way to tell a platform advisor thread apart from an ordinary child, more so than the name.
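
A minimal sketch of that check, using stub objects in place of retrieved threads. The helper, the thread ids, and the "agent" type on the ordinary child are assumptions for illustration.

```python
from types import SimpleNamespace


def is_advisor_thread(thread) -> bool:
    """Hypothetical helper: classify by agent.type rather than by name."""
    return getattr(thread.agent, "type", None) == "advisor"


# Hypothetical stubs. Assumption: an ordinary child's snapshotted agent has type "agent".
threads = [
    SimpleNamespace(id="thread_a", agent=SimpleNamespace(type="advisor", model="claude-opus-5")),
    SimpleNamespace(id="thread_b", agent=SimpleNamespace(type="agent", name="researcher")),
]
advisor_ids = [t.id for t in threads if is_advisor_thread(t)]
print(advisor_ids)  # ['thread_a']
```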

from decimal import Decimal


def usd(money) -> str:
    """Render an integer minor-unit amount ("131" = $1.31) as dollars."""
    return f"${Decimal(money.amount) / 100:.2f}"


advisor_thread_ids = [
    ev.session_thread_id
    for ev in client.beta.sessions.events.list(session.id, limit=1000, betas=BETAS)
    if ev.type == "session.thread_created" and ev.agent_name == "anthropic.advisor"
]

advisor_in = advisor_out = 0
advisor_cents = Decimal("0")
for thread_id in advisor_thread_ids:
    thread = client.beta.sessions.threads.retrieve(thread_id, session_id=session.id, betas=BETAS)
    usage = thread.usage
    advisor_in += usage.input_tokens or 0
    advisor_out += usage.output_tokens or 0
    advisor_cents += Decimal(usage.list_cost.amount)
    print(
        f"{thread.id}  agent.type={thread.agent.type}  model={thread.agent.model}  "
        f"status={thread.status}  "
        f"in={usage.input_tokens} out={usage.output_tokens}  {usd(usage.list_cost)}"
    )

total = client.beta.sessions.retrieve(session.id, betas=BETAS).usage
print(f"\nadvisor tokens: in={advisor_in} out={advisor_out}  cost=${advisor_cents / 100:.2f}")
print(
    f"session total:  in={total.input_tokens} out={total.output_tokens}  "
    f"cost={usd(total.list_cost)}  (advisor included)"
)

sthr_staging_01PnQEQPc1nLxUK4S2vcVbCL  agent.type=advisor  model=claude-opus-5  status=terminated  in=603 out=2468  $0.07

advisor tokens: in=603 out=2468  cost=$0.07
session total:  in=15553 out=8491  cost=$0.21  (advisor included)
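
Because the session total already includes the advisor, subtract rather than add when splitting the bill. A small sketch using this run's amounts ($0.21 and $0.07); split_cost is a hypothetical helper, and since each amount is a whole number of cents the remainder may be off by a cent or so.

```python
def split_cost(session_amount: str, advisor_amounts: list[str]) -> dict:
    """Hypothetical helper. Inputs are list_cost.amount strings in US cents."""
    total_cents = int(session_amount)
    advisor_part = sum(int(amount) for amount in advisor_amounts)
    return {
        "advisor": advisor_part,
        # The advisor is inside the total, so adding it again would double count.
        "rest": total_cents - advisor_part,
        "advisor_share": advisor_part / total_cents if total_cents else 0.0,
    }


split = split_cost("21", ["7"])
print(split["advisor"], split["rest"], f"{split['advisor_share']:.0%}")  # 7 14 33%
```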

6. Read the design

The agent wrote the final document with the write tool. Pull it from the event log and print its outline and first 1,200 characters. The idempotency section is where the consultation landed.

design = ""
for ev in client.beta.sessions.events.list(session.id, limit=1000, betas=BETAS):
    if (
        ev.type == "agent.tool_use"
        and ev.name == "write"
        and ev.input.get("file_path", "").endswith("design.md")
    ):
        design = ev.input["content"]  # keep the last write, in case of revisions

for line in design.splitlines():
    if line.startswith("#"):
        print(line)
print()
print(design[:1200])

# Refunds API Design
## 1. Resources & endpoints
## 2. Idempotency (the core problem: safe retries on flaky mobile networks)
### 2.1 Header contract
### 2.2 Server-side lifecycle (claim → execute → finalize)
### 2.3 Replay semantics (what a retry actually gets back)
### 2.4 Second, independent safety layer: a business invariant
### 2.5 Recovery path for lost responses
## 3. Request / response shapes
### 3.1 Create
### 3.2 Retrieve
### 3.3 List
## 4. Error model

# Refunds API Design

## 1. Resources & endpoints

| Action | Method & path |
|---|---|
| Create a refund | `POST /v1/payments/{payment_id}/refunds` |
| Retrieve a refund | `GET /v1/refunds/{refund_id}` |
| List refunds | `GET /v1/refunds` |
| Look up by idempotency key (recovery) | `GET /v1/refunds?idempotency_key={key}` |

**Why creation is nested but retrieve/list are top-level:** creation under the parent
gives a natural scope for the amount-conservation invariant ("refunds of this payment")
and a clean `404` when `payment_id` doesn't exist or isn't owned by the caller. Retrieve
and list don't need that scope, and clients generally want to fetch/list refunds without
knowing the parent — so they stay at a flat `/refunds` collection. Both resources are
versioned via the URL (`/v1/...`); breaking changes get a new version, not a new header.

Refund IDs: `re_<26-char base32 ulid>` — sortable by creation time, opaque, collision-safe,
visually distinct from payment IDs (`pi_...`). Never expose database auto-increment IDs.

## 2. Idempotency (the core problem: safe retries on flaky mobile networks)

### 2.1 Header contract

- `Idempotency-Key` is **required** on `POST .../refunds`. Cl
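
The 1,200-character slice cuts off just as the idempotency section begins. One way to read that section whole is sketched here; the section helper and the sample document are hypothetical, and it assumes "#"-style headings with no "# " comment lines inside code fences.

```python
def section(markdown: str, keyword: str) -> str:
    """Hypothetical helper: return the first section whose heading contains keyword."""
    kept: list[str] = []
    level = None  # heading depth of the matched section, once found
    for line in markdown.splitlines():
        rest = line.lstrip("#")
        depth = len(line) - len(rest)
        is_heading = depth > 0 and rest.startswith(" ")
        if level is None:
            if is_heading and keyword.lower() in rest.lower():
                level = depth
                kept.append(line)
        elif is_heading and depth <= level:
            break  # a sibling or parent heading ends the section
        else:
            kept.append(line)  # body text and deeper subsections
    return "\n".join(kept)


# Hypothetical sample shaped like the design's outline.
sample = "# Design\n## 1. Endpoints\na\n## 2. Idempotency\n### 2.1 Header\nb\n## 3. Shapes\nc"
print(section(sample, "idempotency"))
```

In the notebook, section(design, "idempotency") would return section 2 with its subsections.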

7. When the advice comes back redacted

Whether you get to read a consultation is a property of the advisor model, set by the same Anthropic policy that governs the Messages API advisor tool. For a model whose output the policy withholds, the delivery event carries [{"type": "redacted"}] placeholder blocks instead of text, and the advisor thread's own agent.message events are placeholders too.

Redaction changes what you observe, not what the agent uses. The working model reads the advice in full either way, so it can still act on the guidance, as it did in this run. Everything structural stays visible: the thread, its status transitions, its timing, and its usage. Only the content is withheld, so the advice_text helper in step 4 renders a marker for that case instead of an empty string. The advisor's own reasoning is never delivered under either policy, only its final text.

Since the policy can change without an API change, treat the text and redacted arms as equally normal in anything that consumes these events.
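
For logs or dashboards, a structured record may serve better than a display string. A minimal sketch, assuming content blocks are plain dicts; summarize_delivery and its field names are hypothetical.

```python
def summarize_delivery(content: list[dict]) -> dict:
    """Hypothetical helper: give both delivery arms the same record shape."""
    redacted = any(block["type"] == "redacted" for block in content)
    # None means "withheld", which keeps it distinct from an empty text delivery.
    text = None if redacted else "".join(b["text"] for b in content if b["type"] == "text")
    return {"redacted": redacted, "text": text}


visible = summarize_delivery([{"type": "text", "text": "use cursor pagination"}])
withheld = summarize_delivery([{"type": "redacted"}])
print(visible)   # {'redacted': False, 'text': 'use cursor pagination'}
print(withheld)  # {'redacted': True, 'text': None}
```

With one shape for both arms, a policy change flips a field instead of breaking the consumer.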

8. An advisor next to a specialist team

The advisor entry shares the agents array with ordinary roster members, so a coordinator can delegate to specialists and consult a stronger model in the same session. Only the primary thread consults. The specialists it spawns run without an advisor of their own, and advisor threads are exempt from the concurrency bound on child threads, so a coordinator already at its child limit can still consult.

# The specialist ids are elided; substitute the ids of your own agents before running.
client.beta.agents.create(
    name="research_coordinator",
    model={"id": WORKER_MODEL},
    system="Delegate research to your specialists, then synthesize their reports.",
    tools=[{"type": "agent_toolset_20260401"}],
    multiagent={
        "type": "coordinator",
        "agents": [
            "agent_01Res...",  # a specialist, by id
            {"type": "agent", "id": "agent_01Aud...", "version": 3},  # by id and version
            {"type": "advisor", "model": ADVISOR_MODEL},  # the advisor
        ],
    },
    betas=BETAS,
)
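
The two threading rules (only the primary consults, and advisor threads skip the child bound) can be sketched as a toy admission check. can_start and its parameters are hypothetical; the limit of 25 child threads, idle ones included, is the platform's.

```python
def can_start(kind: str, from_primary: bool, child_threads: int, child_limit: int) -> bool:
    """Hypothetical model of the rules, not the platform's scheduler."""
    if kind == "advisor":
        # Only the primary thread consults, regardless of how many child threads there are.
        return from_primary
    # Ordinary child threads, idle ones included, count against the concurrency bound.
    return child_threads < child_limit


LIMIT = 25  # at most 25 child threads at a time
print(can_start("specialist", True, child_threads=25, child_limit=LIMIT))  # False
print(can_start("advisor", True, child_threads=25, child_limit=LIMIT))     # True
print(can_start("advisor", False, child_threads=0, child_limit=LIMIT))     # False
```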

The coordinator pattern itself, per-role tool scoping and the delegation event types, is covered in CMA_coordinate_specialist_team.ipynb. The advisor is fixed for a session at creation: changing it on the agent affects sessions created afterward, not one already running.
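
A toy illustration of that behavior, where the advisor is fixed for a session when it is created. The functions and the names model-a and model-b are hypothetical.

```python
import copy


def create_toy_session(agent: dict) -> dict:
    """Hypothetical stand-in: copies the toy roster so the advisor is fixed at creation."""
    return {"roster": copy.deepcopy(agent["multiagent"]["agents"])}


def advisor_model(toy_session: dict) -> str:
    return next(e["model"] for e in toy_session["roster"] if e["type"] == "advisor")


toy_agent = {"multiagent": {"agents": [{"type": "advisor", "model": "model-a"}]}}
running = create_toy_session(toy_agent)
toy_agent["multiagent"]["agents"][0]["model"] = "model-b"  # change the agent afterward
later = create_toy_session(toy_agent)
print(advisor_model(running), advisor_model(later))  # model-a model-b
```

To learn which model handled a past consultation, read thread.agent.model on the advisor thread rather than the agent's current roster.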

9. Clean up

from utilities import wait_for_idle_status

wait_for_idle_status(client, session.id)
client.beta.sessions.archive(session.id, betas=BETAS)
client.beta.environments.archive(env.id, betas=BETAS)
print("archived")

archived