Claude Cookbook

Multiagent: coordinate a specialist team

Build a heterogeneous team with the multiagent coordinator config. A coordinator runs three specialists (a web-search researcher, a file-reading librarian, and a rules-based pricer) with scoped toolsets to assemble a sales proposal, and consults an advisor entry before writing. Covers the multiagent field, the thread_created / thread_message_received event types, and per-role tool scoping.

Mark Nowicki
@markn-ant
Published on May 3, 2026

We'll use Claude Managed Agents and the multi-agent coordinator pattern to automate sales-proposal writing for a fictional company called Northstar, which sells a workflow-automation platform to mid-market operations teams.

Right now, their reps build a tailored proposal for each prospect: research what companies in the prospect's segment typically prioritize, pull two relevant case studies from a library of a few hundred, model pricing from an internal rules sheet, and assemble it into a two-page document. Each step draws on a different source and a different kind of judgment.

We'll have a coordinator agent run three specialists to do this. A researcher uses web search to find what's typical for the prospect's segment. A librarian reads the case-study library and picks the two best matches. A pricing modeler sees only the rules file and the seat count. The coordinator sequences them and writes the proposal.

1. Set up the client

First, let's install the SDK and set up the Anthropic client. The multiagent config and event types are part of the Managed Agents beta.

%%capture
%pip install -qU "anthropic>=0.121.0" python-dotenv

import os

import anthropic
from dotenv import load_dotenv

load_dotenv()

BETAS = ["managed-agents-2026-04-01"]
MODEL = os.environ.get("COOKBOOK_MODEL", "claude-opus-5")
ADVISOR_MODEL = os.environ.get("COOKBOOK_ADVISOR_MODEL", "claude-opus-5")

client = anthropic.Anthropic()

2. Define three specialist subagents

Next, we'll create the three teammates. Each one gets its own system prompt, its own output shape, and only the tools it needs for its job. The researcher gets web search, the case-study picker can only read the local library, and the pricing modeler just sees pricing_rules.md and the seat count. Scoping tools per role keeps the pricer from pulling a competitor's number off the web and keeps the full case-study library out of the coordinator's context.

def make_agent(name, description, system, tools):
    """Create one specialist agent and return its ID for the coordinator's roster."""
    a = client.beta.agents.create(
        name=name,
        description=description,
        model=MODEL,
        system=system,
        tools=tools,
        betas=BETAS,
    )
    print(f"{name}: {a.id}")
    return a.id


# Researcher: gathers segment-level context from the web.
prospect_researcher = make_agent(
    "prospect_researcher",
    "Researches what companies in a given industry segment and size tier typically prioritize.",
    """Given a prospect's industry and size, use web search to find:
- What companies in that segment typically list as strategic priorities
- Recent trends or pressures in that industry
- Common operational pain points at that scale
Return via send_to_parent: {"priorities": [...], "recent_moves": [...], "pain_points": [...], "sources": [...]}""",
    [
        {
            "type": "agent_toolset_20260401",
            "configs": [{"name": "web_search"}, {"name": "web_fetch"}],
        }
    ],
)

# Librarian: reads the mounted case studies and picks two.
case_study_picker = make_agent(
    "case_study_picker",
    "Selects the two most relevant case studies from the library for a given prospect profile.",
    """The case study library is in /mnt/user-data/case_studies/. Each file is one customer story.
You will be given a prospect's industry, size, and top priorities. Read the library, score each study on relevance, and pick the two best matches.
Return via send_to_parent: {"picks": [{"file": ..., "customer": ..., "why_relevant": ...}, ...]}""",
    [{"type": "agent_toolset_20260401"}],
)

# Pricer: applies the internal rules file to a seat count and usage tier.
pricing_modeler = make_agent(
    "pricing_modeler",
    "Builds two or three pricing options for a prospect based on seat count and expected usage.",
    """Pricing rules are in /mnt/user-data/pricing_rules.md. Given a prospect's estimated seat count and usage tier, build:
- a conservative option (annual commit, lower per-seat)
- a flexible option (monthly, higher per-seat)
- if seat count > 500, an enterprise option with a platform fee
Show the first-year total for each. Return via send_to_parent: {"options": [{"name": ..., "structure": ..., "year_one_total": ...}, ...]}""",
    [{"type": "agent_toolset_20260401"}],
)
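
The picker and the pricer above receive the same toolset entry with no configs. If you want the scope enforced in config, here is a minimal sketch of an allowlist. It uses the toolset's default_config field, the per-tool enabled flag, and the file tools named read and glob; none of those appear in this notebook. The names scoped_toolset and ROLE_TOOLS are hypothetical.

```python
def scoped_toolset(*tool_names):
    """Hypothetical helper: disable every tool by default, then enable only the named ones."""
    return {
        "type": "agent_toolset_20260401",
        "default_config": {"enabled": False},
        "configs": [{"name": name, "enabled": True} for name in tool_names],
    }


# Hypothetical role-to-tools table; each value is shaped like make_agent's `tools` argument.
ROLE_TOOLS = {
    "prospect_researcher": [scoped_toolset("web_search", "web_fetch")],
    "case_study_picker": [scoped_toolset("read", "glob")],
    "pricing_modeler": [scoped_toolset("read")],
}
```

An allowlist like this would limit which tools a role can call.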

3. Give the team something to work with

The librarian (case_study_picker) needs a library to choose from. We'll give it seven short case studies across healthcare, manufacturing, logistics, retail, fintech, and the public sector, so you can watch it pick the two that fit our prospect.

CASE_STUDIES = [
    {
        "slug": "stclair_health",
        "title": "St. Clair Health",
        "industry": "regional hospital network",
        "employees": 6200,
        "summary": """Challenge: credentialing and prior-auth workflows spread across 11 systems.
Result with Northstar: consolidated to 3 automated workflows; prior-auth turnaround down 58%; $1.9M annual labor savings.""",
    },
    {
        "slug": "blueridge_health_plan",
        "title": "BlueRidge Health Plan",
        "industry": "regional payer",
        "employees": 2800,
        "summary": """Challenge: claims-adjudication exceptions queued in email; 19% required manual rework.
Result with Northstar: exception routing automated end-to-end; rework rate down to 6%; 11-day faster average claim resolution.""",
    },
    {
        "slug": "calder_mfg",
        "title": "Calder Manufacturing",
        "industry": "industrial",
        "employees": 3100,
        "summary": """Challenge: purchase-order approvals averaging 9 days.
Result with Northstar: PO cycle time cut to 2.1 days; 14% reduction in maverick spend.""",
    },
    {
        "slug": "northwind",
        "title": "Northwind Logistics",
        "industry": "3PL",
        "employees": 4400,
        "summary": """Challenge: carrier-onboarding paperwork took 3 weeks per carrier.
Result with Northstar: onboarding down to 4 days; 22% more carriers activated in Q1.""",
    },
    {
        "slug": "harborview_retail",
        "title": "Harborview Retail Group",
        "industry": "specialty retail",
        "employees": 5600,
        "summary": """Challenge: store-level inventory exceptions handled by regional managers over Slack and spreadsheets.
Result with Northstar: exception triage automated across 140 stores; stockout incidents down 31%.""",
    },
    {
        "slug": "aperture_fintech",
        "title": "Aperture Payments",
        "industry": "fintech",
        "employees": 1900,
        "summary": """Challenge: KYC and merchant-onboarding reviews averaging 6 business days.
Result with Northstar: review SLA cut to 36 hours; onboarding throughput up 2.4x with the same team.""",
    },
    {
        "slug": "summit_county",
        "title": "Summit County Government",
        "industry": "public sector",
        "employees": 3700,
        "summary": """Challenge: building-permit applications routed through five departments by paper packet.
Result with Northstar: single digital intake with parallel department review; median permit time 41 to 17 days.""",
    },
]
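
The picker scores relevance with model judgment, but a crude deterministic baseline can give you something to compare its picks against. This is a minimal sketch using keyword hits minus a size penalty, not the picker's method. The function names, the keyword list, and the 0.5 weight are all assumptions, and the three entries are abridged from the library above.

```python
import math

# Abridged copies of three library entries, so the sketch runs on its own.
SAMPLE_STUDIES = [
    {"slug": "stclair_health", "employees": 6200,
     "text": "St. Clair Health, regional hospital network: credentialing and prior-auth workflows"},
    {"slug": "blueridge_health_plan", "employees": 2800,
     "text": "BlueRidge Health Plan, regional payer: claims-adjudication exceptions"},
    {"slug": "harborview_retail", "employees": 5600,
     "text": "Harborview Retail Group, specialty retail: store-level inventory exceptions"},
]


def relevance(study, keywords, employees):
    """Hypothetical score: +1 per keyword found, minus a penalty for a headcount mismatch."""
    text = study["text"].lower()
    hits = sum(keyword in text for keyword in keywords)
    # The log ratio penalizes "half the size" and "twice the size" equally.
    size_gap = abs(math.log(study["employees"] / employees))
    return hits - 0.5 * size_gap  # ASSUMPTION: 0.5 is an arbitrary weight


def baseline_picks(studies, keywords, employees, k=2):
    """Return the slugs of the k highest-scoring studies."""
    ranked = sorted(studies, key=lambda s: relevance(s, keywords, employees), reverse=True)
    return [s["slug"] for s in ranked[:k]]


# ASSUMPTION: illustrative keywords for an 8,500-employee healthcare prospect.
picks = baseline_picks(SAMPLE_STUDIES, ["health", "hospital", "prior-auth", "claims"], 8500)
print(picks)  # ['stclair_health', 'blueridge_health_plan']
```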

Product and pricing collateral

We'll also provide the product one-pager that the coordinator reads when writing the "How we help" section, and the pricing rules file that the modeler uses to build options.

PRODUCT = """# Northstar Platform — One-Pager
Northstar is a workflow automation platform for mid-market operations teams.
Core capabilities: visual process builder, 200+ SaaS connectors, role-based approvals, SOC 2 Type II.
Typical results: 40-60% reduction in manual ticket handling, 3-week time-to-first-workflow."""
PRICING = """# Pricing Rules (internal)
- Per-seat list: $65/mo (monthly) or $52/mo (annual commit).
- Usage tiers: light = 1.0x, standard = 1.15x, heavy = 1.30x multiplier on per-seat.
- Enterprise (>500 seats): add $48,000/yr platform fee, per-seat drops to $44/mo annual.
- All options include onboarding; enterprise includes a named CSM."""
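
The rules are simple enough to compute by hand, which gives you reference totals to check the modeler's report against. A minimal sketch, assuming the usage multiplier also applies to the $44 enterprise rate but not to the platform fee (the rules file doesn't spell that out). The function name year_one_totals is hypothetical.

```python
from decimal import Decimal

# Multipliers from the rules file; Decimal avoids float rounding in dollar amounts.
USAGE_MULTIPLIER = {
    "light": Decimal("1.0"),
    "standard": Decimal("1.15"),
    "heavy": Decimal("1.30"),
}


def year_one_totals(seats, tier):
    """Hypothetical helper: first-year total in dollars for each option the rules allow."""
    seat_months = seats * 12 * USAGE_MULTIPLIER[tier]
    totals = {
        "conservative": 52 * seat_months,  # annual commit
        "flexible": 65 * seat_months,  # monthly
    }
    if seats > 500:
        # ASSUMPTION: the multiplier scales the $44 rate but not the $48,000 fee.
        totals["enterprise"] = 44 * seat_months + 48_000
    return totals


for name, total in year_one_totals(600, "heavy").items():
    print(f"{name}: ${total:,.0f}")
# conservative: $486,720
# flexible: $608,400
# enterprise: $459,840
```

Under that reading, the enterprise option is the cheapest of the three at 600 heavy-usage seats: the $8 per-seat discount outweighs the platform fee.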

Wire up the coordinator and start a session

Now let's create an environment, upload the nine files, and create the coordinator with its multiagent roster of three specialists. Each entry is a full agent with its own model, prompt, and toolset, so you could mix model tiers per role.
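
As written, make_agent gives every specialist the same MODEL. A minimal sketch of mixing tiers, assuming a naming scheme of one COOKBOOK_MODEL_<ROLE> environment variable per role; that scheme and the model_for helper are hypothetical, not part of this notebook.

```python
import os


def model_for(role, env=None):
    """Hypothetical helper: per-role override, then COOKBOOK_MODEL, then the notebook default."""
    env = os.environ if env is None else env
    shared_default = env.get("COOKBOOK_MODEL", "claude-opus-5")
    # ASSUMPTION: variable names such as COOKBOOK_MODEL_PRICING_MODELER are made up here.
    return env.get(f"COOKBOOK_MODEL_{role.upper()}", shared_default)


# "some-smaller-model" is a placeholder, not a real model ID.
example_env = {"COOKBOOK_MODEL_PRICING_MODELER": "some-smaller-model"}
print(model_for("pricing_modeler", example_env))  # some-smaller-model
print(model_for("prospect_researcher", example_env))  # claude-opus-5
```

Inside make_agent, model=model_for(name) would then replace model=MODEL.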

The roster also holds one entry that isn't an agent: {"type": "advisor", "model": ...} names a stronger model the coordinator can consult mid-turn. (MODEL and ADVISOR_MODEL both default to claude-opus-5 here; set COOKBOOK_MODEL or COOKBOOK_ADVISOR_MODEL to put them on different tiers.) The advisor has no tools and can't be spawned or messaged. The coordinator calls its advisor tool, the platform shows that model the conversation so far, and the guidance comes back into the turn. Here it sanity-checks the case-study picks and the pricing framing before the coordinator writes the proposal. The full pattern is in CMA_consult_an_advisor.ipynb.

env = client.beta.environments.create(
    name="proposal-meridian",
    config={"type": "anthropic_cloud", "networking": {"type": "unrestricted"}},
)

resources = []


def mount(path, content):
    """Upload `content` as a text file and queue it to be mounted at `path`."""
    f = client.beta.files.upload(file=(os.path.basename(path), content.encode(), "text/plain"))
    resources.append({"type": "file", "file_id": f.id, "mount_path": path})


# Seven case studies plus the one-pager and the pricing rules: nine files.
for cs in CASE_STUDIES:
    body = f"# {cs['title']} ({cs['industry']}, {cs['employees']:,} employees)\n{cs['summary']}"
    mount(f"/mnt/user-data/case_studies/{cs['slug']}.md", body)
mount("/mnt/user-data/product_one_pager.md", PRODUCT)
mount("/mnt/user-data/pricing_rules.md", PRICING)

coordinator = client.beta.agents.create(
    name="Proposal Writer",
    model=MODEL,
    system="""You assemble tailored sales proposals.
Given a prospect name and basic profile:
1. Send the prospect's industry and size to prospect_researcher.
2. Send the prospect's industry, size, and (once the researcher reports back) their priorities to case_study_picker.
3. Send the seat count and usage tier to pricing_modeler.
4. Before writing, consult your advisor to check the case-study picks and the pricing framing against the prospect's priorities.
5. Read /mnt/user-data/product_one_pager.md, then write /mnt/session/outputs/proposal.md with sections:
   Executive summary (tied to their priorities), How we help (from the one-pager),
   Proof (the two case studies), Investment (the pricing options), Next steps.
Keep it to two pages.""",
    tools=[{"type": "agent_toolset_20260401"}],
    multiagent={
        "type": "coordinator",
        "agents": [
            prospect_researcher,
            case_study_picker,
            pricing_modeler,
            # a stronger model the coordinator can consult mid-turn
            {"type": "advisor", "model": ADVISOR_MODEL},
        ],
    },
    betas=BETAS,
)

session = client.beta.sessions.create(
    agent={"type": "agent", "id": coordinator.id, "version": coordinator.version},
    environment_id=env.id,
    resources=resources,
    title="Proposal: Meridian Health",
    betas=BETAS,
)
print(f"Session {session.id} ready with {len(resources)} files mounted")

4. Kick off the proposal

Let's send the prospect profile and watch the coordinator work. The researcher and the pricing modeler don't depend on each other, so the coordinator starts them in parallel. It runs the case-study picker once the researcher's findings come back, since the picker needs those priorities to score relevance. Before writing, it consults its advisor, which appears on the stream as a short-lived anthropic.advisor thread.
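
That ordering follows from the data dependencies between steps. As a rough sketch, we can write the dependencies down and group the steps into waves with a topological sort (graphlib, Python 3.9+). This only models the ordering; the coordinator chooses its hand-offs from its prompt rather than by running code like this. The names DEPENDS_ON, waves, advisor, and write_proposal are hypothetical labels.

```python
from graphlib import TopologicalSorter

# Hypothetical table: each step maps to the steps whose output it needs first.
DEPENDS_ON = {
    "prospect_researcher": set(),
    "pricing_modeler": set(),
    "case_study_picker": {"prospect_researcher"},
    "advisor": {"case_study_picker", "pricing_modeler"},
    "write_proposal": {"advisor"},
}


def waves(depends_on):
    """Group steps so that everything in one wave could run in parallel."""
    sorter = TopologicalSorter(depends_on)
    sorter.prepare()
    result = []
    while sorter.is_active():
        ready = sorted(sorter.get_ready())  # steps whose dependencies are all done
        result.append(ready)
        sorter.done(*ready)
    return result


for wave in waves(DEPENDS_ON):
    print(wave)
# ['pricing_modeler', 'prospect_researcher']
# ['case_study_picker']
# ['advisor']
# ['write_proposal']
```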

PROSPECT = {
    "name": "Meridian Health",
    "industry": "regional healthcare system",
    "employees": 8500,
    "estimated_seats": 600,
    "usage_tier": "heavy",
}

client.beta.sessions.events.send(
    session.id,
    betas=BETAS,
    events=[
        {
            "type": "user.message",
            "content": [
                {
                    "type": "text",
                    "text": f"Build a proposal for {PROSPECT['name']}, a {PROSPECT['industry']} with "
                    f"~{PROSPECT['employees']} employees. Estimate {PROSPECT['estimated_seats']} seats "
                    f"at {PROSPECT['usage_tier']} usage. Write to /mnt/session/outputs/proposal.md.",
                }
            ],
        }
    ],
)

# Log each spawn and each report until the session goes idle.
with client.beta.sessions.events.stream(session.id, betas=BETAS) as stream:
    for ev in stream:
        if ev.type == "session.thread_created":
            print(f"[spawn] {ev.agent_name}")
        elif ev.type == "agent.thread_message_received":
            if ev.from_agent_name == "anthropic.advisor":
                print("[advice] advisor guidance received")
            else:
                print(f"[report] {ev.from_agent_name} returned")
        elif ev.type == "session.status_idle":
            print("[done]")
            break
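
The loop stops at the first idle event, which doesn't by itself confirm that every teammate reported. Here is a minimal sketch of that check, using only the event fields shown above. The missing_reports helper is hypothetical, and the SimpleNamespace events are made-up stand-ins for real session events.

```python
from types import SimpleNamespace

# The three specialists plus the advisor thread.
EXPECTED_SENDERS = {
    "prospect_researcher",
    "case_study_picker",
    "pricing_modeler",
    "anthropic.advisor",
}


def missing_reports(events):
    """Hypothetical helper: expected senders with no thread_message_received event."""
    seen = {
        ev.from_agent_name
        for ev in events
        if ev.type == "agent.thread_message_received"
    }
    return sorted(EXPECTED_SENDERS - seen)


# Made-up stand-in events: the picker was spawned but never reported.
fake_events = [
    SimpleNamespace(type="agent.thread_message_received", from_agent_name="prospect_researcher"),
    SimpleNamespace(type="agent.thread_message_received", from_agent_name="pricing_modeler"),
    SimpleNamespace(type="session.thread_created", agent_name="case_study_picker"),
    SimpleNamespace(type="session.status_idle"),
]
print(missing_reports(fake_events))  # ['anthropic.advisor', 'case_study_picker']
```

On a real run you would pass it the result of client.beta.sessions.events.list(session.id, limit=1000, betas=BETAS) and expect an empty list.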

What each teammate sent back

Before we look at the assembled proposal, let's print the three raw send_to_parent payloads plus the advisor's guidance, each capped at 1,200 characters. Each subagent ran in its own context with only its own tools, so the three reports differ in both shape and content. The advisor's block is the sanity check the coordinator asked for before writing.

def text_of(content):
    """Join the text blocks of a message, skipping any non-text blocks."""
    return "".join(b.text for b in content if b.type == "text")


for ev in client.beta.sessions.events.list(session.id, limit=1000, betas=BETAS):
    if ev.type == "agent.thread_message_received":
        body = text_of(ev.content) or "[redacted]"  # advisor content can be withheld
        label = (
            "advisor guidance"
            if ev.from_agent_name == "anthropic.advisor"
            else f"send_to_parent from {ev.from_agent_name}"
        )
        print(f"━━━ {label} ({len(body)} chars) ━━━")
        print(body[:1200] + (f"\n…[{len(body) - 1200} more chars]" if len(body) > 1200 else ""))
        print()
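
Each specialist's output shape is requested in its prompt, so a report may arrive wrapped in prose or missing a key. A minimal sketch of checking the reports against those shapes, assuming the first parseable JSON object in the text is the payload. The helper names and the sample report are hypothetical.

```python
import json

# Top-level keys each system prompt asks for.
REQUIRED_KEYS = {
    "prospect_researcher": {"priorities", "recent_moves", "pain_points", "sources"},
    "case_study_picker": {"picks"},
    "pricing_modeler": {"options"},
}


def extract_payload(text):
    """Hypothetical helper: return the first JSON object found in text, or None."""
    decoder = json.JSONDecoder()
    start = text.find("{")
    while start != -1:
        try:
            # raw_decode parses one value and ignores any trailing prose.
            return decoder.raw_decode(text, start)[0]
        except json.JSONDecodeError:
            start = text.find("{", start + 1)  # not valid JSON here; try the next brace
    return None


def missing_keys(agent_name, text):
    """Hypothetical helper: required keys absent from an agent's report."""
    payload = extract_payload(text) or {}
    return sorted(REQUIRED_KEYS[agent_name] - payload.keys())


# Made-up report with prose around the JSON and two keys missing.
sample = 'Findings: {"priorities": ["cost"], "pain_points": []} Let me know.'
print(missing_keys("prospect_researcher", sample))  # ['recent_moves', 'sources']
```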

5. Read the proposal

Finally, let's pull the assembled proposal. The coordinator wrote it to proposal.md with the write tool, so we'll find that tool-use event in the log and list the section headings it produced. To read the full document, print the proposal variable.

proposal = ""
for ev in client.beta.sessions.events.list(session.id, limit=1000, betas=BETAS):
    if (
        ev.type == "agent.tool_use"
        and ev.name == "write"
        and ev.input["file_path"].endswith("proposal.md")
    ):
        proposal = ev.input["content"]
        break

# Show the section structure rather than the full proposal.
for line in proposal.splitlines():
    if line.startswith("#"):
        print(line)
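
The loop above keeps the first matching write, which could be an earlier draft if the coordinator rewrote the file. Here is a minimal sketch that keeps the last write instead, applies any later edit calls in order, and checks the headings against the five sections in the coordinator's prompt. The helper names and the stand-in events are hypothetical.

```python
from types import SimpleNamespace

# Section names from step 5 of the coordinator's system prompt.
SECTIONS = ["Executive summary", "How we help", "Proof", "Investment", "Next steps"]


def last_write(events, suffix="proposal.md"):
    """Hypothetical helper: content of the final write to a path ending in suffix, with later edits applied."""
    content = ""
    for ev in events:
        if ev.type != "agent.tool_use" or not str(ev.input.get("file_path", "")).endswith(suffix):
            continue
        if ev.name == "write":
            content = ev.input["content"]  # no break, so later writes win
        elif ev.name == "edit":
            content = content.replace(ev.input["old_string"], ev.input["new_string"], 1)
    return content


def missing_sections(markdown):
    """Hypothetical helper: required sections that no heading line mentions."""
    headings = [line.lower() for line in markdown.splitlines() if line.startswith("#")]
    return [s for s in SECTIONS if not any(s.lower() in h for h in headings)]


def fake_write(content):
    """Build a made-up stand-in for a write tool-use event."""
    path = "/mnt/session/outputs/proposal.md"
    return SimpleNamespace(type="agent.tool_use", name="write", input={"file_path": path, "content": content})


draft = fake_write("## Executive Summary")
final = fake_write("## Executive Summary\n## How We Help\n## Proof\n## Investment")
print(missing_sections(last_write([draft, final])))  # ['Next steps']
```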

Why three subagents instead of one

A single agent with all three tools could write this proposal, so why split it up? Scoping each role to its own tools means the pricing modeler can't pull a competitor's list price off the web, because it only has the rules file. The case-study picker reads seven files here, but in production it would read hundreds, and that volume stays in the subagent's context instead of the coordinator's. And the coordinator gets to decide the order and the hand-offs without doing any of the specialist work itself.

For more on multi-agent coordination, see the Managed Agents documentation.
