Claude Cookbook

Managed Agents tutorial: iterate on a failing test suite

Entry-point tutorial for the Claude Managed Agents API. Walks through agent / environment / session creation, file mounts, and the streaming event loop by getting an agent to fix three planted bugs in a calc.py package.

Paul Yang
@pauly-ant
Published on April 8, 2026

Iterate: do → observe → fix

This is the entry-point notebook. You'll learn the Managed Agents API surface by doing the most universal thing an agent does: try something, read what happened, try again. We upload a tiny package with two planted bugs, tell the agent to make the tests pass, and watch it work the loop: run the tests, read the traceback, edit the code, rerun, and repeat until green.

Along the way you'll see every API shape the rest of the cookbook builds on: agent / environment / session, the file mount, the event stream, and the archive call. By the end of this notebook you'll have done everything you need to drive an agent end-to-end.

Concepts

Three resources to know about:

  • Agent: a reusable config (model, system prompt, tools)
  • Environment: a container template (packages, networking)
  • Session: binds an agent and an environment, mounts any files the agent needs, and produces an event stream

You create an agent and an environment once and reuse them across many sessions. Each session is one self-contained run.
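
To make the reuse concrete, here is a minimal sketch that opens several sessions against one agent and one environment. The sessions.create call has the same shape as the one in step 4; start_session, start_batch, and the (title, resources) job format are hypothetical names made up for this example.

```python
# Hypothetical helpers, not part of the SDK.
def start_session(client, agent, env, resources, title):
    """Bind a reusable agent and environment to one fresh run."""
    return client.beta.sessions.create(
        environment_id=env.id,
        agent={"type": "agent", "id": agent.id, "version": agent.version},
        resources=resources,
        title=title,
    )


def start_batch(client, agent, env, jobs):
    """Open one session per (title, resources) job, sharing agent and env."""
    return [
        start_session(client, agent, env, resources, title)
        for title, resources in jobs
    ]
```

Only the title and the mounted resources change from run to run; the agent and environment IDs stay fixed.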

import os
from pathlib import Path

from anthropic import Anthropic

MODEL = os.environ.get("COOKBOOK_MODEL", "claude-sonnet-5-5")
client = Anthropic()
FIXTURE = Path("example_data") / "iterate"

1. Create the agent

The system prompt is deliberately sparse. We want the agent to figure out the iterate loop for itself rather than follow a step-by-step script, and the test output makes the task obvious enough without further hand-holding.

agent_toolset_20260401 is the built-in toolset: bash, read, write, edit, glob, grep, web_fetch, and web_search. Setting permission_policy to always_allow lets the agent run them without round-tripping for confirmation.

agent = client.beta.agents.create(
    name="cookbook-iterate",
    # Tells Anthropic which cookbook this agent came from. Safe to remove.
    metadata={"anthropic_cookbook": "claude-cookbooks/cma-iterate-fix-failing-tests"},
    model=MODEL,
    system=(
        "You are a debugging agent. Your job is to make failing tests pass. "
        "Run the tests, read the failures, fix the code, repeat until green. "
        "Stop when every assertion passes."
    ),
    tools=[
        {
            "type": "agent_toolset_20260401",
            "default_config": {
                "enabled": True,
                "permission_policy": {"type": "always_allow"},
            },
        }
    ],
)

2. Create the environment

An environment is a container template. type: cloud runs in Anthropic's hosted sandbox. networking: limited blocks arbitrary outbound traffic; this notebook doesn't need network access at all, so we keep it locked down.

env = client.beta.environments.create(
    name="cookbook-iterate-env",
    config={"type": "cloud", "networking": {"type": "limited"}},
)

3. Upload the failing tests

Upload files through the Files API to get back IDs. We'll mount them on the session in step 4.

calc.py has two planted bugs and test_calc.py has three assertions that catch them. One of the failures (test_mean) is downstream of the other two, which quietly teaches the agent not to over-fix: mean() calls add and divide internally, so once those are fixed test_mean starts passing on its own without any direct edit to mean().
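
The fixture itself isn't shown on this page, so here is a rough stand-in for that dependency. The particular bugs (subtraction instead of addition, floor division instead of true division), the test inputs, and the names make_mean and run_checks are all assumptions for illustration; the real calc.py may differ.

```python
import operator


# Hypothetical stand-in for the fixture; the real bugs may be different.
def make_mean(add, divide):
    """Build a mean() that depends on the given add and divide."""

    def mean(values):
        total = 0
        for value in values:
            total = add(total, value)
        return divide(total, len(values))

    return mean


def run_checks(add, divide):
    """Report which of the three checks pass. mean() itself never changes."""
    mean = make_mean(add, divide)
    return {
        "add": add(2, 3) == 5,
        "divide": divide(7, 2) == 3.5,
        "mean": mean([1, 2, 3, 4]) == 2.5,
    }


both_broken = run_checks(operator.sub, operator.floordiv)  # all three fail
add_fixed = run_checks(operator.add, operator.floordiv)  # mean still fails: 10 // 4 == 2
both_fixed = run_checks(operator.add, operator.truediv)  # all three pass
```

With that shape in mind, upload the real files: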

calc_file = client.beta.files.upload(
    file=("calc.py", (FIXTURE / "calc.py").read_bytes(), "text/x-python")
)
test_file = client.beta.files.upload(
    file=("test_calc.py", (FIXTURE / "test_calc.py").read_bytes(), "text/x-python")
)
print(f"uploaded: {calc_file.id}, {test_file.id}")
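
With more than a couple of files, it can be tidier to upload in a loop and build the resources list for step 4 at the same time. This is a minimal sketch, assuming a flat directory of Python files that should each mount under their own filename; upload_as_resources is a hypothetical helper, not an SDK call.

```python
from pathlib import Path


# Hypothetical helper; assumes every file to mount is a top-level .py file.
def upload_as_resources(client, directory):
    """Upload each .py file and return matching session resource entries."""
    resources = []
    for path in sorted(Path(directory).glob("*.py")):
        uploaded = client.beta.files.upload(
            file=(path.name, path.read_bytes(), "text/x-python")
        )
        # Reuse the filename as the mount path, as step 4 does by hand.
        resources.append(
            {"type": "file", "file_id": uploaded.id, "mount_path": path.name}
        )
    return resources
```

You could then pass resources=upload_as_resources(client, FIXTURE) when creating the session.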

4. Create the session

A session binds the agent and the environment, mounts any files the agent needs, and starts a fresh container. resources= is how you put data into the container before the agent starts. The orchestrate notebook shows how to use the same field to clone a GitHub repo instead of mounting individual files.

Files mount under /mnt/session/uploads/<mount_path>, which is read-only. The agent has to copy files into a writable directory like /mnt/user or /tmp before it can edit them, and anything you want to retrieve later goes in /mnt/session/outputs/.
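
Inside the container, that layout amounts to a copy, edit, publish cycle. The sketch below shows roughly what the agent has to do with its own tools; the three paths come from the paragraph above, while stage and publish are hypothetical names and the agent may well use plain cp instead.

```python
import shutil
from pathlib import Path

UPLOADS = Path("/mnt/session/uploads")  # read-only mounts
WORKDIR = Path("/mnt/user")  # writable scratch space
OUTPUTS = Path("/mnt/session/outputs")  # files to retrieve later


# Hypothetical helpers illustrating the container-side file flow.
def stage(names, uploads=UPLOADS, workdir=WORKDIR):
    """Copy mounted files somewhere they can be edited."""
    workdir.mkdir(parents=True, exist_ok=True)
    for name in names:
        # copyfile copies contents only, so read-only mode bits are not carried over.
        shutil.copyfile(uploads / name, workdir / name)


def publish(name, workdir=WORKDIR, outputs=OUTPUTS):
    """Copy a finished file to the directory you retrieve results from."""
    outputs.mkdir(parents=True, exist_ok=True)
    return shutil.copyfile(workdir / name, outputs / name)
```

For this notebook that would be stage(["calc.py", "test_calc.py"]) before the first edit and publish("calc.py") after the last. Back on the client side, create the session: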

session = client.beta.sessions.create(
    environment_id=env.id,
    agent={"type": "agent", "id": agent.id, "version": agent.version},
    resources=[
        {"type": "file", "file_id": calc_file.id, "mount_path": "calc.py"},
        {"type": "file", "file_id": test_file.id, "mount_path": "test_calc.py"},
    ],
    title="Get the tests green",
)
print(f"session: {session.id}")

5. Drive the agent and watch it work

Two steps: send a user.message event with the task, then read the event stream until the agent reaches end_turn.
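
The user.message payload is nested a few levels deep, so it may help to see it in isolation first. This is a small sketch of the same dict the send calls in this notebook build inline; user_message is a hypothetical convenience function, not part of the SDK.

```python
# Hypothetical helper wrapping the inline payload used by events.send.
def user_message(text):
    """Build a user.message event holding a single text block."""
    return {
        "type": "user.message",
        "content": [{"type": "text", "text": text}],
    }


# events.send takes a list of events, even when there is only one.
events = [user_message("Make the failing tests pass.")]
```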

The stream is a server-sent events (SSE) connection. We use it rather than polling (covered at the end of this notebook) because the agent will spend ~30 seconds iterating and we want to see each round live.

Two patterns to internalize:

  1. Open the stream first, then send. The with block opens the SSE connection; anything you send inside the block is guaranteed to be observable. Sending before opening risks losing events that fire in the race window.
  2. Exit on session.status_idle with stop_reason.type == "end_turn". The session goes idle any time it's waiting for input, both at end of turn AND when a custom tool call needs a response. stop_reason.type disambiguates; end_turn is our exit signal. The gate notebook shows the requires_action side of the same loop.
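
Both rules can be seen without touching the API in a toy model. ToyBus, idle, and is_turn_over are hypothetical names, and the bus assumes the worst case: events reach only the streams that are already open, with no replay.

```python
from types import SimpleNamespace


class ToyBus:
    """Hypothetical stand-in for the server: no replay for late streams."""

    def __init__(self):
        self.streams = []

    def open_stream(self):
        inbox = []
        self.streams.append(inbox)
        return inbox

    def emit(self, events):
        for inbox in self.streams:
            inbox.extend(events)


def idle(reason):
    """Build a fake session.status_idle event with the given stop reason."""
    return SimpleNamespace(
        type="session.status_idle", stop_reason=SimpleNamespace(type=reason)
    )


def is_turn_over(ev):
    """True only for termination or an idle event that ends the turn."""
    if ev.type == "session.status_terminated":
        return True
    if ev.type != "session.status_idle":
        return False
    return bool(ev.stop_reason and ev.stop_reason.type == "end_turn")


bus = ToyBus()
early = bus.open_stream()  # rule 1: open before anything is emitted
bus.emit([idle("requires_action"), idle("end_turn")])
late = bus.open_stream()  # opened too late, so it stays empty

# Rule 2: only the second idle event should stop the loop.
exits = [is_turn_over(ev) for ev in early]  # [False, True]
```

The real loop against the API applies both rules:
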

with client.beta.sessions.events.stream(session.id) as stream:
    client.beta.sessions.events.send(
        session_id=session.id,
        events=[
            {
                "type": "user.message",
                "content": [
                    {
                        "type": "text",
                        "text": (
                            "The tests in /mnt/session/uploads/test_calc.py are "
                            "failing. Copy both files into /mnt/user, iterate "
                            "on calc.py until every test passes, then write the "
                            "final calc.py to /mnt/session/outputs/calc.py. "
                            "pytest isn't installed here, run the assertions "
                            "directly with `python3 -c ...` instead."
                        ),
                    }
                ],
            }
        ],
    )
    print("--- iterate loop ---")
    for ev in stream:
        match ev.type:
            case "agent.message":
                for b in ev.content:
                    if b.type == "text":
                        print(b.text, end="")
            case "agent.tool_use":
                print(f"\n[{ev.name}]")
            case "session.status_idle" if ev.stop_reason and ev.stop_reason.type == "end_turn":
                break
            case "session.status_terminated":
                break

That match ev.type: block is the canonical streaming pattern. Every other notebook in this cookbook imports it as stream_until_end_turn from utilities.py instead of repeating the loop. We use it for the verify step below.

wait_for_idle_status is the second helper from utilities.py. It absorbs a race that matters for the cleanup in step 7: even after a stream has yielded session.status_idle, the server-side status field on the session record can briefly still read running, and an immediate archive() call would fail with a 400. The helper polls sessions.retrieve until the field settles. Any code that archives a session right after streaming needs it.

from utilities import stream_until_end_turn, wait_for_idle_status
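
For a sense of what that wait involves, here is a minimal sketch rather than the utilities.py source. The name wait_until_settled, the timeout and interval values, passing the session ID positionally to retrieve, and treating any status other than running as settled are all assumptions.

```python
import time


# Hypothetical sketch; the real wait_for_idle_status may differ.
def wait_until_settled(client, session_id, timeout=30.0, interval=0.5):
    """Poll the session record until its status stops reading 'running'."""
    deadline = time.monotonic() + timeout
    while True:
        # Assumption: retrieve takes the ID positionally, like archive does.
        status = client.beta.sessions.retrieve(session_id).status
        if status != "running":
            return status
        if time.monotonic() >= deadline:
            raise TimeoutError(f"session {session_id} still running after {timeout}s")
        time.sleep(interval)
```

The deadline keeps a session that never settles from hanging the notebook.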

6. Verify

Don't take the agent's summary at face value. In a separate turn, have it re-run every assertion from the original test file and print the final calc.py so you can read it yourself. If the agent over-fixed or regressed something between the last in-loop run and the end of the turn, this catches it.

client.beta.sessions.events.send(
    session_id=session.id,
    events=[
        {
            "type": "user.message",
            "content": [
                {
                    "type": "text",
                    "text": (
                        "Re-run every assertion from "
                        "/mnt/session/uploads/test_calc.py one more time "
                        "against your final calc.py with `python3 -c ...` "
                        "to confirm they all pass, then cat the final "
                        "/mnt/session/outputs/calc.py."
                    ),
                }
            ],
        }
    ],
)
stream_until_end_turn(client, session.id)
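
That check still runs through the agent. For one that doesn't, you could save the printed calc.py to a local directory, read it over, and run the original tests against it. This is a minimal pytest-free sketch, assuming test_calc.py imports from calc and defines plain zero-argument test_* functions; run_tests is a hypothetical helper.

```python
import importlib
import importlib.util
import sys


# Hypothetical helper; assumes zero-argument test_* functions that import calc.
def run_tests(test_path, code_dir):
    """Run each test_* function against the calc.py found in code_dir."""
    sys.modules.pop("calc", None)  # drop any previously imported calc
    sys.path.insert(0, str(code_dir))  # make code_dir win the import lookup
    importlib.invalidate_caches()
    try:
        spec = importlib.util.spec_from_file_location("test_calc", test_path)
        module = importlib.util.module_from_spec(spec)
        spec.loader.exec_module(module)

        results = {}
        for name, func in sorted(vars(module).items()):
            if name.startswith("test_") and callable(func):
                try:
                    func()
                    results[name] = True
                except Exception:  # assertion failures and crashes both count as failures
                    results[name] = False
        return results
    finally:
        sys.path.remove(str(code_dir))
```

Calling run_tests(FIXTURE / "test_calc.py", your_directory) returns a pass/fail flag per test.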

7. Cleanup

Archiving is how you mark a session, environment, or agent as finished. It tears down any live container, stops the resource from counting against your workspace quotas, and hides it from default list views, but it keeps the record, configuration, and event history around for audit and for anyone who wants to retrieve the resource later by ID. If you want to remove the record entirely, most resources also expose a separate delete endpoint (the operate notebook walks through resource lifecycle in detail), but archive is almost always what you want at the end of a run.

wait_for_idle_status(client, session.id)
client.beta.sessions.archive(session.id)
client.beta.environments.archive(env.id)
client.beta.agents.archive(agent.id)
print("archived")
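
If an earlier step raises, a straight-line cleanup cell never runs and the resources keep counting against your quotas. One way to guard against that in a script is sketched below with the standard library's ExitStack; archived_on_exit is a hypothetical helper, and the wait function is passed in so you can hand it wait_for_idle_status.

```python
from contextlib import ExitStack, contextmanager


# Hypothetical helper wrapping the same archive calls as the cleanup cell.
@contextmanager
def archived_on_exit(client, agent_id, env_id, session_id, wait_for_idle):
    """Archive session, environment, and agent when the block exits."""
    with ExitStack() as stack:
        # Callbacks run last-in, first-out: wait, session, environment, agent.
        stack.callback(client.beta.agents.archive, agent_id)
        stack.callback(client.beta.environments.archive, env_id)
        stack.callback(client.beta.sessions.archive, session_id)
        stack.callback(wait_for_idle, client, session_id)
        yield
```

Wrapping steps 5 and 6 in with archived_on_exit(client, agent.id, env.id, session.id, wait_for_idle_status): gives the same teardown order, and ExitStack still runs the remaining callbacks if one of them raises.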

The streaming pattern in step 5 is the right choice when you want live progress on something the agent will spend more than a few seconds on. For shorter tasks, or for production code where you don't want a long-lived HTTP connection, you can do the same thing with events.list polling instead:

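import time

# Fill in a live (not yet archived) session ID and a user.message payload as in step 5.
client.beta.sessions.events.send(session_id=..., events=[...])
while True:
    time.sleep(2)
    events = client.beta.sessions.events.list(session.id).data
    last = events[-1] if events else None
    if last and last.type == "session.status_terminated":
        break
    if (
        last
        and last.type == "session.status_idle"
        and last.stop_reason
        and last.stop_reason.type == "end_turn"
    ):
        break

# Walk the events to print agent.message text.
for ev in events:
    if ev.type == "agent.message":
        for b in ev.content:
            if b.type == "text":
                print(b.text, end="")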
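
The loop has no upper bound on how long it waits. A slightly more defensive sketch records the event count before sending and adds a deadline. send_and_poll and its defaults are hypothetical. Because .data holds only one page of results, it iterates the list call, which follows next_page for you, to get the full history.

```python
import time


# Hypothetical helper; iterating the list call auto-paginates through all events.
def send_and_poll(client, session_id, events, interval=2.0, timeout=600.0):
    """Send events, poll until this turn ends, and return only its events."""
    api = client.beta.sessions.events
    seen = len(list(api.list(session_id)))  # everything from earlier turns
    api.send(session_id=session_id, events=events)

    deadline = time.monotonic() + timeout
    while time.monotonic() < deadline:
        time.sleep(interval)
        fresh = list(api.list(session_id))[seen:]
        if not fresh:
            continue  # nothing from this turn has shown up yet
        last = fresh[-1]
        if last.type == "session.status_terminated":
            return fresh
        if (
            last.type == "session.status_idle"
            and last.stop_reason
            and last.stop_reason.type == "end_turn"
        ):
            return fresh
    raise TimeoutError(f"turn did not finish within {timeout}s")
```

Slicing from seen also means you print only the current turn's messages instead of the whole session history.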

Tradeoffs:

Streaming wins when you want to watch the agent work. Every tool call, every partial message, every state transition arrives as soon as the server emits it, which is exactly what you want while developing a new workflow. The cost is a long-lived SSE connection: your process has to stay alive for the duration of the turn, it can't pause and resume across gaps, and a network blip at the wrong moment can drop you mid-stream with no clean way to recover where you left off.

Polling wins in the opposite situation. It's stateless, survives process restarts, and composes cleanly with webhook handlers and queue workers that don't want to hold connections open. The cost is latency and hidden progress: you don't see anything until you poll again, so feedback is bounded by your poll interval, and a long turn looks like silence until it's done.
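
A back-of-the-envelope estimate puts numbers on that cost. Assume a poll interval T, a turn that lasts D, negligible request time, and a finish time spread uniformly within the interval; the symbols are introduced here for illustration.

$$
\mathbb{E}[\text{delay}] = \frac{T}{2}, \qquad \max(\text{delay}) = T, \qquad N_{\text{requests}} \approx \left\lceil \frac{D}{T} \right\rceil
$$

With the 2-second sleep from the polling loop and the ~30-second turn from step 5, that works out to about 1 second of average delay, 2 seconds at worst, and roughly 15 list calls. Halving T halves the delay and doubles the request count.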

In production setups where the agent might run for minutes and your handler can't hold a connection open, the polling pattern (or its production cousin, the session.status_idled webhook shown in the gate notebook) is what you want.

Where to go next

The iterate loop is the simplest shape an agent loop takes. Four companion notebooks in this directory build on the same API shapes and show other workflows you can drive:
