Claude Cookbook

Managed Agents tutorial: production setup

An end-to-end production walkthrough for Managed Agents: vault-backed MCP credentials, the session.status_idled webhook pattern for human-in-the-loop work without long-lived connections, the session.budget_reached webhook, inference_geo pinning for data residency, and the resource lifecycle verbs.

Paul Yang
@pauly-ant
Published on April 8, 2026

Operate: running Managed Agents in production

Most of the other Managed Agents cookbooks focus on the agent loop itself: getting an agent to do something useful against a fixture. This one covers the machinery around that loop, the pieces you need before you can put a Managed Agents app in front of real users:

  1. MCP toolsets instead of custom tools, when your agent needs to talk to a SaaS API without round-tripping every call through your application.
  2. Vaults to hold per-end-user credentials, so each user's GitHub / Linear / Slack tokens stay separate from everyone else's and your audit trail is clean.
  3. Webhooks to drive human-in-the-loop work without holding a long-lived HTTP connection open the whole time.
  4. Resource lifecycle verbs (list, retrieve, update, archive, delete) for managing what your workspace accumulates over time.
  5. Inference geography pinning (inference_geo) when compliance requires model requests to run in a specific region.

We'll build one end-to-end flow that touches the first four, with a short detour on the geography pin along the way. The flow: create a vault for a fictional end user, attach a GitHub MCP credential to it, run an agent session that uses the credential server-side, show the webhook handler you'd register to drive the same session from a real production server, and walk through the management verbs you'd use to clean up afterwards.

This notebook needs GITHUB_TOKEN in your environment.

import os

from anthropic import Anthropic
from utilities import stream_until_end_turn, wait_for_idle_status

MODEL = os.environ.get("COOKBOOK_MODEL", "claude-sonnet-5-5")
client = Anthropic()

GH_TOKEN = os.environ.get("GITHUB_TOKEN")
if not GH_TOKEN:
    raise SystemExit("Set GITHUB_TOKEN to run this notebook.")

Concepts: MCP toolsets and vaults

MCP toolsets are the third extension pattern, after custom tools (the gate notebook) and resources= mounts (the orchestrate notebook). An MCP toolset points the agent at an external server that implements the Model Context Protocol. The agent calls tools on that server directly from inside the sandbox, with no round-trip through your application: Anthropic proxies the calls, the server responds, and the agent keeps going. Most public SaaS APIs (GitHub, Slack, Linear, Stripe, Notion, Salesforce, Asana...) either already have an MCP server or can be wrapped in one in an afternoon, which makes them good MCP candidates.

Rule of thumb: if the service is reachable over the public internet with a bearer token, an MCP toolset will work. If it's only reachable from inside your own network, use a custom tool instead, which is what the gate notebook covers.
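
If you keep an inventory of the services your agents need, the rule of thumb can be written down as a small check. This is a minimal sketch: the Service class, pick_extension, and the returned labels are hypothetical names for illustration, not part of the API.

```python
from dataclasses import dataclass


@dataclass(frozen=True)
class Service:
    # Hypothetical record describing a service the agent needs to reach.
    name: str
    public_internet: bool  # reachable from outside your own network
    bearer_auth: bool      # accepts a bearer token


def pick_extension(svc: Service) -> str:
    """Apply the rule of thumb to one service (labels are illustrative)."""
    if not svc.public_internet:
        # Internal-only services have to be called by your application.
        return "custom_tool"
    if svc.bearer_auth:
        return "mcp_toolset"
    # Public but not bearer-authenticated: the rule of thumb is silent.
    return "review_manually"


print(pick_extension(Service("github", True, True)))        # mcp_toolset
print(pick_extension(Service("billing-db", False, False)))  # custom_tool
```

Reachability is checked first because no choice of token helps if the calls cannot reach the server at all.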

Vaults are the answer to the question "where do I put the tokens?" Hard-coding a single token at session creation time works for a one-tenant setup, but it falls apart the moment you have end users. Each user needs their own GitHub credential, and you need to keep them isolated from each other. A vault is a per-user container of credentials that you register once and then reference by ID on every session you create for that user. You don't run your own secret store, you don't pass tokens on every request, and the audit trail is tied to the vault so you always know which end user an agent was acting for.

1. Create a vault for an end user

A vault has a display_name that shows up in the Console and a metadata dict where you'd typically store your internal user ID, so you can map the vault back to a record in your own database.

vault = client.beta.vaults.create(
    display_name="Cookbook demo user",
    metadata={"internal_user_id": "u_demo_001", "team": "engineering"},
)
print(f"vault: {vault.id}")
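
The metadata maps a vault back to a user; your application also needs the other direction, so it can register a vault once and reuse its ID on every later session. Here is a minimal get-or-create sketch, assuming a SQLite table in your own database. The user_vaults table, open_db, vault_for_user, and the create_vault callback are hypothetical names, not part of the SDK.

```python
import sqlite3
from typing import Callable


def open_db(path: str = ":memory:") -> sqlite3.Connection:
    db = sqlite3.connect(path)
    # Hypothetical table: one vault per user, one user per vault.
    db.execute(
        "CREATE TABLE IF NOT EXISTS user_vaults ("
        " internal_user_id TEXT PRIMARY KEY,"
        " vault_id TEXT NOT NULL UNIQUE)"
    )
    return db


def vault_for_user(
    db: sqlite3.Connection, user_id: str, create_vault: Callable[[str], str]
) -> str:
    """Return the user's vault ID, creating the vault on first use."""
    row = db.execute(
        "SELECT vault_id FROM user_vaults WHERE internal_user_id = ?",
        (user_id,),
    ).fetchone()
    if row is not None:
        return row[0]
    # create_vault is a hypothetical callback that returns the new vault ID.
    vault_id = create_vault(user_id)
    with db:  # commits on success, rolls back on error
        db.execute("INSERT INTO user_vaults VALUES (?, ?)", (user_id, vault_id))
    return vault_id
```

In practice create_vault would wrap the client.beta.vaults.create call above and return vault.id. Two concurrent first requests for the same user could each create a vault; the primary key rejects the second insert, leaving one unused vault to archive.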

2. Attach an MCP credential

Credentials live under a vault. Each credential pairs an MCP server URL with a token the agent uses when calling that server. For the GitHub Copilot MCP server, a static bearer token (your GitHub PAT) is the simplest form. The API also supports a full OAuth flow with refresh for services that require it; both shapes are passed through auth=.

credential = client.beta.vaults.credentials.create(
    vault_id=vault.id,
    display_name="GitHub Copilot",
    auth={
        "type": "static_bearer",
        "mcp_server_url": "https://api.githubcopilot.com/mcp/",
        "token": GH_TOKEN,
    },
)
print(f"credential: {credential.id}")

3. Reference the vault on a session

Pass vault_ids=[vault.id] on sessions.create, and on every tool call the API looks up the credential registered for that MCP server's URL. The agent never sees the token itself, and you don't have to pass it on the request. The agent definition just lists the MCP server as usual; the credential wiring happens at session creation time.

agent = client.beta.agents.create(
    name="cookbook-operate",
    # Tells Anthropic which cookbook this agent came from. Safe to remove.
    metadata={"anthropic_cookbook": "claude-cookbooks/cma-operate-in-production"},
    model=MODEL,
    system="You navigate GitHub repositories on behalf of the logged-in user.",
    mcp_servers=[
        {
            "type": "url",
            "name": "github",
            "url": "https://api.githubcopilot.com/mcp/",
        }
    ],
    tools=[
        {
            "type": "mcp_toolset",
            "mcp_server_name": "github",
            "default_config": {
                "enabled": True,
                "permission_policy": {"type": "always_allow"},
            },
        }
    ],
)

env = client.beta.environments.create(
    name="cookbook-operate-env",
    config={"type": "cloud", "networking": {"type": "unrestricted"}},
)

session = client.beta.sessions.create(
    environment_id=env.id,
    agent={"type": "agent", "id": agent.id, "version": agent.version},
    vault_ids=[vault.id],
    title="Operate demo",
)
print(f"session: {session.id}")
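
Because the agent's url and the credential's mcp_server_url are what tie the two together, a preflight check in your own code can catch a mismatch before the session starts. This is a minimal sketch; servers_without_credentials is a hypothetical helper. Both URLs are normalized before matching, so host case, a default port and a trailing slash don't matter, but a different path, subdomain or non-default port does.

```python
from urllib.parse import urlsplit

DEFAULT_PORTS = {"http": 80, "https": 443}


def normalize(url: str) -> tuple:
    """Ignore host case, a default port and a trailing slash."""
    parts = urlsplit(url)
    port = parts.port or DEFAULT_PORTS.get(parts.scheme)
    return (parts.scheme, parts.hostname, port, parts.path.rstrip("/"), parts.query)


def servers_without_credentials(
    mcp_servers: list[dict], credential_urls: list[str]
) -> list[str]:
    """Return names of MCP servers with no credential for their URL."""
    covered = {normalize(u) for u in credential_urls}
    return [s["name"] for s in mcp_servers if normalize(s["url"]) not in covered]


servers = [
    {"type": "url", "name": "github", "url": "https://api.githubcopilot.com/mcp/"}
]

# The URL registered in step 2 covers the server.
print(servers_without_credentials(servers, ["https://api.githubcopilot.com/mcp/"]))
# []

# Dropping the trailing slash still matches.
print(servers_without_credentials(servers, ["https://api.githubcopilot.com/mcp"]))
# []

# A different path is flagged.
print(servers_without_credentials(servers, ["https://api.githubcopilot.com/other/"]))
# ['github']
```

Defining each server URL once as a constant and using it in both places avoids the mismatch entirely.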

4. Run a turn as the end user

Everything the agent does against GitHub now flows through the vault's credential. Auditing in your own systems is straightforward: you know exactly which end user was acting because the vault is tied to them via the metadata you set in step 1.

client.beta.sessions.events.send(
    session_id=session.id,
    events=[
        {
            "type": "user.message",
            "content": [
                {
                    "type": "text",
                    "text": "List the three most recently updated repos in the anthropics org.",
                }
            ],
        }
    ],
)

print("--- vault-backed MCP call ---")
stream_until_end_turn(client, session.id)
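
One way to record that attribution on your side is a JSON log line per action, keyed by the internal_user_id from step 1. This is a minimal sketch; audit_record, its field names, and the placeholder IDs are hypothetical.

```python
import json
from datetime import datetime, timezone


def audit_record(
    session_id: str, vault_id: str, vault_metadata: dict, action: str
) -> str:
    """Build one JSON log line attributing an action to an end user."""
    user_id = vault_metadata.get("internal_user_id")
    if user_id is None:
        # Refuse to write an entry that cannot be traced to a user.
        raise ValueError(f"vault {vault_id} has no internal_user_id")
    # Field names below are illustrative; match your own log schema.
    return json.dumps(
        {
            "at": datetime.now(timezone.utc).isoformat(),
            "internal_user_id": user_id,
            "vault_id": vault_id,
            "session_id": session_id,
            "action": action,
        },
        sort_keys=True,
    )


# Placeholder IDs stand in for session.id and vault.id.
metadata = {"internal_user_id": "u_demo_001", "team": "engineering"}
print(audit_record("session_demo", "vault_demo", metadata, "user.message"))
```

The record holds IDs only, so no token ends up in your logs.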

5. Webhooks for production HITL

The streaming pattern in the gate notebook is convenient during development because everything happens in one process. But it holds an HTTP connection open while a human reviews, which doesn't scale and doesn't survive process restarts. The production pattern instead registers a webhook in the Console that fires on session.status_idled, the signal that the agent is either done OR waiting on a tool result.

When the webhook fires, your server inspects the events, puts any pending escalation in front of a reviewer, and POSTs the user.custom_tool_result back whenever the human finishes. The session simply sits idle until you respond, with no long-lived connection on your side.
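
To survive restarts, the pending escalations have to live somewhere durable between the webhook and the human's decision. Here is a minimal sketch, assuming a SQLite file and assuming the same escalation can be reported more than once (for example, if a delivery is repeated). ReviewQueue, its table, and its methods are hypothetical.

```python
import json
import sqlite3


class ReviewQueue:
    """Hypothetical durable store of escalations awaiting a human."""

    def __init__(self, path: str = ":memory:") -> None:
        # Pass a file path in production so rows outlive the process.
        self.db = sqlite3.connect(path)
        self.db.execute(
            "CREATE TABLE IF NOT EXISTS reviews ("
            " tool_use_id TEXT PRIMARY KEY,"
            " session_id TEXT NOT NULL,"
            " payload TEXT NOT NULL,"
            " decision TEXT)"
        )

    def enqueue(self, session_id: str, tool_use_id: str, payload: dict) -> bool:
        """Return True if the escalation is new, False if already stored."""
        with self.db:
            cur = self.db.execute(
                "INSERT OR IGNORE INTO reviews VALUES (?, ?, ?, NULL)",
                (tool_use_id, session_id, json.dumps(payload)),
            )
        return cur.rowcount == 1

    def pending(self) -> list[tuple[str, str]]:
        """(session_id, tool_use_id) pairs with no decision yet."""
        return self.db.execute(
            "SELECT session_id, tool_use_id FROM reviews WHERE decision IS NULL"
        ).fetchall()

    def resolve(self, tool_use_id: str, decision: str) -> bool:
        """Record the first decision only; later calls return False."""
        with self.db:
            cur = self.db.execute(
                "UPDATE reviews SET decision = ?"
                " WHERE tool_use_id = ? AND decision IS NULL",
                (decision, tool_use_id),
            )
        return cur.rowcount == 1
```

Keying on the tool use ID makes enqueue idempotent, and the boolean from resolve lets the review UI send user.custom_tool_result for the first decision only.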

If your sessions run with a budget (see CMA_cap_session_spend.ipynb), also register for session.budget_reached. It fires once when a session's list cost reaches its cap, and it's the signal a supervisor process needs to decide, per session, whether to raise the cap or leave the work paused. It carries the session id, so the handler is the same shape as the idle one: look up the session, decide, act.
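
The "decide" step is your own policy. As one possibility, the sketch below raises the cap in fixed steps up to a hard ceiling and otherwise leaves the session paused. next_cap and the step, ceiling, and max_raises values are all hypothetical.

```python
from decimal import Decimal
from typing import Optional


def next_cap(
    current_cap: Decimal,
    raises_so_far: int,
    step: Decimal = Decimal("5"),      # hypothetical increment
    ceiling: Decimal = Decimal("25"),  # hypothetical hard limit
    max_raises: int = 3,               # hypothetical automatic-raise limit
) -> Optional[Decimal]:
    """Return the new cap, or None to leave the session paused."""
    if raises_so_far >= max_raises or current_cap >= ceiling:
        return None  # hand off to an operator
    # Never step past the ceiling.
    return min(current_cap + step, ceiling)


print(next_cap(Decimal("10"), raises_so_far=0))  # 15
print(next_cap(Decimal("22"), raises_so_far=1))  # 25
print(next_cap(Decimal("25"), raises_so_far=2))  # None
```

Bounding both the amount and the number of raises keeps a runaway session from topping itself up indefinitely.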

Webhook registration is a one-time Console step under Settings → Webhooks. You'll get a whsec_... signing secret that is shown only once at creation; store it in your secrets manager.
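
The secret is what lets your server reject forged deliveries. This minimal sketch assumes the scheme the reference handler in this section uses (a hex HMAC-SHA256 over the raw request body); confirm the scheme against the webhook documentation before relying on it. The sign helper, the secret, and the payload are hypothetical test values.

```python
import hashlib
import hmac
import json


def sign(secret: str, body: bytes) -> str:
    # Assumption: signature = hex HMAC-SHA256 of the raw body bytes.
    return hmac.new(secret.encode(), body, hashlib.sha256).hexdigest()


def verify(secret: str, body: bytes, sig: str) -> bool:
    # compare_digest avoids leaking the match length through timing.
    return hmac.compare_digest(sign(secret, body).encode(), sig.encode())


secret = "whsec_test_only"  # hypothetical value, never hard-code a real one
raw = b'{"event_type":"session.status_idled","resource_id":"session_demo"}'
sig = sign(secret, raw)

# Parsing and re-serializing adds spaces, so the bytes change.
reserialized = json.dumps(json.loads(raw)).encode()

print(verify(secret, raw, sig))           # True
print(verify(secret, reserialized, sig))  # False
```

The second result is why verification has to run on the raw body, before any JSON parsing.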

The block below is a reference implementation, not a notebook cell. Copy it into your own server: it depends on FastAPI, which the cookbook doesn't install, and it isn't run as part of this notebook's flow. Paired with the agent definition from the gate notebook and your own versions of the helpers it calls (has_result, enqueue_for_review, finalize_run, review_budget), it's enough to drive the gate workflow end-to-end from a production server.

import hashlib
import hmac
import json

from anthropic import Anthropic
from fastapi import FastAPI, Header, HTTPException, Request

app = FastAPI()
client = Anthropic()
WEBHOOK_SECRET = "whsec_..."  # from Console, load from your secrets manager

# has_result, enqueue_for_review, finalize_run, and review_budget are
# application-specific helpers that you supply.


def verify(body: bytes, sig: str) -> bool:
    # HMAC-SHA256 over the raw body, compared in constant time.
    expected = hmac.new(WEBHOOK_SECRET.encode(), body, hashlib.sha256).hexdigest()
    return hmac.compare_digest(expected, sig)


@app.post("/webhooks/anthropic")
async def receive(req: Request, x_anthropic_signature: str = Header()):
    body = await req.body()
    if not verify(body, x_anthropic_signature):
        raise HTTPException(401)

    event = json.loads(body)
    session_id = event["resource_id"]

    if event["event_type"] == "session.status_idled":
        # Agent went idle. Either it's done OR it called escalate()
        # and is waiting on a user.custom_tool_result. Look at the
        # latest events to decide.
        events = client.beta.sessions.events.list(session_id=session_id)
        pending = [
            e for e in events.data
            if e.type == "agent.custom_tool_use" and e.name == "escalate"
            and not has_result(events, e.id)
        ]
        if pending:
            for tu in pending:
                enqueue_for_review(session_id, tu.id, tu.input)
        else:
            finalize_run(session_id)
    elif event["event_type"] == "session.budget_reached":
        # Session paused at its spend cap with its work intact. Raise
        # the budget to let it continue, or leave it paused and page
        # an operator.
        review_budget(session_id)

    return {"ok": True}


# Called from your review UI once the human decides
def submit_review(session_id: str, custom_tool_use_id: str, decision: str):
    client.beta.sessions.events.send(
        session_id=session_id,
        events=[{
            "type": "user.custom_tool_result",
            "custom_tool_use_id": custom_tool_use_id,
            "content": [{"type": "text",
                         "text": json.dumps({"human_decision": decision})}],
        }],
    )
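
The handler leaves has_result undefined. One plausible version is sketched below, assuming listed user.custom_tool_result events expose the same custom_tool_use_id field that submit_review sends. The SimpleNamespace objects and IDs are hypothetical stand-ins for the SDK's event types.

```python
from types import SimpleNamespace as NS


def has_result(events, tool_use_id: str) -> bool:
    """True if some listed event answers the given custom tool call."""
    # Assumption: result events carry a custom_tool_use_id attribute.
    return any(
        e.type == "user.custom_tool_result"
        and e.custom_tool_use_id == tool_use_id
        for e in events.data
    )


# Hypothetical history: two escalations, only the first one answered.
events = NS(data=[
    NS(type="agent.custom_tool_use", name="escalate", id="tu_1"),
    NS(type="user.custom_tool_result", custom_tool_use_id="tu_1"),
    NS(type="agent.custom_tool_use", name="escalate", id="tu_2"),
])

pending = [
    e.id for e in events.data
    if e.type == "agent.custom_tool_use" and e.name == "escalate"
    and not has_result(events, e.id)
]
print(pending)  # ['tu_2']
```

Both the handler and this helper look only at events.data. If the event list is paginated, collect every page first, or a long session could be finalized while an escalation is still open.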

The code that responds to the agent is identical to the Part A loop in the gate notebook. The only thing that changes is how your server learns there's work to do: instead of a local loop pulling events, a webhook pushes a notification, and you respond on your own schedule.

6. Pin inference geography

When compliance requires model requests to be served from a specific geography, pin it on the agent rather than relying on the workspace default:

# Separate variable, so `agent` still refers to the one from step 3.
pinned_agent = client.beta.agents.create(
    name="residency-pinned agent",
    model={"id": MODEL, "inference_geo": "us"},
    # ...
)

Accepted values are "global" and "us", bounded by the workspace's allowed_inference_geos. When the pin is unset, each request resolves to the workspace's default_inference_geo at serving time, so a later change to that default reaches sessions already running.

When the pin is set, it is validated when the agent is saved, when a session is created, and on every turn. Narrowing the workspace allowlist therefore blocks new sessions from a now-disallowed agent and refuses the next turn of a running one, rather than grandfathering it. That strictness is what makes the pin usable as a residency control.

Passing agent_with_overrides on sessions.create moves a single session to another allowed geography without editing the shared agent. The full walkthrough, including the update semantics that clear the pin, is in CMA_pin_inference_geo.ipynb.
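
These resolution rules can be summarized as a toy model. It is a sketch of the behavior described above, not the service's implementation; Workspace, GeoNotAllowed, and geo_for_turn are hypothetical names.

```python
from dataclasses import dataclass
from typing import Optional


class GeoNotAllowed(Exception):
    """Hypothetical stand-in for the API refusing a session or turn."""


@dataclass
class Workspace:
    allowed_inference_geos: set[str]
    default_inference_geo: str


def geo_for_turn(
    ws: Workspace,
    agent_pin: Optional[str] = None,
    session_override: Optional[str] = None,
) -> str:
    """Resolve the geography for one turn against current workspace settings."""
    # A per-session override takes precedence over the shared agent's pin.
    pin = session_override if session_override is not None else agent_pin
    if pin is None:
        # Unset: read the default at serving time, so changes apply at once.
        return ws.default_inference_geo
    if pin not in ws.allowed_inference_geos:
        # Set: re-validated on every turn, with no grandfathering.
        raise GeoNotAllowed(pin)
    return pin


ws = Workspace({"global", "us"}, default_inference_geo="global")
print(geo_for_turn(ws))                  # global
print(geo_for_turn(ws, agent_pin="us"))  # us

ws.default_inference_geo = "us"
print(geo_for_turn(ws))                  # us (unpinned sessions follow)
```

The default must be a member of the allowlist, so set it back to "global" before removing "us". Removing "us" from the allowlist would then make the pinned call raise on its next turn instead of falling back to the default.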

7. Resource lifecycle: list, retrieve, update, archive

Every resource in the API (agents, environments, sessions, vaults, credentials) follows the same verb pattern: list, retrieve, update, archive, and (for some) delete. We'll demonstrate list, retrieve, and update on agents here, then use archive on every resource type in the cleanup step.

archive vs delete: archive keeps the record around for audit and retrieval but tears down any live container and stops the resource counting against your workspace quotas. delete removes the record entirely. For most workflows archive is the right call; reach for delete only when you specifically need the record gone (e.g. test cleanup).
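
The difference comes down to two observable properties: whether the record is still retrievable, and whether it counts against quota. The toy in-memory model below is only a sketch of those semantics; ResourceStore and quota_used are hypothetical and not part of the SDK.

```python
class ResourceStore:
    """Hypothetical model of archive vs delete semantics."""

    def __init__(self) -> None:
        self._archived: dict[str, bool] = {}  # resource ID -> archived flag

    def create(self, rid: str) -> None:
        self._archived[rid] = False

    def retrieve(self, rid: str) -> dict:
        # Raises KeyError once the record has been deleted.
        return {"id": rid, "archived": self._archived[rid]}

    def archive(self, rid: str) -> None:
        self.retrieve(rid)  # must exist
        self._archived[rid] = True  # record kept for audit

    def delete(self, rid: str) -> None:
        del self._archived[rid]  # record gone

    def quota_used(self) -> int:
        # Only non-archived records count.
        return sum(not archived for archived in self._archived.values())


store = ResourceStore()
for rid in ("a", "b", "c"):
    store.create(rid)
store.archive("a")
store.delete("b")
print(store.quota_used())   # 1
print(store.retrieve("a"))  # {'id': 'a', 'archived': True}
```

Both verbs free the quota, but only the archived record can still be read back.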

listed = client.beta.agents.list(limit=5)
print(f"workspace has at least {len(listed.data)} agents")

retrieved = client.beta.agents.retrieve(agent.id)
print(f"retrieved agent: name={retrieved.name} version={retrieved.version}")

# Updating an agent produces a new version. Pass the current
# version to confirm you're updating from a known state: if another
# process updated the agent first, yours is rejected rather than
# silently overwriting that change.
updated = client.beta.agents.update(
    agent.id,
    version=agent.version,
    system="You navigate GitHub repositories. Be terse.",
)
print(f"updated to version {updated.version}")

# Every historical version is queryable.
versions = client.beta.agents.versions.list(agent_id=agent.id)
print(f"agent has {len(versions.data)} versions")
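
The version check is optimistic concurrency control, and the usual response to a rejection is to re-read and retry. Here is a minimal sketch with the API calls passed in as callbacks. VersionConflict, update_with_retry, and FakeAgent are hypothetical; check which exception the SDK actually raises for a stale version.

```python
from typing import Callable


class VersionConflict(Exception):
    """Hypothetical stand-in for the API's stale-version rejection."""


def update_with_retry(
    retrieve: Callable[[], dict],
    update: Callable[..., dict],
    change: Callable[[dict], dict],
    attempts: int = 3,
) -> dict:
    """Read, compute the change from fresh state, and retry on conflict."""
    for _ in range(attempts):
        current = retrieve()
        try:
            return update(version=current["version"], **change(current))
        except VersionConflict:
            continue  # another writer got there first; re-read
    raise VersionConflict(f"gave up after {attempts} attempts")


class FakeAgent:
    """In-memory agent where a rival writer wins the first `races` rounds."""

    def __init__(self, races: int) -> None:
        self.state = {"version": 1, "system": "Base."}
        self.races = races

    def retrieve(self) -> dict:
        snapshot = dict(self.state)
        if self.races > 0:  # simulate a rival update right after our read
            self.races -= 1
            self.state["version"] += 1
        return snapshot

    def update(self, version: int, **fields) -> dict:
        if version != self.state["version"]:
            raise VersionConflict(version)
        self.state.update(fields, version=version + 1)
        return dict(self.state)


fake = FakeAgent(races=1)
result = update_with_retry(
    fake.retrieve, fake.update, lambda a: {"system": a["system"] + " Be terse."}
)
print(result)  # {'version': 3, 'system': 'Base. Be terse.'}
```

Recomputing the change from the fresh read, rather than resending the old payload, is what preserves the other writer's edit.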

8. Cleanup

Credentials and vaults have their own archive endpoints. Archiving a vault does NOT automatically archive its credentials, so do the credentials first if you want a clean sweep.

wait_for_idle_status(client, session.id)
client.beta.sessions.archive(session.id)
client.beta.environments.archive(env.id)
client.beta.agents.archive(agent.id)
client.beta.vaults.credentials.archive(credential.id, vault_id=vault.id)
client.beta.vaults.archive(vault.id)
print("archived")
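
A real user's vault may hold several credentials, and any one archive call can fail. The sketch below keeps the credentials-first ordering and archives the vault only when every credential went through. archive_vault_tree and its callbacks are hypothetical; in practice the callbacks would wrap the two vault archive calls above.

```python
from typing import Callable


def archive_vault_tree(
    vault_id: str,
    credential_ids: list[str],
    archive_credential: Callable[[str, str], object],  # hypothetical wrapper
    archive_vault: Callable[[str], object],            # hypothetical wrapper
) -> list[str]:
    """Archive credentials, then the vault. Return IDs that failed."""
    failed = []
    for cred_id in credential_ids:
        try:
            archive_credential(cred_id, vault_id)
        except Exception as exc:  # keep going so one failure doesn't stop the rest
            print(f"could not archive {cred_id}: {exc}")
            failed.append(cred_id)
    if not failed:
        # Only archive the vault once nothing live remains under it.
        archive_vault(vault_id)
    return failed


log = []
archive_vault_tree(
    "vault_demo",
    ["cred_a", "cred_b"],
    lambda cred_id, vault_id: log.append(cred_id),
    log.append,
)
print(log)  # ['cred_a', 'cred_b', 'vault_demo']
```

Leaving the vault unarchived on partial failure keeps it visible as unfinished work, so a later sweep can retry the returned IDs.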

The other cookbooks

This notebook is the production-shaped bookend. The workflow notebooks it wraps around, such as the gate and orchestrate notebooks, are worth running first if you haven't already.
