Claude Cookbook

Data residency: pin an agent's inference geography

Pin a Managed Agents agent to US-region inference with model.inference_geo, confirm the pin on a session, work with the workspace allowed_inference_geos policy, and override the geography for a single session with agent_with_overrides.

CJ Avilla
@cj-ant
Published on July 23, 2026

An agent that touches regulated data needs an answer to one question before it ships: where do its model requests run? Answering it in a proxy or a runbook leaves the guarantee outside the system that enforces it.

model.inference_geo puts the answer on the agent definition. It pins the geography that serves the agent's model requests. The pin is validated against the workspace's residency policy and enforced on every turn, so the constraint travels with the agent and holds even if the policy changes after the agent ships.

This notebook walks through:

  • pinning an agent to us inference and confirming the pin on a session
  • how the pin resolves against the workspace's allowed_inference_geos and default_inference_geo
  • the update semantics that clear a pin
  • overriding the geography for one session with agent_with_overrides

1. Set up the client

inference_geo is available under the standard managed-agents-2026-04-01 beta header, and the typed field requires anthropic>=0.121.0.

%%capture
%pip install -qU "anthropic>=0.121.0" python-dotenv

import os

import anthropic
from dotenv import load_dotenv

load_dotenv()

BETAS = ["managed-agents-2026-04-01"]
MODEL = os.environ.get("COOKBOOK_MODEL", "claude-sonnet-5-5")

client = anthropic.Anthropic()

2. Pin the agent to US inference

inference_geo sits inside the model config next to effort and speed. The accepted values are "global" and "us". Leave it out and every model request resolves to your workspace's default_inference_geo at the moment that request is served, which means a later change to the workspace default reaches sessions that are already running. Set it and the pin is fixed on the agent.
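
The difference between a pinned and an unpinned agent can be modeled locally. This is a minimal sketch of the resolution rule as described above, not the service's logic; ToyWorkspace and resolve_geo are hypothetical names and are not part of the SDK.

```python
from dataclasses import dataclass
from typing import Optional


@dataclass
class ToyWorkspace:
    """Hypothetical stand-in for the workspace's residency setting."""

    default_inference_geo: str


def resolve_geo(pin: Optional[str], workspace: ToyWorkspace) -> str:
    """Hypothetical helper: pick the geo for one request at the time it is served."""
    # A pin always wins; otherwise read whatever the default is right now.
    return pin if pin is not None else workspace.default_inference_geo


toy_ws = ToyWorkspace(default_inference_geo="us")
before_change = (resolve_geo(None, toy_ws), resolve_geo("us", toy_ws))

# An admin changes the default while both sessions are still running.
toy_ws.default_inference_geo = "global"
after_change = (resolve_geo(None, toy_ws), resolve_geo("us", toy_ws))

print(before_change)  # ('us', 'us')
print(after_change)  # ('global', 'us')
```

The unpinned agent (first value) follows the new default on its next request, while the pinned agent (second value) does not move.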

The pin is validated three times: when the agent is saved, when a session is created from it, and on every turn that session serves. It is enforced strictly rather than grandfathered. If a workspace admin narrows allowed_inference_geos after the fact, new sessions from a now-disallowed agent are rejected, and a session already running refuses its next turn. That strictness is the point: workspaces rely on it for residency, so the pin holds even against a mid-session policy change.

researcher = client.beta.agents.create(
    name="us_records_analyst",
    description="Answers questions about internal records, pinned to US inference.",
    # Tells Anthropic which cookbook this agent came from. Safe to remove.
    metadata={"anthropic_cookbook": "claude-cookbooks/cma-pin-inference-geo"},
    model={"id": MODEL, "inference_geo": "us"},
    system="You answer questions about the records you are given, concisely.",
    tools=[{"type": "agent_toolset_20260401"}],
    betas=BETAS,
)
print(f"{researcher.name}: {researcher.id} v{researcher.version}")
print("inference_geo:", researcher.model.inference_geo)
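
To see what "not grandfathered" means in practice, here is a minimal local sketch of the three validation points, each checking the pin against the current policy. It uses an agent pinned to global whose workspace later narrows to us only; pin_allowed and the checkpoint labels are hypothetical and make no API calls.

```python
def pin_allowed(pin: str, policy: dict) -> bool:
    """Hypothetical check: is the pin permitted by the policy as it stands now?"""
    allowed = policy["allowed_inference_geos"]
    return allowed == "unrestricted" or pin in allowed


toy_policy = {"allowed_inference_geos": ["us", "global"]}
toy_pin = "global"
outcomes = []

# The pin is validated at save, at session creation, and on each turn.
for checkpoint in ("agent_save", "session_create", "turn_1"):
    outcomes.append((checkpoint, pin_allowed(toy_pin, toy_policy)))

# An admin narrows the policy while the session is running.
toy_policy["allowed_inference_geos"] = ["us"]

# Earlier approvals carry no weight: both checks read the new policy.
for checkpoint in ("turn_2", "new_session_create"):
    outcomes.append((checkpoint, pin_allowed(toy_pin, toy_policy)))

for checkpoint, ok in outcomes:
    print(f"{checkpoint}: {'accepted' if ok else 'rejected'}")
```

The first three checkpoints are accepted and the last two are rejected, because the pin is enforced strictly rather than grandfathered.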

3. Confirm the pin on a session

A session snapshots the agent's config at creation, so the pin is visible on session.agent.model. Reading it back there confirms that this session's turns are bound to us, regardless of the current workspace default.

env = client.beta.environments.create(
    name="residency-demo",
    config={"type": "anthropic_cloud", "networking": {"type": "unrestricted"}},
    betas=BETAS,
)

session = client.beta.sessions.create(
    agent=researcher.id,
    environment_id=env.id,
    title="Records question, US-pinned",
    initial_events=[
        {
            "type": "user.message",
            "content": [
                {"type": "text", "text": "In one sentence: what is a data residency policy?"}
            ],
        }
    ],
    betas=BETAS,
)
# Read the pin from the session's snapshot of the agent config.
print("session pin:", session.agent.model.inference_geo)

# Print the agent's reply, then stop once the session goes idle.
with client.beta.sessions.events.stream(session.id, betas=BETAS) as stream:
    for ev in stream:
        if ev.type == "agent.message":
            print("".join(b.text for b in ev.content if b.type == "text"), end="")
        elif ev.type == "session.status_idle":
            print(f"\n[idle] stop_reason={ev.stop_reason.type}")
            break
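
Printing the pin is enough for a demo, but an application would more likely fail closed. This is a minimal sketch of such a guard; require_pin is a hypothetical helper, and the SimpleNamespace objects are stand-ins that mimic only the session.agent.model.inference_geo path used above, with a deep copy standing in for the snapshot.

```python
import copy
from types import SimpleNamespace


def require_pin(sess, expected: str) -> str:
    """Hypothetical guard: raise unless the session's snapshot carries the expected pin."""
    actual = sess.agent.model.inference_geo
    if actual != expected:
        raise RuntimeError(f"session pin is {actual!r}, expected {expected!r}")
    return actual


# Stand-in objects, not SDK types. The deep copy models the snapshot at creation.
toy_agent = SimpleNamespace(model=SimpleNamespace(inference_geo="us"))
toy_session = SimpleNamespace(agent=copy.deepcopy(toy_agent))

# Clearing the pin on the agent afterward leaves the copied snapshot unchanged.
toy_agent.model.inference_geo = None
print(require_pin(toy_session, "us"))  # us
```

A guard like this runs after sessions.create returns, so it cannot gate anything sent through initial_events. If the first message carries regulated data, one option is to create the session without initial_events and send the message only after the check passes.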

4. The workspace decides what the pin can point at

The workspace's residency policy lives on the Admin API, in the workspace's data_residency block: allowed_inference_geos (a list of geos, or the literal "unrestricted") and default_inference_geo. An agent's inference_geo must be a member of allowed_inference_geos unless that field is "unrestricted". Any other value is rejected with a 400 when the agent is saved. In a multiagent roster the pins must agree: the coordinator and every roster member are either all set to the same geo or all unset.
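
The membership and roster rules can be checked before saving. This is a minimal preflight sketch built only from the two rules stated above; residency_errors and its messages are hypothetical, None stands for an unset pin, and the API remains the authority.

```python
from typing import Optional, Union


def residency_errors(
    coordinator: Optional[str],
    members: list[Optional[str]],
    allowed: Union[list[str], str],
) -> list[str]:
    """Hypothetical preflight: list rule violations, or return [] if none are found."""
    geos = {coordinator, *members}
    errors = []
    # Roster rule: one distinct value overall, whether a geo or None (all unset).
    if len(geos) > 1:
        errors.append("roster pins disagree")
    # Membership rule: skipped entirely when the policy is "unrestricted".
    if allowed != "unrestricted":
        for geo in sorted(g for g in geos if g is not None):
            if geo not in allowed:
                errors.append(f"{geo} is not in allowed_inference_geos")
    return errors


print(residency_errors("us", ["us", "us"], ["us"]))  # []
print(residency_errors(None, [None], ["us"]))  # []
print(residency_errors("us", [None], "unrestricted"))  # ['roster pins disagree']
print(residency_errors("global", [], ["us"]))  # ['global is not in allowed_inference_geos']
```

The third case is the easy one to miss: a pinned coordinator with an unpinned member breaks the roster rule even when the policy is unrestricted.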

Updates have one subtlety. On agents.update, model is replaced as a whole rather than merged, so sending model without inference_geo clears the pin. To change the model id and keep the geography, restate inference_geo in the same update.

# Sending model without inference_geo replaces the config and clears the pin.
cleared = client.beta.agents.update(researcher.id, model={"id": MODEL}, betas=BETAS)
print("after model update without geo:", cleared.model.inference_geo)

researcher = client.beta.agents.update(
    researcher.id,
    model={"id": MODEL, "inference_geo": "us"},  # restate the pin
    betas=BETAS,
)
print("restated:", researcher.model.inference_geo)
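
One way to avoid clearing the pin by accident is to merge on the client and always send the full model object. This is a minimal sketch, assuming you hold the current model config as a plain dict; full_model_payload and the model ids are hypothetical.

```python
def full_model_payload(current: dict, **changes) -> dict:
    """Hypothetical helper: apply changes over the current config and return all of it."""
    merged = {**current, **changes}
    # Drop None values, so passing inference_geo=None clears the pin on purpose.
    return {key: value for key, value in merged.items() if value is not None}


# Placeholder ids, not real model names.
current_model = {"id": "model-a", "inference_geo": "us"}

kept = full_model_payload(current_model, id="model-b")
dropped = full_model_payload(current_model, inference_geo=None)

print(kept)  # {'id': 'model-b', 'inference_geo': 'us'}
print(dropped)  # {'id': 'model-a'}
```

The returned dict would be passed as the model argument to agents.update. This is a read-modify-write pattern, so build current_model from a fresh agents.retrieve call rather than from a stale copy.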

5. Override the geography for one session

The agent's pin is the default for every session created from it. To run one session in a different geography without editing the shared agent, pass an agent_with_overrides object to sessions.create and override model. The override replaces the model config for that session only, and the agent resource is untouched. The same membership rule applies: the geo you override to must be allowed by the workspace, and a roster's members must still all agree.

override = client.beta.sessions.create(
    agent={
        "type": "agent_with_overrides",
        "id": researcher.id,
        "model": {"id": MODEL, "inference_geo": "global"},  # this session only
    },
    environment_id=env.id,
    title="One-off, global geography",
    betas=BETAS,
)
print("override session pin:", override.agent.model.inference_geo)
print(
    "agent still pinned to:",
    client.beta.agents.retrieve(researcher.id, betas=BETAS).model.inference_geo,
)
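
If overrides are built in more than one place, a small builder can apply the membership rule before the request goes out. This is a minimal sketch, assuming the caller already has the workspace's allowed_inference_geos value; geo_override and the ids are hypothetical, and the payload shape is the one used above.

```python
from typing import Union


def geo_override(
    agent_id: str, model_id: str, geo: str, allowed: Union[list[str], str]
) -> dict:
    """Hypothetical builder for a one-session geography override."""
    # Same membership rule that applies to the agent's own pin.
    if allowed != "unrestricted" and geo not in allowed:
        raise ValueError(f"{geo!r} is not in allowed_inference_geos")
    return {
        "type": "agent_with_overrides",
        "id": agent_id,
        # The override replaces the model config, so it states both id and geo.
        "model": {"id": model_id, "inference_geo": geo},
    }


# Placeholder ids for illustration only.
payload = geo_override("agent-123", "model-a", "global", ["us", "global"])
print(payload["model"])  # {'id': 'model-a', 'inference_geo': 'global'}
```

The result would be passed as the agent argument to sessions.create. The builder does not cover the roster rule, and the server-side check still applies.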

6. Clean up

from utilities import wait_for_idle_status

# Let the first session finish its turn before archiving it.
wait_for_idle_status(client, session.id)

for s in (session, override):
    client.beta.sessions.archive(s.id, betas=BETAS)
client.beta.agents.archive(researcher.id, betas=BETAS)
client.beta.environments.archive(env.id, betas=BETAS)
print("archived")

Where the pin fits

inference_geo is a residency and compliance control. It governs only where the agent's tokens are processed, not what the agent can read or where its data is stored. Storage geography is a separate, immutable workspace setting (workspace_geo); together, the two answer the processing and storage questions a compliance review asks.

Because it is enforced on every turn rather than only at creation, the pin is the right control when the guarantee has to survive changes made after the agent ships. For a fleet, set the workspace default_inference_geo so unpinned agents inherit the right geography, and reserve the per-agent pin for the agents whose residency must never depend on that default.
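
That split between inherited and pinned agents can be audited. This is a minimal sketch, assuming you have already collected each agent's pin (None when unset) and keep your own list of agents that must be pinned; audit_fleet and every agent name other than us_records_analyst are hypothetical.

```python
from typing import Optional


def audit_fleet(
    pins: dict[str, Optional[str]],
    must_pin: set[str],
    default_geo: str,
    required_geo: str,
) -> dict[str, str]:
    """Hypothetical audit: map each non-compliant agent to a short finding."""
    findings = {}
    for name, pin in pins.items():
        effective = pin if pin is not None else default_geo
        if name in must_pin and pin is None:
            # Flagged even if today's default happens to be the right geo.
            findings[name] = "depends on the workspace default"
        elif effective != required_geo:
            findings[name] = f"resolves to {effective}"
    return findings


fleet_findings = audit_fleet(
    pins={"us_records_analyst": "us", "claims_agent": None, "faq_agent": None},
    must_pin={"us_records_analyst", "claims_agent"},
    default_geo="us",
    required_geo="us",
)
print(fleet_findings)  # {'claims_agent': 'depends on the workspace default'}
```

Here faq_agent passes by inheriting the default, while claims_agent is flagged because a later change to that default would move its requests.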
