Claude Cookbook

Orchestrator pattern: big models for planning, small models for execution

Two-model team economics via the multiagent config: a frontier orchestrator plans and synthesizes while cheap search workers do the token-heavy web reading in parallel threads, compared on real bills against a rigor-matched solo-frontier control. Covers per-thread usage.list_cost metering, cost attribution, and a session budget as the fan-out guardrail.

Brad Abrams
@bradabrams
Published on July 2, 2026

Introduction

Most agent workloads have two very different jobs inside them: a small amount of planning and judgment, and a large amount of mechanical reading and doing. Web research is the extreme case, and it's the example this notebook uses: verifying twenty facts against their authoritative sources means pulling hundreds of thousands of tokens of web pages through a model, and at frontier rates that reading bill dominates.

The orchestrator pattern splits those two jobs. A frontier model plans the research and synthesizes the answer, but it never touches a raw web page; cheap workers do all the reading in their own parallel context windows and report back distilled findings. This notebook measures the split honestly: it runs the realistic alternative (one frontier agent with the same tools, held to the same verification standard) on the same question, and compares real bills and real wall-clock time. On the authors' runs, made before this notebook moved to the multiagent_20261001 type, both arms read about the same amount, and 84-98% of the team's input tokens billed at the worker rate.
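As a rough feel for what that share is worth, here is a back-of-the-envelope sketch. It uses the $10 and $2 per-million-token input rates of the two default models and assumes, for simplicity, no caching and no output tokens; `blended_input_cost` is a hypothetical helper, not part of the API.

```python
# Input list rates in $ per million tokens for the two default models.
FRONTIER_RATE = 10.0
WORKER_RATE = 2.0


def blended_input_cost(tokens, worker_share):
    """Hypothetical helper: input cost when `worker_share` bills at the worker rate.

    Simplifying assumption: every token is uncached input.
    """
    rate = worker_share * WORKER_RATE + (1 - worker_share) * FRONTIER_RATE
    return tokens * rate / 1e6


for share in (0.0, 0.84, 0.98):
    print(f"{share:.0%} at worker rate: ${blended_input_cost(1_000_000, share):.2f}")
# 0% at worker rate: $10.00
# 84% at worker rate: $3.28
# 98% at worker rate: $2.16
```

Real bills also include cache traffic, output tokens, and delegation overhead, so treat these figures as the shape of the saving, not a forecast.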

By the end of this cookbook, you'll be able to:

  • Configure a two-model team with the multiagent block: a frontier orchestrator and cheap search workers
  • Follow a delegation live through the session event stream (thread_created, thread_message_sent, thread_message_received)
  • Run a rigor-matched solo-frontier control and compare real bills
  • Meter each thread with the typed, cumulative usage object it carries

The same economics apply to any workload where a cheap model can do the token-heavy leg: document review, log analysis, codebase sweeps.

Architecture of the orchestrator pattern: the user's question goes to a frontier-model orchestrator with no tools of its own; it sends one brief per park to parallel small-model search workers and gets distilled findings back; only the workers touch the open web, via web search and page fetch; the orchestrator synthesizes the final answer.

Prerequisites

Before following this guide, ensure you have:

Required Knowledge:

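Required Tools:

  • Python 3.10 or later (the streaming loops use match statements)
  • An Anthropic API key in ANTHROPIC_API_KEY, set in the environment or in a .env file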

If you haven't seen the multiagent block before, the multiagent orchestration documentation introduces it. This notebook uses the simplest possible team (one worker type) because the point here is the cost structure, not the team design.

Setup

%%capture
%pip install -qU "anthropic>=2.0.0" python-dotenv

import os
import time

import anthropic
from dotenv import load_dotenv

load_dotenv()

BETAS = ["managed-agents-2026-04-01"]

# The frontier model plans and synthesizes; the cheap model reads the web.
# COOKBOOK_COORDINATOR_MODEL is the older name for the same setting, kept for setups that use it.
ORCHESTRATOR_MODEL = os.environ.get("COOKBOOK_ORCHESTRATOR_MODEL") or os.environ.get(
    "COOKBOOK_COORDINATOR_MODEL", "claude-fable-5-1"
)
WORKER_MODEL = os.environ.get("COOKBOOK_WORKER_MODEL", "claude-sonnet-5-5")

client = anthropic.Anthropic()

1. The team: cheap readers, expensive thinker

Two agent definitions make the whole team.

The worker is an ordinary agent: a model, a toolset scoped down to web_search + web_fetch, and a system prompt. The docs call it a subagent, and the orchestrator can delegate to it because you list it in subagents.predefined_agents. Each worker instance researches one focused sub-question in its own session thread, so the giant web pages it reads never enter anyone else's context.
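The scoping is deny-by-default: switch everything off, then switch named tools back on. A minimal sketch of that shape follows; `scoped_toolset` and `is_enabled` are hypothetical helpers, and `is_enabled` only models locally the assumption that a per-tool config overrides the default.

```python
def scoped_toolset(*names):
    """Hypothetical helper: a toolset with every tool off except `names`."""
    return {
        "type": "agent_toolset_20260401",
        "default_config": {"enabled": False},
        "configs": [{"name": name, "enabled": True} for name in names],
    }


def is_enabled(toolset, name):
    """Local model (an assumption): a per-tool config wins, else the default applies."""
    for cfg in toolset["configs"]:
        if cfg["name"] == name:
            return cfg["enabled"]
    return toolset["default_config"]["enabled"]


web_only = scoped_toolset("web_search", "web_fetch")
print(is_enabled(web_only, "web_fetch"))  # True
print(is_enabled(web_only, "bash"))  # False
```

An allowlist like this fails closed: a tool you never named stays off.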

The orchestrator has no tools of its own, only a multiagent block listing the worker. That block is what lets it delegate: the server automatically gives the orchestrator create_agent, send_to_agent, and list_agents, and gives workers send_to_parent the same way. You never define any of those tools.

The block also turns off two things that the multiagent_20261001 type enables by default: inline agents, which the orchestrator would define itself, and workflow runs, in which the server executes a program that the orchestrator writes to run many agents and combine what they return. With either left on, the orchestrator could hand work to agents other than the worker you listed, and the setup would no longer guarantee the split this notebook measures. Setting subagents.inline_agents and workflows to {"type": "disabled"} keeps every delegated task on the worker you listed.
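Because both features are on by default, a key omitted when the agent is created is as much of a leak as an explicit opt-in. One possible pre-flight check is sketched here; `split_leaks` is a hypothetical helper that inspects the config dict locally and treats anything not explicitly disabled as enabled.

```python
def split_leaks(multiagent):
    """Hypothetical helper: list settings that could route work past the listed worker."""
    leaks = []
    # A missing key counts as enabled, matching the multiagent_20261001 defaults.
    inline = multiagent.get("subagents", {}).get("inline_agents", {})
    if inline.get("type") != "disabled":
        leaks.append("subagents.inline_agents")
    if multiagent.get("workflows", {}).get("type") != "disabled":
        leaks.append("workflows")
    return leaks


defaults = {"type": "multiagent_20261001", "subagents": {"type": "enabled"}}
locked = {
    "type": "multiagent_20261001",
    "subagents": {
        "type": "enabled",
        "inline_agents": {"type": "disabled"},
        "predefined_agents": [{"type": "agent", "id": "YOUR_WORKER_ID"}],
    },
    "workflows": {"type": "disabled"},
}
print(split_leaks(defaults))  # ['subagents.inline_agents', 'workflows']
print(split_leaks(locked))  # []
```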

Two things to know about how the orchestrator relates to the workers you list. First, the predefined_agents list is snapshotted when the orchestrator is created or updated — if you change the worker's definition, update or recreate the orchestrator. Second, and less obvious: the orchestrator can't see its workers' system prompts. Its create_agent tool takes an agent name and a task string. Everything the orchestrator believes about how its workers behave comes from its own system prompt, so keep that prompt's description of the workers and the workers' actual prompts in agreement — nothing on the server enforces it. (With several worker types, name them explicitly in the orchestrator's prompt.)
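One way to keep the two prompts from drifting is to render both from a single description of the worker. A minimal sketch, where `WORKER_SPEC`, `worker_prompt`, and `orchestrator_prompt` are hypothetical names and the wording is illustrative:

```python
# Hypothetical single source of truth for what the worker has and returns.
WORKER_SPEC = {
    "name": "search-worker",
    "tools": ["web_search", "web_fetch"],
    "reports": "the answer, its evidence (URLs, quotes), and what remains uncertain",
}


def worker_prompt(spec):
    """System prompt for the worker itself."""
    return (
        f"Use {' and '.join(spec['tools'])} to research one sub-question. "
        f"Finish by calling send_to_parent with {spec['reports']}."
    )


def orchestrator_prompt(specs):
    """System prompt that names each worker type and describes its behavior."""
    lines = [
        f"- {s['name']}: has {', '.join(s['tools'])}; reports {s['reports']}."
        for s in specs
    ]
    return "Delegate via create_agent to these workers:\n" + "\n".join(lines)


print(worker_prompt(WORKER_SPEC))
print(orchestrator_prompt([WORKER_SPEC]))
```

Editing the spec changes both prompts at once, but the snapshot rule still applies: update the worker, then update or recreate the orchestrator.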

worker = client.beta.agents.create(
    name="search-worker",
    # Tells Anthropic which cookbook this agent came from. Safe to remove.
    metadata={"anthropic_cookbook": "claude-cookbooks/cma-plan-big-execute-small"},
    model=WORKER_MODEL,
    # Everything off except the two web tools: the worker's job is
    # reading, and scoping keeps the cheap model from wandering into
    # bash or the filesystem. It's also the security boundary: workers
    # read arbitrary (untrusted) web pages, so a worker that can only
    # search, fetch, and report back is the blast radius you want for
    # that input, and the orchestrator reading the reports is given
    # no tools of its own.
    tools=[
        {
            "type": "agent_toolset_20260401",
            "default_config": {"enabled": False},
            "configs": [
                {"name": "web_search", "enabled": True},
                {"name": "web_fetch", "enabled": True},
            ],
        }
    ],
    system=(
        "You are a search worker researching one focused sub-question for "
        "an orchestrator. Use web_search and web_fetch to find the answer. "
        "Be thorough: try multiple query phrasings, follow promising "
        "links, and cross-check facts across sources. Report back with "
        "the specific answer you found and the evidence (URLs, quotes) "
        "that supports it. If you could not find a definitive answer, say "
        "exactly what you did find and what remains uncertain. Always "
        "finish by calling send_to_parent with your report."
    ),
    betas=BETAS,
)

orchestrator = client.beta.agents.create(
    name="search-orchestrator",
    # Tells Anthropic which cookbook this agent came from. Safe to remove.
    metadata={"anthropic_cookbook": "claude-cookbooks/cma-plan-big-execute-small"},
    model=ORCHESTRATOR_MODEL,
    multiagent={
        "type": "multiagent_20261001",
        "subagents": {
            "type": "enabled",
            # Delegate only to the worker listed here. Inline agents,
            # which the orchestrator would define itself, are on by
            # default and would run on the orchestrator's model.
            "inline_agents": {"type": "disabled"},
            "predefined_agents": [{"type": "agent", "id": worker.id}],
        },
        # Workflow runs are also on by default with multiagent_20261001.
        # Off here, so every delegated task goes to the worker.
        "workflows": {"type": "disabled"},
    },
    system=(
        "You are coordinating a team of search workers to answer a hard "
        "web-research question. Your workers have web_search and "
        "web_fetch; you do not. Break the question into focused "
        "sub-questions and delegate each to a worker via create_agent. "
        "Run several workers in parallel on independent sub-questions, "
        "and do not draw any conclusion until every worker has "
        "reported. When a worker reports, decide whether its "
        "findings answer the sub-question or whether to send a follow-up "
        "with send_to_agent. If a worker returns an infrastructure error "
        "(rate limit, timeout) instead of findings, re-assign the same "
        "sub-question to a fresh worker. Once every worker has reported "
        "and you have enough evidence, synthesize the workers' findings "
        "into a single final answer to the original question."
    ),
    betas=BETAS,
)

print(f"worker {worker.id}")
print(f"orchestrator {orchestrator.id}")

2. Run a research question

Create an environment and a session for the orchestrator, send the question as a user.message, and stream the events. The session-level stream is the orchestrator's primary thread, a condensed view of the whole run. Worker threads show up in it as delegation traffic: session.thread_created when a worker is spawned, agent.thread_message_sent when the orchestrator hands one a sub-question, and agent.thread_message_received when the findings come back.
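Those three event types are enough to summarize a run. The sketch below tallies a made-up sequence of event types offline; `tally` is a hypothetical helper.

```python
from collections import Counter

LABELS = {
    "session.thread_created": "spawn",
    "agent.thread_message_sent": "delegate",
    "agent.thread_message_received": "report",
}


def tally(event_types):
    """Hypothetical helper: count delegation events and ignore all other types."""
    counts = Counter(LABELS[t] for t in event_types if t in LABELS)
    return counts


# Made-up sequence: two workers briefed, one has reported so far.
recorded = [
    "agent.message",
    "session.thread_created",
    "agent.thread_message_sent",
    "session.thread_created",
    "agent.thread_message_sent",
    "agent.thread_message_received",
]
summary = tally(recorded)
print(summary["spawn"], summary["delegate"], summary["report"])  # 2 2 1
```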

The question is a coverage task: twenty facts (10 parks x 2 attributes), each of which must be verified against a specific authoritative source. Coverage questions are where the pattern shines, because the reading is mandatory: nobody gets to answer from memory, so the only open questions are what rate the reading bills at and whether it happens in parallel. (Discovery questions, which hunt for one answer hiding in a big search space in the style of benchmarks like BrowseComp, reward a frontier model's search intuition more, and the gap narrows.)
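A coverage task is a grid that has to be filled cell by cell, which makes "done" easy to check. A minimal sketch with placeholder park names, attribute keys, and URL (all hypothetical, as is `missing_facts`):

```python
from itertools import product

# Placeholder names; the real list comes from the orchestrator's decomposition.
PARKS = [f"park-{i}" for i in range(1, 11)]
ATTRIBUTES = ["vehicle_fee", "reservation_required"]


def missing_facts(findings):
    """Hypothetical helper: grid cells that have no source URL yet."""
    return [cell for cell in product(PARKS, ATTRIBUTES) if not findings.get(cell)]


# One fact sourced so far (placeholder URL).
findings = {("park-1", "vehicle_fee"): "https://www.nps.gov/example/fees"}
print(len(missing_facts({})))  # 20
print(len(missing_facts(findings)))  # 19
```

The check takes the park list as given, so it audits the cells but not the rows.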

Fan-out is data-dependent: the orchestrator decides how many workers to spawn, and nothing in the prompt puts a ceiling on that number. The session below therefore carries a budget, an enforced cap on the whole team's list cost across every thread. The $10 cap is generous enough that a normal run never touches it, but if a bad question ever sent the orchestrator spawning workers without end, the session would pause at the cap instead of running up the bill. The pause mechanics, and how to raise the cap afterward, are covered in CMA_cap_session_spend.ipynb.
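The cap's amount is an integer string in cents, so $10 is written "1000", which is easy to get wrong by a factor of 100. A small sketch that does the conversion; `list_cost_budget` is a hypothetical helper, not an SDK function.

```python
from decimal import Decimal


def list_cost_budget(usd):
    """Hypothetical helper: build the session budget dict from a dollar string."""
    cents = Decimal(usd) * 100  # Decimal avoids binary floating-point rounding
    if cents != cents.to_integral_value():
        raise ValueError(f"{usd} is not a whole number of cents")
    return {
        "type": "limit",
        "max_list_cost": {"currency": "USD", "amount": str(int(cents))},
    }


print(list_cost_budget("10")["max_list_cost"]["amount"])  # 1000
print(list_cost_budget("2.50")["max_list_cost"]["amount"])  # 250
```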

env = client.beta.environments.create(
    name="research-fanout",
    config={"type": "anthropic_cloud", "networking": {"type": "unrestricted"}},
)

session = client.beta.sessions.create(
    agent=orchestrator.id,
    environment_id=env.id,
    # Guardrail on data-dependent fan-out: cap the whole team's list cost.
    # The amount is in cents, so "1000" is the $10 cap.
    budget={"type": "limit", "max_list_cost": {"currency": "USD", "amount": "1000"}},
    betas=BETAS,
)

QUESTION = (
    "For each of the ten largest national parks in the contiguous United "
    "States by area, find: the current standard private-vehicle entrance "
    "fee, and whether the park currently requires a timed-entry or "
    "day-use reservation for peak season. Each fact must be verified "
    "against that park's official nps.gov pages (fees page and alerts/"
    "reservations page) - not from third-party summaries. Give park, fee, "
    "reservation requirement, and the nps.gov URLs you used."
)

t_start = time.monotonic()
client.beta.sessions.events.send(
    session.id,
    betas=BETAS,
    events=[{"type": "user.message", "content": [{"type": "text", "text": QUESTION}]}],
)


def text_of(content):
    """Join the text blocks of an event's content (which may be None)."""
    return "".join(b.text for b in content or [] if b.type == "text")


def clip(s, n=160):
    """Truncate s to n characters for one-line logging."""
    return s[:n] + ("..." if len(s) > n else "")


final_answer = ""
with client.beta.sessions.events.stream(session.id, betas=BETAS) as stream:
    for ev in stream:
        match ev.type:
            case "agent.message":
                # Keep the latest non-empty message; the last one is the synthesis.
                if text := text_of(ev.content).strip():
                    final_answer = text
                    print(f"[orchestrator] {clip(text, 200)}")
            case "session.thread_created":
                print(f"[spawn] {ev.agent_name} ({ev.session_thread_id})")
            case "agent.thread_message_sent":
                print(f"[delegate -> {ev.to_agent_name}] {clip(text_of(ev.content))}")
            case "agent.thread_message_received":
                print(f"[report <- {ev.from_agent_name}] {clip(text_of(ev.content))}")
            case "session.status_idle":
                break

print(f"\n[team finished in {time.monotonic() - t_start:.0f}s]")
print("=" * 70)
print(final_answer)

The shape to notice: every [delegate ->] line is a small message, and every [report <-] line is a distilled summary. The megabytes of search results and fetched pages that produced those reports never entered the orchestrator's context. That separation is the entire cost story. To price it fairly, section 3 runs the realistic alternative and section 4 meters both.
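The separation can be mimicked without any API calls. This toy model uses local threads as stand-ins for worker threads, and every name and page size in it is made up; it only shows which side of the boundary the bulk text stays on.

```python
from concurrent.futures import ThreadPoolExecutor

# Made-up stand-ins for fetched pages: 10 pages of 50,000 characters each.
PAGES = {f"park-{i}": "x" * 50_000 for i in range(1, 11)}


def toy_worker(park):
    """Hypothetical worker: reads the whole page, returns only a short report."""
    page = PAGES[park]
    return len(page), f"{park}: fee and reservation status, with source URLs"


with ThreadPoolExecutor(max_workers=5) as pool:
    results = list(pool.map(toy_worker, PAGES))

read_by_workers = sum(size for size, _ in results)
read_by_orchestrator = sum(len(text) for _, text in results)
print(f"workers read {read_by_workers:,} chars")  # workers read 500,000 chars
print(f"orchestrator read {read_by_orchestrator:,} chars")
```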

3. Run the control: one frontier agent, same verification standard

What would this cost without the pattern? The realistic alternative is a single frontier agent with the same two web tools. One subtlety makes this comparison fair or worthless: the solo agent must be held to the same verification standard. Left to its own judgment, a frontier model is economical — it reads a single source per fact and comes in cheap, but that's a lower-rigor product, not the same work at a different price. So the solo prompt below demands what the team already does: every fact verified from two independent fetches, conflicts re-checked and flagged.
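The standard can also be checked mechanically on either arm's citations. A rough sketch, assuming you have parsed each answer into a claim-to-URLs mapping; `under_sourced` and the URLs are hypothetical, and "two distinct URLs" is only a weak proxy for independence.

```python
from urllib.parse import urlparse


def under_sourced(facts):
    """Hypothetical helper: claims lacking two distinct URLs or an nps.gov source."""
    failed = []
    for claim, urls in facts.items():
        hosts = {urlparse(u).hostname or "" for u in urls}
        official = any(h == "nps.gov" or h.endswith(".nps.gov") for h in hosts)
        if len(set(urls)) < 2 or not official:
            failed.append(claim)
    return failed


# Placeholder claims and URLs.
cited = {
    "fee A": ["https://www.nps.gov/example/fees", "https://example.org/a"],
    "fee B": ["https://www.nps.gov/example/fees"],  # one source only
    "fee C": ["https://example.org/c", "https://example.net/c"],  # no official page
}
print(under_sourced(cited))  # ['fee B', 'fee C']
```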

Same question, quiet stream.

solo = client.beta.agents.create(
    name="solo-researcher",
    # Tells Anthropic which cookbook this agent came from. Safe to remove.
    metadata={"anthropic_cookbook": "claude-cookbooks/cma-plan-big-execute-small"},
    model=ORCHESTRATOR_MODEL,
    tools=[
        {
            "type": "agent_toolset_20260401",
            "default_config": {"enabled": False},
            "configs": [
                {"name": "web_search", "enabled": True},
                {"name": "web_fetch", "enabled": True},
            ],
        }
    ],
    system=(
        "You research hard web questions with audit-grade rigor. Use "
        "web_search and web_fetch. For EVERY fact you report, verify it "
        "from at least two independent fetches (the authoritative page "
        "plus one corroborating source), and re-fetch when two sources "
        "disagree. Never carry a fact forward on one source or from "
        "memory. In your answer, give each fact with both source URLs, "
        "and explicitly flag any fact where sources conflicted. Before "
        "finishing, audit your own answer: list each claim and check it "
        "has two cited sources."
    ),
    betas=BETAS,
)

t_solo = time.monotonic()
solo_session = client.beta.sessions.create(agent=solo.id, environment_id=env.id, betas=BETAS)
client.beta.sessions.events.send(
    solo_session.id,
    betas=BETAS,
    events=[{"type": "user.message", "content": [{"type": "text", "text": QUESTION}]}],
)

solo_answer = ""
with client.beta.sessions.events.stream(solo_session.id, betas=BETAS) as stream:
    for ev in stream:
        match ev.type:
            case "agent.message":
                if text := text_of(ev.content).strip():
                    solo_answer = text
            case "session.status_idle":
                break

print(f"[solo finished in {time.monotonic() - t_solo:.0f}s]")
print(clip(solo_answer, 300))

4. Meter and price both runs

Cost attribution is built into the API. Every session thread carries a cumulative usage, and both the session and each thread report usage.list_cost: the token cost at public list rates, computed server-side. List the threads: the primary thread (parent_thread_id is None) is the orchestrator, and the child threads are the workers. The solo session simply has no child threads. The session's own list_cost is the total, so there is no rate table to keep in sync for the headline numbers.

(If you ever need per-request detail instead, it's in each thread's own event feed; the session-level feed carries only the primary thread's span.model_request_end events.)
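The attribution rule can be tried offline on stand-in thread objects. In this sketch the `SimpleNamespace` objects mimic only the fields the notebook reads, the amounts and thread id are made up, and `cents_by_role` is a hypothetical helper.

```python
from types import SimpleNamespace as NS


def fake_thread(parent, cents):
    """Stand-in for an API thread; list_cost.amount is an integer string in cents."""
    return NS(parent_thread_id=parent, usage=NS(list_cost=NS(amount=str(cents))))


def cents_by_role(threads):
    """Hypothetical helper: sum list cost per role, in integer cents."""
    totals = {"orchestrator": 0, "workers": 0}
    for t in threads:
        role = "orchestrator" if t.parent_thread_id is None else "workers"
        totals[role] += int(t.usage.list_cost.amount)
    return totals


# Made-up amounts: one primary thread and two workers.
team = [fake_thread(None, 90), fake_thread("primary", 40), fake_thread("primary", 35)]
print(cents_by_role(team))  # {'orchestrator': 90, 'workers': 75}
```

Summing in integer cents and converting to dollars only for display keeps floating-point error out of the totals.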

One number the API can't hand you is a counterfactual: what this exact team workload would have billed at all-frontier rates. That takes a rate table applied to the token counts, so the code keeps the input, output, and cache-read rates from the pricing page for that one what-if and uses list_cost for everything real. In the what-if, 5-minute cache writes bill at 1.25x the input rate, 1-hour writes at 2x, and cache reads at each model's cache-read rate.
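A worked example of those multipliers, broken out by token class. The rates match the notebook's price table, the token counts are made up, and `line_items` is a hypothetical helper.

```python
# $ / MTok rates for the frontier and worker models.
FRONTIER = {"input": 10.0, "output": 50.0, "cache_read": 0.25}
SMALL = {"input": 2.0, "output": 10.0, "cache_read": 0.20}


def line_items(tokens, rates):
    """Hypothetical helper: dollar cost of each token class at the given rates."""
    per_mtok = {
        "input": rates["input"],
        "write_5m": rates["input"] * 1.25,  # 5-minute cache write
        "write_1h": rates["input"] * 2.0,  # 1-hour cache write
        "cache_read": rates["cache_read"],
        "output": rates["output"],
    }
    return {k: tokens[k] * rate / 1e6 for k, rate in per_mtok.items()}


# Made-up token counts for one worker thread.
sample = {
    "input": 100_000,
    "write_5m": 200_000,
    "write_1h": 0,
    "cache_read": 1_000_000,
    "output": 20_000,
}
print(f"${sum(line_items(sample, FRONTIER).values()):.2f}")  # $4.75
print(f"${sum(line_items(sample, SMALL).values()):.2f}")  # $1.10
```

Input and output rates differ by 5x, but cache reads cost nearly the same on both models, so a cache-heavy thread shows a smaller ratio (about 4.3x on these made-up counts).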

# $ / MTok input, output, and cache-read rates from the pricing page,
# used only for the all-frontier counterfactual below; the real bills
# come from the API's server-side list_cost. If you override
# ORCHESTRATOR_MODEL, add its rates here or the lookup raises KeyError.
PRICES = {
    "claude-fable-5-1": {"input": 10.0, "output": 50.0, "cache_read": 0.25},
    "claude-sonnet-5-5": {"input": 2.0, "output": 10.0, "cache_read": 0.20},
}


def total_input(u):
    """All input-side tokens: uncached, cache reads, and cache writes."""
    cache = u.cache_creation  # None on threads with no cache activity
    return (
        u.input_tokens
        + u.cache_read_input_tokens
        + (cache.ephemeral_5m_input_tokens if cache else 0)
        + (cache.ephemeral_1h_input_tokens if cache else 0)
    )


def counterfactual_cost(u, model):
    """Re-price a thread's tokens at another model's rates (the what-if)."""
    p = PRICES[model]
    cache = u.cache_creation
    return (
        u.input_tokens * p["input"]
        + (cache.ephemeral_5m_input_tokens if cache else 0) * p["input"] * 1.25
        + (cache.ephemeral_1h_input_tokens if cache else 0) * p["input"] * 2.0
        + u.cache_read_input_tokens * p["cache_read"]
        + u.output_tokens * p["output"]
    ) / 1e6


def dollars(list_cost):
    return float(list_cost.amount) / 100  # amount is an integer string in cents


def report(session_id):
    """Print per-role usage and cost; return (total dollars, threads)."""
    session_usage = client.beta.sessions.retrieve(session_id, betas=BETAS).usage
    threads = list(client.beta.sessions.threads.list(session_id, betas=BETAS))
    primary = next(t for t in threads if t.parent_thread_id is None)
    workers = [t for t in threads if t.parent_thread_id is not None]
    workers_in = sum(total_input(t.usage) for t in workers)
    print(
        f" primary thread ({primary.agent.model.id}): "
        f"{total_input(primary.usage):>9,} in / {primary.usage.output_tokens:>6,} out"
        f" -> ${dollars(primary.usage.list_cost):.2f}"
    )
    if workers:
        print(
            f" {len(workers)} worker(s): {workers_in:>9,} in / "
            f"{sum(t.usage.output_tokens for t in workers):>6,} out"
            f" -> ${sum(dollars(t.usage.list_cost) for t in workers):.2f}"
        )
        print(
            f" workers' share of input: {workers_in / (workers_in + total_input(primary.usage)):.0%}"
        )
    total = dollars(session_usage.list_cost)
    print(f" total cost (session usage.list_cost): ${total:.2f}")
    return total, threads


print(f"split team ({ORCHESTRATOR_MODEL} orchestrator + {WORKER_MODEL} workers):")
split_cost, split_threads = report(session.id)
print("\nsolo frontier agent:")
solo_cost, _ = report(solo_session.id)

# The counterfactual that isolates the rate split: this run's team
# workload with every token billed at the frontier rate.
frontier_team_cost = sum(counterfactual_cost(t.usage, ORCHESTRATOR_MODEL) for t in split_threads)
print(f"\nsolo / split cost ratio on this pair of runs: {solo_cost / split_cost:.1f}x")
print(f"the split team's workload at all-frontier rates: ${frontier_team_cost:.2f}")

The results described below come from the authors' runs, made before this notebook moved to the multiagent_20261001 type. The two arms did nearly the same reading, which is the point of matching the verification standard. What differs is the rate the reading billed at and the shape of the work: the team's twenty lookups ran as parallel worker threads at the cheap rate, while the solo agent ground through them serially in one frontier-priced context. On those runs, 84-98% of the team's input tokens billed at the worker rate. Token volumes vary from run to run, so treat any single printed ratio as one sample; the structure is the stable part.
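If you repeat the pair of runs, a median and a range say more than any one ratio. A minimal sketch; the dollar figures are placeholders rather than measurements, and `ratio_summary` is a hypothetical helper.

```python
from statistics import median


def ratio_summary(pairs):
    """Hypothetical helper: (min, median, max) of solo / split cost ratios."""
    ratios = [solo_usd / split_usd for solo_usd, split_usd in pairs]
    return min(ratios), median(ratios), max(ratios)


# Placeholder (solo, split) bills in dollars; substitute your own runs.
bills = [(9.0, 3.0), (8.0, 4.0), (10.0, 4.0)]
low, mid, high = ratio_summary(bills)
print(f"{mid:.1f}x (range {low:.1f}x to {high:.1f}x)")  # 2.5x (range 2.0x to 3.0x)
```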

Four honest caveats, all observed while building this notebook:

  • Hold the comparison to matched rigor. A solo frontier agent left to its own judgment reads far less (one source per fact) and comes in cheaper than the team, but that's a different, lower-rigor product. Compare the two arms only with the verification standard held fixed.
  • Delegation has a floor cost. Each worker thread pays a fixed setup overhead. Splitting the same work into more, narrower briefs raised our bill instead of lowering it, so brief granularity has an optimum.
  • The verification standard only covers what you put in it. On one of the authors' runs, both arms verified all twenty facts against nps.gov, yet both built their list of parks from model memory, which put Kings Canyon in the #10 slot that actually belongs to Great Smoky Mountains (Kings Canyon is #12 by area). The facts were audited; the question decomposition wasn't. If the premise matters, spend one more delegation having a worker verify it.
  • The orchestrator only knows what you tell it. Nothing on the server shows it the workers' prompts (see section 1), so the economics also depend on you describing the workers' behavior accurately in the orchestrator's prompt.
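The floor-cost caveat can be illustrated with a toy model, which is an assumption of this sketch rather than something the authors measured: each worker pays a fixed setup cost, and each turn re-reads the pages already in its context. All constants and the `team_tokens` helper are hypothetical.

```python
# Made-up constants, in tokens.
SETUP = 60_000  # fixed overhead per worker thread
PAGE = 10_000  # reading added per lookup
LOOKUPS = 20


def team_tokens(n_workers):
    """Hypothetical model: total input tokens with lookups split evenly."""
    k = LOOKUPS // n_workers  # lookups per worker; n_workers must divide LOOKUPS
    reading = PAGE * k * (k + 1) // 2  # turn i re-reads all i pages so far
    return n_workers * (SETUP + reading)


options = [1, 2, 4, 5, 10, 20]
for n in options:
    print(f"{n:>2} workers: {team_tokens(n):>9,} tokens")
print("cheapest:", min(options, key=team_tokens))  # cheapest: 5
```

Too few workers pay for long, re-read contexts; too many pay the setup cost over and over. Where the minimum falls depends entirely on the constants, and prompt caching would shift it.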

When does the split not pay? On narrow questions there's too little reading to arbitrage. If the orchestrator answers from its own knowledge (no delegation), you paid for a frontier round-trip and got none of the savings; watch for runs with no [spawn] lines. And if the task needs frontier judgment on the raw material itself (subtle document analysis rather than fact-finding), a cheap reader may summarize away exactly what mattered.
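"Too little reading" can be roughed out as a break-even point: the rate saving on the reading has to cover what delegation adds. A simplified sketch, assuming both arms read the same uncached input; the overhead figure and `break_even_tokens` are hypothetical.

```python
def break_even_tokens(overhead_usd, frontier_rate=10.0, worker_rate=2.0):
    """Hypothetical helper: input tokens needed before the split saves money.

    Rates are $ per million input tokens. overhead_usd is the extra cost of
    delegating (planning, briefs, per-worker setup, synthesis).
    """
    return overhead_usd / (frontier_rate - worker_rate) * 1e6


# Made-up overhead of $0.80 per run.
print(f"{break_even_tokens(0.80):,.0f} tokens")  # 100,000 tokens
```

Below that volume the solo agent wins on price; above it, each additional million tokens of reading saves the full rate difference.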

Recap

In this guide you built the cheapest useful shape of a multi-agent team and measured what it buys:

  • Configured a two-model team: a frontier orchestrator with no tools of its own (only a multiagent block listing the worker) and a cheap worker scoped to the web tools
  • Followed the delegation live through thread_created / thread_message_sent / thread_message_received on the session stream
  • Ran a rigor-matched solo-frontier control and compared real bills and real wall-clock, not estimates
  • Metered each thread with the typed cumulative usage every session thread carries (session.usage is the whole-team total)

To take this further:

  1. Add specialist worker types with scoped toolsets: CMA_coordinate_specialist_team.ipynb shows a three-role team and why per-role scoping matters
  2. Put the per-thread metering into your production telemetry: the thread-level usage is how you attribute spend per delegation, not just per session
  3. Try the same split on your own token-heavy workload: document review and log triage have the same read-heavy, coverage-shaped profile as web research
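For the telemetry step, one option is to emit a JSON line per thread. This is a sketch on a stand-in object: the record schema, `usage_record`, and all values are hypothetical.

```python
import json
from types import SimpleNamespace as NS


def usage_record(session_id, thread):
    """Hypothetical helper: one JSON log line attributing spend to a thread."""
    return json.dumps(
        {
            "session": session_id,
            "thread": thread.id,
            "role": "orchestrator" if thread.parent_thread_id is None else "worker",
            "model": thread.agent.model.id,
            "output_tokens": thread.usage.output_tokens,
            "list_cost_cents": int(thread.usage.list_cost.amount),
        }
    )


# Stand-in worker thread with made-up values.
example_thread = NS(
    id="thread-2",
    parent_thread_id="thread-1",
    agent=NS(model=NS(id="claude-sonnet-5-5")),
    usage=NS(output_tokens=1200, list_cost=NS(amount="37")),
)
print(usage_record("session-1", example_thread))
```

Because thread usage is cumulative, log it once when the session goes idle, or keep only the latest record per thread, so spend isn't double-counted.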

Reference: multiagent orchestration documentation.
