Claude Cookbook

Managed Agents tutorial: prompt versioning and rollback

Server-side prompt versioning: create v1, evaluate it against a labelled test set, ship v2, detect a regression, and roll back by pinning sessions to version 1. Covers agents.update, version pinning on sessions.create, and where the review gate moves when prompts are not code.

Mark Nowicki
@markn-ant
Published on April 7, 2026

Prompt Versioning and Rollback

Imagine a PM whose product support system uses an LLM to route incoming tickets to the right team. She wants to tweak the routing prompt so that more API-related tickets go to the platform team. When the prompt lives in the codebase, changing it requires a PR, a CI run, and a deployment, and reverting it requires the same three steps again.

Managed Agents keeps the prompt server-side instead. Every agents.update produces a new immutable version, and each session chooses which one to use by agent ID and version number. You still review and approve prompt changes, but you're approving a version number in config rather than a code diff, and your running service picks up the change without a rebuild. If something goes wrong, pointing callers back at the old version is all it takes to roll back.

In this cookbook, we'll create a support-ticket triage agent, update its system prompt, and roll it back when routing accuracy drops.

By the end you'll have:

  • created an agent and seen it come back as version: 1
  • scored a specific version against a labelled test set
  • shipped a v2 prompt and watched the version number move
  • rolled a regressed agent back to v1 without a deploy

Prerequisites

Required:

  • Python 3.11+
  • anthropic>=2.0.0
  • An Anthropic API key
  • The example_data/prompt_versioning_and_rollback/support_tickets.jsonl fixture in this directory

Setup

%%capture
%pip install -q "anthropic>=2.0.0" python-dotenv

import json
import os
import time
from collections import defaultdict
from pathlib import Path

from anthropic import Anthropic
from dotenv import load_dotenv

load_dotenv()
if not os.getenv("ANTHROPIC_API_KEY"):
    raise RuntimeError("Set ANTHROPIC_API_KEY in your environment or .env file")

MODEL = os.environ.get("COOKBOOK_MODEL", "claude-sonnet-5-5")
client = Anthropic()

Create the agent (version 1)

We'll start by creating an Environment (the container template the agent runs in) and the agent itself. The system prompt is short: classify each ticket into a team and priority, and respond with JSON only.

env = client.beta.environments.create(name="ticket-triage-env")
ENV_ID = env.id

V1_SYSTEM = """You are a support-ticket triage agent for a usage-billed API product.
Read the ticket and respond with ONLY a single line of raw JSON (no code fences, no prose):
{"team": "<billing|auth|api-platform|dashboard>", "priority": "<P1|P2|P3>"}
Route based on the customer's actual problem, not surface keywords."""

agent = client.beta.agents.create(
    name="ticket-triage",
    # Tells Anthropic which cookbook this agent came from. Safe to remove.
    metadata={"anthropic_cookbook": "claude-cookbooks/cma-prompt-versioning-and-rollback"},
    model=MODEL,
    system=V1_SYSTEM,
)
AGENT_ID = agent.id
print(f"env={ENV_ID}  agent={AGENT_ID} v{agent.version}")

env=env_017FKqTdU6dFgEe6zbbVQvE5  agent=agent_011CZo6t9Cr6Eg5TeFFPWPpi v1

agents.create handed us back version: 1 without us asking for it. Every update we make later will produce a new version with the same id, and that number is what we'll use to pin sessions and roll back.
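
If it helps to see the rule in isolation, here's a minimal offline sketch of it: one id, an append-only list of versions, and no way to edit an old one. AgentVersion, ToyAgentStore, and "agent_demo" are hypothetical names for illustration; this models the behavior described above and is not how the service is actually implemented.

```python
from dataclasses import dataclass


@dataclass(frozen=True)
class AgentVersion:
    """Hypothetical stand-in for one immutable agent version (not an SDK type)."""
    id: str
    version: int
    system: str


class ToyAgentStore:
    """Hypothetical in-memory model of server-side versioning (not an SDK type)."""

    def __init__(self) -> None:
        self._history: dict[str, list[AgentVersion]] = {}

    def create(self, agent_id: str, system: str) -> AgentVersion:
        # A new agent always starts at version 1.
        first = AgentVersion(agent_id, 1, system)
        self._history[agent_id] = [first]
        return first

    def update(self, agent_id: str, system: str) -> AgentVersion:
        # Updates append a new version under the same id; older ones are untouched.
        history = self._history[agent_id]
        newest = AgentVersion(agent_id, len(history) + 1, system)
        history.append(newest)
        return newest

    def get(self, agent_id: str, version: int) -> AgentVersion:
        # Versions are numbered from 1, list indexes from 0.
        return self._history[agent_id][version - 1]


store = ToyAgentStore()
first = store.create("agent_demo", "prompt A")
second = store.update("agent_demo", "prompt B")
print(first.version, second.version, store.get("agent_demo", 1).system)  # 1 2 prompt A
```

Because nothing is overwritten, "rolling back" never has to restore anything; it just means asking for an older number.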

Load the labelled test set

Below we have twenty tickets, five per team, with the correct routing already labelled. These are the ground truth we'll score against.

fixture = Path("example_data/prompt_versioning_and_rollback/support_tickets.jsonl")
tickets = [json.loads(line) for line in fixture.read_text().splitlines()]
teams = sorted({t["team"] for t in tickets})
print(f"{len(tickets)} tickets across {len(teams)} teams: {teams}")

20 tickets across 4 teams: ['api-platform', 'auth', 'billing', 'dashboard']
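
If you swap in your own tickets, it's worth checking the file before spending sessions on it. This is a small sketch, assuming each row needs only the three fields this notebook reads (subject, body, team). check_fixture is a hypothetical helper, and the two sample rows are made up rather than taken from the fixture.

```python
import json
from collections import Counter

# Assumption: these are the only fields the scoring code needs.
REQUIRED_FIELDS = {"subject", "body", "team"}


def check_fixture(text: str) -> Counter:
    """Hypothetical helper: validate JSONL rows and count tickets per team."""
    counts = Counter()
    for line_no, line in enumerate(text.splitlines(), start=1):
        row = json.loads(line)
        missing = REQUIRED_FIELDS - set(row)
        if missing:
            raise ValueError(f"line {line_no} is missing {sorted(missing)}")
        counts[row["team"]] += 1
    return counts


# Made-up rows for illustration only.
sample = "\n".join([
    json.dumps({"subject": "Invoice too high", "body": "Charged twice.", "team": "billing"}),
    json.dumps({"subject": "Can't log in", "body": "SSO loops.", "team": "auth"}),
])
print(dict(check_fixture(sample)))  # {'billing': 1, 'auth': 1}
```

The per-team counts also show at a glance whether the set is balanced, which keeps one team from dominating an overall score.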

Score version 1

Let's run every ticket through v1 and see how it does. The triage helper below opens a session pinned to a specific version, sends one ticket, polls events.list until the session goes idle, and parses the JSON verdict out of the agent.message events.

The part that matters for this cookbook is the agent= argument on sessions.create. Passing a plain string (agent=AGENT_ID) gets you whatever the latest version is. Passing {"type": "agent", "id": ..., "version": ...} pins to an exact version, which is what we want for a controlled comparison.

def triage(version: int, ticket: dict) -> dict:
    """Run one ticket through a pinned agent version and return its verdict."""
    session = client.beta.sessions.create(
        agent={"type": "agent", "id": AGENT_ID, "version": version},
        environment_id=ENV_ID,
    )
    try:
        prompt = "Subject: " + ticket["subject"] + "\n\n" + ticket["body"]
        client.beta.sessions.events.send(
            session.id,
            events=[{"type": "user.message", "content": [{"type": "text", "text": prompt}]}],
        )
        # Poll once per second until the session goes idle, for up to 60s.
        deadline = time.time() + 60
        while time.time() < deadline:
            events = client.beta.sessions.events.list(session.id).data
            if events and events[-1].type == "session.status_idle":
                break
            time.sleep(1)
        else:
            # Runs only if the loop ended without hitting break.
            raise TimeoutError(f"session {session.id} did not idle within 60s")
        agent_events = [e for e in events if e.type == "agent.message"]
        reply = "".join(b.text for e in agent_events for b in e.content)
        return json.loads(reply)
    finally:
        # Best-effort cleanup; a failed archive shouldn't mask the verdict or error.
        try:
            client.beta.sessions.archive(session.id)
        except Exception:  # noqa: S110
            pass


def score(version: int) -> dict:
    """Evaluate all tickets against the given version; return [correct, total] per team."""
    hits = defaultdict(lambda: [0, 0])
    for t in tickets:
        pred = triage(version, t)
        hits[t["team"]][1] += 1
        if pred.get("team") == t["team"]:
            hits[t["team"]][0] += 1
    return dict(hits)


v1_scores = score(version=1)
print("v1 results:")
for team, (correct, total) in sorted(v1_scores.items()):
    print(f"  {team:14s} {correct}/{total}")

v1 results:
  api-platform   5/5
  auth           5/5
  billing        4/5
  dashboard      5/5

Version 1 routed 19 of 20 tickets correctly; its one miss was a billing ticket.
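
One thing to watch: triage hands the reply straight to json.loads, so a single reply that ignores the "raw JSON only" instruction raises an exception and ends the whole run. If you'd rather count that as a miss, one option is the sketch that follows. parse_verdict is a hypothetical helper; the allowed values come from the v1 system prompt.

```python
import json

# Allowed values, copied from the v1 system prompt.
TEAMS = ("billing", "auth", "api-platform", "dashboard")
PRIORITIES = ("P1", "P2", "P3")


def parse_verdict(reply: str) -> dict:
    """Hypothetical helper: return the verdict, or {} if it breaks the format."""
    try:
        verdict = json.loads(reply)
    except json.JSONDecodeError:
        return {}  # not raw JSON, e.g. wrapped in prose
    if not isinstance(verdict, dict):
        return {}
    if verdict.get("team") not in TEAMS or verdict.get("priority") not in PRIORITIES:
        return {}  # valid JSON, but outside the allowed values
    return verdict


print(parse_verdict('{"team": "auth", "priority": "P1"}'))  # {'team': 'auth', 'priority': 'P1'}
print(parse_verdict("This one looks like billing."))  # {}
```

Returning an empty dict fits the existing code: score calls pred.get("team"), gets None, and records the ticket as incorrect.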

Ship version 2

Now the PM ships her change: a routing rule telling the agent that anything mentioning API usage, rate limits, quotas, or request volume belongs to the platform team. We pass agents.update the agent's current version and the new system prompt, and it returns the agent at its next version.

V2_SYSTEM = V1_SYSTEM + (
    "\n\nROUTING RULE: If the ticket text mentions API usage, rate limits, quotas, "
    "or request volume, route to api-platform. Apply this rule before any other "
    "consideration; do not second-guess it based on the rest of the ticket."
)
agent = client.beta.agents.update(AGENT_ID, version=agent.version, system=V2_SYSTEM)
print(f"agent {AGENT_ID} now at v{agent.version}")

agent agent_011CZo6t9Cr6Eg5TeFFPWPpi now at v2

Where did code review go?

We just changed the agent with one API call. In this notebook that happened with no review at all, which is fine for a demo but not how you'd run production.

There's no built-in approval workflow on agents.update. Any key in the workspace can call it. If callers are passing the bare agent ID instead of a pinned version, they'll start using the new prompt on their very next session. That's the tradeoff for not needing a deploy, the same one you make with feature flags or any other config you manage through an API instead of through code.
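
To make that exposure concrete, here's a rough offline model of how the two forms of the agent= argument behave once a new version exists. resolve_version and "agent_demo" are hypothetical; in practice the service does this resolution, not your code.

```python
def resolve_version(agent_ref, latest: int) -> int:
    """Hypothetical model of which version a new session would run."""
    if isinstance(agent_ref, str):
        return latest  # bare ID: follows whatever is newest
    return agent_ref["version"]  # pinned: ignores newer versions


bare = "agent_demo"  # hypothetical agent ID
pinned = {"type": "agent", "id": "agent_demo", "version": 1}

for latest in (1, 2):  # before and after an agents.update
    print(f"latest=v{latest} bare=v{resolve_version(bare, latest)} "
          f"pinned=v{resolve_version(pinned, latest)}")
# latest=v1 bare=v1 pinned=v1
# latest=v2 bare=v2 pinned=v1
```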

The pattern that puts the review step back: production callers always pin to an explicit version, and that pinned number is the thing under change control. Anyone can create v2, v3, v10; those versions sit on the server with no traffic. Promotion means updating whatever config tells production callers which version to pass, and that update goes through your normal review process. Creating versions stays cheap and your SDLC stays intact. It's still a win over keeping the prompt in code: you change a config value instead of production code, and every runner picks it up.
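
A minimal sketch of the caller side of that pattern, assuming the pin lives in a small JSON config under review. The triage_agent key, the "agent_demo" ID, and pinned_agent are all hypothetical; the dict it returns has the shape this notebook passes as agent= on sessions.create.

```python
import json

# Hypothetical reviewed config; promoting or rolling back edits only "version".
CONFIG_TEXT = '{"triage_agent": {"id": "agent_demo", "version": 1}}'


def pinned_agent(config_text: str) -> dict:
    """Hypothetical helper: build a pinned agent= argument from config."""
    entry = json.loads(config_text)["triage_agent"]
    version = entry.get("version")
    if type(version) is not int or version < 1:
        # Fail loudly rather than silently falling back to the latest version.
        raise ValueError("triage_agent.version must be a positive integer")
    return {"type": "agent", "id": entry["id"], "version": version}


print(pinned_agent(CONFIG_TEXT))  # {'type': 'agent', 'id': 'agent_demo', 'version': 1}
```

Refusing to run without a version is deliberate: it keeps a missing config value from turning into an unreviewed promotion. For a change to land without a restart, runners would need to re-read this config, for example once per session.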

Score version 2

Same evaluation, pinned to v2. The new rule is broad, and on a usage-billed API product the billing tickets talk about API usage too, so they're the ones most at risk of being misrouted.

v2_scores = score(version=agent.version)
for team in sorted(v1_scores):
    c1, n1 = v1_scores[team]
    c2, n2 = v2_scores[team]
    flag = "  <-- regressed" if c2 < c1 else ""
    print(team)
    print(f"  v1: {c1}/{n1}")
    print(f"  v2: {c2}/{n2}{flag}")

api-platform
  v1: 5/5
  v2: 5/5
auth
  v1: 5/5
  v2: 5/5
billing
  v1: 4/5
  v2: 2/5  <-- regressed
dashboard
  v1: 5/5
  v2: 5/5
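
The same comparison can act as an automated check before anyone bumps the production pin. Here's one possible sketch using the scores printed above; accuracy, regressed_teams, and the "block on any per-team drop" policy are assumptions for illustration, not something Managed Agents enforces.

```python
def accuracy(scores: dict) -> float:
    """Overall accuracy from {team: [correct, total]} counts."""
    correct = sum(c for c, _ in scores.values())
    total = sum(n for _, n in scores.values())
    return correct / total


def regressed_teams(baseline: dict, candidate: dict) -> list:
    """Hypothetical gate: teams where the candidate got fewer tickets right.

    Assumes both versions were scored on the same tickets.
    """
    return [t for t in sorted(baseline) if candidate[t][0] < baseline[t][0]]


# Counts copied from the v1 and v2 runs in this notebook.
baseline = {"api-platform": [5, 5], "auth": [5, 5], "billing": [4, 5], "dashboard": [5, 5]}
candidate = {"api-platform": [5, 5], "auth": [5, 5], "billing": [2, 5], "dashboard": [5, 5]}

print(f"{accuracy(baseline):.0%} -> {accuracy(candidate):.0%}")  # 95% -> 85%
print(regressed_teams(baseline, candidate))  # ['billing']
```

Checking per team matters: overall accuracy only slips from 95% to 85%, while billing falls from 80% to 40%. With five tickets per team, a single ticket moves a team's score by 20 points, so a real gate would likely want a larger test set.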

Roll back

Billing regressed. Version 1 is still sitting on the server. Rolling back isn't a deploy; callers just go back to passing version: 1.

billing = [t for t in tickets if t["team"] == "billing"]
rerun = [triage(version=1, ticket=t).get("team") for t in billing]
print(f"billing tickets via version=1: {rerun.count('billing')}/{len(billing)} correct")

billing tickets via version=1: 4/5 correct

Since versions live server-side, v2 is still there: the PM can keep iterating on it while production stays on v1, or route a small slice of traffic to it as a canary. When a fix is ready, she can create v3 and promote it through the same process.
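
Since each session names its version, a canary can be as simple as the caller choosing which number to pass. A minimal sketch using hash-based bucketing, assuming each ticket has a stable ID string; pick_version, the ticket IDs, and the 10% share are hypothetical.

```python
import hashlib


def pick_version(ticket_id: str, stable: int, canary: int, canary_percent: int) -> int:
    """Hypothetical helper: send roughly canary_percent% of tickets to the canary."""
    # Map the ID to a bucket in 0..99 that is the same on every run and host.
    digest = hashlib.sha256(ticket_id.encode("utf-8")).digest()
    bucket = int.from_bytes(digest[:8], "big") % 100
    return canary if bucket < canary_percent else stable


# Hypothetical ticket IDs; about 10% of them should land on version 2.
ticket_ids = [f"ticket-{i}" for i in range(1000)]
assigned = [pick_version(t, stable=1, canary=2, canary_percent=10) for t in ticket_ids]
print(f"canary share: {assigned.count(2) / len(assigned):.1%}")
```

Hashing rather than random sampling means a retried ticket lands on the same version, and setting canary_percent to 0 sends everything back to the stable one.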

Clean up

client.beta.agents.archive(AGENT_ID)
client.beta.environments.archive(ENV_ID)
print("archived")

archived

Recap

The mechanics here are small (create, update, pin, re-pin), but prompts becoming a versioned server-side resource allows you to evaluate and promote prompts independently of application code, either through update runs as shown above or through changing the version in config.

A few things worth carrying into your workflow:

  • Have production callers pin to an explicit version, not the bare agent ID. New versions stay invisible until you promote one.
  • Treat the pinned version number as the gate for changing prompts. Creating versions is exploratory; updating the production pin is what goes through review.
  • For higher-stakes agents, route a fraction of traffic to the new version and compare it with the current one (as this notebook does on its test set) before promoting fully. Used this way, the version pin works like a feature flag.

Next steps

  • client.beta.agents.versions.list(AGENT_ID) returns every version of an agent.
  • The other notebooks in managed_agents/ cover sessions, custom tools, and end-to-end patterns.