Claude Cookbook

Build agents that remember your users

Give your Claude Managed Agents a Memory store so they learn and remember your users' preferences across multiple interactions.

Gagan Bhat
@gaganb-ant
Published on April 24, 2026

Most agents start every conversation from scratch. A customer tells your shopping assistant their size, their budget, and which materials they avoid, and the next time they return, the agent has forgotten everything. They have to repeat themselves, and the experience feels generic rather than personal.

We just introduced Memory in Claude Managed Agents to solve this. Think of it as a shared notebook your agent gets for each customer: Claude jots relevant things down during a session, and those notes are still there the next time the same customer comes back. Setup takes one API call to create a store and one extra entry to attach it when you start a session.

In this guide you will build an example shopping assistant for a retail brand. The agent will learn a customer's preferences during their first visit, save them to a user-specific memory store, and recall them automatically on the next visit without being told again.

What you will build

  • A memory store that holds one customer's shopping preferences
  • A shopping agent configured to check and update that store
  • Two separate sessions that demonstrate memory carrying across visits
  • A pattern for inspecting and seeding memories from your own application

How memory works

When you attach a memory store to a session, it appears as a directory inside the agent's environment at /mnt/memory/{store-name}. For example, the store named "Shopper Preferences" in this guide mounts at /mnt/memory/shopper-preferences. Claude reads and writes files there using its standard file tools. Your application has full read and write access to the same files through the REST API, so you can seed a store with known facts, audit what the agent has written, or export everything to your own systems.
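
The agent and your application see the same file under two different paths. The sketch below converts between them, assuming API paths are relative to the mount root with a leading slash, which matches the paths printed later in this guide. Both helpers are hypothetical and are not part of the SDK.

```python
from pathlib import PurePosixPath


def to_api_path(mount_path: str, agent_path: str) -> str:
    """Hypothetical helper: map a path the agent sees to the path the API reports."""
    # Assumption: API paths are relative to the mount root, with a leading slash.
    # relative_to raises ValueError if agent_path is outside the mount.
    relative = PurePosixPath(agent_path).relative_to(mount_path)
    return str(PurePosixPath("/") / relative)


def to_agent_path(mount_path: str, api_path: str) -> str:
    """Hypothetical helper: map an API path to its location under the mount."""
    # Strip the leading slash so the join stays inside the mount directory.
    return str(PurePosixPath(mount_path) / api_path.lstrip("/"))


mount = "/mnt/memory/shopper-preferences"
print(to_api_path(mount, f"{mount}/preferences.md"))  # /preferences.md
print(to_agent_path(mount, "/purchase-history.md"))
```

In real code, take the mount path from the session response rather than deriving it from the store name.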

Beta feature. Memory stores are part of the Claude Managed Agents public beta. The API may change before general availability. The Python SDK adds the required anthropic-beta header automatically for every method under client.beta.

Prerequisites

  • An Anthropic API key with access to the Claude Managed Agents beta. Set it as the ANTHROPIC_API_KEY environment variable.
  • Python 3.11 or later.
  • The Anthropic Python SDK. Memory store methods require a recent release (this guide installs 0.91.0 or later):

uv add anthropic
# or: pip install -U anthropic

Set up the client

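%%capture
%pip install -q "anthropic>=0.91.0"

import os

from anthropic import Anthropic

# utilities is a local helper module, not part of the SDK.
from utilities import wait_for_idle_status

# Override the model by setting the COOKBOOK_MODEL environment variable.
MODEL = os.environ.get("COOKBOOK_MODEL", "claude-sonnet-4-6")

# Reads the API key from the ANTHROPIC_API_KEY environment variable.
client = Anthropic()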

A helper for conversational turns

Managed agent sessions are event-driven: you send a user message, then stream events until the session goes idle. To keep the rest of this guide readable, wrap that loop in a helper that prints the agent's replies and the files it touches under /mnt/memory/.

def run_turn(session_id: str, user_text: str) -> str:
    """Send one user message and stream the agent's response until it goes idle.

    Returns the agent's full text reply for callers who want it programmatically.
    """
    print(f"\n[user]  {user_text}")
    reply_parts: list[str] = []

    with client.beta.sessions.events.stream(session_id) as stream:
        client.beta.sessions.events.send(
            session_id,
            events=[
                {
                    "type": "user.message",
                    "content": [{"type": "text", "text": user_text}],
                }
            ],
        )

        for event in stream:
            if event.type == "agent.message":
                for block in event.content:
                    if block.type == "text":
                        reply_parts.append(block.text)
                        print(f"[agent] {block.text}")
            elif event.type == "agent.tool_use":
                # Surface reads and writes to the memory mount so you can see
                # the agent checking and updating its memory.
                inp = event.input or {}
                target = inp.get("file_path") or inp.get("command", "")
                if "/mnt/memory/" in str(target):
                    print(f"  [memory] {event.name}: {target}")
            elif event.type == "session.status_idle":
                # Break on any idle reason so an unexpected stop_reason
                # (such as requires_action) cannot hang the loop.
                break
            elif event.type == "session.status_terminated":
                break

    wait_for_idle_status(client, session_id)
    return "".join(reply_parts)
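
The source of wait_for_idle_status is not shown in this guide. If you do not have the utilities module, a polling loop with a timeout could plausibly stand in for it. This is a minimal sketch, not the real helper: wait_until_idle is a hypothetical name, and the status strings are assumed from the session.status_idle and session.status_terminated event names. You supply get_status, a function that fetches the session's current status.

```python
import time
from collections.abc import Callable


def wait_until_idle(
    get_status: Callable[[], str],
    timeout_s: float = 60.0,
    interval_s: float = 1.0,
) -> str:
    """Hypothetical stand-in: poll until the session is idle or terminated."""
    deadline = time.monotonic() + timeout_s
    while True:
        status = get_status()
        # Assumption: status strings mirror the session event names.
        if status in ("idle", "terminated"):
            return status
        # Give up rather than block forever on a session that never settles.
        if time.monotonic() >= deadline:
            raise TimeoutError(f"session still {status!r} after {timeout_s}s")
        time.sleep(interval_s)


# Canned statuses stand in for real API calls ("running" is a placeholder value).
statuses = iter(["running", "running", "idle"])
result = wait_until_idle(lambda: next(statuses), interval_s=0.0)
print(result)  # idle
```

Returning on "terminated" as well keeps the wait from running out its timeout when a session ends instead of going idle.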

Step 1: Create a memory store

A memory store is a named container for text files, scoped to your workspace. In a production deployment you would typically create one store per end user and keep a mapping from your user IDs to store IDs in your own database.

The description you set here is rendered into the agent's system prompt whenever the store is attached, so use it to tell Claude what the store is for.

store = client.beta.memory_stores.create(
    name="Shopper Preferences",
    description=(
        "Personal shopping preferences for a single customer: "
        "sizes, style, budget, favorite brands, and materials to avoid."
    ),
)
print(store.id)  # memstore_01...

memstore_01NKkumXZXY8mEhoRA3xhBvN
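
One way to keep the user-to-store mapping is a small lookup table that creates a store only on a customer's first visit. This is a minimal sketch using SQLite; the table schema, the helper name, and the IDs are all hypothetical. In a real application, create_store would call client.beta.memory_stores.create as above and return the new store's id.

```python
import sqlite3
from collections.abc import Callable


def get_or_create_store_id(
    db: sqlite3.Connection, user_id: str, create_store: Callable[[], str]
) -> str:
    """Hypothetical helper: return the user's store ID, creating it on first use."""
    # Assumed schema: one row per user.
    db.execute(
        "CREATE TABLE IF NOT EXISTS user_stores "
        "(user_id TEXT PRIMARY KEY, store_id TEXT NOT NULL)"
    )
    row = db.execute(
        "SELECT store_id FROM user_stores WHERE user_id = ?", (user_id,)
    ).fetchone()
    if row is not None:
        return row[0]

    store_id = create_store()
    with db:  # commits on success, rolls back on error
        db.execute("INSERT INTO user_stores VALUES (?, ?)", (user_id, store_id))
    return store_id


# Fake IDs stand in for the API call.
db = sqlite3.connect(":memory:")
fake_ids = iter(["fake-store-a", "fake-store-b"])
first = get_or_create_store_id(db, "user-1", lambda: next(fake_ids))
again = get_or_create_store_id(db, "user-1", lambda: next(fake_ids))
print(first == again)  # True
```

If two first-visit requests for the same user race, both can create a store and the second insert fails on the primary key, so production code would need a lock or a step that deletes the orphaned store.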

Step 2: Define the shopping agent

Every managed agent session needs an agent (the model, system prompt, and tools) and an environment (the container the agent runs in). You can create these once and reuse them across many customers and sessions.

Give the agent the built-in agent_toolset, which includes the file tools it uses to read and write memory. The agent_toolset_20260401 type string is the toolset's API identifier, not a model alias, so you do not need to update it when newer models ship.

environment = client.beta.environments.create(
    name="shopping-demo",
    config={"type": "cloud", "networking": {"type": "limited"}},
)

agent = client.beta.agents.create(
    name="Personal Shopper",
    model=MODEL,
    system=(
        "You are a personal shopping assistant for a retail brand. "
        "Help the customer find products that match their taste and budget, "
        "and remember what you learn about them for future visits."
    ),
    tools=[
        {
            "type": "agent_toolset_20260401",
            "default_config": {
                "enabled": True,
                "permission_policy": {"type": "always_allow"},
            },
        }
    ],
)
print(agent.id)  # agent_01...

agent_011CaMbJoHMUyR5TjeFDtMG9
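
To reuse the agent and environment across customers, you only need to persist their identifiers. The sketch below saves them as JSON and rebuilds the keyword arguments that this guide passes to client.beta.sessions.create. The Deployment class and the sample values are hypothetical, and treating the agent version as an integer is an assumption.

```python
import json
from dataclasses import asdict, dataclass


@dataclass(frozen=True)
class Deployment:
    """Hypothetical record of the resources shared by every customer."""

    agent_id: str
    agent_version: int  # assumption: the version is an integer
    environment_id: str

    def session_kwargs(self, resources: list[dict]) -> dict:
        """Build session arguments; only the resources vary per customer."""
        return {
            "agent": {
                "type": "agent",
                "id": self.agent_id,
                "version": self.agent_version,
            },
            "environment_id": self.environment_id,
            "resources": resources,
        }


# Save once at deploy time (placeholder IDs), then load on each request.
saved = json.dumps(asdict(Deployment("fake-agent", 1, "fake-environment")))
deployment = Deployment(**json.loads(saved))
kwargs = deployment.session_kwargs(resources=[])
print(kwargs["agent"])
```

A request handler could then call client.beta.sessions.create(**deployment.session_kwargs(resources)) with that customer's resources.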

Step 3: First visit, where the agent learns preferences

Now start a session and attach the memory store through the resources array. The instructions field is per-attachment guidance that tells Claude how to use this particular store in this particular session.

Because this is the customer's first visit, the store is empty. Watch the [memory] lines in the output: the agent checks the store, finds nothing yet, and then writes a new file capturing what it learned.

memory_resource = {
    "type": "memory_store",
    "memory_store_id": store.id,
    "access": "read_write",
    "instructions": (
        "This customer's personal preferences: sizes, style, budget, and "
        "materials to avoid. Check it at the start of every conversation "
        "and update it whenever you learn something new."
    ),
}

session_one = client.beta.sessions.create(
    agent={"type": "agent", "id": agent.id, "version": agent.version},
    environment_id=environment.id,
    resources=[memory_resource],
)

# The response tells you where the store is mounted inside the agent's environment.
for resource in session_one.resources:
    if resource.type == "memory_store":
        print(f"Mounted at {resource.mount_path}")

Mounted at /mnt/memory/shopper-preferences

run_turn(
    session_one.id,
    "Hi! I'm looking for a new jacket. A few things about me: I wear a size "
    "medium, I only buy vegan leather (no animal leather please), my budget "
    "is usually under $200, and I love earth tones. What would you suggest?",
)

[user]  Hi! I'm looking for a new jacket. A few things about me: I wear a size medium, I only buy vegan leather (no animal leather please), my budget is usually under $200, and I love earth tones. What would you suggest?
[agent] Let me check if I have any info about you on file, and save your preferences right away!
  [memory] bash: cat /mnt/memory/shopper-preferences 2>/dev/null || echo "No file found"
  [memory] write: /mnt/memory/shopper-preferences
  [memory] write: /mnt/memory/shopper-preferences/preferences.md
[agent] I've saved your preferences for future visits! Now, here are some great **vegan leather jacket picks in earth tones under $200** that I'd suggest:

---

### 🌿 Top Picks for You

#### 1. **Olive Moto Jacket** — ~$110–$150
A classic biker silhouette in a deep **olive green** faux leather. Look for styles with zip-detail sleeves and a fitted waist. Great for casual or edgy looks.
- *Why you'll love it:* Earthy tone, very on-trend, versatile for layering.

#### 2. **Camel/Tan Oversized Blazer-Jacket** — ~$80–$160
A structured vegan leather blazer in **camel or tan** gives a polished, sophisticated vibe. Works dressed up or down.
- *Why you'll love it:* Classic earth tone, medium sizing runs well in this style, timeless investment.

#### 3. **Rust/Cognac Bomber Jacket** — ~$90–$170
A **rust or cognac-toned** vegan leather bomber is a bold earth-tone statement piece with a relaxed, comfortable fit.
- *Why you'll love it:* Rich warm color, bomber silhouettes are flattering in medium, cozy feel.

#### 4. **Terracotta Cropped Jacket** — ~$75–$140
A cropped vegan leather jacket in **terracotta** pairs beautifully with high-waisted jeans or wide-leg trousers.
- *Why you'll love it:* Trendy silhouette, stunning earthy hue, well within budget.

---

### 🛍️ Brands to Check Out
Here are some brands known for quality vegan leather within your budget:
- **ASOS** – Wide range of faux leather styles in various earth tones
- **Free People** – Boho-leaning earth tone options
- **H&M** – Affordable vegan leather jackets in seasonal colors
- **Lulus** – Great selection of trendy vegan styles under $100
- **Noize** – A dedicated vegan outerwear brand, often has earthy tones under $200

---

Do any of these styles appeal to you? I can help narrow it down further — for example, do you prefer a **fitted or relaxed fit**, or a particular style like moto, bomber, or blazer? 😊

Step 4: Inspect what the agent saved

Everything the agent writes to the mount is a regular memory document that your application can read, edit, or delete through the API. List the store's contents with view="full" to include file content in the response.

This is how you build a "What we know about you" page in your product, sync memories into your own database, or let a human reviewer correct something the agent got wrong.

page = client.beta.memory_stores.memories.list(
    store.id,
    view="full",
)

for memory in page.data:
    if memory.type == "memory":
        print(f"=== {memory.path} ===")
        print(memory.content)
        print()

=== /preferences.md ===
# Shopper Preferences

## Sizes
- Tops/Jackets: Medium

## Style
- Loves earth tones (browns, tans, olive, terracotta, camel, rust, etc.)
- Interested in jackets

## Budget
- Usually under $200

## Materials
- VEGAN LEATHER ONLY — absolutely no animal leather
- (No other material restrictions noted yet)

## Favorite Brands
- None noted yet

## Other Notes
- First visit; preferences collected 2026-04-23

You should see a file (typically something like /preferences.md) containing the size, budget, material, and color preferences the customer mentioned, organized by topic. Claude chose the filename and structure on its own.
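
To feed a "What we know about you" page or your own database, you could export the listing and group each file's bullets by heading. This is a minimal sketch with hypothetical helper names. It assumes the file uses "## " headings and "- " bullets like the one above, which is not guaranteed because Claude chooses the structure.

```python
from collections.abc import Iterable
from types import SimpleNamespace


def export_memories(items: Iterable) -> dict[str, str]:
    """Hypothetical helper: map each memory's path to its content."""
    return {m.path: m.content for m in items if m.type == "memory"}


def parse_sections(text: str) -> dict[str, list[str]]:
    """Hypothetical helper: group "- " bullets under their "## " heading."""
    sections: dict[str, list[str]] = {}
    current: list[str] | None = None
    for line in text.splitlines():
        if line.startswith("## "):
            current = sections.setdefault(line[3:].strip(), [])
        elif line.startswith("- ") and current is not None:
            current.append(line[2:].strip())
    return sections


# A stand-in for page.data, using a shortened copy of the file above.
sample = [
    SimpleNamespace(
        type="memory",
        path="/preferences.md",
        content="## Sizes\n- Tops/Jackets: Medium\n\n## Budget\n- Usually under $200\n",
    )
]
profile = parse_sections(export_memories(sample)["/preferences.md"])
print(profile)
# {'Sizes': ['Tops/Jackets: Medium'], 'Budget': ['Usually under $200']}
```

Fall back to showing the raw content when parsing finds no sections, and check the API reference for pagination, since page.data may not hold every memory in a large store.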

Step 5: Return visit, where the agent recalls on its own

This is the moment that matters. Create a brand-new session and attach the same memory store. The customer does not repeat any of their preferences, but the agent reads them from memory and tailors its recommendations accordingly.

session_two = client.beta.sessions.create(
    agent={"type": "agent", "id": agent.id, "version": agent.version},
    environment_id=environment.id,
    resources=[memory_resource],  # same store, new session
)

run_turn(
    session_two.id,
    "Hey, I'm back! I need a bag for work. Any recommendations?",
)

[user]  Hey, I'm back! I need a bag for work. Any recommendations?
[agent] Welcome back! Let me check your preferences before making any recommendations!
  [memory] read: /mnt/memory/shopper-preferences
  [memory] bash: ls /mnt/memory/shopper-preferences/
  [memory] read: /mnt/memory/shopper-preferences/preferences.md
[agent] Great news — I already have your preferences on file! Here's what I kept in mind for you:

- 🎨 **Style:** Earth tones (browns, tans, olive, camel, etc.)
- 💰 **Budget:** Under $200
- 🌱 **Materials:** Vegan leather only — no animal leather

With that in mind, here are some work bag recommendations that would suit you perfectly:

---

### 🛍️ Top Picks for a Work Bag

1. **Structured Tote in Camel Vegan Leather** — A polished, professional look in a warm earth tone. Fits a laptop + daily essentials. Great desk-to-commute bag.

2. **Olive Canvas & Vegan Leather Trim Laptop Bag** — A sleek crossbody/shoulder bag with a relaxed but put-together vibe. The canvas keeps it lightweight.

3. **Tan Vegan Leather Satchel** — A classic work satchel with a top handle and shoulder strap. Timeless silhouette, stays under budget.

4. **Terracotta Faux-Leather Tote** — A bold but grounded earth tone that adds personality to a work outfit without being over the top.

---

Do any of these styles appeal to you? I can also ask a few quick questions to narrow it down further:

- **Do you prefer a tote, backpack, crossbody, or briefcase-style?**
- **Do you need to carry a laptop, and if so, what size?**
- **Do you lean more structured/professional or relaxed/casual for work?**

In the output, notice that the agent reads /mnt/memory/shopper-preferences/ before answering, then recommends bags that are vegan leather, in earth tones, and under $200, even though this message mentioned none of those things. The preferences carried across from the first session.
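
If you collect the streamed events in a list, you can check for recall automatically instead of reading the log. This sketch uses a hypothetical helper and assumes the agent opens files with the read tool and a file_path input, as the output above suggests. It compares against the last agent message because the agent may send a greeting before it checks memory.

```python
from types import SimpleNamespace


def read_memory_before_reply(events: list, mount_path: str) -> bool:
    """Hypothetical check: was a file under the mount read before the final reply?"""
    replies = [i for i, e in enumerate(events) if e.type == "agent.message"]
    if not replies:
        return False
    for event in events[: replies[-1]]:
        # Assumption: file reads use the "read" tool with a "file_path" input.
        if event.type == "agent.tool_use" and event.name == "read":
            path = (event.input or {}).get("file_path", "")
            if path.startswith(mount_path + "/"):
                return True
    return False


# Stand-in events that follow the order of the return visit above.
mount = "/mnt/memory/shopper-preferences"
events = [
    SimpleNamespace(type="agent.message"),
    SimpleNamespace(
        type="agent.tool_use",
        name="read",
        input={"file_path": f"{mount}/preferences.md"},
    ),
    SimpleNamespace(type="agent.message"),
]
print(read_memory_before_reply(events, mount))  # True
```

The check misses reads made through bash commands such as cat, so treat a False result as a prompt to inspect the log.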

Going further: patterns for production

Seed a store from your existing data

If you already know things about a customer from their account profile or purchase history, you can write them into the store before the first session so the agent starts informed. In a real application you would run this seeding step before any sessions are created; it appears here, after the demo, only so the main learn-then-recall flow above stays focused.

Note: Run this cell before the cleanup cell at the end of the notebook, because that cell deletes the store.

# Optional: run before the cleanup cell.
seeded = client.beta.memory_stores.memories.create(
    store.id,
    path="/purchase-history.md",
    content=(
        "## Recent purchases\n"
        "- Canvas tote, olive, $89 (Jan 2026)\n"
        "- Wool beanie, rust, $34 (Dec 2025)\n"
    ),
)
print(f"Seeded {seeded.path}")

Seeded /purchase-history.md
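
In practice you would generate that content from your own records instead of hard-coding it. This is a minimal sketch that reproduces the seeded text above; the Purchase fields, the helper name, and the day-of-month values are hypothetical, and month names assume an English locale.

```python
from dataclasses import dataclass
from datetime import date


@dataclass(frozen=True)
class Purchase:
    """Hypothetical order record from your own database."""

    item: str
    color: str
    price_usd: int
    purchased_on: date


def render_purchase_history(purchases: list[Purchase]) -> str:
    """Hypothetical helper: format purchases as a bulleted file, newest first."""
    lines = ["## Recent purchases"]
    for p in sorted(purchases, key=lambda p: p.purchased_on, reverse=True):
        # %b gives the abbreviated month name (assumes an English locale).
        lines.append(f"- {p.item}, {p.color}, ${p.price_usd} ({p.purchased_on:%b %Y})")
    return "\n".join(lines) + "\n"


# The day of the month is a placeholder; only the month and year are rendered.
content = render_purchase_history(
    [
        Purchase("Wool beanie", "rust", 34, date(2025, 12, 1)),
        Purchase("Canvas tote", "olive", 89, date(2026, 1, 1)),
    ]
)
print(content)
```

Pass the result as the content argument of client.beta.memory_stores.memories.create.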

Combine per-customer and shared stores

A session can attach up to eight memory stores, each with its own access level. A common pattern is one read-write store per customer plus a read-only store of brand-wide knowledge that every session shares.

catalog = client.beta.memory_stores.create(
    name="Product Catalog Notes",
    description="Current promotions, sizing guidance, and stock notes.",
)

session = client.beta.sessions.create(
    agent={"type": "agent", "id": agent.id, "version": agent.version},
    environment_id=environment.id,
    resources=[
        {
            "type": "memory_store",
            "memory_store_id": store.id,
            "access": "read_write",
            "instructions": "This customer's personal preferences.",
        },
        {
            "type": "memory_store",
            "memory_store_id": catalog.id,
            "access": "read_only",
            "instructions": "Brand-wide product guidance. Consult before recommending items.",
        },
    ],
)

# Remember to clean up this session and the catalog store when you are done:
# client.beta.sessions.archive(session.id)
# client.beta.memory_stores.delete(catalog.id)
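
As you add shared stores, it may help to build the resources list in one place so that shared stores are always read-only and the eight-store limit is checked before the request is sent. This is a sketch with a hypothetical helper and placeholder IDs; the dictionary keys and access values come from the example above.

```python
MAX_STORES_PER_SESSION = 8


def build_resources(customer_store_id: str, shared: dict[str, str]) -> list[dict]:
    """Hypothetical helper: one read-write customer store plus read-only shared stores.

    shared maps each shared store's ID to its per-attachment instructions.
    """
    if 1 + len(shared) > MAX_STORES_PER_SESSION:
        raise ValueError(f"a session can attach at most {MAX_STORES_PER_SESSION} stores")

    entries = [
        (customer_store_id, "read_write", "This customer's personal preferences.")
    ]
    # Shared stores are read-only so one session cannot alter what others see.
    entries += [(store_id, "read_only", text) for store_id, text in shared.items()]

    return [
        {
            "type": "memory_store",
            "memory_store_id": store_id,
            "access": access,
            "instructions": instructions,
        }
        for store_id, access, instructions in entries
    ]


resources = build_resources("fake-customer", {"fake-catalog": "Brand-wide guidance."})
print([r["access"] for r in resources])  # ['read_write', 'read_only']
```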

Audit and correct

Every write to a memory store is recorded as an immutable version with the session that made it. Use client.beta.memory_stores.memory_versions.list(...) to review history, and client.beta.memory_stores.memories.update(...) to correct a file that the agent got wrong. See the Memory API reference for the full surface.
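
Before sending a correction, you might show the reviewer a diff of the proposed change. This sketch covers only that local step, using a hypothetical helper and a made-up correction from Medium to Large; it does not assume the arguments of memories.update(...), which you should take from the API reference.

```python
import difflib


def preview_correction(path: str, current: str, old: str, new: str) -> tuple[str, str]:
    """Hypothetical helper: return the corrected content and a unified diff."""
    # Refuse missing or ambiguous matches so the wrong line is never edited.
    if current.count(old) != 1:
        raise ValueError(f"expected exactly one match for {old!r} in {path}")
    corrected = current.replace(old, new)
    diff = difflib.unified_diff(
        current.splitlines(),
        corrected.splitlines(),
        fromfile=path,
        tofile=path,
        lineterm="",
    )
    return corrected, "\n".join(diff)


# Made-up correction: a reviewer learns the jacket size should be Large.
original = "## Sizes\n- Tops/Jackets: Medium\n"
corrected, diff = preview_correction("/preferences.md", original, "Medium", "Large")
print(diff)
```

Once the reviewer approves the diff, the corrected string is the content to write back.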

Clean up

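Archive or delete the resources you created while following this guide. If you ran the shared-store example, also archive its session and delete the catalog store, since this cell does not cover them.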

wait_for_idle_status(client, session_one.id)
wait_for_idle_status(client, session_two.id)
client.beta.sessions.archive(session_one.id)
client.beta.sessions.archive(session_two.id)
client.beta.memory_stores.delete(store.id)
client.beta.agents.archive(agent.id)
client.beta.environments.archive(environment.id)
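
In a script or test, an exception partway through would skip this cleanup. One option is to register each cleanup call right after creating its resource with contextlib.ExitStack, which runs callbacks in reverse order even on failure. This sketch logs strings in place of the real API calls, and run_demo is a hypothetical name. It assumes you create the environment, agent, store, and session in that order, so teardown follows the same order as the cell above.

```python
from contextlib import ExitStack


def run_demo(log: list[str]) -> None:
    """Hypothetical demo whose cleanup steps run even when the body fails."""
    with ExitStack() as cleanup:
        # Register each step right after creating its resource. With the real
        # client: cleanup.callback(client.beta.agents.archive, agent.id)
        cleanup.callback(log.append, "archive environment")
        cleanup.callback(log.append, "archive agent")
        cleanup.callback(log.append, "delete store")
        cleanup.callback(log.append, "archive session")
        raise RuntimeError("simulated failure mid-conversation")


log: list[str] = []
try:
    run_demo(log)
except RuntimeError:
    pass  # the callbacks have already run, last registered first
print(log)
# ['archive session', 'delete store', 'archive agent', 'archive environment']
```

Delete the store only in demos and tests; in production it has to outlive the session for memory to carry over.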

Summary

You built a shopping agent that remembers its customers across visits by:

  1. Creating a memory store for the customer
  2. Attaching it to each session through resources
  3. Letting Claude read and write files under /mnt/memory/ as it learned new preferences
  4. Inspecting those files from your own application through the Memory API

From here you can map your own user IDs to memory store IDs, seed stores from your existing customer data, and layer shared read-only stores on top for brand-wide knowledge.
