Claude Cookbook

Skills: pick up a repo's .claude/skills automatically

Mount a GitHub repository so its root .claude/skills directory is discovered at session start and injected into the agent, watch the read-then-follow protocol when a request matches a skill description, and learn the layout and lifecycle rules.

CJ Avilla
@cj-ant
Published on July 23, 2026

A team that already writes skills for Claude Code keeps them in the repository, under .claude/skills/<skill-name>/SKILL.md, versioned next to the code they describe. Uploading each of those to the Skills API and pinning versions on every agent duplicates that work, and the uploaded copies drift from the source the moment someone edits the repo.

When a session mounts a GitHub repository, the harness scans the repository's root .claude/skills/ directory at session start and injects every skill it finds into the agent's system prompt: the skill's name, its description, and its path inside the sandbox. The model reads a skill's SKILL.md with the built-in read tool the moment a request matches the skill's description, then follows it, including any scripts or reference files the skill ships. No upload, no skills field on the agent, no version bookkeeping. The skill you get is the one on the branch you checked out.
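
To make the injected data concrete, here is a minimal sketch of the three fields each skill contributes. SkillEntry is a hypothetical name, and the harness's actual prompt wording is not shown here.

```python
from dataclasses import dataclass


# Hypothetical record holding the three fields announced per skill.
@dataclass(frozen=True)
class SkillEntry:
    name: str
    description: str
    path: str


entries = [
    SkillEntry(
        name="cookbook-audit",
        description="Audit an Anthropic Cookbook notebook based on a rubric. "
        "Use whenever a notebook review or audit is requested.",
        path="/workspace/claude-cookbooks/.claude/skills/cookbook-audit/SKILL.md",
    )
]
print(entries)
```

The body of SKILL.md is absent from the entry. The model gets the path and opens the file only when a request matches the description.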

This notebook walks through:

  • the on-disk layout the scanner expects
  • mounting a repository so its skills are discovered
  • confirming discovery and watching the read-then-follow protocol
  • where the boundaries are: layout rules, the skill cap, and mid-session changes

1. Set up the client

You'll need GITHUB_TOKEN in your environment. A fine-grained personal access token with public-repo read access is enough, because the repository this notebook mounts is public. Repository skills are discovered only on Anthropic-hosted environments (anthropic_cloud). Self-hosted sandboxes don't clone GitHub repositories, so the feature is out of scope there.

%%capture
%pip install -qU "anthropic>=2.0.0" python-dotenv

import os

import anthropic
from dotenv import load_dotenv

load_dotenv()

BETAS = ["managed-agents-2026-04-01"]
MODEL = os.environ.get("COOKBOOK_MODEL", "claude-sonnet-5-5")
GH_TOKEN = os.environ.get("GITHUB_TOKEN")
if not GH_TOKEN:
    raise SystemExit(
        "Set GITHUB_TOKEN in your environment (a fine-grained PAT with public-repo read)."
    )

client = anthropic.Anthropic()

2. The layout the scanner looks for

At session start, skills are discovered from one place: .claude/skills/ at the repository root, one directory per skill, each with a SKILL.md at its top level. This is the same convention Claude Code uses.

your-repo/
└── .claude/
    └── skills/
        ├── cookbook-audit/
        │   ├── SKILL.md              <- name + description frontmatter, then instructions
        │   ├── style_guide.md        <- reference file the instructions point at
        │   └── validate_notebook.py  <- script the instructions run
        └── another-skill/
            └── SKILL.md

SKILL.md opens with YAML frontmatter carrying name and description. The description is what the model matches against when deciding whether to open the file, so it should read like a trigger: what the skill does and when to reach for it.

---
name: cookbook-audit
description: Audit an Anthropic Cookbook notebook based on a rubric. Use whenever a notebook review or audit is requested.
---
# Cookbook Audit
...

The public anthropics/claude-cookbooks repository ships exactly this skill, with a scoring rubric in style_guide.md and a validate_notebook.py script. Mounting that repository gets you a skill with instructions, a reference file, and a runnable script in one go.
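
To add a skill to your own repository, you only need the directory and the file. A minimal sketch, where scaffold_skill and the run-tests skill are hypothetical and a temporary directory stands in for a checkout:

```python
import json
import tempfile
from pathlib import Path


def scaffold_skill(repo_root, name, description, body):
    """Hypothetical helper: write .claude/skills/<name>/SKILL.md under repo_root."""
    skill_dir = Path(repo_root) / ".claude" / "skills" / name
    skill_dir.mkdir(parents=True, exist_ok=True)
    # A JSON string doubles as a YAML double-quoted scalar, so ": " in the
    # description cannot be misread as a nested key.
    quoted = json.dumps(description, ensure_ascii=False)
    skill_md = skill_dir / "SKILL.md"
    skill_md.write_text(
        f"---\nname: {name}\ndescription: {quoted}\n---\n{body}\n", encoding="utf-8"
    )
    return skill_md


repo = Path(tempfile.mkdtemp())  # stand-in for a local checkout
skill_md = scaffold_skill(
    repo,
    "run-tests",  # hypothetical skill
    "Run the test suite. Use whenever a change needs verifying.",
    "# Run tests\nRun the project's test command and report failures.",
)
print(skill_md.relative_to(repo).as_posix())  # .claude/skills/run-tests/SKILL.md
```

The sample description follows the trigger pattern: one sentence for what the skill does, one for when to use it.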

3. Create an agent with no skills attached

Nothing about the agent references skills. It gets the standard toolset and a general-purpose prompt. The skills arrive with the repository, not with the agent definition.

env = client.beta.environments.create(
    name="repo-skills-demo",
    config={"type": "anthropic_cloud", "networking": {"type": "unrestricted"}},
    betas=BETAS,
)

reviewer = client.beta.agents.create(
    name="cookbook_reviewer",
    description="Reviews notebooks in a mounted cookbook repository.",
    # Tells Anthropic which cookbook this agent came from. Safe to remove.
    metadata={"anthropic_cookbook": "claude-cookbooks/cma-use-skills-from-a-repo"},
    model={"id": MODEL},
    system="You review notebooks in the repository mounted under /workspace. "
    "When the repository provides a process for a task, follow it.",
    tools=[{"type": "agent_toolset_20260401"}],
    betas=BETAS,
)
print(f"{reviewer.name}: {reviewer.id} v{reviewer.version}")

4. Mount the repository

The github_repository resource clones the repo into the container at session start. url is the plain https://github.com/{owner}/{repo} form (no .git suffix, no SSH form). checkout pins a branch or a commit, and mount_path overrides the default /workspace/<repo-name>. Skill discovery follows the checked-out ref, so checking out a different branch yields that branch's skills.

session = client.beta.sessions.create(
    agent=reviewer.id,
    environment_id=env.id,
    title="Cookbook audit",
    resources=[
        {
            "type": "github_repository",
            "url": "https://github.com/anthropics/claude-cookbooks",
            "authorization_token": GH_TOKEN,
            "checkout": {"type": "branch", "name": "main"},
            # mount_path defaults to /workspace/claude-cookbooks
        }
    ],
    betas=BETAS,
)
print(session.id, session.status)
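
If you mount repositories from user input, it can help to check the URL form before creating the session. A minimal sketch using only the resource fields shown above; github_resource and skills_dir are hypothetical helpers, and the regex is an assumption about what counts as the plain form.

```python
import re

# Assumption: plain form means exactly two path segments after the host.
PLAIN_GITHUB_URL = re.compile(r"https://github\.com/[^/\s]+/[^/\s]+")


def github_resource(url, token, branch, mount_path=None):
    """Hypothetical helper: build a github_repository resource entry."""
    if not PLAIN_GITHUB_URL.fullmatch(url) or url.endswith(".git"):
        raise ValueError(f"expected https://github.com/<owner>/<repo>, got {url!r}")
    resource = {
        "type": "github_repository",
        "url": url,
        "authorization_token": token,
        "checkout": {"type": "branch", "name": branch},
    }
    if mount_path is not None:
        resource["mount_path"] = mount_path
    return resource


def skills_dir(resource):
    """Hypothetical helper: sandbox directory scanned at session start."""
    repo_name = resource["url"].rsplit("/", 1)[1]
    mount = resource.get("mount_path", f"/workspace/{repo_name}")
    return f"{mount}/.claude/skills"


resource = github_resource(
    "https://github.com/anthropics/claude-cookbooks", "placeholder-token", "main"
)
print(skills_dir(resource))  # /workspace/claude-cookbooks/.claude/skills
```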

5. Ask the agent what skills it has

Discovery already happened when the session started, so this question needs no file exploration to answer. The agent names cookbook-audit and the path of its SKILL.md straight from its system prompt.

from utilities import stream_until_end_turn

client.beta.sessions.events.send(
    session.id,
    events=[
        {
            "type": "user.message",
            "content": [{"type": "text", "text": "What skills are available to you in this repo?"}],
        }
    ],
    betas=BETAS,
)
stream_until_end_turn(client, session.id)

6. Trigger the skill without naming it

The point of the description is that the model routes on intent. This request never says "skill" or "cookbook-audit". It asks for the outcome the skill produces.

Watch the tool events. The first read in the turn opens the skill's SKILL.md. The agent then follows what the skill tells it to do: read style_guide.md, run validate_notebook.py, and score against the rubric, rather than inventing an audit process of its own.

client.beta.sessions.events.send(
    session.id,
    events=[
        {
            "type": "user.message",
            "content": [
                {
                    "type": "text",
                    "text": "Do a notebook audit of "
                    "managed_agents/CMA_iterate_fix_failing_tests.ipynb "
                    "against the cookbook style guide, and give me the score.",
                }
            ],
        }
    ],
    betas=BETAS,
)

with client.beta.sessions.events.stream(session.id, betas=BETAS) as stream:
    for ev in stream:
        if ev.type == "agent.tool_use":
            target = ev.input.get("file_path") or ev.input.get("command") or ""
            print(f"[{ev.name}] {str(target)[:100]}")
        elif ev.type == "agent.message":
            print("".join(b.text for b in ev.content if b.type == "text"), end="")
        elif ev.type == "session.status_idle":
            print(f"\n[idle] stop_reason={ev.stop_reason.type}")
            break

Pull out the read calls to see the protocol on its own: the skill's SKILL.md first, then the reference and script the skill ships, then whatever repository files the work touches.

reads = [
    ev.input.get("file_path")
    for ev in client.beta.sessions.events.list(session.id, limit=1000, betas=BETAS)
    if ev.type == "agent.tool_use" and ev.name == "read"
]
for path in reads:
    print(path)
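
To check the read-then-follow order programmatically instead of by eye, filter the list down to the skill's own files. A minimal sketch; opened_skill_first is a hypothetical helper and sample_reads is made-up input, not output from a real session.

```python
def opened_skill_first(read_paths, skill_name):
    """Hypothetical check: was SKILL.md the first of this skill's files to be read?"""
    marker = f".claude/skills/{skill_name}/"
    # Drop None entries (events without a file_path) and unrelated files.
    skill_reads = [p for p in read_paths if p and marker in p]
    return bool(skill_reads) and skill_reads[0].endswith("/SKILL.md")


# Illustrative data only, shaped like the reads list.
root = "/workspace/claude-cookbooks"
sample_reads = [
    f"{root}/.claude/skills/cookbook-audit/SKILL.md",
    f"{root}/.claude/skills/cookbook-audit/style_guide.md",
    f"{root}/managed_agents/CMA_iterate_fix_failing_tests.ipynb",
]
print(opened_skill_first(sample_reads, "cookbook-audit"))  # True
```

Pass the real reads list in place of sample_reads. A False result means the skill's files were never read, or a reference file was opened before the instructions.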

7. The rules the scanner enforces

Layout is strict. Only .claude/skills/<name>/SKILL.md at the repository root is announced at session start. A bare .claude/skills/SKILL.md with no subdirectory, a doubly nested .claude/skills/a/b/SKILL.md, and a skills/<name>/SKILL.md missing the .claude parent are all ignored.
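
The layout rule reduces to a one-level glob, which makes a handy local check before you push. A minimal sketch that mimics the rule, not the harness's own scanner; split_by_layout and the fixture names are hypothetical.

```python
import tempfile
from pathlib import Path


def split_by_layout(repo_root):
    """Hypothetical check: return (announced, not announced) SKILL.md paths."""
    # "*/" matches exactly one directory level below .claude/skills.
    announced = set((repo_root / ".claude" / "skills").glob("*/SKILL.md"))
    others = set(repo_root.rglob("SKILL.md")) - announced

    def relative(paths):
        return sorted(p.relative_to(repo_root).as_posix() for p in paths)

    return relative(announced), relative(others)


repo = Path(tempfile.mkdtemp())
for rel in [
    ".claude/skills/good/SKILL.md",  # correct layout
    ".claude/skills/SKILL.md",  # no subdirectory
    ".claude/skills/a/b/SKILL.md",  # doubly nested
    "skills/orphan/SKILL.md",  # missing the .claude parent
]:
    target = repo / rel
    target.parent.mkdir(parents=True, exist_ok=True)
    target.write_text("# skill\n", encoding="utf-8")

announced, skipped = split_by_layout(repo)
print(announced)  # ['.claude/skills/good/SKILL.md']
```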

Frontmatter is lenient. A SKILL.md with no frontmatter is still announced, with the directory name as its name and an empty description. A long description is flattened to one line and truncated past 2,000 characters. CRLF line endings parse fine.
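
These fallbacks can be sketched as a small parser. It is an approximation, not the harness's code: preview_announcement is hypothetical, and it swaps a simple line-based reader in for a full YAML parser.

```python
MAX_DESCRIPTION = 2000


def preview_announcement(dir_name, text):
    """Hypothetical preview of the (name, description) pair for a SKILL.md."""
    lines = text.splitlines()  # handles both LF and CRLF
    if not lines or lines[0].strip() != "---":
        # No frontmatter: the directory name and an empty description.
        return dir_name, ""
    fields, key = {}, None
    for line in lines[1:]:
        if line.strip() == "---":
            break
        if key and line[:1].isspace():
            # An indented line continues the previous value.
            fields[key] += " " + line.strip()
        elif ":" in line:
            raw_key, value = line.split(":", 1)
            key = raw_key.strip()
            fields[key] = value.strip()
    name = fields["name"]
    # Collapse whitespace to a single line, then truncate.
    description = " ".join(fields["description"].split())[:MAX_DESCRIPTION]
    return name, description


print(preview_announcement("lint", "# Lint\n"))  # ('lint', '')
```

An empty description leaves the model nothing to match a request against, so frontmatter is optional for discovery but still worth writing.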

There is a cap. The first 64 skill directories are announced. Directories past that are dropped without an error, so a repository with a large skill library should keep the count low and make sure the skills its sessions rely on fall within the first 64.
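
Because the overflow is silent, a count in CI can catch it. A minimal sketch; skills_over_cap is hypothetical, and it counts skill directories in the .claude/skills/<name>/SKILL.md layout. It reports how many skills overflow rather than which ones, so it does not depend on scan order.

```python
import tempfile
from pathlib import Path

SKILL_CAP = 64


def skills_over_cap(repo_root):
    """Hypothetical CI check: number of root-level skills beyond the cap."""
    # One directory per skill, each with a SKILL.md at its top level.
    count = sum(1 for _ in (repo_root / ".claude" / "skills").glob("*/SKILL.md"))
    return max(0, count - SKILL_CAP)


repo = Path(tempfile.mkdtemp())
for i in range(70):  # build a fixture with 70 placeholder skills
    skill_dir = repo / ".claude" / "skills" / f"skill-{i:02d}"
    skill_dir.mkdir(parents=True)
    (skill_dir / "SKILL.md").write_text("# skill\n", encoding="utf-8")

print(skills_over_cap(repo))  # 6
```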

The scan runs once. Discovery happens at session start and is persisted for that session. Pushing a new skill to the repository mid-session does nothing for the running session. The next session created against that repository sees it.
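
One way to tell whether a long-running session is behind the repository is to record the skill names when you create it and compare later. A minimal sketch, assuming you keep a local checkout of the same ref; skill_names, add_skill, and the two skill names are hypothetical.

```python
import tempfile
from pathlib import Path


def skill_names(repo_root):
    """Hypothetical helper: root-level skill directory names in a checkout."""
    skills = repo_root / ".claude" / "skills"
    return frozenset(p.parent.name for p in skills.glob("*/SKILL.md"))


def add_skill(repo_root, name):
    """Hypothetical fixture helper: stands in for pushing a new skill."""
    skill_dir = repo_root / ".claude" / "skills" / name
    skill_dir.mkdir(parents=True)
    (skill_dir / "SKILL.md").write_text("# skill\n", encoding="utf-8")


repo = Path(tempfile.mkdtemp())
add_skill(repo, "review")
at_session_start = skill_names(repo)  # snapshot taken when the session is created

add_skill(repo, "deploy")  # lands mid-session
unseen = skill_names(repo) - at_session_start
print(sorted(unseen))  # ['deploy']
```

A non-empty result means only a new session will announce those skills.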

Nested skills are found lazily. A repository with packages/foo/.claude/skills/lint/SKILL.md and no root-level skills announces nothing at start. Once the agent reads a file under packages/foo/ with the built-in read tool, the harness notices the nested .claude/skills/ directory and surfaces lint for the rest of the session. Reading the same file through bash (cat) does not trigger it. Only the read tool does.
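
The lazy rule can be modeled as a check on the tool that was used and the file that was read. This is a sketch of the observable behavior, not the harness's implementation: nested_skills_surfaced is hypothetical.

```python
import tempfile
from pathlib import Path


def nested_skills_surfaced(tool, relative_file, package_dir, repo_root):
    """Hypothetical model: nested skills one tool call would surface."""
    if tool != "read":  # bash (cat) and other tools do not trigger discovery
        return []
    if Path(package_dir) not in Path(relative_file).parents:  # file is not under package_dir
        return []
    skills = repo_root / package_dir / ".claude" / "skills"
    return sorted(p.parent.name for p in skills.glob("*/SKILL.md"))


repo = Path(tempfile.mkdtemp())
lint = repo / "packages" / "foo" / ".claude" / "skills" / "lint"
lint.mkdir(parents=True)
(lint / "SKILL.md").write_text("# lint\n", encoding="utf-8")

# packages/foo/main.py is a hypothetical file path.
print(nested_skills_surfaced("read", "packages/foo/main.py", "packages/foo", repo))  # ['lint']
print(nested_skills_surfaced("bash", "packages/foo/main.py", "packages/foo", repo))  # []
```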

8. Repository skills next to the Skills API

Both mechanisms coexist on one session, and both kinds of skill show up in the agent's list.

Use repository skills when the skill belongs with the code: build and test conventions, review checklists, deploy runbooks, anything you'd want a pull request to change together with the source. Whoever clones the repo, human or agent, gets the same instructions.

Use the Skills API (skills=[{"type": "custom", "skill_id": ...}] on the agent) when the skill is an organization-wide asset that spans repositories, needs its own versioning independent of any codebase, or has to be available in sessions that mount no repository at all.
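
On the agent definition, the difference between the two is a single field. A minimal sketch using only fields that appear in this notebook; agent_params is a hypothetical helper and the skill ID is a placeholder for one of your own uploaded skills.

```python
def agent_params(name, model_id, org_skill_ids=()):
    """Hypothetical helper: keyword arguments for client.beta.agents.create."""
    params = {
        "name": name,
        "model": {"id": model_id},
        "tools": [{"type": "agent_toolset_20260401"}],
    }
    # Only Skills API skills are listed here. Repository skills need no entry.
    if org_skill_ids:
        params["skills"] = [
            {"type": "custom", "skill_id": skill_id} for skill_id in org_skill_ids
        ]
    return params


repo_only = agent_params("cookbook_reviewer", "claude-sonnet-5-5")
# "YOUR_SKILL_ID" is a placeholder, not a real identifier.
with_org = agent_params("cookbook_reviewer", "claude-sonnet-5-5", ["YOUR_SKILL_ID"])
print("skills" in repo_only, "skills" in with_org)  # False True
```

Either dictionary can be passed as client.beta.agents.create(**params, betas=BETAS). Mounting a repository on the session adds its skills in both cases.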

A name collision between the two is allowed: a repository verify skill and an org verify skill both appear, at different paths, and the model picks based on the request. If two mounted repositories both ship a same-named skill, both are announced with their distinct mount paths.
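
Since names are not unique, any tooling you build around skills should treat the path as the identity. A minimal sketch for the two-repository case; find_collisions and the service-a and service-b mount paths are hypothetical.

```python
from collections import defaultdict
from pathlib import PurePosixPath


def find_collisions(skill_md_paths):
    """Hypothetical helper: map each shared skill name to all of its paths."""
    by_name = defaultdict(list)
    for path in skill_md_paths:
        # Assumption: the directory name matches the skill's announced name.
        by_name[PurePosixPath(path).parent.name].append(path)
    return {name: paths for name, paths in by_name.items() if len(paths) > 1}


# Hypothetical mounts: two repositories that both ship a verify skill.
paths = [
    "/workspace/service-a/.claude/skills/verify/SKILL.md",
    "/workspace/service-b/.claude/skills/verify/SKILL.md",
    "/workspace/service-b/.claude/skills/deploy/SKILL.md",
]
collisions = find_collisions(paths)
print(list(collisions))  # ['verify']
```

When names do collide, distinct descriptions give the model something to choose on.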

9. Clean up

from utilities import wait_for_idle_status

wait_for_idle_status(client, session.id)
client.beta.sessions.archive(session.id, betas=BETAS)
client.beta.environments.archive(env.id, betas=BETAS)
print("archived")