Claude Cookbook

Multiagent: watch a curriculum team work in real time

Stream a coordinator and its subagents live with per-thread event deltas, seed the session with initial_events, set model effort per agent, and update agents without the version round trip.

CJ Avilla
@cj-ant
Published on July 15, 2026

A coordinator that delegates to subagents has an observability gap. The session-level stream previews the primary thread's text as the model generates it, but a subagent's output only becomes visible after its whole turn is buffered. If the researcher runs for two minutes, you watch nothing for two minutes.

This notebook closes that gap, using four Managed Agents API features together:

  • Per-thread delta streaming. Each session thread's stream accepts the same event_deltas parameter as the session-level stream, so a subagent's text previews live on its own stream.
  • Initial events on session create. sessions.create accepts initial_events, so a session starts working in the same call that creates it.
  • Effort on the agent's model. model.effort sets how hard Claude works on each inference call, per agent. In a team, that's a per-role cost lever.
  • Optional version on agent update. agents.update treats the current version as an optional concurrency key rather than a required one.

The team you'll build plans a one-week 7th-grade science unit: a coordinator delegates to a standards researcher (web search, high effort) and a lesson writer (no web access), then assembles the unit plan. If the multiagent coordinator pattern is new to you, start with CMA_coordinate_specialist_team.ipynb. This notebook builds on those shapes.

1. Set up the client

These features ride the standard managed-agents-2026-04-01 beta header. The SDK calls in this notebook (initial_events on sessions.create, event_deltas on thread streams, model.effort) need at least anthropic 0.118.0; the install cell asks for anthropic>=2.0.0, which satisfies that floor.

%%capture
%pip install -qU "anthropic>=2.0.0" python-dotenv

import os

import anthropic
from dotenv import load_dotenv

load_dotenv()

BETAS = ["managed-agents-2026-04-01"]
MODEL = os.environ.get("COOKBOOK_MODEL", "claude-sonnet-5-5")
client = anthropic.Anthropic()

2. Create the two specialists

The researcher gets web search and a high effort level, because standards alignment is judgment-heavy work: it has to weigh which performance expectations actually fit the unit rather than list everything it finds. effort goes inside the model object and accepts low, medium, high, xhigh, or max (as a bare string or {"type": "high"}). Not every model accepts every level, and an invalid combination is rejected at create time.

Effort is also the team's main cost lever: higher levels let Claude spend more tokens per inference call, and lower levels cap that spend. Because it's set per agent, you buy depth only for the roles that need it. In a larger team, a formatting or triage role could drop to low without touching the researcher's budget.

Set effort on the agent, not per session: an effort level inside a per-session model override isn't applied.
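
One way to keep per-role effort in a single place is a small table plus a builder for the model object. This is a minimal sketch: model_config, ROLE_EFFORT, and the formatter role are hypothetical names, not part of the SDK. It only catches typos locally. Whether a given model accepts a given level is still decided by the server at create time.

```python
EFFORT_LEVELS = ("low", "medium", "high", "xhigh", "max")


def model_config(model_id, effort=None):
    """Hypothetical helper: build the model object passed to agents.create."""
    config = {"id": model_id}
    if effort is None:
        return config  # omit the field so the model's default effort applies
    # Accept both spellings: "high" and {"type": "high"}.
    level = effort["type"] if isinstance(effort, dict) else effort
    if level not in EFFORT_LEVELS:
        raise ValueError(f"unknown effort level: {level!r}")
    config["effort"] = level
    return config


# "formatter" is a hypothetical extra role, included to show a low-effort agent.
ROLE_EFFORT = {
    "standards_researcher": "high",
    "lesson_writer": None,
    "formatter": {"type": "low"},
}
models = {
    role: model_config("claude-sonnet-5-5", effort)
    for role, effort in ROLE_EFFORT.items()
}
```

Each value in models can be passed as the model argument when you create that role's agent.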

The web tools' configuration also accepts allowed- and blocked-domain lists, so a production deployment can fence this researcher to the standards sites it should trust. See Configuring the toolset for the config shape.

RESEARCHER_SYSTEM = """You research US middle school science standards.
Given a unit topic and grade level, use web search to find:
- The two or three NGSS performance expectations the unit should target
- What students are expected to already know, and where the topic leads next
- Two or three documented student misconceptions for the topic
Return via send_to_parent:
{"standards": [...], "prior_knowledge": ..., "leads_to": ...,
"misconceptions": [...], "sources": [...]}"""

standards_researcher = client.beta.agents.create(
    name="standards_researcher",
    description="Finds the NGSS standards and documented misconceptions for a science topic.",
    # Tells Anthropic which cookbook this agent came from. Safe to remove.
    metadata={"anthropic_cookbook": "claude-cookbooks/cma-watch-subagents-live"},
    model={"id": MODEL, "effort": "high"},
    system=RESEARCHER_SYSTEM,
    tools=[
        {
            "type": "agent_toolset_20260401",
            "configs": [{"name": "web_search"}, {"name": "web_fetch"}],
        }
    ],
    betas=BETAS,
)

The lesson writer works only from what the coordinator hands it. Disabling the web tools keeps its lessons grounded in the researcher's vetted findings instead of whatever a fresh search returns.

WRITER_SYSTEM = """You write middle school lesson plans.
You will be given a topic, grade level, target standards, and known misconceptions.
Draft five 45-minute lessons, one per day. For each day give:
- Objective (tied to a target standard)
- Warm-up (5 min)
- Main activity (30 min)
- Exit ticket (one question that probes a misconception where possible)
Return via send_to_parent: {"days": [{"day": 1, "objective": ..., "warm_up": ...,
"main_activity": ..., "exit_ticket": ...}, ...]}"""

lesson_writer = client.beta.agents.create(
    name="lesson_writer",
    description="Drafts a day-by-day lesson sequence from standards and misconceptions.",
    # Tells Anthropic which cookbook this agent came from. Safe to remove.
    metadata={"anthropic_cookbook": "claude-cookbooks/cma-watch-subagents-live"},
    model={"id": MODEL},
    system=WRITER_SYSTEM,
    tools=[
        {
            "type": "agent_toolset_20260401",
            "configs": [
                {"name": "web_search", "enabled": False},
                {"name": "web_fetch", "enabled": False},
            ],
        }
    ],
    betas=BETAS,
)

The create response echoes the resolved model configuration, including fields you omitted. The researcher shows the high effort level you set, and the writer shows the model's default. If effort comes back None, your organization's beta header doesn't carry the feature yet: the field is dropped, not rejected, so this echo is the place to catch it.

for agent in (standards_researcher, lesson_writer):
    effort = getattr(agent.model, "effort", None)
    print(f"{agent.name}: {agent.id} v{agent.version} effort={effort and effort.type}")
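
In a provisioning script nobody reads that printout, so it may be safer to turn the echo into a hard check. A minimal sketch follows. require_effort is a hypothetical helper, and the SimpleNamespace objects are stand-ins that mimic only the name and model.effort.type attributes used above.

```python
from types import SimpleNamespace


def require_effort(agent, expected=None):
    """Hypothetical helper: return the echoed effort level, or raise if it is wrong."""
    effort = getattr(agent.model, "effort", None)
    if effort is None:
        # A dropped field produces no API error, so fail here instead.
        raise RuntimeError(f"{agent.name}: effort was dropped, check the beta header")
    if expected is not None and effort.type != expected:
        raise RuntimeError(f"{agent.name}: expected {expected}, got {effort.type}")
    return effort.type


# Stand-ins for create responses, with and without the echoed field.
echoed = SimpleNamespace(
    name="standards_researcher",
    model=SimpleNamespace(effort=SimpleNamespace(type="high")),
)
dropped = SimpleNamespace(name="lesson_writer", model=SimpleNamespace())

level = require_effort(echoed, expected="high")
```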

3. Create the coordinator

The coordinator carries the multiagent roster. The spawn and delegation tools are injected from the roster automatically, and the roster pins each child to the version that's current when the coordinator is created. That pinning matters later, when you update the researcher.

COORDINATOR_SYSTEM = """You plan one-week teaching units.
Given a topic and grade level:
1. Send the topic and grade to standards_researcher.
2. When the researcher reports back, send the topic, grade, target standards, and
misconceptions to lesson_writer.
3. Write /mnt/session/outputs/unit_plan.md with sections: Overview, Standards alignment,
Day-by-day plan (from the writer), Misconceptions to watch for, Materials.
Keep it under three pages. To revise the plan, rewrite the whole file with the write
tool rather than patching it with edit. While a subagent is working, wait silently: no
status commentary until its report arrives."""

coordinator = client.beta.agents.create(
    name="unit_planner",
    description="Plans one-week teaching units by delegating research and drafting.",
    # Tells Anthropic which cookbook this agent came from. Safe to remove.
    metadata={"anthropic_cookbook": "claude-cookbooks/cma-watch-subagents-live"},
    model={"id": MODEL},
    system=COORDINATOR_SYSTEM,
    tools=[{"type": "agent_toolset_20260401"}],
    multiagent={
        "type": "coordinator",
        "agents": [standards_researcher.id, lesson_writer.id],
    },
    betas=BETAS,
)
print(f"{coordinator.name}: {coordinator.id} v{coordinator.version}")

4. Start the session with its first message inline

Without initial_events, starting a session takes two calls: create it, then post a user.message. Seeding the first message at create time collapses that into one. The array accepts up to 50 user.message and user.define_outcome events, processed in order, and validation is all-or-nothing: if any event fails, no session is created. A non-empty list starts the agent loop in the same call, so the session comes back already moving toward running.

If you want the unit plan graded against a rubric, add a single user.define_outcome event here (it must include a rubric, and only one is allowed per create). CMA_verify_with_outcome_grader.ipynb covers that loop.
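
Because one bad event sinks the whole create call, it can help to check these rules locally first. This is a sketch, not the server's validator: preflight_initial_events is a hypothetical helper, and only the rules stated above are covered.

```python
MAX_INITIAL_EVENTS = 50
ALLOWED_TYPES = {"user.message", "user.define_outcome"}


def preflight_initial_events(events):
    """Hypothetical helper: list rule violations; an empty list means none were found."""
    problems = []
    if len(events) > MAX_INITIAL_EVENTS:
        problems.append(f"too many events: {len(events)}")
    outcomes = 0
    for index, event in enumerate(events):
        kind = event.get("type")
        if kind not in ALLOWED_TYPES:
            problems.append(f"event {index}: unsupported type {kind!r}")
        elif kind == "user.define_outcome":
            outcomes += 1
            # The rubric field is required on user.define_outcome.
            if not event.get("rubric"):
                problems.append(f"event {index}: missing rubric")
    if outcomes > 1:
        problems.append("only one user.define_outcome is allowed")
    return problems


message = {"type": "user.message", "content": [{"type": "text", "text": "Plan a unit."}]}
clean = preflight_initial_events([message])
broken = preflight_initial_events([message, {"type": "user.define_outcome"}])
```

Collecting every problem instead of raising on the first one lets you fix the whole list in one pass.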

import time
env = client.beta.environments.create(
name="curriculum-studio",
config={"type": "anthropic_cloud", "networking": {"type": "unrestricted"}},
betas=BETAS,
)
session = client.beta.sessions.create(
agent=coordinator.id,
environment_id=env.id,
title="Unit plan: water cycle, grade 7",
initial_events=[
{
"type": "user.message",
"content": [
{
"type": "text",
"text": "Plan a one-week unit on the water cycle for 7th grade science. "
"Classes are 45 minutes. Write the plan to /mnt/session/outputs/unit_plan.md.",
}
],
}
],
betas=BETAS,
)
deadline = time.monotonic() + 60
while session.status == "idle" and time.monotonic() < deadline:
time.sleep(1)
session = client.beta.sessions.retrieve(session.id, betas=BETAS)
print(f"{session.id}: {session.status}")
if session.status == "idle":
events = client.beta.sessions.events.list(session.id, limit=1, betas=BETAS)
if next(iter(events), None) is None:
raise RuntimeError(
"The session has no events: your organization's beta header does not carry "
"initial_events yet. The field is dropped at the gateway, not rejected."
)
raise RuntimeError(
"The seeded message is in the event log but the session is still idle after 60s. "
"Re-run this cell to keep waiting."
)

5. Watch the whole team live

Previews are thread-scoped by design. A connection previews only the thread it reads: the session-level stream previews the primary thread, and a child's previews appear only on that child's own stream at GET /v1/sessions/{session_id}/threads/{thread_id}/stream. So the pattern is one stream per thread: read the session-level stream for the coordinator, and every time a session.thread_created event announces a child (it carries session_thread_id and agent_name), attach a watcher to that thread's stream in a background thread.

Two rules shape the code:

  • The preview is a scratch buffer; the buffered event is the record. Deltas are best-effort and may stop under load. The buffered agent.message that follows carries the complete content. The SDK's accumulate_managed_agents_event helper folds event_start, event_delta, and the buffered event into one snapshot, replacing the preview when the record arrives. Run one accumulator per stream connection.
  • No replay. A connection opened after a model request started receives no deltas for that in-flight request, and a reconnect never replays missed deltas. Attaching the watcher as soon as session.thread_created arrives catches the child's work from its first response onward. The same rule applies to the coordinator: initial_events starts the loop before you open the session stream, so its first response may arrive without a preview.
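
Both rules can be sketched offline with a toy accumulator. This is not the SDK's accumulate_managed_agents_event: fold and replay are hypothetical names, and the dict events are trimmed to a few fields of the real payloads. It shows that shed deltas and a late connection both end at the same record.

```python
def fold(snapshot, event):
    """Toy accumulator over trimmed event dicts."""
    kind = event["type"]
    if kind == "event_start":
        return {"id": event["event"]["id"], "text": "", "final": False}  # fresh scratch buffer
    if kind == "event_delta" and snapshot and not snapshot["final"]:
        return {**snapshot, "text": snapshot["text"] + event["delta"]["content"]["text"]}
    if kind == "agent.message":
        # The record replaces whatever the preview held.
        text = "".join(b["text"] for b in event["content"] if b["type"] == "text")
        return {"id": event["id"], "text": text, "final": True}
    return snapshot


def replay(events):
    """Fold one connection's events and return the text seen after each one."""
    snapshot, seen = None, []
    for event in events:
        snapshot = fold(snapshot, event)
        seen.append(snapshot["text"] if snapshot else "")
    return seen


record = {
    "type": "agent.message",
    "id": "m1",
    "content": [{"type": "text", "text": "Day 1: evaporation"}],
}
shed = replay([
    {"type": "event_start", "event": {"type": "agent.message", "id": "m1"}},
    {"type": "event_delta", "event_id": "m1", "delta": {"content": {"text": "Day 1: "}}},
    {"type": "event_delta", "event_id": "m1", "delta": {"content": {"text": "evap"}}},  # later deltas were shed under load
    record,
])
late = replay([record])  # connected mid-request, so no deltas arrived
```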

Each watcher exits on session.thread_status_idle, the event emitted when the child's turn finishes, or on session.thread_status_terminated.

import threading

from anthropic.lib.sessions import accumulate_managed_agents_event

print_lock = threading.Lock()
current_speaker = None
reconciliations = []


def say(speaker, text):
    """Print streamed text, labeling it whenever the speaker changes."""
    global current_speaker
    with print_lock:
        if speaker != current_speaker:
            print(f"\n\n=== {speaker} ===")
            current_speaker = speaker
        print(text, end="", flush=True)


def text_of(event):
    if event is None:
        return ""
    return "".join(block.text for block in event.content if block.type == "text")


def fold_preview(snapshot, ev, speaker):
    """Fold one preview event into the speaker's snapshot and return the new snapshot.

    Prints delta text as it arrives. When the buffered record lands, logs a
    reconciliation row comparing it against the accumulated preview. The id
    check guards the case where every delta for a message was shed: the
    snapshot then still holds the previous message, not a preview of this one.
    """
    if ev.type == "event_delta":
        say(speaker, ev.delta.content.text)
    elif ev.type == "agent.message":
        preview = text_of(snapshot) if snapshot and snapshot.id == ev.id else ""
        final = text_of(ev)
        reconciliations.append((speaker, len(preview), len(final), final.startswith(preview)))
    return accumulate_managed_agents_event(snapshot, ev)


def watch_child(thread_id, agent_name):
    """Stream one child thread, previewing its text as the model generates it."""
    snapshot = None
    with client.beta.sessions.threads.events.stream(
        thread_id,
        session_id=session.id,
        event_deltas=["agent.message"],
        betas=BETAS,
    ) as thread_stream:
        for ev in thread_stream:
            if ev.type in ("event_start", "event_delta", "agent.message"):
                snapshot = fold_preview(snapshot, ev, agent_name)
            elif ev.type == "agent.tool_use":
                detail = ev.input.get("query", "") if ev.name == "web_search" else ""
                say(agent_name, f"\n[{ev.name}] {detail}")
            elif ev.type in ("session.thread_status_idle", "session.thread_status_terminated"):
                break

The main loop uses the same fold_preview for the coordinator's text and also handles the coordination events that only appear on the primary thread: session.thread_created when a child spawns, agent.thread_message_sent when the coordinator hands off a task, and agent.thread_message_received when a child reports back. A tool call cross-posted from a child thread carries session_thread_id, so the loop skips it: the child's own watcher already shows it.

The loop ends on any session.status_idle, printing the stop reason when it isn't end_turn: a session waiting on a tool confirmation or out of retries should end the cell, not hang it. Both loops also break on the terminated status events, so an unrecoverable session error ends the cell instead of leaving the stream open.

watchers = []
snapshot = None

with client.beta.sessions.events.stream(
    session.id, event_deltas=["agent.message"], betas=BETAS
) as stream:
    for ev in stream:
        if ev.type in ("event_start", "event_delta", "agent.message"):
            snapshot = fold_preview(snapshot, ev, "unit_planner")
        elif ev.type == "session.thread_created":
            say("unit_planner", f"\n[spawned {ev.agent_name}]")
            watcher = threading.Thread(
                target=watch_child,
                args=(ev.session_thread_id, ev.agent_name),
                daemon=True,
            )
            watcher.start()
            watchers.append(watcher)
        elif ev.type == "agent.thread_message_sent":
            say("unit_planner", f"\n[task sent to {ev.to_agent_name}]")
        elif ev.type == "agent.thread_message_received":
            say("unit_planner", f"\n[{ev.from_agent_name} reported back]")
        elif ev.type == "agent.tool_use" and not ev.session_thread_id:
            # session_thread_id marks a call cross-posted from a child thread;
            # that child's watcher already shows it
            say("unit_planner", f"\n[{ev.name}]")
        elif ev.type == "session.status_terminated":
            break
        elif ev.type == "session.status_idle":
            if ev.stop_reason.type != "end_turn":
                say("unit_planner", f"\n[idle without end_turn: {ev.stop_reason.type}]")
            break

for watcher in watchers:
    watcher.join(timeout=60)
if any(watcher.is_alive() for watcher in watchers):
    print("\n[a child stream is still open after the join timeout]")

If a stream connects but only ever delivers buffered events, the event_deltas parameter was stripped rather than rejected: that's the signature of a beta header that doesn't carry the feature. A 404 on the thread stream URL means a wrong path or a missing managed-agents beta header (the thread endpoints are beta-gated). The path is /threads/{thread_id}/stream, not /threads/{thread_id}/events/stream.
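
Those two symptoms can be folded into a quick triage function. A minimal sketch: thread_stream_path and diagnose_stream are hypothetical helpers, and the threshold of three buffered messages is an arbitrary assumption. It is there because a single message without deltas can also come from attaching late or from load shedding.

```python
def thread_stream_path(session_id, thread_id):
    """Hypothetical helper: note /stream, not /events/stream."""
    return f"/v1/sessions/{session_id}/threads/{thread_id}/stream"


def diagnose_stream(status_code, event_types, min_messages=3):
    """Hypothetical helper: map the observed symptoms to a likely cause."""
    if status_code == 404:
        return "wrong path or missing beta header"
    previews = sum(t in ("event_start", "event_delta") for t in event_types)
    messages = event_types.count("agent.message")
    # Assumption: min_messages records with zero previews is enough evidence.
    if previews == 0 and messages >= min_messages:
        return "event_deltas likely stripped"
    return "no known symptom"


path = thread_stream_path("s1", "t1")
verdict = diagnose_stream(200, ["agent.message"] * 3)
```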

The streaming contract in full (delta shapes, the reconciliation guarantees, and the troubleshooting table) is in events and streaming.

6. Check the preview against the record

Concatenating a preview's deltas gives a prefix of the buffered event's text: a prefix, not necessarily the whole text, because deltas may be shed under load. That guarantee is what makes reconciliation a single replace. Each row below is one buffered agent.message, compared against the preview the accumulator had built when the record arrived.

for agent_name, preview_chars, final_chars, is_prefix in reconciliations:
    print(
        f"{agent_name:22s} preview {preview_chars:5d} chars | "
        f"final {final_chars:5d} chars | preview is prefix: {is_prefix}"
    )
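
The prefix guarantee also helps on append-only output such as a terminal, where printed text can't be replaced. When the record lands, you can print only the part the preview never showed. This is a small sketch; unseen_tail is a hypothetical helper, and its fallback branch is a defensive choice rather than documented behavior.

```python
def unseen_tail(preview, final):
    """Hypothetical helper: return the text still to print once the record arrives."""
    if final.startswith(preview):
        return final[len(preview):]  # empty when no deltas were shed
    # Defensive fallback: reprint the whole record on a new line.
    return "\n" + final


tail = unseen_tail("Day 1: evap", "Day 1: evaporation demo")
```

Inside fold_preview, calling say(speaker, unseen_tail(preview, final)) in the agent.message branch would complete any message whose deltas stopped early.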

7. Read the unit plan

The coordinator's prompt says to write the plan with whole-file write calls, so the full document is in the event log and the last write to the file is the final version. If your own agent patches files with edit, read the file itself instead of replaying writes.

unit_plan = ""
for ev in client.beta.sessions.events.list(session.id, limit=1000, betas=BETAS):
    if (
        ev.type == "agent.tool_use"
        and ev.name == "write"
        and ev.input.get("file_path", "").endswith("unit_plan.md")
    ):
        unit_plan = ev.input["content"]  # keep the last write, in case of revisions

# Show the structure rather than the full plan. Print unit_plan to read it all.
for line in unit_plan.splitlines():
    if line.startswith("#"):
        print(line)
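
A prompt instruction is not a guarantee, so you may want to detect when an edit has made the last write stale. A minimal sketch: plan_from_log and tool_use are hypothetical helpers, and it assumes events arrive oldest first and that edit names its target with file_path, as write does.

```python
from types import SimpleNamespace


def plan_from_log(events, suffix="unit_plan.md"):
    """Hypothetical helper: return the last write's content, or None if it can't be trusted."""
    content = None
    for ev in events:  # assumption: oldest first
        if ev.type != "agent.tool_use":
            continue
        if not ev.input.get("file_path", "").endswith(suffix):
            continue
        if ev.name == "write":
            content = ev.input["content"]
        elif ev.name == "edit":  # assumption: edit also uses file_path
            content = None  # the file has moved past the last write
    return content


def tool_use(name, **tool_input):
    """Stand-in for an agent.tool_use event."""
    return SimpleNamespace(type="agent.tool_use", name=name, input=tool_input)


PLAN = "/mnt/session/outputs/unit_plan.md"
writes = [
    tool_use("write", file_path=PLAN, content="# Draft"),
    tool_use("write", file_path=PLAN, content="# Final"),
]
trusted = plan_from_log(writes)
stale = plan_from_log(writes + [tool_use("edit", file_path=PLAN)])
```

A None result is the signal to read the file itself.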

8. Ship a prompt change without the version round trip

Suppose review feedback says every alignment claim needs the standard's code next to it. agents.update treats the agent's current version as an optional concurrency key: omit it and the update applies unconditionally, with the server incrementing the version for you. A provisioning script doesn't have to read the agent just to write it back.

Supply version when concurrent writers are possible (a mismatch returns a 409, so you always update from a known state). Omit it when a single flow owns the agent, like a CI job that syncs checked-in agent definitions.

updated = client.beta.agents.update(
    standards_researcher.id,
    system=RESEARCHER_SYSTEM
    + "\nCite the performance expectation code (for example MS-ESS2-4) next to every "
    "alignment claim.",
    betas=BETAS,
)
print(f"standards_researcher v{standards_researcher.version} -> v{updated.version}")
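
For the concurrent case, supplying version usually pairs with a read, modify, write loop that retries on a 409. The sketch below models that against an in-memory stand-in rather than the API: AgentStore, Conflict, and append_rule are all hypothetical names, and the retry count is arbitrary.

```python
class Conflict(Exception):
    """Stand-in for the 409 returned on a version mismatch."""


class AgentStore:
    """Hypothetical in-memory model of one agent's system prompt and version."""

    def __init__(self, system):
        self.system, self.version = system, 1

    def update(self, system, version=None):
        # No version means an unconditional write; a stale version is refused.
        if version is not None and version != self.version:
            raise Conflict(f"sent v{version}, current is v{self.version}")
        self.system = system
        self.version += 1
        return self.version


def append_rule(store, rule, attempts=3):
    """Re-read the current state on every attempt so another writer's change survives."""
    for _ in range(attempts):
        system, version = store.system, store.version
        try:
            return store.update(system + "\n" + rule, version=version)
        except Conflict:
            continue
    raise RuntimeError("gave up after repeated version conflicts")


store = AgentStore("base")
stale_version = store.version
store.update("base\nrule A")  # another writer updates unconditionally
try:
    store.update("base\nrule B", version=stale_version)
    conflicted = False
except Conflict:
    conflicted = True  # the stale write was refused, so rule A survives
final_version = append_rule(store, "rule B")
```

With the Python SDK, a 409 response surfaces as anthropic.ConflictError, which is the exception to catch in place of Conflict.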

One caveat for multiagent setups: the coordinator's roster pinned the researcher's version at coordinator create time, so existing coordinators keep delegating to the old version. Update the coordinator (its multiagent field, or any field) to re-resolve the roster against the latest child versions.
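
A sketch of that refresh, resending the same multiagent value used at create time. refresh_roster is a hypothetical wrapper, and FakeAgents is a stand-in that models only the pinning behavior described above so the block runs offline.

```python
from types import SimpleNamespace


def refresh_roster(client, coordinator_id, child_ids, betas):
    """Hypothetical wrapper: update the coordinator so its roster re-resolves."""
    return client.beta.agents.update(
        coordinator_id,
        multiagent={"type": "coordinator", "agents": list(child_ids)},
        betas=betas,
    )


class FakeAgents:
    """Stand-in: the roster is a snapshot of child versions taken at create or update."""

    def __init__(self, latest):
        self.latest = latest
        self.roster = dict(latest)  # pinned at coordinator create time

    def update(self, agent_id, multiagent, betas):
        self.roster = {child: self.latest[child] for child in multiagent["agents"]}


agents = FakeAgents({"researcher": 1, "writer": 1})
fake_client = SimpleNamespace(beta=SimpleNamespace(agents=agents))

agents.latest["researcher"] = 2  # the child is updated
before = dict(agents.roster)  # the roster still points at v1
refresh_roster(fake_client, "coordinator", ["researcher", "writer"], betas=[])
after = dict(agents.roster)
```

Against the real client, the call would be refresh_roster(client, coordinator.id, [standards_researcher.id, lesson_writer.id], BETAS).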

9. Clean up

from utilities import wait_for_idle_status

# Let the session settle into idle, then archive it and its environment.
wait_for_idle_status(client, session.id)
client.beta.sessions.archive(session.id, betas=BETAS)
client.beta.environments.archive(env.id, betas=BETAS)
print("archived")