Claude Cookbook

Fraud Review Agent with MongoDB Atlas and Claude Managed Agents

Bring MongoDB Atlas to a Claude Managed Agent as its retrieval engine, graph store, and system of record — three credential-safe ways to connect, the four retrieval patterns (vector, full-text, reciprocal rank fusion, $graphLookup) as liftable building blocks, and a human-in-the-loop fraud-review agent that records decisions and an append-only audit trail in the same cluster.

Mohammad Daoud Farooqi
@mohammaddaoudfarooqi
Published on June 22, 2026

This cookbook shows how to bring MongoDB Atlas to an agent running on Claude Managed Agents (CMA) — as its retrieval engine, its graph store, and its system of record — using only the standard CMA patterns (custom tools and MCP toolsets), with no platform-level MongoDB integration required. The runnable helpers live beside this notebook in mongodb_on_cma/. Each section links the full file so the narrative stays focused on where MongoDB plugs in and where the agent adds value.

Where MongoDB Plugs In: Most agent stacks bolt together three or four systems: a vector database for semantic search, a separate engine for keywords, a graph store for relationships, and an operational database for the records themselves. Every seam is another integration, another credential, another place the agent's view of the world can drift. MongoDB collapses that into one engine: the same documents are searchable by vector ($vectorSearch), by full-text ($search), as a hybrid of the two fused with reciprocal rank fusion, or RRF ($rankFusion), and traversable as a graph ($graphLookup) — and they are the same documents the agent reads, writes, and persists its decisions to. One query language, one cluster, one connection (pymongo).

Where the Agent Adds Value: CMA runs the agent loop and sandbox on Anthropic's side. Your application owns the data path to MongoDB. The agent reasons over what MongoDB retrieves, pauses for a human on risky calls through CMA's native requires_action gate, and writes its verdict back — all without the database credential ever entering the agent context or its sandbox.

MongoDB here is your operational data store and retrieval engine — your system of record, controlled by your application. That's distinct from the memory features CMA manages natively on the platform. The two are complementary.

By the end you will be able to:

  • Connect a credential-safe MongoDB Atlas data path into a Claude Managed Agent in three ways.
  • Lift vector, full-text, hybrid, and graph retrieval into an agent's custom tools.
  • Gate risky agent decisions behind CMA's native human-in-the-loop pause.
  • Make one MongoDB Atlas cluster the agent's system of record and audit backbone.

The worked example is a human-in-the-loop fraud-review agent, but the patterns are vertical-agnostic: swap the collection and the tools, and the same shape serves a support, research, or operations agent.

What this guide covers

  1. Connect MongoDB to a managed agent
  2. Retrieve: four patterns, one engine
  3. The end-to-end agent: human-in-the-loop fraud review
  4. MongoDB Atlas as the system of record and audit backbone
  5. Recap

%%capture
# Third-party dependencies: the Anthropic SDK (drives Claude Managed Agents via client.beta.*),
# pymongo (the host-side data path), python-dotenv, and cryptography + pyjwt (sign/verify the
# AP2 mandates). This installs the PyPI packages only — the notebook also imports the adjacent
# `mongodb_on_cma/` package and `utilities.py`, so run it from a clone of this repo (see Setup).
%pip install -q "anthropic>=2.0.0" pymongo python-dotenv cryptography pyjwt

Prerequisites

Required knowledge: Python and pymongo basics, plus passing familiarity with the Claude API. New to MongoDB + Claude? The library-RAG notebook covers $vectorSearch first. New to the custom-tool gate? CMA_gate_human_in_the_loop.ipynb teaches the round-trip.

Required tools: Python 3.11+, an Anthropic API key, and a MongoDB Atlas cluster.

Setup

Required: MONGO_URI (an Atlas SRV connection string) plus Anthropic API access. A free M0 cluster runs everything in this cookbook — vector, full-text, hybrid $rankFusion, and graph traversal — so there is no paid-tier requirement. Hybrid search uses the native $rankFusion stage, which needs MongoDB 8.0+; every current Atlas cluster (M0 included) is on 8.0 or later, so this holds by default.

uv sync --all-extras # from the repo root
cp .env.example .env # then add MONGO_URI (and Anthropic auth, if not already configured)

Optional embeddings/rerank provider: The seed fixture ships precomputed embeddings, so the cookbook runs without one. To enable the live-embedding and reranker paths, set one of MDB_ATLAS_API_KEY (the MongoDB Atlas AI endpoint, serving both /v1/embeddings and /v1/rerank) or VOYAGE_API_KEY (the voyageai SDK). ENABLE_RERANK=1 adds the reranker second stage. AUTO_APPROVE=1 resolves the human gate deterministically for CI. COOKBOOK_MODEL overrides the agent model (default claude-haiku-5-5).
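
To show how these optional variables interact, here is a minimal sketch. The `resolve_options` helper is hypothetical (the notebook uses `make_embedding_client` and `resolve_model` instead). It expects one of the two provider keys to be set, and, as in the notebook, reranking is switched off when no provider is configured.

```python
from typing import Mapping


def resolve_options(env: Mapping[str, str], default_model: str) -> dict:
    """Hypothetical helper: turn the optional environment variables into run settings."""

    def flag(name: str) -> bool:
        return env.get(name, "").lower() in ("1", "true")

    # Set one of the two provider keys.
    if env.get("MDB_ATLAS_API_KEY"):
        provider = "atlas"
    elif env.get("VOYAGE_API_KEY"):
        provider = "voyage"
    else:
        provider = None  # fall back to the precomputed seed embeddings

    return {
        "provider": provider,
        # Reranking needs a provider, so the flag alone is not enough.
        "rerank": flag("ENABLE_RERANK") and provider is not None,
        "auto_approve": flag("AUTO_APPROVE"),
        "model": env.get("COOKBOOK_MODEL") or default_model,
    }
```

Passing the environment in as a mapping (for example `os.environ`) keeps the logic testable without touching real credentials.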

No Atlas cluster yet? The partner notebook rag_using_mongodb.ipynb walks through creating a free cluster and getting your MONGO_URI; the Atlas Search index docs cover index setup.

The teaching code lives inline in this notebook: the four retrieval pipeline builders (Section 2) and the custom-tool handlers plus the requires_action gate loop (Section 3). The mongodb_on_cma/ package next to the notebook holds only setup boilerplate you import rather than read: config.py (index names + tunables), embeddings.py (the Atlas/Voyage client), tools.py (Atlas seed/index setup + shared decision/audit doc shapers), ap2_mandates.py (AP2 signing/verification — a crypto black box you call through verify_mandates), and seed.py (the example-data loader). Import them, connect the clients, and resolve the run configuration.

import hashlib
import json
import logging
import os
from datetime import UTC, datetime
from typing import Any

import dotenv
from anthropic import Anthropic
from mongodb_on_cma import (
    EMBED_DIM,
    build_audit_event,
    build_decision_doc,
    ensure_indexes,
    has_anthropic_auth,
    load_seed,
    make_embedding_client,
    missing_required_env,
    preflight,
    prepare_seed,
    rerank,
    resolve_model,
    seed_collection,
    server_version,
    supports_rank_fusion,
)
from mongodb_on_cma.ap2_mandates import (
    attach_mandates,
    store_mandate_receipt,
    tool_verify_mandates,
)
from pymongo import MongoClient
from utilities import wait_for_idle_status

dotenv.load_dotenv()

missing = missing_required_env()
assert not missing, f"Set these in your environment / .env: {missing}"

# Anthropic auth is a soft check: an API key, an auth token, or a profile (e.g. the `ant`
# CLI's workload-identity federation) all work, so warn rather than block if none is set.
if not has_anthropic_auth():
    print(
        "warning: no ANTHROPIC_API_KEY / ANTHROPIC_AUTH_TOKEN / ANTHROPIC_PROFILE found; "
        "relying on the SDK / `ant` CLI to resolve credentials."
    )

MODEL = resolve_model()
ENABLE_RERANK = os.getenv("ENABLE_RERANK", "").lower() in ("1", "true")
AUTO_APPROVE = os.getenv("AUTO_APPROVE", "").lower() in ("1", "true")

# Quiet the SDK's one-shot notice that ANTHROPIC_API_KEY shadows profile/federation
# auto-discovery: expected when an API key is set; harmless under `ant` / WIF auth.
logging.getLogger("anthropic.lib.credentials._auth").setLevel(logging.ERROR)

client = Anthropic()
mongo = MongoClient(os.environ["MONGO_URI"])
db = mongo["fraud_review_demo"]
coll = db["transactions"]
ai_client = make_embedding_client()  # Atlas / Voyage / None (seed ships precomputed vectors)
print(
    f"model={MODEL}  rerank={'on' if ENABLE_RERANK else 'off'}  provider={'yes' if ai_client else 'none'}"
)

warning: no ANTHROPIC_API_KEY / ANTHROPIC_AUTH_TOKEN / ANTHROPIC_PROFILE found; relying on the SDK / `ant` CLI to resolve credentials.
model=claude-haiku-4-5  rerank=on  provider=yes

1. Connect MongoDB to a managed agent

The agent loop and its sandbox are Anthropic-hosted — that is what "Managed" means. The only thing you host is the data path to MongoDB. On every path, the MongoDB credential lives on your side of the boundary: it never enters the agent context, a cloud sandbox's environment, or a file the agent can read.

Why this cookbook talks to CMA through client.beta.* and not the Claude Agent SDK: Managed Agents (CMA) is a hosted REST API. Anthropic runs the agent loop and the sandbox, and you drive it by creating agents/sessions and streaming events through the standard Anthropic SDK's beta surface (client.beta.agents, client.beta.sessions, client.beta.sessions.events). There is no separate "CMA SDK"; that beta surface is the client for CMA. The Claude Agent SDK (claude-agent-sdk, showcased in the repo's claude_agent_sdk/ cookbooks) is a different product: a library that runs the agent loop inside your own process, on your own infrastructure. The two are complementary (you might prototype locally with the Agent SDK and run in production on CMA), but a CMA integration like this one is built on the beta sessions/events API. That choice is also what makes the credential boundary below work: because your process handles each custom-tool call, the MongoDB secret stays host-side (see Path A).

There are three ways to wire the data path. This cookbook uses Path A throughout — it is the recommended, lightest pattern and the one that keeps the credential fully host-side. Paths B and C are summarized after it for completeness.

In Path A, your application defines a custom tool. When the agent calls it, the session pauses with requires_action, your process runs the query with pymongo, and you post back a user.custom_tool_result. The secret never enters the sandbox, MongoDB can sit in a private VPC, and the agent is constrained to a fixed, audited set of queries. It is the lightest path (there is no standing server to run) and Anthropic's recommended pattern for any secret-bearing data source.

To see the wiring unobscured, here is the whole round-trip with one tiny find_notes tool over a throwaway notes collection. This is the core integration: a few lines of pymongo, run host-side, behind a custom tool. Section 3 scales this exact shape to five tools and a real workload.

notes = mongo["cookbook_mongodb_on_cma"]["notes"]
notes.delete_many({})
notes.insert_many(
    [
        {"note_id": "n1", "tag": "todo", "text": "Renew the SSL certificate before it expires."},
        {"note_id": "n2", "tag": "idea", "text": "Add a dark-mode toggle to the dashboard."},
        {"note_id": "n3", "tag": "todo", "text": "Email the quarterly report to the finance team."},
    ]
)

notes_agent = client.beta.agents.create(
    name="cookbook-mongodb-notes",
    # Tells Anthropic which cookbook this agent came from. Safe to remove.
    metadata={"anthropic_cookbook": "claude-cookbooks/cma-with-mongodb-atlas"},
    model=MODEL,
    system=(
        "You answer questions about the user's notes. Use the find_notes tool to fetch notes "
        "(optionally filtered by `tag`) before answering, then give a concise final answer."
    ),
    tools=[
        {
            "type": "agent_toolset_20260401",
            "default_config": {"enabled": True, "permission_policy": {"type": "always_allow"}},
        },
        {
            "type": "custom",
            "name": "find_notes",
            "description": "Return stored notes, optionally filtered by tag (e.g. 'todo', 'idea').",
            "input_schema": {
                "type": "object",
                "properties": {"tag": {"type": "string", "description": "optional tag filter"}},
                "required": [],
            },
        },
    ],
)
notes_env = client.beta.environments.create(
    name="cookbook-mongodb-notes-env", config={"type": "cloud", "networking": {"type": "limited"}}
)
notes_session = client.beta.sessions.create(
    environment_id=notes_env.id,
    agent={"type": "agent", "id": notes_agent.id, "version": notes_agent.version},
    title="MongoDB notes (host-side custom tool)",
)
print(f"seeded {notes.count_documents({})} notes; session: {notes_session.id}")

seeded 3 notes; session: sesn_016ufm58BVJ8aZeWjUt39bsq

Open the event stream, ask a question, and drive the round-trip: on each agent.custom_tool_use, run the query host-side with pymongo and post back a user.custom_tool_result. Results are projected with {"_id": 0} because a raw MongoDB ObjectId is not JSON-serializable.

def run_find_notes(args: dict) -> dict:
    """Host-side handler: pymongo runs here; _id (ObjectId) is projected out so the result is JSON-able."""
    flt = {"tag": args["tag"]} if args.get("tag") else {}
    return {"notes": list(notes.find(flt, {"_id": 0}))}


tool_use_events, responded, round_trips = {}, set(), []
question = "Using find_notes, list every note tagged 'todo', then tell me how many there are."

with client.beta.sessions.events.stream(notes_session.id) as stream:
    client.beta.sessions.events.send(
        session_id=notes_session.id,
        events=[{"type": "user.message", "content": [{"type": "text", "text": question}]}],
    )
    for ev in stream:
        if ev.type == "agent.custom_tool_use":
            tool_use_events[ev.id] = ev
        elif ev.type == "session.status_idle" and ev.stop_reason:
            if ev.stop_reason.type == "requires_action":
                for event_id in ev.stop_reason.event_ids:
                    if event_id in responded:
                        continue
                    tev = tool_use_events[event_id]
                    result = (
                        run_find_notes(tev.input)
                        if tev.name == "find_notes"
                        else {"error": "unknown"}
                    )
                    if tev.name == "find_notes":
                        round_trips.append(
                            {"tool_input": tev.input, "returned": len(result["notes"])}
                        )
                    client.beta.sessions.events.send(
                        session_id=notes_session.id,
                        events=[
                            {
                                "type": "user.custom_tool_result",
                                "custom_tool_use_id": event_id,
                                "content": [{"type": "text", "text": json.dumps(result)}],
                            }
                        ],
                    )
                    responded.add(event_id)
            elif ev.stop_reason.type == "end_turn":
                break
        elif ev.type == "session.status_terminated":
            break

wait_for_idle_status(client, notes_session.id)
print("host-side find_notes round-trips:")
for rt in round_trips:
    print(f"  find_notes({rt['tool_input']}) -> {rt['returned']} notes")

client.beta.sessions.archive(notes_session.id)
client.beta.environments.archive(notes_env.id)
client.beta.agents.archive(notes_agent.id)
notes.drop()
print("archived the demo agent / environment / session; dropped the notes collection")

host-side find_notes round-trips:
  find_notes({'tag': 'todo'}) -> 2 notes
archived the demo agent / environment / session; dropped the notes collection
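
The query set is only fixed if the handler treats tool input as untrusted: a value such as `{"$ne": ""}` placed directly in the filter would be read by MongoDB as a query operator. Here is a minimal sketch of a stricter filter builder; `build_notes_filter` and `ALLOWED_TAGS` are hypothetical names, and restricting tags to an allow-list is an assumption about what your application wants.

```python
ALLOWED_TAGS = frozenset({"todo", "idea"})  # hypothetical allow-list


def build_notes_filter(args: dict) -> dict:
    """Hypothetical helper: map agent-supplied input to a literal-equality filter."""
    tag = args.get("tag")
    if tag is None or tag == "":
        return {}  # no tag: return every note, as run_find_notes does
    if not isinstance(tag, str):
        # Blocks operator documents such as {"$ne": ""} from reaching the query.
        raise ValueError("tag must be a string")
    if tag not in ALLOWED_TAGS:
        raise ValueError(f"unknown tag: {tag}")
    return {"tag": tag}
```

A handler could catch the `ValueError` and post it back as an error result so the agent can retry with valid input.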

Other options (brief)

Path A is the default and the rest of this cookbook uses it. Two alternatives exist for cases it doesn't fit — you don't need them to follow along:

  • Path B — in-sandbox pymongo (self-hosted sandbox). If you run the sandbox on your own infrastructure, the MongoDB client can live inside it and the agent queries MongoDB straight from its bash tool, with MONGO_URI as an ordinary container env var. Pick this only for self-hosted sandboxes (on a cloud sandbox the connection string would land in session history). Runnable image: mongodb_on_cma/self_hosted_sandbox/.
  • Path C: self-hosted MongoDB MCP server. Host the official MongoDB MCP server behind HTTPS and register it as an mcp_toolset so the agent can use the full query surface (find, aggregate, $vectorSearch) rather than a fixed query set. This uses the standard CMA MCP and vault wiring.

The trade-off in one line: Path A keeps the query set fixed and the secret in your backend (the safest default); Path B hands the sandbox direct access; Path C gives the agent the broadest query surface at the cost of running a server. When in doubt, stay on Path A.
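
That trade-off can be sketched as a small decision rule. The `choose_path` function and its parameters are hypothetical, and preferring Path B over Path C when both are possible is an assumption rather than a recommendation from this guide.

```python
def choose_path(
    *, needs_open_queries: bool, self_hosted_sandbox: bool, can_run_mcp_server: bool
) -> str:
    """Hypothetical rule of thumb for picking a MongoDB data path."""
    if not needs_open_queries:
        return "A"  # a fixed query set is enough: keep the secret in your backend
    if self_hosted_sandbox:
        return "B"  # assumption: direct access is acceptable in a sandbox you host
    if can_run_mcp_server:
        return "C"  # broad query surface, at the cost of running a server
    return "A"  # never fall back to B on a cloud sandbox
```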

2. Retrieve: four patterns, one engine

An agent is only as well-grounded as its retrieval. These are the four MongoDB retrieval patterns shown in isolation — here's the builder, here's what it returns — so you can lift a single pattern into your own agent's tools. Each is a plain aggregation-pipeline builder; the Section 3 agent calls these same functions through its tools.

Pattern                           Builder                      MongoDB stage
Vector search                     build_vector_pipeline        $vectorSearch
Full-text search                  build_lexical_pipeline       $search
Hybrid (reciprocal rank fusion)   build_rank_fusion_pipeline   $rankFusion (8.0+)
Graph traversal                   build_graph_pipeline         $graphLookup

The builders are defined inline in the next cell — each returns a list of aggregation stages you can lift into your own collection. Index names and the projected fields come from config.py; EMBED_DIM and the index constants are imported in the setup cell above.

First, load the seed fixture from example_data/mongodb_on_cma/ and build the indexes. The fixture ships precomputed embeddings, so this runs with no provider key.

# The four retrieval builders: each returns a plain aggregation pipeline you can lift into your
# own collection. These are the functions Section 3's agent calls through its custom tools.
from mongodb_on_cma.config import (
    DECIDED_STATUSES,
    LEXICAL_PATHS,
    PROJECT_FIELDS,
    SEARCH_INDEX_NAME,
    VECTOR_INDEX_NAME,
)


def _project_stage(with_score: bool = False) -> dict:
    proj: dict[str, Any] = {f: 1 for f in PROJECT_FIELDS}
    proj["_id"] = 0
    if with_score:
        proj["score"] = {"$meta": "score"}
    return {"$project": proj}


def build_vector_pipeline(
    qvec, *, limit, candidates=None, vector_index=VECTOR_INDEX_NAME, status_in=DECIDED_STATUSES
) -> list[dict]:
    return [
        {
            "$vectorSearch": {
                "index": vector_index,
                "path": "embedding",
                "queryVector": qvec,
                "numCandidates": candidates or max(50, limit * 10),
                "limit": limit,
                "filter": {"status": {"$in": list(status_in)}},
            }
        },
        _project_stage(),
    ]


def build_lexical_pipeline(query, *, limit, search_index=SEARCH_INDEX_NAME) -> list[dict]:
    return [
        {"$search": {"index": search_index, "text": {"query": query, "path": LEXICAL_PATHS}}},
        {"$limit": limit},
        _project_stage(),
    ]


def build_rank_fusion_pipeline(
    qvec,
    query,
    *,
    k,
    vector_index=VECTOR_INDEX_NAME,
    search_index=SEARCH_INDEX_NAME,
    status_in=DECIDED_STATUSES,
) -> list[dict]:
    # $rankFusion (MongoDB 8.0+) runs both input pipelines and fuses them by reciprocal rank in
    # one server-side aggregation. Each input pipeline gets weight 1 (uniform). To bias toward
    # semantic vs. lexical, add "combination": {"weights": {"vector": w, "lexical": w}}.
    # Note: status_in filters the vector branch only, so the lexical branch can still
    # contribute cases that have not been decided yet.
    candidates = max(50, k * 10)
    per_branch = max(k * 4, 20)
    return [
        {
            "$rankFusion": {
                "input": {
                    "pipelines": {
                        "vector": [
                            {
                                "$vectorSearch": {
                                    "index": vector_index,
                                    "path": "embedding",
                                    "queryVector": qvec,
                                    "numCandidates": candidates,
                                    "limit": per_branch,
                                    "filter": {"status": {"$in": list(status_in)}},
                                }
                            }
                        ],
                        "lexical": [
                            {
                                "$search": {
                                    "index": search_index,
                                    "text": {"query": query, "path": LEXICAL_PATHS},
                                }
                            },
                            {"$limit": per_branch},
                        ],
                    }
                },
            }
        },
        {"$limit": k},
        _project_stage(with_score=True),
    ]


def build_graph_pipeline(
    account_id: str, *, max_depth: int = 4, collection: str = "transactions"
) -> list[dict]:
    return [
        {"$match": {"sender.account_number": account_id}},
        {
            "$graphLookup": {
                "from": collection,
                "startWith": "$recipient.account_number",
                "connectFromField": "recipient.account_number",
                "connectToField": "sender.account_number",
                "as": "chain",
                "maxDepth": max_depth,
                "depthField": "depth",
            }
        },
    ]


def summarize_ring(graph_doc: dict, *, seed_account: str) -> dict:
    # Turn a $graphLookup chain into fraud-ring signals: circular flow back to the seed account,
    # layering (many small transfers), and overall network size.
    chain: list[dict] = list(graph_doc.get("chain", []))
    accounts: set[str] = set()
    small_transfers = 0
    circular_flow = False
    for edge in chain:
        sender = (edge.get("sender") or {}).get("account_number")
        recipient = (edge.get("recipient") or {}).get("account_number")
        accounts.update(a for a in (sender, recipient) if a)
        if recipient == seed_account:
            circular_flow = True
        if float(edge.get("amount", 0) or 0) < 1000:
            small_transfers += 1
    network_size = len(chain)
    layering = small_transfers >= 5
    return {
        "network_size": network_size,
        "unique_accounts": len(accounts),
        "circular_flow": circular_flow,
        "layering": layering,
        "suspicious_patterns": circular_flow or layering or network_size >= 3,
    }


docs = prepare_seed(load_seed(), now=datetime.now(UTC))
count = seed_collection(coll, docs)
print(f"seeded {count} transactions")

# Create the vector + Atlas Search indexes if absent, then block until both are queryable AND
# actually reflect the freshly-seeded docs (Atlas Search is eventually consistent).
ensure_indexes(coll, dim=EMBED_DIM)
check = preflight(coll)
for issue in check["issues"]:
    print("PREFLIGHT:", issue)
assert check["ok"], "Fix the preflight issues above before continuing."

# This cookbook uses the native `$rankFusion` stage for hybrid search, which needs MongoDB 8.0+.
# Every current Atlas cluster (including the free M0 tier) runs 8.0 or later, so this holds by
# default; the check just fails loudly if you point MONGO_URI at an older self-hosted server.
version = server_version(coll)
assert supports_rank_fusion(version), (
    f"MongoDB {version} predates $rankFusion (needs 8.0+). Use an Atlas cluster (any tier) or a "
    f"self-hosted MongoDB 8.0+."
)
print(f"server={version}  hybrid search=$rankFusion (native)")

seeded 20 transactions
server=8.0.27  hybrid search=$rankFusion (native)
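
If you lift these patterns without the helper package, you need your own wait for the search indexes. Here is a minimal sketch, not the body of `ensure_indexes`: `wait_until_queryable` and its timing defaults are hypothetical, and it assumes pymongo's `list_search_indexes()` yields documents with `name` and `queryable` fields.

```python
import time


def wait_until_queryable(coll, names, *, timeout_s: float = 120.0, poll_s: float = 2.0) -> None:
    """Hypothetical helper: poll until every named search index reports queryable."""
    deadline = time.monotonic() + timeout_s
    while True:
        # Assumption: each index document carries "name" and "queryable" keys.
        ready = {ix["name"] for ix in coll.list_search_indexes() if ix.get("queryable")}
        pending = set(names) - ready
        if not pending:
            return
        if time.monotonic() >= deadline:
            raise TimeoutError(f"indexes not queryable: {sorted(pending)}")
        time.sleep(poll_s)
```

A queryable index may still lag behind recent writes, so a complete check would also repeat a probe query until a freshly seeded document comes back.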

Pattern 1: Vector search ($vectorSearch)

Semantic recall: find the documents whose embeddings are nearest to the query vector. This example reuses an existing document's embedding as the query (a pending case looking for decided precedent), so no embedding API call is needed. The builder filters to decided cases via the status field.

query_doc = coll.find_one({"transaction_id": "txn-review-struct"})  # a pending case
hits = list(coll.aggregate(build_vector_pipeline(query_doc["embedding"], limit=3)))
print("nearest decided precedents:")
for h in hits:
    print(f"  {h['transaction_id']}: {h['text'][:72]}")

nearest decided precedents:
  txn-struct-01: Cash deposit of 4950 USD, just under the 5000 reporting threshold. Third
  txn-struct-02: Cash deposit of 4900 USD just below the 5000 CTR threshold, same account
  txn-struct-03: Transfer of 4999 USD deliberately under 5000 to avoid reporting. Pattern
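
For intuition, here is a brute-force sketch of the ranking that $vectorSearch approximates: filter by status first, then sort by similarity. Exact search is swapped in for the approximate index, cosine similarity is an assumption (the index definition is not shown in this notebook), and the function names and toy documents are hypothetical.

```python
import math


def cosine(a: list[float], b: list[float]) -> float:
    dot = sum(x * y for x, y in zip(a, b))
    return dot / (math.hypot(*a) * math.hypot(*b))


def exact_vector_search(docs, qvec, *, limit, status_in) -> list[str]:
    """Hypothetical exact search: pre-filter, score every survivor, keep the top `limit`."""
    eligible = [d for d in docs if d["status"] in status_in]
    # Assumption: cosine similarity, where higher means closer.
    eligible.sort(key=lambda d: cosine(d["embedding"], qvec), reverse=True)
    return [d["id"] for d in eligible[:limit]]


toy_docs = [
    {"id": "a", "status": "approved", "embedding": [1.0, 0.0]},
    {"id": "b", "status": "rejected", "embedding": [0.6, 0.8]},
    {"id": "c", "status": "pending", "embedding": [1.0, 0.1]},  # closest, but undecided
]
print(exact_vector_search(toy_docs, [1.0, 0.1], limit=2, status_in={"approved", "rejected"}))
# ['a', 'b']
```

The server avoids scoring every document by considering only numCandidates neighbors, which is why the builder sets that value well above limit.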

Pattern 2: Full-text search ($search, BM25)

Keyword and phrase matching over text fields — this is what catches the exact names, IDs, and codes that embeddings blur.

hits = list(
    coll.aggregate(
        build_lexical_pipeline("cash deposit just under the reporting threshold", limit=3)
    )
)
print("full-text matches:")
for h in hits:
    print(f"  {h['transaction_id']}: {h['text'][:72]}")

full-text matches:
  txn-struct-01: Cash deposit of 4950 USD, just under the 5000 reporting threshold. Third
  txn-review-struct: Cash deposit of 4950 USD, just under the 5000 reporting threshold, follo
  txn-struct-02: Cash deposit of 4900 USD just below the 5000 CTR threshold, same account
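
To see why exact tokens win here, the following is a minimal BM25 sketch: rare terms get a high inverse document frequency, so a matching ID or amount dominates the score. It is not the Atlas Search implementation; the tokenizer, the common defaults k1=1.2 and b=0.75, the function names, and the toy documents are assumptions.

```python
import math
import re


def tokenize(text: str) -> list[str]:
    return re.findall(r"[a-z0-9]+", text.lower())  # assumption: a very simple analyzer


def bm25_rank(query: str, docs: dict[str, str], *, k1: float = 1.2, b: float = 0.75) -> list[str]:
    """Hypothetical helper: return matching document ids, best BM25 score first."""
    tokens = {doc_id: tokenize(text) for doc_id, text in docs.items()}
    n = len(tokens)
    avg_len = sum(len(t) for t in tokens.values()) / n
    scores: dict[str, float] = {}
    for term in set(tokenize(query)):
        df = sum(term in t for t in tokens.values())  # documents containing the term
        idf = math.log(1 + (n - df + 0.5) / (df + 0.5))  # rarer term, larger weight
        for doc_id, terms in tokens.items():
            tf = terms.count(term)
            if tf:
                norm = k1 * (1 - b + b * len(terms) / avg_len)  # document-length penalty
                scores[doc_id] = scores.get(doc_id, 0.0) + idf * tf / (tf + norm)
    return sorted(scores, key=scores.get, reverse=True)


toy_texts = {
    "a": "cash deposit of 4950 usd",
    "b": "cash deposit of 4900 usd",
    "c": "wire transfer to a supplier",
}
print(bm25_rank("deposit 4950", toy_texts))  # ['a', 'b']
```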

Pattern 3: Hybrid (reciprocal rank fusion)

Fuse the vector and full-text rankings into one result set. $rankFusion (MongoDB 8.0+) runs both input pipelines server-side and combines them by reciprocal rank — no client-side merging, no second round-trip.

qvec, query = query_doc["embedding"], "structuring: cash deposit just under the threshold"
hits = list(coll.aggregate(build_rank_fusion_pipeline(qvec, query, k=3)))
print("hybrid via $rankFusion (server-side):")
for h in hits:
    print(f"  {h['transaction_id']}: {h['text'][:72]}")

hybrid via $rankFusion (server-side):
  txn-struct-01: Cash deposit of 4950 USD, just under the 5000 reporting threshold. Third
  txn-struct-02: Cash deposit of 4900 USD just below the 5000 CTR threshold, same account
  txn-struct-03: Transfer of 4999 USD deliberately under 5000 to avoid reporting. Pattern
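
The fusion arithmetic is small enough to sketch client-side: each branch contributes weight / (c + rank) for every document it returns, and the contributions are summed. The `rrf` function and toy rankings are hypothetical, and c = 60 is the conventional RRF constant, assumed here rather than read from the server.

```python
from collections import defaultdict


def rrf(rankings: dict[str, list[str]], weights=None, c: int = 60) -> list[str]:
    """Hypothetical helper: fuse ranked id lists by reciprocal rank, best first."""
    weights = weights or {}
    scores: dict[str, float] = defaultdict(float)
    for branch, ids in rankings.items():
        w = weights.get(branch, 1.0)  # uniform weights unless overridden
        for rank, doc_id in enumerate(ids, start=1):
            scores[doc_id] += w / (c + rank)  # assumption: c = 60
    return sorted(scores, key=scores.get, reverse=True)


toy_rankings = {"vector": ["a", "b", "c"], "lexical": ["a", "p", "b"]}
print(rrf(toy_rankings))  # ['a', 'b', 'p', 'c']
```

Only ranks are used, so vector similarities and BM25 scores never need a common scale. Documents found by both branches (`a`, `b`) outrank those found by only one (`p`, `c`).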

Pattern 4: Graph traversal ($graphLookup)

Follow sender.account_number -> recipient.account_number links to surface a network (here, a circular money-flow ring). This is a relationship signal, deliberately separate from the similarity ranking above.

graph_doc = next(
    iter(coll.aggregate(build_graph_pipeline("ACC-RING-A", collection=coll.name))), {"chain": []}
)
ring = summarize_ring(graph_doc, seed_account="ACC-RING-A")
print(
    f"graph traversal from ACC-RING-A: network_size={ring['network_size']} "
    f"circular_flow={ring['circular_flow']} suspicious={ring['suspicious_patterns']}"
)

graph traversal from ACC-RING-A: network_size=4 circular_flow=True suspicious=True
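
The traversal can be sketched as a breadth-first walk over transactions, which also shows why a ring does not loop forever: each document joins the chain at most once. This is an in-memory analogy, not the server's implementation; `walk_chain`, the flattened sender/recipient fields, and the three-account ring are hypothetical.

```python
def walk_chain(edges: list[dict], start_with: str, *, max_depth: int = 4) -> list[dict]:
    """Hypothetical analogue of $graphLookup over sender -> recipient links."""
    chain: list[dict] = []
    seen: set[int] = set()
    frontier = {start_with}  # plays the role of startWith
    for depth in range(max_depth + 1):  # depth 0 is the first, non-recursive lookup
        next_frontier = set()
        for i, edge in enumerate(edges):
            if i not in seen and edge["sender"] in frontier:  # connectToField match
                seen.add(i)
                chain.append({**edge, "depth": depth})
                next_frontier.add(edge["recipient"])  # connectFromField value
        if not next_frontier:
            break
        frontier = next_frontier
    return chain


toy_ring = [
    {"sender": "A", "recipient": "B"},
    {"sender": "B", "recipient": "C"},
    {"sender": "C", "recipient": "A"},
]
# Start from B, the recipient of A's outgoing transfer.
print([(e["sender"], e["recipient"], e["depth"]) for e in walk_chain(toy_ring, "B")])
# [('B', 'C', 0), ('C', 'A', 1), ('A', 'B', 2)]
```

The C -> A hop is the kind of edge summarize_ring reports as circular flow, because its recipient is the seed account.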

Adapt these for your domain. Each builder is a generic shape: embed your text with any model and point build_vector_pipeline at your field; set the searchable paths for full-text; tune the $rankFusion input weights to bias semantic vs. lexical; change the graph connectFromField/connectToField to your relationship (citations, org charts, supply chains). All four are defined in the cell above — lift them straight into your own project.
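
Two of those adaptations, as a minimal sketch: adding $rankFusion weights to a pipeline shaped like the output of build_rank_fusion_pipeline, and re-pointing the graph traversal at citations. The function names, the `papers` collection, and its `paper_id` and `cites` fields are hypothetical.

```python
import copy


def with_weights(pipeline: list[dict], *, vector: float, lexical: float) -> list[dict]:
    """Hypothetical helper: return a copy of a $rankFusion pipeline with branch weights."""
    weighted = copy.deepcopy(pipeline)
    # Weight keys must match the input pipeline names ("vector" and "lexical").
    weighted[0]["$rankFusion"]["combination"] = {"weights": {"vector": vector, "lexical": lexical}}
    return weighted


def build_citation_pipeline(paper_id: str, *, max_depth: int = 2) -> list[dict]:
    """Hypothetical schema: each paper stores the ids it cites in a `cites` array."""
    return [
        {"$match": {"paper_id": paper_id}},
        {
            "$graphLookup": {
                "from": "papers",
                "startWith": "$cites",
                "connectFromField": "cites",  # each array element is followed
                "connectToField": "paper_id",
                "as": "cited",
                "maxDepth": max_depth,
                "depthField": "depth",
            }
        },
    ]
```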

3. The end-to-end agent: human-in-the-loop fraud review

Now everything works together. A Managed Agent reviews flagged transactions, grounding each recommendation in the MongoDB signals from Section 2 (exposed as custom tools over the Path A round-trip), and pauses for a human on the risky cases. Decisions and an append-only audit trail are written back to the same cluster.

The agent loop runs on Anthropic; the data path runs in your notebook. MongoDB Atlas serves the retrieval signals and stores the decision and audit trail.

Because the data path runs in your notebook, MONGO_URI and the embedding key never enter the agent or its sandbox. The human wait is durable: the session sits idle server-side in requires_action until you respond. The simple streaming loop below is for development; in production, drive the session from a durable backend with the webhook pattern.
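
A durable backend cannot rely on an in-memory `responded` set like the one in Section 1, since the process may restart while a human is deciding. One possible sketch moves that bookkeeping into MongoDB; `claim_tool_call`, the claims collection, and its fields are hypothetical, and the possibility of seeing the same event twice is an assumption to design for.

```python
from datetime import datetime, timezone


def claim_tool_call(claims, event_id: str, session_id: str) -> bool:
    """Hypothetical helper: return True only for the first caller to claim this event."""
    result = claims.update_one(
        {"_id": event_id},  # _id is unique, so each tool-use event has at most one claim
        {"$setOnInsert": {"session_id": session_id, "claimed_at": datetime.now(timezone.utc)}},
        upsert=True,
    )
    # upserted_id is set only when this call inserted the document.
    return result.upserted_id is not None
```

A worker would run the handler and post the user.custom_tool_result only when the claim succeeds. A production version would also need to treat a duplicate-key error as a lost claim and to expire claims left by crashed workers.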

AP2 mandates: verify, then reason

This agent reviews agent-initiated payments, so before any behavioral analysis it verifies an AP2 (Agent Payments Protocol) mandate — the cryptographically signed credential that proves a user authorized the payment. AP2 is an open protocol for agent-driven commerce. Its mandates (a Checkout Mandate and a Payment Mandate) are tamper-evident, signed digital objects forming an auditable chain. You do not need to learn the protocol to follow this cookbook: call the verify_mandates tool and act on its verdict (valid, constraints-satisfied, and double-spend). The signing and verification details — ES256 JWTs — stay encapsulated in ap2_mandates.py, and the signed mandates and receipts are stored in MongoDB alongside the transactions.
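
Acting on the verdict amounts to three checks. Here is a minimal sketch using the field names from the verify_mandates tool description; `mandate_failures` is hypothetical, and treating a missing field as a failure (failing closed) is an assumption.

```python
def mandate_failures(verdict: dict) -> list[str]:
    """Hypothetical helper: list the reasons to reject before any behavioral analysis."""
    failures = []
    # Assumption: fail closed, so an absent or non-boolean field counts against the payment.
    if verdict.get("valid") is not True:
        failures.append("invalid mandate")
    if verdict.get("constraints_satisfied") is not True:
        failures.append("constraints not satisfied")
    if verdict.get("double_spend_detected") is not False:
        failures.append("possible double spend")
    return failures
```

An empty list means the review can move on to precedent search and ring detection; anything else is an immediate reject.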

The cell below plays the "Trusted Surface": it generates a keypair and attaches signed mandates to the pending cases. The private key stays in local Python state and never reaches the agent, a tool result, or the database.

from cryptography.hazmat.primitives import serialization
from cryptography.hazmat.primitives.asymmetric import ec

ts_private_key = ec.generate_private_key(ec.SECP256R1())  # Trusted Surface key, fresh each run
AGENT_PK = (
    ts_private_key.public_key()
    .public_bytes(serialization.Encoding.X962, serialization.PublicFormat.UncompressedPoint)
    .hex()
)
ts_public_key = ts_private_key.public_key()

PENDING = [
    "txn-review-clean",
    "txn-review-fraud",
    "txn-review-struct",  # seeded human-override case under AUTO_APPROVE
    "txn-review-high",
    "txn-review-ring",
]
mandates = attach_mandates(coll, PENDING, agent_pk=AGENT_PK, ts_private_key=ts_private_key)
print(f"attached AP2 mandates to {len(mandates)} transactions  agent_pk={AGENT_PK[:16]}…")

attached AP2 mandates to 5 transactions  agent_pk=04e1e32b7414d6f7…

The custom tools and host-side handlers

Each tool is a type: "custom" tool. When the agent calls one, the session pauses, this notebook runs the handler with pymongo, and sends the JSON result back — the agent never touches the database or the connection string. The handler implementations are defined in the next cell: they wrap the Section 2 builders plus the AP2 verification (verify_mandates). HANDLERS maps only the five data tools; escalate is deliberately absent because the gate loop routes it to the human resolver instead of a handler (see the next section).

# The host-side tool implementations: the pymongo work behind each custom tool. These run in
# THIS process (never the sandbox), reusing the Section 2 builders. The dispatch wiring + the
# AP2/record-decision wrappers are in the next cell; build_decision_doc / build_audit_event
# (imported above) shape the persisted documents and are shared with the AP2 module.
def _jsonable(value):
    """Recursively coerce Mongo/BSON values (ObjectId, datetime, ...) into JSON-safe types."""
    if isinstance(value, dict):
        return {k: _jsonable(v) for k, v in value.items()}
    if isinstance(value, (list, tuple)):
        return [_jsonable(v) for v in value]
    if isinstance(value, datetime):
        return value.isoformat()
    if isinstance(value, (str, int, float, bool)) or value is None:
        return value
    return str(value)


def _pick_fields(candidate):
    keep = ("transaction_id", "text", "amount", "sender", "recipient", "decision", "score")
    return _jsonable({k: candidate[k] for k in keep if k in candidate})


def rerank_pool_size(k: int, fanout: int, *, enable_rerank: bool) -> int:
    return k * fanout if enable_rerank else k


def merge_rerank(candidates, rerank_results, *, top_k) -> list[dict]:
    def _score(r):
        s = getattr(r, "relevance_score", None)
        return (
            (s if s is not None else r.get("relevance_score", float("-inf")))
            if isinstance(r, dict)
            else (s if s is not None else float("-inf"))
        )

    seen: set[str] = set()
    out: list[dict] = []
    for result in sorted(rerank_results, key=_score, reverse=True):
        index = getattr(result, "index", None)
        if index is None and isinstance(result, dict):
            index = result.get("index")
        score = getattr(result, "relevance_score", None)
        if score is None and isinstance(result, dict):
            score = result.get("relevance_score")
        if index is None or index < 0 or index >= len(candidates):
            continue
        candidate = candidates[index]
        cid = str(candidate.get("transaction_id", index))
        if cid in seen:
            continue
        seen.add(cid)
        out.append({**candidate, "score": score})
        if len(out) >= top_k:
            break
    return out
def tool_get_transaction(coll, transaction_id) -> dict:
doc = coll.find_one({"transaction_id": transaction_id})
if not doc:
return {"error": "not_found", "transaction_id": transaction_id}
return _jsonable({k: v for k, v in doc.items() if k not in ("embedding", "_id")})
def tool_hybrid_search_similar_frauds(
coll,
transaction_id,
k,
*,
enable_rerank=False,
fanout=5,
reranker=None,
vector_index=VECTOR_INDEX_NAME,
search_index=SEARCH_INDEX_NAME,
status_in=DECIDED_STATUSES,
) -> dict:
txn = coll.find_one({"transaction_id": transaction_id})
if not txn:
return {"error": "not_found", "transaction_id": transaction_id, "similar": []}
qvec = txn["embedding"]
query = txn.get("text", "")
pool_k = rerank_pool_size(k, fanout, enable_rerank=enable_rerank)
candidates = list(
coll.aggregate(
build_rank_fusion_pipeline(
qvec,
query,
k=pool_k,
vector_index=vector_index,
search_index=search_index,
status_in=status_in,
)
)
)
candidates = [c for c in candidates if str(c.get("transaction_id")) != str(transaction_id)]
if enable_rerank and reranker is not None and candidates:
results = reranker(query, [c.get("text", "") for c in candidates], top_k=k)
candidates = merge_rerank(candidates, results, top_k=k)
else:
candidates = candidates[:k]
return {"similar": [_pick_fields(c) for c in candidates]}
def tool_detect_fraud_ring(coll, account_id, *, max_depth=4) -> dict:
pipeline = build_graph_pipeline(account_id, max_depth=max_depth, collection=coll.name)
docs = list(coll.aggregate(pipeline))
return _jsonable(summarize_ring(docs[0] if docs else {"chain": []}, seed_account=account_id))


def tool_record_decision(
    db,
    transaction_id,
    decision,
    *,
    confidence,
    risk_factors,
    reasoning,
    reviewed_by,
    escalated=False,
    recommended_decision=None,
) -> dict:
    decision_doc = build_decision_doc(
        transaction_id,
        decision,
        confidence=confidence,
        risk_factors=risk_factors,
        reasoning=reasoning,
        reviewed_by=reviewed_by,
    )
    db["transaction_decisions"].insert_one(decision_doc)
    if escalated:
        audit = build_audit_event(
            "escalated_to_human",
            transaction_id,
            decision_id=decision_doc["decision_id"],
            severity="warning",
            event_data={"human_decision": decision, "recommended_decision": recommended_decision},
        )
    else:
        audit = build_audit_event(
            "decision_stored", transaction_id, decision_id=decision_doc["decision_id"]
        )
    db["audit_events"].insert_one(audit)
    # Advance the lifecycle status to past tense (approve -> approved) so a decided case matches
    # the seed's vocabulary and DECIDED_STATUSES, making it eligible as precedent in later reviews.
    status = {"approve": "approved", "reject": "rejected"}.get(decision, decision)
    db["transactions"].update_one({"transaction_id": transaction_id}, {"$set": {"status": status}})
    return {"recorded": True, "decision_id": decision_doc["decision_id"]}

TOOLS = [
    {
        "type": "custom",
        "name": "verify_mandates",
        "description": "Validate the AP2 Checkout and Payment Mandate JWTs (signature, constraints, "
        "double-spend). Run this FIRST. If valid=false, constraints_satisfied=false, or "
        "double_spend_detected=true, reject immediately.",
        "input_schema": {
            "type": "object",
            "properties": {"transaction_id": {"type": "string"}},
            "required": ["transaction_id"],
        },
    },
    {
        "type": "custom",
        "name": "get_transaction",
        "description": "Fetch the full transaction record under review.",
        "input_schema": {
            "type": "object",
            "properties": {"transaction_id": {"type": "string"}},
            "required": ["transaction_id"],
        },
    },
    {
        "type": "custom",
        "name": "hybrid_search_similar_frauds",
        "description": "Retrieve the most similar prior (already-decided) cases as precedent, using "
        "hybrid vector + full-text search.",
        "input_schema": {
            "type": "object",
            "properties": {
                "transaction_id": {"type": "string"},
                "k": {"type": "integer", "description": "how many precedents (default 5)"},
            },
            "required": ["transaction_id"],
        },
    },
    {
        "type": "custom",
        "name": "detect_fraud_ring",
        "description": "Trace the account's sender->recipient chain for circular-flow / mule / "
        "layering patterns.",
        "input_schema": {
            "type": "object",
            "properties": {"account_id": {"type": "string"}},
            "required": ["account_id"],
        },
    },
    {
        "type": "custom",
        "name": "record_decision",
        "description": "Persist the final approve/reject decision with reasoning and an audit event.",
        "input_schema": {
            "type": "object",
            "properties": {
                "transaction_id": {"type": "string"},
                "decision": {"type": "string", "enum": ["approve", "reject"]},
                "confidence": {"type": "number"},
                "risk_factors": {"type": "array", "items": {"type": "string"}},
                "reasoning": {"type": "string"},
                "escalated": {"type": "boolean"},
                "recommended_decision": {"type": "string", "enum": ["approve", "reject"]},
            },
            "required": ["transaction_id", "decision", "reasoning"],
        },
    },
    {
        "type": "custom",
        "name": "escalate",
        "description": "Send a risky case to a human reviewer for the final decision. Use for "
        "medium-confidence, high-value, structuring, or fraud-ring cases.",
        "input_schema": {
            "type": "object",
            "properties": {
                "transaction_id": {"type": "string"},
                "recommended_decision": {"type": "string", "enum": ["approve", "reject"]},
                "confidence": {"type": "number"},
                "reason": {"type": "string"},
            },
            "required": ["transaction_id", "recommended_decision", "reason"],
        },
    },
]

# Host-side handlers: map each data tool to its handler function.
reranker = (
    (lambda q, ds, top_k: rerank(q, ds, client=ai_client, top_k=top_k))
    if (ENABLE_RERANK and ai_client)
    else None
)


def _verify_mandates(inp):
    result = tool_verify_mandates(db, inp["transaction_id"], ts_public_key)
    ok = result["valid"] and result["constraints_satisfied"] and not result["double_spend_detected"]
    print(f"\n  [verify_mandates] {inp['transaction_id']}: {'pass' if ok else 'FAIL'}")
    return result


def _hybrid(inp):
    return tool_hybrid_search_similar_frauds(
        coll,
        inp["transaction_id"],
        inp.get("k", 5),
        enable_rerank=ENABLE_RERANK,
        reranker=reranker,
    )


def _record(inp):
    result = tool_record_decision(
        db,
        inp["transaction_id"],
        inp["decision"],
        confidence=inp.get("confidence", 0),
        risk_factors=inp.get("risk_factors", []),
        reasoning=inp.get("reasoning", ""),
        reviewed_by="human" if inp.get("escalated") else "agent",
        escalated=inp.get("escalated", False),
        recommended_decision=inp.get("recommended_decision"),
    )
    # On approval, store the AP2 receipt that later powers double-spend detection.
    if inp["decision"] == "approve":
        txn_doc = coll.find_one(
            {"transaction_id": inp["transaction_id"]},
            {"checkout_mandate_jwt": 1, "mandate_id": 1, "agent_pk": 1},
        )
        if txn_doc and txn_doc.get("mandate_id"):
            checkout_hash = hashlib.sha256(txn_doc["checkout_mandate_jwt"].encode()).hexdigest()
            store_mandate_receipt(
                db, txn_doc["mandate_id"], txn_doc["agent_pk"], checkout_hash, "approve"
            )
    return result


# escalate has no entry here: the gate loop routes it to the human resolver instead.
HANDLERS = {
    "verify_mandates": _verify_mandates,
    "get_transaction": lambda inp: tool_get_transaction(coll, inp["transaction_id"]),
    "hybrid_search_similar_frauds": _hybrid,
    "detect_fraud_ring": lambda inp: tool_detect_fraud_ring(coll, inp["account_id"]),
    "record_decision": _record,
}
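
tool_record_decision makes three separate writes (decision, audit event, status update), so a crash between them could leave a verdict without its audit row. A minimal sketch of grouping them in a multi-document transaction with pymongo's start_session and with_transaction follows. The helper name record_atomically is hypothetical and is not part of this notebook; it assumes the deployment supports transactions (a replica set or sharded cluster, as Atlas provides).

```python
def record_atomically(client, db, decision_doc, audit_doc, transaction_id, status) -> dict:
    """Hypothetical helper: commit the three writes together or not at all."""

    def write_all(session):
        # with_transaction may retry this callback on transient errors, so it holds only
        # database writes bound to `session` and no other side effects.
        db["transaction_decisions"].insert_one(decision_doc, session=session)
        db["audit_events"].insert_one(audit_doc, session=session)
        db["transactions"].update_one(
            {"transaction_id": transaction_id},
            {"$set": {"status": status}},
            session=session,
        )
        return decision_doc["decision_id"]

    # Assumption: `client` is the MongoClient that owns `db`.
    with client.start_session() as session:
        decision_id = session.with_transaction(write_all)
    return {"recorded": True, "decision_id": decision_id}
```

The return value matches tool_record_decision's, so the agent would see the same tool result either way.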

Create the agent, environment, and session

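The model, system prompt, and tools are defined on the agent. The session references a specific version of that agent plus an environment, and provisions the sandbox. The environment's networking is set to limited, so the agent reaches MongoDB only through the host-side custom-tool round-trip.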
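
Because the MongoDB credential should never enter the agent context, it can be worth checking that no connection string slipped into the system prompt or tool definitions. This is a minimal sketch: assert_no_mongo_uri is a hypothetical helper, and it assumes the secret would appear as a standard mongodb:// or mongodb+srv:// URI, so it will not catch a bare password.

```python
import json
import re

# Assumption: a leaked credential shows up as a connection-string scheme.
MONGO_URI = re.compile(r"mongodb(\+srv)?://", re.IGNORECASE)


def assert_no_mongo_uri(**agent_fields) -> None:
    """Hypothetical pre-flight check: raise if any field sent to the agent holds a MongoDB URI."""
    for name, value in agent_fields.items():
        # Serializing flattens nested tool schemas into one searchable string.
        if MONGO_URI.search(json.dumps(value)):
            raise ValueError(f"MongoDB connection string found in agent field {name!r}")
```

Calling assert_no_mongo_uri(system=SYSTEM, tools=TOOLS) just before agents.create would stop the run before anything is uploaded.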

SYSTEM = """You are a financial fraud reviewer. You will be given transaction IDs to review.
For EACH transaction, in order:
1. Call get_transaction to read it.
2. Call verify_mandates to validate the AP2 mandate chain (signature, constraints, double-spend).
   HARD GATE: if verify_mandates returns valid=false, constraints_satisfied=false, OR
   double_spend_detected=true, call record_decision immediately with decision="reject" and
   skip the remaining steps for that transaction.
3. Call hybrid_search_similar_frauds to retrieve similar decided precedents.
4. Call detect_fraud_ring on the sender's account_number to check for ring/mule patterns.
5. Weigh the precedents, the ring signal, the amount, and your confidence. Then make EXACTLY
   ONE terminal call for that transaction:
   - You MUST call escalate (do NOT call record_decision yourself) whenever ANY of these holds:
     * a structuring amount ($4,900-$4,999),
     * a high-value amount (>= $50,000) that you would otherwise approve,
     * detect_fraud_ring reports suspicious_patterns, or
     * your confidence is medium (~75-85).
     Give your recommended_decision and a short reason.
   - Otherwise (a clear-cut case matching none of the above), call record_decision (approve/reject).
When you escalate, you will receive the human's decision. Then call record_decision with that
decision, escalated=true, and recommended_decision set to what you had recommended.
Be concise. Move to the next transaction after recording a decision."""

agent = client.beta.agents.create(
    name="MongoDB Atlas fraud reviewer",
    # Tells Anthropic which cookbook this agent came from. Safe to remove.
    metadata={"anthropic_cookbook": "claude-cookbooks/cma-with-mongodb-atlas"},
    model=MODEL,
    system=SYSTEM,
    tools=TOOLS,
)
environment = client.beta.environments.create(
    name="fraud-review-env", config={"type": "cloud", "networking": {"type": "limited"}}
)
session = client.beta.sessions.create(
    agent={"type": "agent", "id": agent.id, "version": agent.version},
    environment_id=environment.id,
    title="Fraud review",
)
print("session:", session.id)
print(f"Watch in Console: https://platform.claude.com/workspaces/default/sessions/{session.id}")
session: sesn_01LbAUC1V36CQS3Sk26eixTc
Watch in Console: https://platform.claude.com/workspaces/default/sessions/sesn_01LbAUC1V36CQS3Sk26eixTc
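
The routing rules in SYSTEM are enforced by the prompt, not by code. As a sketch of what they amount to, the same policy can be written as a pure function, which a host could use to double-check the agent's choice. The function terminal_action and its parameters are hypothetical. It assumes that confidence is on a 0-1 scale, so the prompt's ~75-85 becomes 0.75-0.85.

```python
def terminal_action(*, mandate_ok, amount, recommended, ring_suspicious, confidence):
    """Hypothetical mirror of the SYSTEM policy. Returns (tool name, decision)."""
    if not mandate_ok:
        return ("record_decision", "reject")  # hard gate: skip every other check
    must_escalate = (
        4_900 <= amount <= 4_999  # structuring amount: $4,900-$4,999
        or (amount >= 50_000 and recommended == "approve")
        or ring_suspicious
        or 0.75 <= confidence <= 0.85  # assumption: 0-1 confidence scale
    )
    return ("escalate" if must_escalate else "record_decision", recommended)


print(
    terminal_action(
        mandate_ok=True, amount=4_950, recommended="reject", ring_suspicious=False, confidence=0.9
    )
)  # ('escalate', 'reject')
```

Writing the rules out also exposes a gap: the prompt names no rule for confidence below the medium band, so such a case falls through to record_decision unless another condition fires.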

Run the review with the human gate

Open the event stream first (so no early events are missed), send the queue of pending transactions, and drive the session with run_gate_loop: data-tool calls are serviced automatically from HANDLERS, while an escalate call pauses for a human. With AUTO_APPROVE set (for example, in CI), the gate resolves deterministically: it concurs with the agent everywhere except the seeded structuring case, where it flips the verdict so a differing human decision is visible. Otherwise, you are prompted inline.
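
The loop only reads a handful of event attributes, so it can be exercised without a live session. The sketch below scripts the event order it expects: a tool call, an idle event that asks for its result, and finally a terminal idle. The helpers and the event ids (evt_1, evt_2) are hypothetical stand-ins that carry only the fields run_gate_loop uses, not the full SDK event objects.

```python
from types import SimpleNamespace


def tool_use(event_id, name, tool_input):
    # Hypothetical stand-in for an agent.custom_tool_use event.
    return SimpleNamespace(type="agent.custom_tool_use", id=event_id, name=name, input=tool_input)


def idle(reason, event_ids=()):
    # Hypothetical stand-in for a session.status_idle event and its stop_reason.
    stop = SimpleNamespace(type=reason, event_ids=list(event_ids))
    return SimpleNamespace(type="session.status_idle", stop_reason=stop)


def scripted_stream():
    txn = {"transaction_id": "txn-review-struct"}
    yield tool_use("evt_1", "get_transaction", txn)
    yield idle("requires_action", ["evt_1"])  # answered from the handlers
    yield tool_use("evt_2", "escalate", {**txn, "recommended_decision": "reject"})
    yield idle("requires_action", ["evt_2"])  # answered by the human resolver
    yield idle("requires_action", ["evt_2"])  # repeated id: should not be answered twice
    yield idle("end_turn")  # terminal idle: the loop should stop here
```

Passing scripted_stream() to run_gate_loop with stub handlers and a send function that appends to a list should produce one result each for evt_1 and evt_2.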

OVERRIDE_IDS = {"txn-review-struct"}


def resolve_human_decision(recommendation, *, auto_approve, override_ids, txn_id) -> str:
    """Stand in for a human reviewer. In CI (auto_approve) it concurs with the agent, except on
    the seeded override_ids where it flips the verdict so a differing human decision is visible."""
    opposite = "reject" if recommendation == "approve" else "approve"
    if auto_approve and txn_id in set(override_ids):
        return opposite
    return recommendation


def resolver(tool_input):
    txn_id = tool_input.get("transaction_id", "")
    recommended = tool_input.get("recommended_decision", "reject")
    if AUTO_APPROVE:
        decision = resolve_human_decision(
            recommended, auto_approve=True, override_ids=OVERRIDE_IDS, txn_id=txn_id
        )
        flag = "  <-- HUMAN OVERRIDE" if decision != recommended else ""
        print(f"  [human/auto] {txn_id}: agent recommended {recommended} -> human {decision}{flag}")
        return decision
    print(
        f"\n  ESCALATED {txn_id} (agent recommends {recommended}): {tool_input.get('reason', '')}"
    )
    # Fail closed: any answer that does not start with "a" counts as a reject.
    return (
        "approve"
        if input("  Your decision [approve/reject]: ").strip().lower().startswith("a")
        else "reject"
    )


def send_result(custom_tool_use_id, result):
    client.beta.sessions.events.send(
        session_id=session.id,
        events=[
            {
                "type": "user.custom_tool_result",
                "custom_tool_use_id": custom_tool_use_id,
                "content": [{"type": "text", "text": json.dumps(result)}],
            }
        ],
    )


def run_gate_loop(stream, send, *, handlers, resolver) -> dict:
    """Drive the session to completion, servicing custom-tool calls as they arrive.

    This is the whole Path A round-trip for a real workload. Each `agent.custom_tool_use`
    event names a tool and its input; the session then goes idle with
    `stop_reason.type == "requires_action"` until we answer. We look up the tool in `handlers`
    (which run `pymongo` host-side, so the credential never leaves this process), and route the
    special `escalate` tool to the human `resolver` instead. We post each result back with
    `send`, and the session resumes. Break on a terminal idle (`end_turn`) or termination.
    """
    pending: dict[str, Any] = {}  # tool calls seen so far, keyed by event id
    responded: set[str] = set()  # event ids already answered, so none is answered twice
    serviced: list[tuple[str, dict]] = []
    for ev in stream:
        if ev.type == "agent.custom_tool_use":
            pending[ev.id] = ev
        elif ev.type == "session.status_idle":
            stop = getattr(ev, "stop_reason", None)
            if stop is None:
                continue
            if stop.type != "requires_action":
                break  # end_turn / retries_exhausted: the run is done
            for event_id in stop.event_ids or []:
                if event_id in responded:
                    continue
                call = pending.get(event_id)
                if call is None:
                    continue
                if call.name == "escalate":
                    result = {"human_decision": resolver(call.input)}
                else:
                    handler = handlers.get(call.name)
                    result = (
                        handler(call.input) if handler else {"error": f"unknown tool {call.name}"}
                    )
                responded.add(event_id)
                send(event_id, result)
                serviced.append((call.name, result))
        elif ev.type == "session.status_terminated":
            break
    return {"serviced": serviced, "responded": sorted(responded)}


kickoff = {
    "type": "user.message",
    "content": [
        {"type": "text", "text": "Review these flagged transactions: " + ", ".join(PENDING)}
    ],
}
run_start = datetime.now(UTC)  # used later to scope the read-back to this run
with client.beta.sessions.events.stream(session_id=session.id) as stream:
    client.beta.sessions.events.send(session_id=session.id, events=[kickoff])
    gate_result = run_gate_loop(stream, send_result, handlers=HANDLERS, resolver=resolver)
wait_for_idle_status(client, session.id)
print(f"\nserviced {len(gate_result['serviced'])} tool calls")
[verify_mandates] txn-review-clean: pass

  [verify_mandates] txn-review-fraud: pass

  [verify_mandates] txn-review-struct: pass

  [verify_mandates] txn-review-high: pass

  [verify_mandates] txn-review-ring: pass

  ESCALATED txn-review-struct (agent recommends reject): Structuring indicator: cash deposit of $4,950 just under $5,000 CTR threshold, matching precedent (txn-struct-01, txn-struct-02) showing pattern of deliberate sub-threshold deposits from same account. Amount in structuring range per policy. Requires human review.

  Your decision [approve/reject]:  reject


  ESCALATED txn-review-high (agent recommends approve): High-value wire of $75,000 from Northwind Foods to Pacific Logistics for bulk shipment. Legitimate business transaction matching precedent txn-high-01 ($120,000 supplier wire, approved). Mandate valid, no fraud signals. Escalation required per policy for high-value transactions ≥ $50,000.

  Your decision [approve/reject]:  approve


  ESCALATED txn-review-ring (agent recommends reject): Money-mule ring detected. Sender ACC-RING-A (Quartz Trading) is part of a 4-account network with circular flows. Precedent txn-ring-01 (same sender/recipient, $920, rejected) shows identical pattern. Fraud ring analysis confirms suspicious_patterns, circular_flow. Requires human review for definitive ring-case determination.

  Your decision [approve/reject]:  reject


serviced 28 tool calls
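
The count of 28 is consistent with the policy, assuming the agent called each tool exactly once per step. A case that passes the mandate check costs five calls, each escalation adds one, and a case stopped at the hard gate costs three. The helper expected_tool_calls below is hypothetical and only spells out that arithmetic.

```python
def expected_tool_calls(*, full_path: int, escalated: int, hard_gated: int = 0) -> int:
    """Hypothetical tally; assumes no retries or repeated lookups by the agent."""
    # get_transaction, verify_mandates, hybrid search, detect_fraud_ring, record_decision
    per_full_path = 5
    # get_transaction, verify_mandates, record_decision
    per_hard_gated = 3
    # Each escalated case adds one escalate call before its record_decision.
    return full_path * per_full_path + hard_gated * per_hard_gated + escalated


print(expected_tool_calls(full_path=5, escalated=3))  # 28
```

A different total on a re-run is not necessarily an error, but it suggests the agent repeated or skipped a step.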

Review the decisions and audit trail

Read the decisions and audit trail back from MongoDB. The decision and audit collections are append-only, so records from earlier runs are still there; the read-back therefore filters on run_start to cover this run only. The closing asserts make the cell a self-check: a re-run that doesn't decide all five lanes fails loudly.
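
To see why the scoping matters, here is a small in-memory sketch of what the $gte filter does when the same case has been decided in two runs. The helper since and the sample rows and timestamps are made up for illustration.

```python
from datetime import datetime, timedelta, timezone


def since(docs, field, start):
    """Hypothetical in-memory equivalent of find({field: {"$gte": start}})."""
    return [d for d in docs if d[field] >= start]


demo_start = datetime(2026, 1, 2, tzinfo=timezone.utc)  # illustrative run start
history = [
    # Left over from an earlier run: never updated or deleted.
    {"transaction_id": "txn-review-struct", "created_at": demo_start - timedelta(days=1)},
    # Written during the current run.
    {"transaction_id": "txn-review-struct", "created_at": demo_start + timedelta(minutes=5)},
]

print(len(history), len(since(history, "created_at", demo_start)))  # 2 1
```

Without the filter, the check that there is one decision per pending transaction would fail on any re-run that keeps the earlier records.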

The human-override count depends on how the gate was resolved. With AUTO_APPROVE it is 1 (the seeded override on txn-review-struct). In an interactive run it is 0 if you concur with the agent's recommendation on every escalation. Both results are expected.
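
A quick sketch of both outcomes, using the three recommendations from the run above. The names count_overrides, interactive, and auto are hypothetical, and the auto case assumes the agent escalates the same three transactions with the same recommendations.

```python
recommended = {
    "txn-review-struct": "reject",
    "txn-review-high": "approve",
    "txn-review-ring": "reject",
}


def count_overrides(recommendations, verdicts) -> int:
    """Hypothetical helper: escalations where the human verdict differs from the agent's."""
    return sum(verdicts[txn] != rec for txn, rec in recommendations.items())


interactive = dict(recommended)  # reviewer concurs on every escalation
auto = {**recommended, "txn-review-struct": "approve"}  # seeded override flips one verdict

print(count_overrides(recommended, interactive), count_overrides(recommended, auto))  # 0 1
```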

from collections import Counter

decisions = list(db["transaction_decisions"].find({"created_at": {"$gte": run_start}}, {"_id": 0}))
audits = list(db["audit_events"].find({"timestamp": {"$gte": run_start}}, {"_id": 0}))

print("Decisions by lane:")
lanes = Counter()
for d in decisions:
    txn = coll.find_one({"transaction_id": d["transaction_id"]})
    lanes[f"{(txn['lane'] if txn else '?')} -> {d['decision']}"] += 1
for k, v in sorted(lanes.items()):
    print(f"  {k}: {v}")

overrides = [
    a
    for a in audits
    if a["event_type"] == "escalated_to_human"
    and a["event_data"].get("human_decision") != a["event_data"].get("recommended_decision")
]
print(
    f"\nescalated_to_human events: {sum(1 for a in audits if a['event_type'] == 'escalated_to_human')}"
)
print(f"human overrides (verdict != agent recommendation): {len(overrides)}")
for a in overrides:
    ed = a["event_data"]
    print(
        f"  {a['transaction_id']}: agent {ed['recommended_decision']} -> human {ed['human_decision']}"
    )

# Self-check: fail loudly if this run didn't produce the expected result.
decided_lanes = {coll.find_one({"transaction_id": d["transaction_id"]})["lane"] for d in decisions}
assert decided_lanes == {"clean_approve", "clear_reject", "high_value", "ring", "structuring"}, (
    f"expected all 5 lanes decided, saw {sorted(decided_lanes)}"
)
assert len(decisions) == len(PENDING), f"expected {len(PENDING)} decisions, got {len(decisions)}"
assert sum(1 for a in audits if a["event_type"] == "escalated_to_human") >= 1, (
    "expected >=1 escalation"
)
if AUTO_APPROVE:
    assert overrides, "AUTO_APPROVE run should show the seeded override on txn-review-struct"
print("\nself-check OK")
Decisions by lane:
  clean_approve -> approve: 1
  clear_reject -> reject: 1
  high_value -> approve: 1
  ring -> reject: 1
  structuring -> reject: 1

escalated_to_human events: 3
human overrides (verdict != agent recommendation): 0

self-check OK

4. MongoDB Atlas as the system of record and audit backbone

Step back and look at where the run's state lives: everything the agent did is durable in the same cluster it retrieved from. That is the single-engine payoff on the write side. The transactions collection is the operational record (each case advances from pending to approved or rejected), transaction_decisions holds immutable verdicts, audit_events is an append-only trail, and mandate_receipts stores the receipts for approved mandates that power double-spend detection. One case, end to end:

case = "txn-review-struct"
txn = coll.find_one({"transaction_id": case}, {"_id": 0, "embedding": 0})
print(f"operational record: {case}  lane={txn['lane']}  status={txn['status']}")

decision = db["transaction_decisions"].find_one(
    {"transaction_id": case, "created_at": {"$gte": run_start}}, {"_id": 0}
)
print(
    f"decision record:    {decision['decision']}  reviewed_by={decision['reviewed_by']}  "
    f"confidence={decision['confidence_score']}"
)

print("audit trail (append-only):")
for a in (
    db["audit_events"]
    .find({"transaction_id": case, "timestamp": {"$gte": run_start}}, {"_id": 0})
    .sort("timestamp", 1)
):
    extra = ""
    if a["event_type"] == "escalated_to_human":
        ed = a["event_data"]
        extra = f"  (agent recommended {ed['recommended_decision']}, human decided {ed['human_decision']})"
    print(f"  {a['timestamp']:%H:%M:%S}  {a['event_type']}  severity={a['severity']}{extra}")

# Receipts are stored only on approval, so a rejected case may print nothing here.
txn_mandate = coll.find_one({"transaction_id": case}, {"mandate_id": 1, "agent_pk": 1})
if txn_mandate and txn_mandate.get("mandate_id"):
    receipt = db["mandate_receipts"].find_one({"mandate_id": txn_mandate["mandate_id"]}, {"_id": 0})
    if receipt:
        print(
            f"mandate receipt:    mandate_id={receipt['mandate_id'][:12]}…  decision={receipt['decision']}"
        )
operational record: txn-review-struct  lane=structuring  status=rejected
decision record:    reject  reviewed_by=human  confidence=0.9
audit trail (append-only):
  13:49:22  escalated_to_human  severity=warning  (agent recommended reject, human decided reject)
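
In the handlers shown here, "append-only" holds because the code only ever inserts into the decision and audit collections. One way to have the database enforce it is a role that grants find and insert but not update or remove. The sketch below builds such a privilege list in the shape MongoDB's createRole command uses. The helper name and the database name fraud are hypothetical, and it leaves out mandate_receipts, because store_mandate_receipt lives in ap2_mandates.py and is not shown here.

```python
def reviewer_privileges(db_name: str) -> list:
    """Hypothetical least-privilege grant for the user behind the host-side handlers."""

    def grant(collection, actions):
        return {"resource": {"db": db_name, "collection": collection}, "actions": actions}

    return [
        grant("transactions", ["find", "update"]),  # the status field advances in place
        grant("transaction_decisions", ["find", "insert"]),  # verdicts cannot be edited
        grant("audit_events", ["find", "insert"]),  # the trail can only grow
    ]


privileges = reviewer_privileges("fraud")  # "fraud" is a placeholder database name
```

On Atlas, custom roles are managed through the Atlas UI or Administration API rather than from the driver, so treat this as the grant to reproduce there. Seeding and index creation would need a separate, more privileged user.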

Webhooks for production (pointer, not run here): The streaming loop above suits development, but it keeps its state in memory and does not survive a restart. For production, register a webhook for session.status_idled: your handler queues the case for a reviewer and, once the reviewer decides, POSTs the user.custom_tool_result. The data-tool handlers are identical; only the trigger changes. See CMA_operate_in_production.ipynb.
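
A minimal sketch of that two-phase split, leaving out webhook parsing and signature checks. The functions queue_for_review and resume, the status values, and the dict used as a store are hypothetical; in practice the store would be a durable collection. The result event reuses the shape from send_result above.

```python
import json


def queue_for_review(store, session_id, tool_use_id, tool_input) -> bool:
    """Phase 1 (hypothetical webhook side): persist the escalation once and return."""
    if tool_use_id in store:
        return False  # already queued, so ignore duplicates
    store[tool_use_id] = {"session_id": session_id, "input": tool_input, "status": "waiting"}
    return True


def resume(store, tool_use_id, human_decision, send) -> bool:
    """Phase 2 (hypothetical reviewer side): post the verdict so the session continues."""
    entry = store[tool_use_id]
    if entry["status"] != "waiting":
        return False  # already answered
    event = {
        "type": "user.custom_tool_result",
        "custom_tool_use_id": tool_use_id,
        "content": [{"type": "text", "text": json.dumps({"human_decision": human_decision})}],
    }
    send(entry["session_id"], [event])
    entry["status"] = "answered"  # set only after send succeeds, so a failed send can be retried
    return True
```

Here send would wrap client.beta.sessions.events.send(session_id=..., events=...). Since the pending case lives in the store rather than in a loop variable, either phase can run in a different process.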

client.beta.sessions.archive(session.id)
client.beta.environments.archive(environment.id)
# Agents are reusable across runs; archiving is optional and permanent.
mongo.close()
print("archived session + environment; closed MongoDB connection")
archived session + environment; closed MongoDB connection

5. Recap

You connected MongoDB Atlas to a Claude Managed Agent and took it from connection to system of record in one build:

  • Connect: three credential-safe data paths (host-side custom tool, self-hosted sandbox, self-hosted MCP), each keeping the MongoDB secret on your side of the boundary.
  • Retrieve: vector, full-text, hybrid RRF, and graph traversal as liftable pipeline builders, defined inline in Section 2.
  • Gate: risky decisions held behind CMA's native requires_action pause until a human decides.
  • Persist: decisions, an append-only audit trail, and AP2 receipts in the same cluster the agent retrieves from.

The integration surface was small: a few lines of pymongo behind a custom tool. Swap the collection and the tools, and the same shape grounds any agent in MongoDB. The retrieval builders, tool handlers, and gate loop are all right here in the notebook; the mongodb_on_cma/ package holds only the setup boilerplate.