Claude Cookbook

Build a data analyst agent with Claude Managed Agents

Build an analyst that turns a CSV into a narrative HTML report with interactive charts, using a sandboxed environment and file mounting.

Charmaine Lee
@charmaine
Jess Yan
@jyan-anthropic
Published on April 8, 2026

Introduction

Every team has someone who gets handed a CSV and asked "what's interesting in here?" In this cookbook you'll build an agent that answers for them: upload a CSV, get back a narrative HTML report with interactive charts.

You'll run it on Claude Managed Agents, Anthropic's hosted runtime for stateful, tool-using agents, built on four core concepts:

  • Agent: the model, system prompt, tools, MCP servers, and skills
  • Environment: a configured container template (packages, network access)
  • Session: a running agent instance within an environment, performing a specific task and generating outputs
  • Events: messages exchanged between your application and the agent (user turns, tool results, status updates)

An agent plus an environment gives you a session. You attach your data to it as resources, then drive it by sending events and reading back the stream.
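
To make the relationship concrete, here is a toy model of the four concepts. The classes and their fields are hypothetical stand-ins, not SDK types; they only show that agents and environments are shared, while resources and events belong to a single session.

```python
from dataclasses import dataclass, field


# Hypothetical stand-ins for illustration only; these are not SDK classes.
@dataclass(frozen=True)
class ToyAgent:
    model: str
    system: str


@dataclass(frozen=True)
class ToyEnvironment:
    pip: tuple[str, ...]


@dataclass
class ToySession:
    agent: ToyAgent
    environment: ToyEnvironment
    resources: list[str] = field(default_factory=list)
    events: list[dict] = field(default_factory=list)

    def send(self, text: str) -> None:
        # Each user turn is recorded on this session only.
        self.events.append(
            {"type": "user.message", "content": [{"type": "text", "text": text}]}
        )


# One agent and one environment back two independent sessions.
toy_agent = ToyAgent(model="some-model", system="You are a data analyst.")
toy_env = ToyEnvironment(pip=("pandas", "plotly"))
first = ToySession(toy_agent, toy_env, resources=["a.csv"])
second = ToySession(toy_agent, toy_env, resources=["b.csv"])
first.send("What's interesting in here?")

print(first.agent is second.agent, len(first.events), len(second.events))  # True 1 0
```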

Anthropic handles the sandbox, tool execution, and context management for you. If you need full control over the agent loop and deployment, try the Claude Agent SDK instead.

What you'll learn

By the end of this cookbook you'll be able to:

  • Set up a reusable environment and agent for data analysis
  • Hand the agent a dataset to work with
  • Watch the agent's progress as it runs
  • Download the report and any other files it produced

Prerequisites

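Install the dependencies, then create the client. The client reads ANTHROPIC_API_KEY from the environment, so export it in your shell or put it in a local .env file for load_dotenv() to pick up: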

%%capture
%pip install -q "anthropic>=2.0.0" python-dotenv

from pathlib import Path

from anthropic import Anthropic
from dotenv import load_dotenv, set_key

load_dotenv()
client = Anthropic()
MODEL = "claude-sonnet-5-5"
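
If you want a missing key to fail loudly before the first request, a small preflight check works. This sketch assumes you authenticate with the ANTHROPIC_API_KEY variable; require_api_key is a hypothetical helper, not part of the SDK.

```python
import os
from collections.abc import Mapping


# Hypothetical helper; assumes API-key auth via ANTHROPIC_API_KEY.
def require_api_key(environ: Mapping[str, str] = os.environ) -> str:
    key = environ.get("ANTHROPIC_API_KEY", "").strip()
    if not key:
        raise RuntimeError("Set ANTHROPIC_API_KEY in your shell or .env file.")
    return key


# Demo against a plain dict with a dummy value instead of the real environment.
demo_key = require_api_key({"ANTHROPIC_API_KEY": " dummy-key "})
print(demo_key)  # dummy-key
```

Call require_api_key() with no arguments right after load_dotenv() to check the real environment.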

1. Create an environment

An environment is a reusable container spec. Declaring pandas and plotly here means every session starts with them preinstalled, so the agent can begin analyzing immediately instead of running pip install first.

Networking is unrestricted here so the agent can load plotly from its CDN. That setting also lets the agent reach any host on the internet, so use a host allowlist in production.

env = client.beta.environments.create(
    name="cookbook-data-analyst-env",
    config={
        "type": "cloud",
        "networking": {"type": "unrestricted"},
        "packages": {
            "type": "packages",
            "pip": ["pandas", "plotly"],
        },
    },
)
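
A production variant might restrict the container to the plotly CDN and package managers. This sketch uses the "limited" networking type with the "allowed_hosts" and "allow_package_managers" keys from the environments reference, and allowlist_config is a hypothetical helper.

```python
# Hypothetical helper.
def allowlist_config(hosts: list[str]) -> dict:
    return {
        "type": "cloud",
        # Deduplicate and sort so the config is stable across runs.
        "networking": {
            "type": "limited",
            "allow_package_managers": True,
            "allowed_hosts": sorted(set(hosts)),
        },
        "packages": {"type": "packages", "pip": ["pandas", "plotly"]},
    }


prod_config = allowlist_config(["cdn.plot.ly"])
print(prod_config["networking"])
```

You would pass the result as config= in the same environments.create call.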

2. Create the agent

An agent pairs a model with a system prompt and a set of tools. Most of the output quality comes from the system prompt; this one pushes for narrative structure, findings backed by specific figures, and the right pattern for embedding multiple plotly charts in one HTML file.
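
That embedding pattern is roughly: load plotly.js once in the page head, then paste in one HTML fragment per chart. The sketch below uses placeholder divs in place of real charts so it runs without plotly; build_report is a hypothetical helper and the pinned CDN version is an assumption.

```python
from html import escape

# Assumed version; pick the plotly.js release that matches your plotly package.
PLOTLY_CDN = "https://cdn.plot.ly/plotly-2.35.2.min.js"


# Hypothetical helper: each section is (paragraph text, chart HTML fragment).
def build_report(title: str, sections: list[tuple[str, str]]) -> str:
    body = "\n".join(f"<p>{escape(text)}</p>\n{chart}" for text, chart in sections)
    return (
        "<!DOCTYPE html>\n<html>\n<head>\n<meta charset='utf-8'>\n"
        f"<title>{escape(title)}</title>\n"
        # plotly.js is loaded exactly once, before any chart fragment.
        f"<script src='{PLOTLY_CDN}'></script>\n"
        f"</head>\n<body>\n<h1>{escape(title)}</h1>\n{body}\n</body>\n</html>"
    )


# Placeholders. With plotly, each fragment would come from
# fig.to_html(include_plotlyjs=False, full_html=False).
demo_sections = [(f"Finding {i}", f"<div id='chart-{i}'></div>") for i in range(1, 4)]
demo_html = build_report("Sales & regions", demo_sections)
print(demo_html.count(PLOTLY_CDN))  # 1
```

Passing include_plotlyjs=False matters because the default inlines the multi-megabyte plotly.js bundle into every fragment.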

agent_toolset_20260401 provides eight tools: bash, read, write, edit, glob, grep, web_fetch, and web_search. Here the two web tools are disabled because the analysis needs only the uploaded data; the other six run under always_allow.

ANALYST_SYSTEM_PROMPT = """\
You are a senior data analyst producing a publication-quality report.

## Style
- Professional and precise. Let the data speak with concrete numbers.
- Short paragraphs (2-3 sentences) between charts.
- Lead with the most actionable finding.

## Execution
- Write .py scripts and run them with `python3 script.py`.
- Sample large tables (`nrows=` / `.sample()`) instead of loading everything.
- Sanity-check key metrics before building narrative around them.

## Charts
- Build each chart as its own `go.Figure()`, embed with
  `fig.to_html(include_plotlyjs=False, full_html=False)`, and load plotly
  from the CDN once in <head>.
- Always set `marker_color` and `template='simple_white'`.

## Output
Write a single self-contained `report.html` to /mnt/session/outputs/
with inline CSS, 3+ embedded plotly charts, and a closing section of
actionable recommendations. Confirm "Saved: report.html" when done.
"""

agent = client.beta.agents.create(
    name="cookbook-data-analyst",
    # Tells Anthropic which cookbook this agent came from. Safe to remove.
    metadata={"anthropic_cookbook": "claude-cookbooks/data-analyst-agent"},
    model=MODEL,
    system=ANALYST_SYSTEM_PROMPT,
    tools=[
        {
            "type": "agent_toolset_20260401",
            # default_config applies to every tool in the set;
            # entries in configs override specific tools.
            "default_config": {
                "enabled": True,
                "permission_policy": {"type": "always_allow"},
            },
            "configs": [
                {"name": "web_search", "enabled": False},
                {"name": "web_fetch", "enabled": False},
            ],
        }
    ],
)
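
To see which tools end up enabled, you can resolve default_config and configs locally. default_config applies to every tool in the set and entries in configs override specific tools; effective_config is a hypothetical helper.

```python
TOOL_NAMES = ["bash", "read", "write", "edit", "glob", "grep", "web_fetch", "web_search"]


# Hypothetical helper; applies each tool's configs entry over default_config.
def effective_config(toolset: dict) -> dict[str, dict]:
    overrides = {c["name"]: c for c in toolset.get("configs", [])}
    resolved = {}
    for name in TOOL_NAMES:
        # Drop "name" so only settings are layered over the defaults.
        extra = {k: v for k, v in overrides.get(name, {}).items() if k != "name"}
        resolved[name] = {**toolset["default_config"], **extra}
    return resolved


demo_toolset = {
    "default_config": {"enabled": True, "permission_policy": {"type": "always_allow"}},
    "configs": [
        {"name": "web_search", "enabled": False},
        {"name": "web_fetch", "enabled": False},
    ],
}
enabled = [n for n, cfg in effective_config(demo_toolset).items() if cfg["enabled"]]
print(enabled)  # ['bash', 'read', 'write', 'edit', 'glob', 'grep']
```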

3. Upload the dataset

The included sample CSV has 50 rows, so the analysis completes in a few minutes. You can swap in any CSV (or a zip of CSVs) here. The flow stays the same, but update the content type for a zip and the column list in the step 4 prompt to match your data.

DATA_PATH = Path("example_data/data_analyst_agent/sales_data.csv")

with DATA_PATH.open("rb") as f:
    dataset = client.beta.files.upload(file=(DATA_PATH.name, f, "text/csv"))

print(f"Uploaded {DATA_PATH.name} ({dataset.size_bytes} bytes) as {dataset.id}")

Uploaded sales_data.csv (2833 bytes) as file_011CZqKKomgL45BLo2J8K5X9
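
For the zip case, one approach is to bundle a folder of CSVs and choose the content type from the file extension. Both helpers and the file names below are hypothetical.

```python
import tempfile
import zipfile
from pathlib import Path

# Standard media types for CSV and zip files.
CONTENT_TYPES = {".csv": "text/csv", ".zip": "application/zip"}


# Hypothetical helper: zip every top-level CSV in folder into dest.
def bundle_csvs(folder: Path, dest: Path) -> Path:
    csvs = sorted(folder.glob("*.csv"))
    if not csvs:
        raise FileNotFoundError(f"No CSV files in {folder}")
    with zipfile.ZipFile(dest, "w", zipfile.ZIP_DEFLATED) as zf:
        for path in csvs:
            zf.write(path, arcname=path.name)  # store bare names, no directories
    return dest


# Hypothetical helper: map a file extension to its upload content type.
def content_type(path: Path) -> str:
    return CONTENT_TYPES[path.suffix.lower()]


# Demo on two throwaway files.
with tempfile.TemporaryDirectory() as tmp:
    folder = Path(tmp)
    for name in ("orders.csv", "returns.csv"):
        (folder / name).write_text("id\n1\n")
    bundle = bundle_csvs(folder, folder / "data.zip")
    with zipfile.ZipFile(bundle) as zf:
        names = zf.namelist()

print(names, content_type(bundle))  # ['orders.csv', 'returns.csv'] application/zip
```

Point DATA_PATH at the zip, pass content_type(DATA_PATH) in place of "text/csv", and tell the agent in the prompt that the file is an archive.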

4. Create a session and send the task

A session binds the agent to the environment and any mounted files. Passing {"type": "agent", "id": ..., "version": ...} reuses the versioned agent you created above. resources mounts the uploaded file at the given absolute path inside the container.

After creating the session, send a user.message event with the task. The agent will start working immediately.
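
Both payloads are plain dicts, so small builders keep them consistent if you mount more than one file. The dict shapes mirror this notebook's calls; the helper names and file IDs are hypothetical. A session can mount several files, one resources entry per file.

```python
from pathlib import PurePosixPath

# PurePosixPath keeps forward slashes even when the notebook runs on Windows.
UPLOADS = PurePosixPath("/mnt/session/uploads")


# Hypothetical helper: maps {filename: file_id} to one resource entry per file.
def file_resources(uploads: dict[str, str]) -> list[dict]:
    return [
        {"type": "file", "file_id": file_id, "mount_path": str(UPLOADS / name)}
        for name, file_id in uploads.items()
    ]


# Hypothetical helper: wraps text in a user.message event.
def user_message(text: str) -> dict:
    return {"type": "user.message", "content": [{"type": "text", "text": text}]}


demo_resources = file_resources({"orders.csv": "file_a", "returns.csv": "file_b"})
print(demo_resources[0]["mount_path"])  # /mnt/session/uploads/orders.csv
```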

MOUNT_PATH = f"/mnt/session/uploads/{DATA_PATH.name}"

session = client.beta.sessions.create(
    environment_id=env.id,
    agent={"type": "agent", "id": agent.id, "version": agent.version},
    resources=[{"type": "file", "file_id": dataset.id, "mount_path": MOUNT_PATH}],
    title="Sales analysis",
)

ANALYSIS_PROMPT = f"""\
Analyze the e-commerce orders in {MOUNT_PATH}.

Columns: order_id, customer_id, product, category, price, quantity,
order_date, region.

Focus on revenue by category and region, repeat-customer behavior, and
one surprising pattern. Produce report.html per your system instructions.
"""

client.beta.sessions.events.send(
    session.id,
    events=[
        {"type": "user.message", "content": [{"type": "text", "text": ANALYSIS_PROMPT}]},
    ],
)
print(f"Session {session.id} running")

Session sesn_011CZqKKqyPRph9J5khKLn6u running
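
While the agent works, you can compute a local baseline to check its headline numbers against. This sketch assumes price is a unit price (revenue = price × quantity) and that a repeat customer has more than one distinct order_id. The helpers are hypothetical and the rows are made up, not taken from the sample CSV.

```python
import csv
import io
from collections import defaultdict


# Hypothetical helper; assumes revenue = unit price * quantity.
def revenue_by(rows: list[dict], key: str) -> dict[str, float]:
    totals: defaultdict[str, float] = defaultdict(float)
    for row in rows:
        totals[row[key]] += float(row["price"]) * int(row["quantity"])
    return dict(totals)


# Hypothetical helper: share of customers with more than one distinct order.
def repeat_rate(rows: list[dict]) -> float:
    orders: defaultdict[str, set] = defaultdict(set)
    for row in rows:
        orders[row["customer_id"]].add(row["order_id"])
    return sum(len(ids) > 1 for ids in orders.values()) / len(orders)


# Made-up rows for illustration only.
SAMPLE = """order_id,customer_id,category,price,quantity,region
1,c1,Books,10.00,2,East
2,c1,Toys,5.00,1,East
3,c2,Books,10.00,1,West
"""
rows = list(csv.DictReader(io.StringIO(SAMPLE)))
print(revenue_by(rows, "category"))  # {'Books': 30.0, 'Toys': 5.0}
print(revenue_by(rows, "region"))  # {'East': 25.0, 'West': 10.0}
print(repeat_rate(rows))  # 0.5
```

To run it on your data, build rows from csv.DictReader over DATA_PATH instead of SAMPLE.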

5. Stream the run

Open the session in the Console under Sessions to watch every event, tool call, and token count live:

[Image: session trace in the Console]

The helper below tails the same event stream, printing agent.message text and agent.tool_use calls as they arrive, and returns on session.status_idle.

def wait_for_idle(session_id: str) -> None:
    for ev in client.beta.sessions.events.stream(session_id):
        t = ev.type
        if t == "agent.message":
            # Print a preview of each text block.
            for block in ev.content:
                if block.type == "text":
                    text = block.text
                    print(text[:300] + ("..." if len(text) > 300 else ""))
        elif t in ("agent.tool_use", "agent.mcp_tool_use"):
            # Show only the tool name; the Console trace has the details.
            print(f" [{ev.name}]")
        elif t == "session.status_idle":
            return
        elif t == "session.status_terminated":
            raise RuntimeError(
                "Session terminated before going idle. "
                f"Trace: https://platform.claude.com/sessions/{session_id}"
            )


wait_for_idle(session.id)
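
One gap in wait_for_idle: if the stream closes without either status event, the loop ends and the function returns as if the run succeeded. A variant that takes any iterable of events can flag that case and be tested offline. The collect_run helper is hypothetical, and the fake events assume only the attributes the helper above already reads.

```python
from collections.abc import Iterable
from types import SimpleNamespace as Fake


# Hypothetical helper: returns (message texts, tool names) once the session is idle.
def collect_run(events: Iterable) -> tuple[list[str], list[str]]:
    texts, tools = [], []
    for ev in events:
        if ev.type == "agent.message":
            texts.extend(b.text for b in ev.content if b.type == "text")
        elif ev.type in ("agent.tool_use", "agent.mcp_tool_use"):
            tools.append(ev.name)
        elif ev.type == "session.status_idle":
            return texts, tools
        elif ev.type == "session.status_terminated":
            raise RuntimeError("Session terminated before going idle.")
    # Reached only if the stream ended with no status event.
    raise RuntimeError("Stream ended before the session went idle.")


# Fake events stand in for the live stream.
demo_events = [
    Fake(type="agent.tool_use", name="bash"),
    Fake(type="agent.message", content=[Fake(type="text", text="Saved: report.html")]),
    Fake(type="session.status_idle"),
]
print(collect_run(demo_events))  # (['Saved: report.html'], ['bash'])
```

Against a live session, pass client.beta.sessions.events.stream(session.id) as the argument.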

6. Retrieve the report

Anything the agent writes to /mnt/session/outputs/ is persisted and surfaced via the Files API with scope_id=<session_id>. Files written elsewhere in the container are not persisted.

The Files API is a separate beta feature, so filtering by scope_id also requires the Managed Agents beta header.

outputs = client.beta.files.list(scope_id=session.id, betas=["managed-agents-2026-04-01"])
for f in outputs.data:
    print(f.filename, f.size_bytes)

# The list also includes the mounted input CSV; pick out the report.
report = next((f for f in outputs.data if f.filename == "report.html"), None)
if report is None:
    raise RuntimeError(f"report.html not found. Files: {[f.filename for f in outputs.data]}")

content = client.beta.files.download(report.id)
Path("report.html").write_bytes(content.read())
print("Downloaded report.html")

report.html 53728
sales_data.csv 2833
Downloaded report.html
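
If the agent produced more than the report, you can save everything except the input. In this sketch save_outputs is a hypothetical helper, the download function is injected so it runs offline, and the fake file list assumes only the id and filename attributes used above.

```python
import tempfile
from collections.abc import Callable, Iterable
from pathlib import Path
from types import SimpleNamespace as Fake


# Hypothetical helper: write each listed file to dest unless its name is in skip.
def save_outputs(
    files: Iterable, download: Callable[[str], bytes], dest: Path, skip: set[str]
) -> list[str]:
    dest.mkdir(parents=True, exist_ok=True)
    saved = []
    for f in files:
        name = Path(f.filename).name  # drop any directory components
        if name in skip:
            continue
        (dest / name).write_bytes(download(f.id))
        saved.append(name)
    return saved


# Fake listing and contents stand in for the Files API.
demo_files = [Fake(id="a", filename="report.html"), Fake(id="b", filename="sales_data.csv")]
demo_blobs = {"a": b"<html></html>", "b": b"id\n"}
with tempfile.TemporaryDirectory() as tmp:
    saved = save_outputs(demo_files, demo_blobs.__getitem__, Path(tmp), {"sales_data.csv"})
    written = (Path(tmp) / "report.html").read_bytes()

print(saved)  # ['report.html']
```

With the real client, pass outputs.data, lambda fid: client.beta.files.download(fid).read(), a destination folder, and {DATA_PATH.name}.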

7. Clean up and next steps

You create the agent and environment once and reuse them across runs; you create a new session for each conversation. Now that you have the report, archive this session to release its container. The lines below save the agent and environment IDs to .env so slack_data_bot.ipynb can start new sessions with them.
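
Since .env may also hold your API key, it is worth checking that git ignores it. The hypothetical is_ignored helper below only approximates gitignore matching for a file at the repo root; git check-ignore .env gives the authoritative answer.

```python
from fnmatch import fnmatchcase


# Hypothetical helper; approximates gitignore rules for a repo-root file only.
def is_ignored(name: str, gitignore_text: str) -> bool:
    ignored = False
    for raw in gitignore_text.splitlines():
        line = raw.strip()
        if not line or line.startswith("#"):
            continue  # blank lines and comments never match
        negated = line.startswith("!")
        pattern = line.removeprefix("!").removeprefix("/")
        if fnmatchcase(name, pattern):
            ignored = not negated  # the last matching rule wins
    return ignored


print(is_ignored(".env", "# secrets\n.env\n"))  # True
print(is_ignored(".env", "*.pyc\n"))  # False
```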

Warning: make sure .env is listed in .gitignore before running the next cell, and never commit it.

client.beta.sessions.archive(session.id)

set_key(".env", "ANALYST_ENV_ID", env.id)
set_key(".env", "ANALYST_AGENT_ID", agent.id)
set_key(".env", "ANALYST_AGENT_VERSION", str(agent.version))
print("Saved ANALYST_ENV_ID, ANALYST_AGENT_ID, ANALYST_AGENT_VERSION to .env")

Saved ANALYST_ENV_ID, ANALYST_AGENT_ID, ANALYST_AGENT_VERSION to .env
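
A later script could turn those saved values back into sessions.create arguments along these lines. This is a sketch, not what slack_data_bot.ipynb does: session_kwargs and the demo IDs are hypothetical, and converting the version back to an integer is an assumption about its type.

```python
from collections.abc import Mapping

KEYS = ("ANALYST_ENV_ID", "ANALYST_AGENT_ID", "ANALYST_AGENT_VERSION")


# Hypothetical helper: rebuild the arguments used in step 4 from saved IDs.
def session_kwargs(environ: Mapping[str, str], file_id: str, filename: str) -> dict:
    missing = [k for k in KEYS if not environ.get(k)]
    if missing:
        raise KeyError(f"Missing from environment: {missing}")
    return {
        "environment_id": environ["ANALYST_ENV_ID"],
        "agent": {
            "type": "agent",
            "id": environ["ANALYST_AGENT_ID"],
            # Assumption: the version is an integer; .env stores it as a string.
            "version": int(environ["ANALYST_AGENT_VERSION"]),
        },
        "resources": [
            {
                "type": "file",
                "file_id": file_id,
                "mount_path": f"/mnt/session/uploads/{filename}",
            }
        ],
    }


# Placeholder IDs for illustration.
demo_environ = dict(zip(KEYS, ("env_demo", "agent_demo", "1")))
kwargs = session_kwargs(demo_environ, "file_demo", "orders.csv")
print(kwargs["agent"])  # {'type': 'agent', 'id': 'agent_demo', 'version': 1}
```

After load_dotenv(), pass os.environ and unpack the result into client.beta.sessions.create(**kwargs).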

You've built and run a data analyst agent end to end: a reusable environment and agent, a session that mounted your CSV, a live event stream, and a downloaded HTML report.

