Claude Cookbook

Build a Slack data analyst bot with Claude Managed Agents

Mention the bot with a CSV to get an analysis report in-thread, with multi-turn follow-ups on the same session.

Charmaine Lee
@charmaine
Published on April 8, 2026

Introduction

You'll wrap the agent from data_analyst_agent.ipynb in a Slack bot built with Bolt for Python, Slack's official framework for building apps. Mention the bot with a question and a CSV attachment to get a narrative report posted back to the thread. Follow-up messages continue the same session.

user: @databot what's driving Q1 revenue? [sales.csv]
│
▼
bot uploads the CSV and starts an agent session
│
▼
bot streams the agent's progress back to the thread
│
▼
bot posts the finished report to the thread

What you'll learn

  • Kick off an agent run from a Slack mention
  • Show the agent's progress as thread updates
  • Post the finished report back to the thread
  • Keep the conversation going with follow-up replies

Prerequisites

  1. Run the install cell below.

  2. Create a Slack app: choose Create New App → From a manifest, paste slack_app_manifest.yaml, and install it to your workspace. The manifest enables Socket Mode (Slack delivers events over a WebSocket, so you don't need a public URL) and the required scopes. Then grab two tokens:

    • OAuth & Permissions → copy the Bot User OAuth Token (xoxb-...)
    • Basic Information → App-Level Tokens → generate one with scope connections:write (xapp-...)

    In a channel you want the bot in, run /invite @databot.

  3. Run data_analyst_agent.ipynb, which saves ANALYST_ENV_ID, ANALYST_AGENT_ID, and ANALYST_AGENT_VERSION to .env.

The setup cell below prompts for your Slack tokens and saves them to .env so you don't have to re-enter them after a restart. To skip the prompt, add SLACK_BOT_TOKEN and SLACK_APP_TOKEN to .env beforehand. .env is already in .gitignore; never commit it to version control. You can follow the code without a Slack workspace, since each section explains what it does, but you'll need one to run the bot.

%%capture
%pip install -q "anthropic>=2.0.0" python-dotenv slack_bolt requests markdown-to-mrkdwn

import io
import os
import threading
from getpass import getpass

import requests
from anthropic import Anthropic
from dotenv import load_dotenv, set_key
from markdown_to_mrkdwn import SlackMarkdownConverter
from slack_bolt import App
from slack_bolt.adapter.socket_mode import SocketModeHandler

load_dotenv(override=True)

# Prompt for Slack tokens on first run and save them to .env.
for key in ("SLACK_BOT_TOKEN", "SLACK_APP_TOKEN"):
    if not os.environ.get(key):
        os.environ[key] = getpass(f"{key}: ")
        set_key(".env", key, os.environ[key])

# Anthropic() reads ANTHROPIC_API_KEY from the environment.
client = Anthropic()
app = App(token=os.environ["SLACK_BOT_TOKEN"])

# Fail early if the data analyst notebook hasn't saved its IDs yet.
for key in ("ANALYST_ENV_ID", "ANALYST_AGENT_ID", "ANALYST_AGENT_VERSION"):
    if not os.environ.get(key):
        raise RuntimeError(f"{key} not set. Run data_analyst_agent.ipynb first.")

# Set these from the IDs saved by the data analyst notebook. Reusing
# the agent and environment avoids re-provisioning on every bot restart.
ANALYST_AGENT = {
    "id": os.environ["ANALYST_AGENT_ID"],
    "version": int(os.environ["ANALYST_AGENT_VERSION"]),
}
ANALYST_ENV_ID = os.environ["ANALYST_ENV_ID"]

# thread_ts -> session_id, so follow-ups land in the same session.
# Sessions stay open for replies. In production, persist this and
# archive sessions when threads go stale.
thread_sessions: dict[str, str] = {}

# Converts the agent's Markdown into Slack's mrkdwn format.
mrkdwn = SlackMarkdownConverter()
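
The two Slack tokens are easy to swap when you paste them. Here is a minimal sketch of a sanity check, assuming your tokens use the xoxb- and xapp- prefixes from the prerequisites (rotating tokens may look different). token_problems is a hypothetical helper, not part of Bolt.

```python
from collections.abc import Mapping

# Assumption: non-rotating tokens with the prefixes listed in the prerequisites.
EXPECTED_PREFIXES = {"SLACK_BOT_TOKEN": "xoxb-", "SLACK_APP_TOKEN": "xapp-"}


def token_problems(env: Mapping[str, str]) -> list[str]:
    """Hypothetical helper: describe missing or mismatched Slack tokens."""
    problems = []
    for key, prefix in EXPECTED_PREFIXES.items():
        value = env.get(key, "")
        if not value:
            problems.append(f"{key} is not set")
        elif not value.startswith(prefix):
            problems.append(f"{key} should start with {prefix}")
    return problems


# Placeholder values with the two tokens swapped.
swapped = {"SLACK_BOT_TOKEN": "xapp-placeholder", "SLACK_APP_TOKEN": "xoxb-placeholder"}
print(token_problems(swapped))
# ['SLACK_BOT_TOKEN should start with xoxb-', 'SLACK_APP_TOKEN should start with xapp-']
```

Calling token_problems(os.environ) before creating App would turn a swapped token into a readable message instead of an authentication error.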

1. Start a session when the bot is mentioned

Bolt passes an ack callback into every handler; calling it tells Slack the event was received. Slack retries anything not acknowledged within three seconds, so on_mention calls ack() immediately and hands the slow work (file upload, session creation, streaming) to start_analysis on a background thread.
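
The ordering is easier to see without Slack in the loop. This is a minimal sketch using only the standard library: handler, slow_work, and the lambda standing in for ack are hypothetical stand-ins, and a threading.Event simulates work that takes a while.

```python
import threading

log: list[str] = []
release = threading.Event()  # simulates a long-running analysis


def slow_work(question: str) -> None:
    """Hypothetical stand-in for start_analysis."""
    release.wait()  # blocks until the "analysis" is allowed to finish
    log.append(f"done: {question}")


def handler(event: dict, ack) -> threading.Thread:
    """Hypothetical stand-in for on_mention: ack first, then offload."""
    ack()
    worker = threading.Thread(target=slow_work, args=(event["text"],))
    worker.start()
    return worker


worker = handler({"text": "Q1 revenue?"}, ack=lambda: log.append("ack"))
log.append("handler returned")  # reached while slow_work is still blocked
release.set()
worker.join()
print(log)  # ['ack', 'handler returned', 'done: Q1 revenue?']
```

The handler returns while the worker is still waiting, so the length of the analysis has no effect on the acknowledgment.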

Each mention creates a session you can open in the Console under Sessions to watch the full trace.

@app.event("app_mention")
def on_mention(event, say, ack):
    ack()
    channel = event["channel"]
    thread_ts = event.get("thread_ts") or event["ts"]
    # Mention text arrives as "<@BOTID> question"; drop the mention prefix.
    question = event["text"].split(">", 1)[-1].strip()
    slack_file = (event.get("files") or [None])[0]

    say(text="On it. Analyzing now.", thread_ts=thread_ts)

    # Run the slow work in a background thread so this handler
    # returns within Slack's 3s limit.
    threading.Thread(
        target=start_analysis, args=(channel, thread_ts, question, slack_file)
    ).start()


def start_analysis(channel: str, thread_ts: str, question: str, slack_file: dict | None) -> None:
    try:
        # If the mention had a file attached, pull it from Slack and
        # re-upload to the Anthropic Files API so the session can mount it.
        resources = []
        if slack_file:
            resp = requests.get(
                slack_file["url_private"],
                headers={"Authorization": f"Bearer {app.client.token}"},
                timeout=30,
            )
            resp.raise_for_status()
            mime = slack_file.get("mimetype", "text/csv")
            uploaded = client.beta.files.upload(
                file=(slack_file["name"], io.BytesIO(resp.content), mime)
            )
            mount = "/mnt/session/uploads/data.csv"
            resources.append({"type": "file", "file_id": uploaded.id, "mount_path": mount})
            question += f"\n\nThe data is mounted at {mount}."

        # One session per Slack thread. Store the thread coordinates in
        # metadata so anyone reading the event stream knows where to reply.
        session = client.beta.sessions.create(
            environment_id=ANALYST_ENV_ID,
            agent={"type": "agent", **ANALYST_AGENT},
            resources=resources,
            # Titles are capped at 80 chars and can't contain Unicode
            # control/format characters (Slack sometimes inserts them).
            title="".join(c for c in question if c.isprintable())[:80],
            metadata={"slack_channel": channel, "slack_thread_ts": thread_ts},
        )
        thread_sessions[thread_ts] = session.id

        # Send the question as a user.message event. The agent starts
        # working immediately; relay_stream posts its progress to the thread.
        client.beta.sessions.events.send(
            session.id,
            events=[{"type": "user.message", "content": [{"type": "text", "text": question}]}],
        )
        relay_stream(session.id, channel, thread_ts)
    except Exception as e:
        app.client.chat_postMessage(
            channel=channel, thread_ts=thread_ts, text=f"Analysis failed: {type(e).__name__}: {e}"
        )
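
The text cleanup above assumes the bot's mention comes first, and isprintable() drops newlines without leaving a space behind. If that matters for your channels, here is a minimal sketch of stricter versions. strip_mention, session_title, and the user IDs are hypothetical; it assumes you know the bot's own user ID.

```python
import re


def strip_mention(text: str, bot_user_id: str) -> str:
    """Hypothetical helper: remove only the bot's mention, wherever it appears."""
    pattern = rf"\s*<@{re.escape(bot_user_id)}>\s*"
    return re.sub(pattern, " ", text).strip()


def session_title(question: str, limit: int = 80) -> str:
    """Hypothetical helper: build a single-line, printable title."""
    spaced = " ".join(question.split())  # newlines and tabs become single spaces
    return "".join(c for c in spaced if c.isprintable())[:limit]


text = "ask <@U2> then <@UBOT> compare Q1"  # placeholder user IDs
print(text.split(">", 1)[-1].strip())  # then <@UBOT> compare Q1
print(strip_mention(text, "UBOT"))  # ask <@U2> then compare Q1

# \u200b is a zero-width space, a Unicode format character.
print(session_title("Q1\u200b revenue?\n\nThe data"))  # Q1 revenue? The data
```

In the running bot, app.client.auth_test()["user_id"] returns the bot's user ID, so you could look it up once at startup.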

2. Relay progress and results to the thread

The relay_stream function defined below bridges the two APIs: it reads the Anthropic session event stream and posts to Slack. It loops until the session goes idle, then posts the final summary and uploads any files the agent wrote. If the session terminates instead, it posts a link to the trace and stops.
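
To see which events lead to which posts, you can replay a fake stream offline. This minimal sketch mirrors the branching in relay_stream but returns messages instead of sending them. posts_for_turn and the SimpleNamespace events are hypothetical stand-ins that carry only the fields relay_stream reads.

```python
from types import SimpleNamespace as NS


def posts_for_turn(events) -> list[str]:
    """Hypothetical offline version of the relay loop."""
    posts: list[str] = []
    summary = ""
    posted_progress = False
    for ev in events:
        if ev.type == "agent.message":
            for block in ev.content:
                if block.type == "text" and block.text.strip():
                    summary = block.text  # later text replaces earlier text
        elif ev.type == "agent.tool_use" and not posted_progress:
            posts.append("Running analysis...")
            posted_progress = True
        elif ev.type == "session.status_idle":
            break
        elif ev.type == "session.status_terminated":
            posts.append("Session terminated unexpectedly.")
            return posts  # skip the summary on failure
    if summary:
        posts.append(summary)
    return posts


def message(text: str) -> NS:
    """Build a fake agent.message event with one text block."""
    return NS(type="agent.message", content=[NS(type="text", text=text)])


fake_stream = [
    message("Let me look at the file."),
    NS(type="agent.tool_use"),
    NS(type="agent.tool_use"),
    message("Final summary."),
    NS(type="session.status_idle"),
]
print(posts_for_turn(fake_stream))  # ['Running analysis...', 'Final summary.']
```

Two tool calls produce one progress post, and only the last text block reaches the thread.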

files.list(scope_id=...) returns every file in the session: both the uploaded CSV and anything the agent wrote. relay_stream skips files where downloadable is false, so only agent-generated outputs (the report, charts) are posted back to Slack, not the user's own input.
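
Because the listing covers the whole session, a follow-up turn can also return files that an earlier turn already posted. A minimal sketch of filtering those out is to remember the IDs you have sent. FakeFile, new_outputs, and the IDs are hypothetical.

```python
from typing import NamedTuple


class FakeFile(NamedTuple):
    """Hypothetical stand-in for an entry returned by files.list."""

    id: str
    filename: str
    downloadable: bool


posted_ids: dict[str, set[str]] = {}  # session_id -> file IDs already returned


def new_outputs(session_id: str, files: list[FakeFile]) -> list[FakeFile]:
    """Return agent outputs not yet seen for this session, and record them."""
    seen = posted_ids.setdefault(session_id, set())
    fresh = [f for f in files if f.downloadable and f.id not in seen]
    seen.update(f.id for f in fresh)
    return fresh


turn_1 = [FakeFile("f1", "sales.csv", False), FakeFile("f2", "report.html", True)]
turn_2 = turn_1 + [FakeFile("f3", "chart.png", True)]

first = [f.filename for f in new_outputs("session-a", turn_1)]
second = [f.filename for f in new_outputs("session-a", turn_2)]
print(first, second)  # ['report.html'] ['chart.png']
```

This version records IDs before any upload happens; recording each ID only after its upload succeeds would let a failed upload be retried on the next turn.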

def relay_stream(session_id: str, channel: str, thread_ts: str) -> None:
summary = ""
posted_progress = False
for ev in client.beta.sessions.events.stream(session_id):
t = ev.type
if t == "agent.message":
# Keep the latest text block; it becomes the final summary.
for b in ev.content:
if b.type == "text" and b.text.strip():
summary = b.text
elif t == "agent.tool_use" and not posted_progress:
# Post a one-time progress update when the agent starts
# running commands.
app.client.chat_postMessage(
channel=channel, thread_ts=thread_ts, text="Running analysis..."
)
posted_progress = True
elif t == "session.status_idle":
break
elif t == "session.status_terminated":
trace = f"https://platform.claude.com/sessions/{session_id}"
app.client.chat_postMessage(
channel=channel,
thread_ts=thread_ts,
text=f"Session terminated unexpectedly. Trace: {trace}",
)
return
# Turn is done. Post the summary, then upload any generated files.
if summary:
text = mrkdwn.convert(summary)
if len(text) > 3900: # Slack text limit ~4000 chars
text = text[:3900] + "\n_(truncated)_"
app.client.chat_postMessage(channel=channel, thread_ts=thread_ts, text=text)
outputs = client.beta.files.list(scope_id=session_id, betas=["managed-agents-2026-04-01"])
for f in outputs.data:
if not f.downloadable:
continue
content = client.beta.files.download(f.id).read()
app.client.files_upload_v2(
channel=channel, thread_ts=thread_ts, filename=f.filename, content=content
)
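
Truncating keeps the thread short but discards the end of a long summary. As an alternative, here is a minimal sketch that splits the text into several posts at line breaks. split_message is a hypothetical helper that reuses the 3900-character budget from relay_stream.

```python
def split_message(text: str, limit: int = 3900) -> list[str]:
    """Hypothetical helper: split text into chunks of at most `limit` chars."""
    chunks = []
    while len(text) > limit:
        # Prefer the last newline that keeps the chunk within the limit.
        cut = text.rfind("\n", 0, limit + 1)
        if cut <= 0:
            cut = limit  # no usable newline: hard cut
        chunks.append(text[:cut])
        text = text[cut:].lstrip("\n")
    if text:
        chunks.append(text)
    return chunks


print(split_message("aaaa\nbbbb\ncccc", limit=9))  # ['aaaa\nbbbb', 'cccc']
```

You would post each chunk with its own chat_postMessage call. The splitter ignores formatting, so a code block that spans a cut may render incorrectly.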

3. Handle follow-ups in the same session

A reply in the thread becomes another turn in the existing session – you don't need to @mention the bot again. The container filesystem and conversation history persist across turns.
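
Each reply runs on its own background thread, so two quick replies could relay the same session at the same time. A minimal sketch of one way to prevent that is a lock per Slack thread. lock_for, run_turn, fake_turn, and the timestamp are hypothetical.

```python
import threading
import time
from collections.abc import Callable

_locks: dict[str, threading.Lock] = {}
_locks_guard = threading.Lock()  # protects the _locks dict itself


def lock_for(thread_ts: str) -> threading.Lock:
    """Hypothetical helper: one lock per Slack thread, created on first use."""
    with _locks_guard:
        return _locks.setdefault(thread_ts, threading.Lock())


def run_turn(thread_ts: str, turn: Callable[[], None]) -> None:
    """Run a turn only after any other turn in the same thread finishes."""
    with lock_for(thread_ts):
        turn()


stats = {"active": 0, "peak": 0}


def fake_turn() -> None:
    """Stand-in for send + relay; tracks how many turns overlap."""
    stats["active"] += 1
    stats["peak"] = max(stats["peak"], stats["active"])
    time.sleep(0.01)
    stats["active"] -= 1


workers = [
    threading.Thread(target=run_turn, args=("1700000000.000100", fake_turn))
    for _ in range(5)
]
for w in workers:
    w.start()
for w in workers:
    w.join()
print(stats["peak"])  # 1
```

Different Slack threads still run in parallel. A lock does not guarantee that waiting replies run in arrival order; a per-thread queue would be the next step if order matters.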

def continue_session(session_id: str, channel: str, thread_ts: str, text: str) -> None:
    try:
        client.beta.sessions.events.send(
            session_id,
            events=[{"type": "user.message", "content": [{"type": "text", "text": text}]}],
        )
        relay_stream(session_id, channel, thread_ts)
    except Exception as e:
        app.client.chat_postMessage(
            channel=channel, thread_ts=thread_ts, text=f"Analysis failed: {type(e).__name__}: {e}"
        )


@app.event("message")
def on_thread_reply(event, ack):
    ack()
    thread_ts = event.get("thread_ts")
    # Only handle human replies in a thread where we already started
    # a session. Skip edits/deletes and other message subtypes.
    if event.get("subtype"):
        return
    if not thread_ts or event.get("bot_id") or thread_ts not in thread_sessions:
        return
    threading.Thread(
        target=continue_session,
        args=(thread_sessions[thread_ts], event["channel"], thread_ts, event["text"]),
    ).start()
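
One edge case to watch: if a user @mentions the bot inside a thread that already has a session, Slack can deliver both an app_mention and a message event, so the bot may start a new session and continue the old one. This minimal sketch puts both rules in one hypothetical route function. It assumes a reply with an attachment arrives as a message with the file_share subtype, which on_thread_reply skips.

```python
def route(event_type: str, event: dict, sessions: dict[str, str]) -> str:
    """Hypothetical router: return "start", "continue", or "ignore"."""
    known = event.get("thread_ts") in sessions
    if event_type == "app_mention":
        # A text-only mention in a known thread is left to the message path.
        if known and not event.get("files"):
            return "ignore"
        return "start"
    if event_type == "message":
        # Same filters as on_thread_reply. Assumption: attachments carry
        # the file_share subtype, so they are ignored on this path.
        if event.get("subtype") or event.get("bot_id") or not known:
            return "ignore"
        return "continue"
    return "ignore"


sessions = {"100.1": "session-a"}  # placeholder thread_ts and session ID
reply = {"thread_ts": "100.1", "text": "<@UBOT> break it down by region"}

# The same reply, seen through both event types, triggers a single action.
print(route("app_mention", reply, sessions), route("message", reply, sessions))
# ignore continue
```

Under these rules, a mention with a new file still starts a fresh session, since start_analysis mounts files only when it creates a session.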

4. Run the bot

The cell below connects to Slack and starts listening. It blocks while the bot runs – stop it with the ■ interrupt button when you're done.

In any channel the bot is in, mention it with a CSV attached. It posts progress, then the summary and report.html in the thread:

[Screenshot: Slack thread showing the bot's analysis]

Reply in-thread to go deeper on the same data.

SocketModeHandler(app, os.environ["SLACK_APP_TOKEN"]).start()

Next steps

You've wrapped the analyst agent in a Slack bot: mentions start a session, the event stream relays progress to the thread, outputs get uploaded, and replies continue the same conversation.

  • Swap the agent's system prompt in data_analyst_agent.ipynb to change its analysis style. Re-running that notebook creates a new agent and saves its ID to .env, which the bot picks up the next time you restart it.
  • Persist thread_sessions to a database so conversations survive bot restarts.
  • Move the bot out of this notebook: copy the code to a .py file (leave out the %%capture and %pip notebook magics) and deploy it anywhere that can hold a long-lived WebSocket connection.
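
For the persistence step, here is a minimal sketch backed by SQLite from the standard library. SessionStore, its table layout, and the file name are assumptions. It supports the three operations the bot performs on thread_sessions (set, get, and membership), so it could stand in for the dict.

```python
import os
import sqlite3
import tempfile
import threading


class SessionStore:
    """Hypothetical dict-like thread_ts -> session_id map stored in SQLite."""

    def __init__(self, path: str) -> None:
        # Handlers run on several threads, so share one connection behind a lock.
        self._db = sqlite3.connect(path, check_same_thread=False)
        self._lock = threading.Lock()
        with self._lock, self._db:
            self._db.execute(
                "CREATE TABLE IF NOT EXISTS thread_sessions ("
                "thread_ts TEXT PRIMARY KEY, session_id TEXT NOT NULL)"
            )

    def _lookup(self, thread_ts: str):
        with self._lock:
            return self._db.execute(
                "SELECT session_id FROM thread_sessions WHERE thread_ts = ?",
                (thread_ts,),
            ).fetchone()

    def __setitem__(self, thread_ts: str, session_id: str) -> None:
        with self._lock, self._db:  # the connection commits on successful exit
            self._db.execute(
                "INSERT OR REPLACE INTO thread_sessions VALUES (?, ?)",
                (thread_ts, session_id),
            )

    def __getitem__(self, thread_ts: str) -> str:
        row = self._lookup(thread_ts)
        if row is None:
            raise KeyError(thread_ts)
        return row[0]

    def __contains__(self, thread_ts: str) -> bool:
        return self._lookup(thread_ts) is not None

    def close(self) -> None:
        self._db.close()


with tempfile.TemporaryDirectory() as tmp:
    path = os.path.join(tmp, "sessions.db")  # hypothetical file name
    store = SessionStore(path)
    store["100.1"] = "session-a"
    store.close()

    store = SessionStore(path)  # simulates a bot restart
    restored, missing = store["100.1"], "999.9" in store
    store.close()

print(restored, missing)  # session-a False
```

Setting thread_sessions = SessionStore("sessions.db") in the setup cell should leave the handlers unchanged. A bot running on several hosts would need a shared database instead.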