Claude Cookbook

Manage your organization with the Admin API

Invite users, create workspaces, audit API keys, provision service accounts, and read rate limits with client.beta.organization in the Python SDK.

CJ Avilla
@cj-ant
Published on August 26, 2026

Onboarding a team onto the Claude API means the same Console clicks every time: invite each person, create a workspace, add members, check which API keys exist, and set up an identity for CI. Doing that by hand leaves no record and doesn't scale past a few teams.

The Admin API exposes those controls as REST endpoints under /v1/organizations, and the Python SDK wraps them as client.beta.organization. This notebook onboards a team end to end, audits the organization's API keys along the way, and then removes everything it created.

By the end of this notebook, you'll be able to:

  • Authenticate as an organization admin with an OAuth login or a Console Admin API key
  • Invite users, set organization roles, and create a workspace with members
  • Audit the organization's API keys and read its rate limits
  • Create a service account for automation and grant it workspace access

The same calls work unchanged in a provisioning script or a scheduled audit job.

Prerequisites

  • Python fundamentals, and familiarity with Claude Console organizations, workspaces, and API keys
  • Python 3.11+ and anthropic>=1.1.0, the first release with client.beta.organization
  • A Claude Console organization where you hold the admin, owner, or primary_owner role. The Admin API isn't available for individual accounts.
  • Optional: the ant CLI for the OAuth login path

Authenticate as an admin

API keys scoped to a single workspace can't call the Admin API. It accepts three credentials: an org:admin OAuth token, an Admin API key, and a personal or service account key that isn't scoped to one workspace. This notebook uses the first two, and only organization admins can create either:

Credential                             How to get it                                      Coverage
OAuth token with the org:admin scope   ant auth login --profile admin --scope org:admin   Every endpoint in this notebook
Admin API key (sk-ant-admin01-...)     Claude Console → Settings → Admin keys             Everything except service accounts and workload identity federation

The OAuth login opens a browser, asks you to pick the organization, and stores a refreshable token under ~/.config/anthropic/. The SDK loads it when you construct the client with profile="admin".

To use an Admin API key instead, add ANTHROPIC_ADMIN_API_KEY=sk-ant-admin01-... to a .env file next to this notebook. The setup cell uses the key if it's set and falls back to the OAuth profile otherwise.

%%capture
%pip install -U "anthropic>=1.1.0" python-dotenv

import os
import time
from datetime import UTC, datetime
from itertools import islice

import anthropic
from dotenv import load_dotenv

load_dotenv()

ADMIN_KEY = os.getenv("ANTHROPIC_ADMIN_API_KEY")
# The profile name you passed to `ant auth login --profile`.
PROFILE = os.getenv("ANTHROPIC_PROFILE", "admin")
# Only used to pick which rate limit group to print.
MODEL = "claude-sonnet-5-5"

if ADMIN_KEY:
    client = anthropic.Anthropic(api_key=ADMIN_KEY)
else:
    client = anthropic.Anthropic(profile=PROFILE)

org = client.beta.organization.retrieve()
auth = "an Admin API key" if ADMIN_KEY else f"OAuth profile {PROFILE!r}"
print(f"Connected to {org.name} ({org.id}) with {auth}")

Connected to Example Org (1f6e8a52-93c4-4d7b-a1e0-5b2c9d8e4f37) with OAuth profile 'admin'

organization.retrieve() calls GET /v1/organizations/me. Check the name before going further: an admin credential is bound to one organization, and every call that follows reads or writes it.
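
An unattended script can't eyeball the name, so one option is to compare the ID and stop on a mismatch. This is a minimal sketch: require_org is a hypothetical helper, not part of the SDK, and it assumes only the id and name fields that retrieve() returns.

```python
# Hypothetical helper, not part of the SDK.
def require_org(org, expected_id: str):
    """Return org if it matches expected_id, otherwise stop before any write."""
    if org.id != expected_id:
        raise RuntimeError(
            f"Credential is bound to {org.name} ({org.id}), expected {expected_id}"
        )
    return org
```

Call it as require_org(client.beta.organization.retrieve(), expected_id), with the expected ID coming from your own configuration. The ID is a safer check than the name because two organizations could have similar names.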

The rest of the notebook names what it creates after one timestamped team name, so those objects are easy to spot in the Console.

RUN_ID = datetime.now(UTC).strftime("%Y%m%d-%H%M%S")
TEAM = f"research-{RUN_ID}"
print(TEAM)

research-20260826-180659

Invite teammates and set roles

An invite emails the recipient a sign-up link and records the role they get when they accept. For Console organizations the API accepts user, developer, billing, and claude_code_user. The admin role can only be granted in the Console.

Start new members as user, which grants Console and playground access without API keys, and promote them when they need more.

An invite sends a real email. Some organizations accept invites only to their own email domain, and an invite to any other domain returns a 400. The next cell defaults to a placeholder address on an existing admin's domain so it runs in any organization. Set INVITE_EMAIL to a teammate's address to try the full flow.

INVITE_EMAIL = os.getenv("INVITE_EMAIL")
if not INVITE_EMAIL:
    # Invites to other domains return a 400 in organizations that restrict invite domains.
    users = client.beta.organization.users.list(limit=100)
    admin = next((u for u in users if u.role in {"admin", "owner", "primary_owner"}), None)
    if admin is None:
        raise RuntimeError("No admin user to borrow an email domain from. Set INVITE_EMAIL.")
    INVITE_EMAIL = f"new.teammate+{RUN_ID}@{admin.email.split('@', 1)[1]}"

invite = client.beta.organization.invites.create(email=INVITE_EMAIL, role="user")
print(f"{invite.id}  {invite.email}  role={invite.role}  status={invite.status}")
print(f"expires {invite.expires_at:%Y-%m-%d}")

invite_015gWxHNr6h6TdRPZTmuCGnn  new.teammate+20260826-180659@example.com  role=user  status=pending
expires 2026-09-16
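
Because every invite sends a real email, it can help to check a whole roster before sending any of it. The sketch below validates roles against the four that invites accept and skips people who are already members or already invited. plan_invites is a hypothetical helper, and comparing addresses case-insensitively is an assumption.

```python
# Roles the invite endpoint accepts for Console organizations.
INVITABLE_ROLES = {"user", "developer", "billing", "claude_code_user"}


# Hypothetical helper: decides what to send and makes no API calls.
def plan_invites(roster: dict[str, str], known_emails: set[str]) -> list[tuple[str, str]]:
    """Return (email, role) pairs that still need an invite."""
    bad = {email: role for email, role in roster.items() if role not in INVITABLE_ROLES}
    if bad:
        # Fail before anything is sent, so a typo can't leave a half-invited team.
        raise ValueError(f"Roles that can't be set by invite: {bad}")
    # Assumption: email addresses are compared case-insensitively.
    known = {email.lower() for email in known_emails}
    return [(email, role) for email, role in roster.items() if email.lower() not in known]
```

Build known_emails from users.list() and the pending entries in invites.list(), then pass each returned pair to invites.create(email=..., role=...).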

Invites expire after 21 days. invites.list() returns every invite in the organization with its status, and invites.delete() revokes a pending one.

for inv in client.beta.organization.invites.list(limit=100):
    print(f"{inv.email:<45} {inv.role:<16} {inv.status:<9} sent {inv.invited_at:%Y-%m-%d}")

new.teammate+20260826-180659@example.com                 user             pending   sent 2026-08-26

Once someone accepts, they show up in users.list(). The next cell prints the first 10. Filter by email to find one person, then change their role with users.update() or offboard them with users.remove(). Admins can't be removed through the API.

While the invite is pending, the next cell finds no user and skips the promotion, and the membership cell later skips the add. Rerun both cells after the invite is accepted to see those steps take effect.

# Iterating a list call fetches every page, so cap what gets printed.
for user in islice(client.beta.organization.users.list(limit=100), 10):
    print(f"{user.email:<45} {user.role:<16} joined {user.added_at:%Y-%m-%d}")

teammate = next(iter(client.beta.organization.users.list(email=INVITE_EMAIL)), None)
if teammate is None:
    print(f"\n{INVITE_EMAIL} hasn't accepted yet, nothing to promote")
else:
    teammate = client.beta.organization.users.update(teammate.id, role="developer")
    print(f"\n{teammate.email} is now {teammate.role}")

ada@example.com                              admin            joined 2026-06-01

new.teammate+20260826-180659@example.com hasn't accepted yet, nothing to promote
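
Offboarding follows the same lookup-by-email pattern. The sketch below is one way to wrap it. offboard is a hypothetical helper, and it makes two assumptions: users.remove() takes the user ID as its first argument the way users.update() does, and owner and primary_owner fall under the same restriction as admin.

```python
# Assumption: all three roles are treated as admins that the API won't remove.
ADMIN_ROLES = {"admin", "owner", "primary_owner"}


# Hypothetical helper; users_api is client.beta.organization.users.
def offboard(users_api, email: str) -> str:
    """Remove the user with this email and report what happened."""
    user = next(iter(users_api.list(email=email)), None)
    if user is None:
        return "not a member"
    if user.role in ADMIN_ROLES:
        return "skipped: admin"
    # Assumption: remove() takes the user ID positionally, like update().
    users_api.remove(user.id)
    return "removed"
```

Returning a status instead of raising lets a script work through a list of departures and report the skipped ones at the end.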

Create a workspace for the team

Workspaces partition API keys, spend limits, rate limits, and usage reporting inside one organization. One workspace per team or per environment is the usual layout. tags carry your own metadata, such as a cost center, and come back on every read.

workspace = client.beta.organization.workspaces.create(
    name=TEAM,
    tags={"team": "research", "cost-center": "4711"},
)
print(workspace.id, workspace.name, workspace.tags)

wrkspc_01JwQvzr7rXLA5AGx3HKfFUJ research-20260826-180659 {'team': 'research', 'cost-center': '4711'}

workspaces.update() changes the name, display color, or tags. Tags merge with what's already there, and setting a tag to None removes it.

workspace = client.beta.organization.workspaces.update(
    workspace.id, tags={"env": "sandbox", "cost-center": None}
)
print(workspace.tags)

{'env': 'sandbox', 'team': 'research'}
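
Merging means an update can't replace the tag set just by omitting keys. The sketch below models the merge rule locally and builds the payload that would leave a workspace with exactly the tags you want. merge_tags and replace_payload are hypothetical helpers that mirror the behavior described here, not the server's implementation.

```python
# Hypothetical local model of the merge rule: update wins, None deletes.
def merge_tags(current: dict, update: dict) -> dict:
    merged = {**current, **update}
    return {key: value for key, value in merged.items() if value is not None}


# Hypothetical helper: a payload that leaves only the desired tags in place.
def replace_payload(current: dict, desired: dict) -> dict:
    # Keys missing from desired must be sent as None, or the merge keeps them.
    removals = {key: None for key in current if key not in desired}
    return {**removals, **desired}


before = {"team": "research", "cost-center": "4711"}
after = merge_tags(before, {"env": "sandbox", "cost-center": None})
payload = replace_payload(after, {"env": "prod"})
```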

Organization admins and billing users are implicit members of every workspace and don't appear in members.list(). Everyone else needs an explicit workspace role, such as workspace_user, workspace_developer, or workspace_admin.

members.update() changes a role and members.remove() drops someone from the workspace without touching their organization membership.

if teammate:
    client.beta.organization.workspaces.members.add(
        workspace.id, user_id=teammate.id, workspace_role="workspace_developer"
    )

members = list(client.beta.organization.workspaces.members.list(workspace.id))
print(f"{workspace.name}: {len(members)} explicit member(s)")
for m in members:
    print(f"  {m.user_id}  {m.workspace_role}")

research-20260826-180659: 0 explicit member(s)
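
With add, update, and remove available, a provisioning script can treat membership as a desired state and compute the difference. This is a sketch under the assumption that both sides are plain user ID to workspace role mappings; plan_membership is a hypothetical name and makes no API calls.

```python
# Hypothetical helper: diff current explicit members against the desired set.
def plan_membership(current: dict[str, str], desired: dict[str, str]):
    """Return (to_add, to_update, to_remove) for one workspace."""
    to_add = {uid: role for uid, role in desired.items() if uid not in current}
    to_update = {
        uid: role for uid, role in desired.items() if uid in current and current[uid] != role
    }
    to_remove = sorted(uid for uid in current if uid not in desired)
    return to_add, to_update, to_remove
```

Build current from members.list() as {m.user_id: m.workspace_role for m in members}. Leave admins and billing users out of desired: they never appear in the list, so the plan would try to add them on every run.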

Audit API keys

The Admin API lists, renames, deactivates, and archives API keys, but it can't create them: new keys come from the Console only. Use it for a scheduled audit, not for provisioning.

The next cell walks every active key in the organization and flags keys older than MAX_KEY_AGE_DAYS and keys with no expiry.

MAX_KEY_AGE_DAYS = 90
now = datetime.now(UTC)

# The default workspace isn't returned by workspaces.list(), so any ID missing here is it.
workspace_names = {w.id: w.name for w in client.beta.organization.workspaces.list(limit=1000)}

flagged = []
for key in client.beta.organization.api_keys.list(status="active", limit=1000):
    if key.scope.type == "workspace":
        where = workspace_names.get(key.scope.workspace_id, "Default")
    else:
        where = "(organization)"
    age = (now - key.created_at).days
    expires = f"{key.expires_at:%Y-%m-%d}" if key.expires_at else "never"

    flags = []
    if age > MAX_KEY_AGE_DAYS:
        flags.append("old")
    if key.expires_at is None:
        flags.append("no-expiry")
    if flags:
        flagged.append(key)

    hint = key.partial_key_hint or "-"
    print(f"{key.name:<28} {where:<18} {hint:<24}", end=" ")
    print(f"{age:>4}d  expires {expires:<10} {' '.join(flags)}")

print(f"\n{len(flagged)} key(s) flagged")

backend-prod                 production         sk-ant-api03-R2D...igAA    14d  expires 2027-08-12
ci-deploy                    production         sk-ant-api03-9xQ...0mAA    14d  expires 2026-12-09

0 key(s) flagged
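
For a scheduled audit, pulling the two rules into a pure function makes them testable without a credential. This sketch applies the same checks as the audit loop; key_flags is a hypothetical name, and created_at is assumed to be timezone-aware.

```python
from datetime import datetime


# Hypothetical helper with the same two rules as the audit loop.
def key_flags(key, now: datetime, max_age_days: int = 90) -> list[str]:
    flags = []
    # timedelta.days counts whole days, so partial days are dropped.
    if (now - key.created_at).days > max_age_days:
        flags.append("old")
    if key.expires_at is None:
        flags.append("no-expiry")
    return flags
```

Because the age is counted in whole days and compared with a strict greater-than, a key first gets the old flag once it is 91 full days old.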

Deactivating a key is reversible (status="active" turns it back on). Archiving is not. Leave APPLY = False for a dry run, or set it to True to deactivate the flagged keys.

Read the flagged list first. A key with no expiry is flagged even if it serves production traffic, and a deactivated key starts failing requests immediately.

APPLY = False

if not flagged:
    print("no flagged keys, nothing to do")
for key in flagged:
    if APPLY:
        key = client.beta.organization.api_keys.update(key.id, status="inactive")
    print(f"{key.name:<28} -> {key.status}{'' if APPLY else ' (dry run, unchanged)'}")

no flagged keys, nothing to do
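
Since deactivation is reversible but takes effect immediately, an automated version might skip known production keys and record what it changed so it can be undone. A minimal sketch: deactivate_keys, reactivate_keys, and the protected set are hypothetical, and the only SDK call used is api_keys.update() with a status.

```python
# Hypothetical helpers; keys_api is client.beta.organization.api_keys.
def deactivate_keys(keys_api, keys, protected: set[str], changed: list[str]) -> None:
    """Deactivate keys not in protected, appending each changed ID to changed."""
    for key in keys:
        if key.id in protected:
            continue
        keys_api.update(key.id, status="inactive")
        # The caller owns the list, so it survives an exception partway through.
        changed.append(key.id)


def reactivate_keys(keys_api, key_ids: list[str]) -> None:
    """Undo a deactivation run."""
    for key_id in key_ids:
        keys_api.update(key_id, status="active")
```

Matching on key.id rather than key.name keeps the protected set valid when someone renames a key.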

Create a service account for automation

A service account is a non-human member of the organization for CI jobs and backend services. It holds an organization role and workspace roles like a person does, so credentials issued to it don't depend on an employee's account. The service account endpoints accept only the org:admin OAuth credential. An Admin API key is rejected here.

name is a slug of lowercase letters, digits, and hyphens, and it must be unique in the organization. The service account endpoints can lag behind creation: an object created a few seconds ago can briefly return 404 or be missing from a list. Retry on 404 when a call references something you just created, as the helper in the next cell does.

# New objects can briefly 404 on the service account endpoints.
def retry_on_not_found(call, attempts: int = 6, delay: float = 5.0):
    for attempt in range(attempts):
        try:
            return call()
        except anthropic.NotFoundError:
            if attempt == attempts - 1:
                raise
            time.sleep(delay)


service_account = None
if ADMIN_KEY:
    print("Skipped: service account endpoints need the org:admin OAuth credential")
else:
    service_account = client.beta.organization.service_accounts.create(
        name=f"ci-{TEAM}",
        description="Deploy pipeline for the research team",
    )
    print(service_account.id, service_account.name, service_account.organization_role)

svac_01ABCDEFabcdef0123456789XY ci-research-20260826-180659 developer
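
TEAM is already a valid slug, but names that come from a roster or ticket usually aren't. One way to normalize them is sketched below. to_slug is a hypothetical helper; it enforces only the character rule, not uniqueness or any length limit the API may apply.

```python
import re


# Hypothetical helper: reduce free text to lowercase letters, digits, and hyphens.
def to_slug(text: str) -> str:
    # Collapse each run of other characters into one hyphen, then trim the ends.
    slug = re.sub(r"[^a-z0-9]+", "-", text.lower()).strip("-")
    if not slug:
        raise ValueError(f"No usable characters in {text!r}")
    return slug


print(to_slug("CI / Research Team"))  # prints "ci-research-team"
```

Different inputs can map to the same slug, so a suffix such as RUN_ID still helps keep names unique.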

Grant it a role in the team workspace, then list its memberships. Every service account is also an implicit workspace_user in the default workspace, and a grant made seconds ago can take a moment to appear in the list.

if service_account:
    grant = retry_on_not_found(
        lambda: client.beta.organization.service_accounts.workspaces.add(
            service_account.id, workspace_id=workspace.id, workspace_role="workspace_developer"
        )
    )
    print(f"granted {grant.workspace_role} in {workspace.name}\n")
    for m in client.beta.organization.service_accounts.workspaces.list(service_account.id):
        name = workspace.name if m.workspace_id == workspace.id else "Default"
        print(f"{name:<28} {m.workspace_role:<22} {'implicit' if m.implicit else 'explicit'}")

granted workspace_developer in research-20260826-180659

Default                      workspace_user         implicit
research-20260826-180659     workspace_developer    explicit
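
A grant that is missing from a list doesn't raise a 404, so retry_on_not_found won't wait for it. If a later step depends on seeing the grant, polling the list is one option. In this sketch, wait_for_membership is a hypothetical helper and the attempt count and delay simply reuse the notebook's retry defaults.

```python
import time


# Hypothetical helper; list_memberships is a zero-argument callable that re-fetches the list.
def wait_for_membership(list_memberships, workspace_id: str, attempts: int = 6, delay: float = 5.0):
    """Poll until a membership in workspace_id appears, then return it."""
    for attempt in range(attempts):
        for membership in list_memberships():
            if membership.workspace_id == workspace_id:
                return membership
        # No need to sleep after the final attempt.
        if attempt < attempts - 1:
            time.sleep(delay)
    raise TimeoutError(f"No membership in {workspace_id} after {attempts} attempts")
```

Pass lambda: client.beta.organization.service_accounts.workspaces.list(service_account.id) as the first argument so each attempt makes a fresh request.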

To let a pipeline authenticate as this service account without storing a secret, register your CI provider as a federation issuer and add a rule that maps its OIDC tokens to the account. The workload identity federation documentation covers that setup.

Check rate limits

Rate limits are set per organization. Each group covers a model family or another part of the API, such as batch, files, or web_search. rate_limits.list() returns every group. The next cell prints the group that covers MODEL, which the setup cell defines, plus the groups that aren't tied to a model.

for rl in client.beta.organization.rate_limits.list():
    if rl.group_type == "model_group" and MODEL not in (rl.models or []):
        continue
    label = MODEL if rl.group_type == "model_group" else rl.group_type
    limits = ", ".join(f"{limit.type}={limit.value:,}" for limit in rl.limits)
    print(f"{label:<18} {limits}")

batch              enqueued_batch_requests=500,000, requests_per_minute=4,000
claude-sonnet-5    input_tokens_per_minute=10,000,000, output_tokens_per_minute=2,000,000, requests_per_minute=10,000

Workspaces inherit those values. An admin can cap a workspace lower in the Console, and workspaces.rate_limits.list() returns only the values that were overridden.

overrides = list(client.beta.organization.workspaces.rate_limits.list(workspace.id))
if not overrides:
    print(f"{workspace.name} has no overrides and inherits the organization limits")
for rl in overrides:
    print(rl.group_type, rl.models, [(limit.type, limit.value) for limit in rl.limits])

research-20260826-180659 has no overrides and inherits the organization limits
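
To see the limits a workspace actually runs under, overlay its overrides on the organization values. The sketch below assumes an override group carries the same group_type and models as the organization group it caps; effective_limits is a hypothetical name.

```python
# Hypothetical helper: organization limits with workspace overrides applied on top.
def effective_limits(org_groups, override_groups) -> dict:
    # Assumption: group_type plus the model list identifies a group on both endpoints.
    def group_key(rl):
        return rl.group_type, tuple(sorted(rl.models or []))

    result = {
        group_key(rl): {limit.type: limit.value for limit in rl.limits} for rl in org_groups
    }
    for rl in override_groups:
        # Only overridden limit types change; the rest keep the organization value.
        overrides = {limit.type: limit.value for limit in rl.limits}
        result.setdefault(group_key(rl), {}).update(overrides)
    return result
```

Pass rate_limits.list() as the first argument and workspaces.rate_limits.list(workspace.id) as the second.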

Clean up

Remove what this notebook created. Archiving a workspace is permanent and revokes every API key in it, so double-check workspace.name before running this against a real organization. Archived workspaces don't count toward the 100-workspace limit.

If an earlier cell raised an exception, run the next cell by hand. It needs client, workspace, service_account, invite, and retry_on_not_found to be defined in the kernel.

archived = client.beta.organization.workspaces.archive(workspace.id)
print(f"archived workspace {archived.name} at {archived.archived_at:%Y-%m-%d %H:%M}")

if service_account:
    retry_on_not_found(
        lambda: client.beta.organization.service_accounts.archive(service_account.id)
    )
    print(f"archived service account {service_account.name}")

# Deleting an accepted invite returns a 400, because that person is a member now.
if client.beta.organization.invites.retrieve(invite.id).status == "pending":
    client.beta.organization.invites.delete(invite.id)
    print(f"deleted invite for {invite.email}")
else:
    print(f"{invite.email} joined the organization, offboard them with users.remove()")

archived workspace research-20260826-180659 at 2026-08-26 18:07
archived service account ci-research-20260826-180659
deleted invite for new.teammate+20260826-180659@example.com
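
In a script there's no kernel to go back to after a failure. One way to get cleanup even when a step raises is to register the undo call right after each create, using contextlib.ExitStack. This is a sketch for throwaway test runs only, since it always archives the workspace. run_sandbox and its work callback are hypothetical, and it assumes workspaces.create() works without tags.

```python
from contextlib import ExitStack


# Hypothetical wrapper; org_api is client.beta.organization.
def run_sandbox(org_api, team: str, email: str, work):
    """Create an invite and a workspace, run work, then undo both."""

    def delete_if_pending(invite_id: str) -> None:
        # Deleting an accepted invite returns a 400, so check the status first.
        if org_api.invites.retrieve(invite_id).status == "pending":
            org_api.invites.delete(invite_id)

    with ExitStack() as stack:
        invite = org_api.invites.create(email=email, role="user")
        stack.callback(delete_if_pending, invite.id)
        # Assumption: tags is optional on create().
        workspace = org_api.workspaces.create(name=team)
        stack.callback(org_api.workspaces.archive, workspace.id)
        # Callbacks run in reverse order on exit, whether or not work raises.
        return work(invite, workspace)
```

Only objects that were actually created get a cleanup call, so a failure in workspaces.create() still deletes the pending invite and never tries to archive a workspace that doesn't exist.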

Next steps

You authenticated as an admin, invited a user, created a workspace, gave a service account access to it, audited the organization's API keys, and read its rate limits, all through client.beta.organization.

Related admin surfaces that aren't covered here:
