Claude Cookbook

Batch processing with Message Batches API

Process large volumes of Claude requests asynchronously with 50% cost reduction using batches.

Alex Albert
@alexalbertt
Published on October 8, 2024

The Message Batches API lets you process large volumes of Messages requests asynchronously while reducing costs by 50%, which makes it a good fit for bulk operations that do not need an immediate response.

In this cookbook, we will show how to:

  1. Create and submit message batches
  2. Monitor batch processing status
  3. Retrieve and handle batch results
  4. Implement best practices for effective batching
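
To make the 50% saving concrete, here is a rough cost sketch. The per-token prices are the base rates for Claude Sonnet 5.5, the workload size and the estimate_cost helper are hypothetical, and the discount applies equally to input and output tokens, so substitute your model's current rates before relying on the numbers.

```python
# Claude Sonnet 5.5 base prices in dollars per million tokens.
INPUT_PRICE_PER_MTOK = 2.00
OUTPUT_PRICE_PER_MTOK = 10.00
# The 50% discount applies to both input and output tokens.
BATCH_DISCOUNT = 0.5


def estimate_cost(input_tokens, output_tokens, batch=False):
    """Hypothetical helper: estimate the dollar cost of a workload."""
    cost = (
        input_tokens * INPUT_PRICE_PER_MTOK + output_tokens * OUTPUT_PRICE_PER_MTOK
    ) / 1_000_000
    return cost * (1 - BATCH_DISCOUNT) if batch else cost


# Hypothetical workload: 10,000 requests, 500 input and 300 output tokens each.
total_input = 10_000 * 500
total_output = 10_000 * 300

standard_cost = estimate_cost(total_input, total_output)
batch_cost = estimate_cost(total_input, total_output, batch=True)
print(f"Standard: ${standard_cost:.2f}")  # Standard: $40.00
print(f"Batch: ${batch_cost:.2f}")  # Batch: $20.00
```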

Setup

First, let's install the SDK, import what we need, and create a client:

%pip install anthropic

import time

import anthropic

# The client reads your API key from the ANTHROPIC_API_KEY environment variable
client = anthropic.Anthropic()
MODEL_NAME = "claude-sonnet-5-5"

Example 1: Basic Batch Processing

Let's start with a simple example that demonstrates creating and monitoring a batch of message requests.

# Prepare a list of questions for batch processing
questions = [
    "How do solar panels convert sunlight into electricity?",
    "What's the difference between mutual funds and ETFs?",
    "What is a pick and roll in basketball?",
    "Why do leaves change color in autumn?",
]

# Create batch requests
batch_requests = [
    {
        "custom_id": f"question-{i}",
        "params": {
            "model": MODEL_NAME,
            "max_tokens": 1024,
            "messages": [{"role": "user", "content": question}],
        },
    }
    for i, question in enumerate(questions)
]

# Submit the batch
response = client.beta.messages.batches.create(requests=batch_requests)

print(f"Batch ID: {response.id}")
print(f"Status: {response.processing_status}")
print(f"Created at: {response.created_at}")

Batch ID: msgbatch_01GgqTz9XzriGNHzTSGZsJJ8
Status: in_progress
Created at: 2024-10-08 00:46:30.694748+00:00
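
Each custom_id is how a result gets tied back to its request, so it can be worth checking the IDs before submitting. Below is a minimal sketch: validate_custom_ids is a hypothetical helper, and the allowed format (1 to 64 letters, digits, hyphens, or underscores) is an assumption to confirm against the API reference.

```python
import re

# Assumed custom_id format; confirm against the API reference.
CUSTOM_ID_PATTERN = re.compile(r"[A-Za-z0-9_-]{1,64}")


def validate_custom_ids(requests):
    """Hypothetical helper: return a list of problems found in the custom IDs."""
    problems = []
    seen = set()
    for request in requests:
        custom_id = request["custom_id"]
        if not CUSTOM_ID_PATTERN.fullmatch(custom_id):
            problems.append(f"invalid custom_id: {custom_id!r}")
        if custom_id in seen:
            problems.append(f"duplicate custom_id: {custom_id!r}")
        seen.add(custom_id)
    return problems


# Hypothetical requests with one duplicate ID and one ID containing a space
sample_requests = [
    {"custom_id": "question-0", "params": {}},
    {"custom_id": "question-0", "params": {}},
    {"custom_id": "question 2", "params": {}},
]
problems = validate_custom_ids(sample_requests)
print(problems)
```

Calling validate_custom_ids(batch_requests) before create would let you fix every ID problem in one pass; an empty list means none were found.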

Monitoring Batch Progress

Batches run asynchronously, so let's poll the batch until its processing_status changes to "ended":

def monitor_batch(batch_id, polling_interval=5):
    # Poll every polling_interval seconds until processing has ended
    while True:
        batch_update = client.beta.messages.batches.retrieve(batch_id)
        batch_update_status = batch_update.processing_status
        print(batch_update)
        print(f"Status: {batch_update_status}")

        if batch_update_status == "ended":
            return batch_update

        time.sleep(polling_interval)


# Monitor our batch
batch_result = monitor_batch(response.id)

print("\nBatch processing complete!")
print("\nRequest counts:")
print(f"  Succeeded: {batch_result.request_counts.succeeded}")
print(f"  Errored: {batch_result.request_counts.errored}")
print(f"  Processing: {batch_result.request_counts.processing}")
print(f"  Canceled: {batch_result.request_counts.canceled}")
print(f"  Expired: {batch_result.request_counts.expired}")

BetaMessageBatch(id='msgbatch_01GgqTz9XzriGNHzTSGZsJJ8', cancel_initiated_at=None, created_at=datetime.datetime(2024, 10, 8, 0, 46, 30, 694748, tzinfo=datetime.timezone.utc), ended_at=None, expires_at=datetime.datetime(2024, 10, 9, 0, 46, 30, 694748, tzinfo=datetime.timezone.utc), processing_status='in_progress', request_counts=RequestCounts(canceled=0, errored=0, expired=0, processing=4, succeeded=0), results_url=None, type='message_batch')
Status: in_progress
BetaMessageBatch(id='msgbatch_01GgqTz9XzriGNHzTSGZsJJ8', cancel_initiated_at=None, created_at=datetime.datetime(2024, 10, 8, 0, 46, 30, 694748, tzinfo=datetime.timezone.utc), ended_at=datetime.datetime(2024, 10, 8, 0, 46, 47, 283392, tzinfo=TzInfo(UTC)), expires_at=datetime.datetime(2024, 10, 9, 0, 46, 30, 694748, tzinfo=datetime.timezone.utc), processing_status='ended', request_counts=RequestCounts(canceled=0, errored=0, expired=0, processing=0, succeeded=4), results_url='https://api.anthropic.com/v1/messages/batches/msgbatch_01GgqTz9XzriGNHzTSGZsJJ8/results', type='message_batch')
Status: ended

Batch processing complete!

Request counts:
  Succeeded: 4
  Errored: 0
  Processing: 0
  Canceled: 0
  Expired: 0
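
The monitor_batch loop polls at a fixed interval and never gives up, which is fine for four questions but less so for a long-running batch. One possible variation, sketched here, swaps in capped exponential backoff and a timeout. The wait_for_batch helper and its default timings are assumptions, and the demo uses a fake retrieve function instead of the API.

```python
import time
from types import SimpleNamespace


def wait_for_batch(
    retrieve,
    batch_id,
    timeout=3600.0,  # assumed default: give up after one hour
    initial_delay=5.0,
    max_delay=60.0,
    sleep=time.sleep,
):
    """Hypothetical helper: poll with capped exponential backoff until ended."""
    deadline = time.monotonic() + timeout
    delay = initial_delay
    while True:
        batch = retrieve(batch_id)
        if batch.processing_status == "ended":
            return batch
        remaining = deadline - time.monotonic()
        if remaining <= 0:
            raise TimeoutError(f"Batch {batch_id} did not end within {timeout}s")
        # Never sleep past the deadline
        sleep(min(delay, remaining))
        # Double the wait each round, up to max_delay
        delay = min(delay * 2, max_delay)


# Fake retrieve: three "in_progress" responses, then "ended"
statuses = iter(["in_progress", "in_progress", "in_progress", "ended"])


def fake_retrieve(batch_id):
    return SimpleNamespace(id=batch_id, processing_status=next(statuses))


# Record the delays instead of actually sleeping
delays = []
finished = wait_for_batch(fake_retrieve, "demo-batch", sleep=delays.append)
print(finished.processing_status, delays)  # ended [5.0, 10.0, 20.0]
```

Against the real client, the call would look like wait_for_batch(client.beta.messages.batches.retrieve, response.id). A timeout here only stops the polling; the batch itself keeps running and can be retrieved again later by its ID.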

Retrieving Results

Once the batch has ended, we can retrieve the results. An ended batch does not mean every request succeeded, so we check the result type of each one:

def process_results(batch_id):
    # First get the batch status
    batch = client.beta.messages.batches.retrieve(batch_id)

    print(f"\nBatch {batch.id} Summary:")
    print(f"Status: {batch.processing_status}")
    print(f"Created: {batch.created_at}")
    print(f"Ended: {batch.ended_at}")
    print(f"Expires: {batch.expires_at}")

    # Results are only available once processing has ended
    if batch.processing_status == "ended":
        print("\nIndividual Results:")
        for result in client.beta.messages.batches.results(batch_id):
            print(f"\nResult for {result.custom_id}:")
            print(f"Status: {result.result.type}")

            if result.result.type == "succeeded":
                # The message can start with a thinking block, so read the text block.
                # Fall back to an empty string if the message has no text block.
                text = next(
                    (b.text for b in result.result.message.content if b.type == "text"),
                    "",
                )
                print(f"Content: {text[:200]}...")
            elif result.result.type == "errored":
                print(f"Request errored: {result.result.error}")
            elif result.result.type == "canceled":
                print("Request was canceled")
            elif result.result.type == "expired":
                print("Request expired")


# Example usage:
batch_status = monitor_batch(response.id)
if batch_status.processing_status == "ended":
    process_results(batch_status.id)

BetaMessageBatch(id='msgbatch_01GgqTz9XzriGNHzTSGZsJJ8', cancel_initiated_at=None, created_at=datetime.datetime(2024, 10, 8, 0, 46, 30, 694748, tzinfo=datetime.timezone.utc), ended_at=datetime.datetime(2024, 10, 8, 0, 46, 47, 283392, tzinfo=TzInfo(UTC)), expires_at=datetime.datetime(2024, 10, 9, 0, 46, 30, 694748, tzinfo=datetime.timezone.utc), processing_status='ended', request_counts=RequestCounts(canceled=0, errored=0, expired=0, processing=0, succeeded=4), results_url='https://api.anthropic.com/v1/messages/batches/msgbatch_01GgqTz9XzriGNHzTSGZsJJ8/results', type='message_batch')
Status: ended

Batch msgbatch_01GgqTz9XzriGNHzTSGZsJJ8 Summary:
Status: ended
Created: 2024-10-08 00:46:30.694748+00:00
Ended: 2024-10-08 00:46:47.283392+00:00
Expires: 2024-10-09 00:46:30.694748+00:00

Individual Results:

Result for question-0:
Status: succeeded
Content: Solar panels convert sunlight into electricity through a process called the photovoltaic effect. Here's a step-by-step explanation of how this works:

1. Solar panel composition:
Solar panels are made...

Result for question-1:
Status: succeeded
Content: Mutual funds and ETFs (Exchange-Traded Funds) are both popular investment vehicles that allow investors to diversify their portfolios, but they have several key differences:

1. Trading:
- Mutual fund...

Result for question-2:
Status: succeeded
Content: A pick and roll, also known as a screen and roll, is a fundamental offensive play in basketball involving two players. Here's how it works:

1. The ball handler (usually a guard) has possession of the...

Result for question-3:
Status: succeeded
Content: Leaves change color in autumn due to a combination of factors, primarily related to changes in temperature, daylight, and the tree's biological processes. Here's a breakdown of why this happens:

1. C...
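
The results here happen to come back in submission order, but the API does not guarantee that, so it is safer to match on custom_id than on position. A minimal sketch follows, assuming the question-{i} ID scheme from Example 1; pair_answers is a hypothetical helper, and the SimpleNamespace objects are stand-ins shaped like the fields process_results reads.

```python
from types import SimpleNamespace


def pair_answers(prompts, results):
    """Hypothetical helper: pair each prompt with its answer, or None on failure."""
    # Index by custom_id so the order of the results does not matter
    by_id = {item.custom_id: item.result for item in results}
    pairs = []
    for i, prompt in enumerate(prompts):
        outcome = by_id.get(f"question-{i}")
        if outcome is not None and outcome.type == "succeeded":
            # Skip non-text blocks and take the first text block
            answer = next(
                (b.text for b in outcome.message.content if b.type == "text"), ""
            )
        else:
            answer = None
        pairs.append((prompt, answer))
    return pairs


def fake_success(custom_id, text):
    # Stand-in for a succeeded result, not a real SDK object
    block = SimpleNamespace(type="text", text=text)
    message = SimpleNamespace(content=[block])
    return SimpleNamespace(
        custom_id=custom_id,
        result=SimpleNamespace(type="succeeded", message=message),
    )


# Hypothetical results: out of order, with one expired request
sample_prompts = ["First?", "Second?", "Third?"]
sample_results = [
    fake_success("question-2", "C"),
    SimpleNamespace(custom_id="question-1", result=SimpleNamespace(type="expired")),
    fake_success("question-0", "A"),
]
pairs = pair_answers(sample_prompts, sample_results)
print(pairs)  # [('First?', 'A'), ('Second?', None), ('Third?', 'C')]
```

With the real batch, pair_answers(questions, client.beta.messages.batches.results(response.id)) would play the same role.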

Example 2: Advanced Batch Processing for Different Message Types

This example adds error handling around batch creation and mixes four request types in a single batch: a simple message, a message with an image, a message with a system prompt, and a multi-turn conversation.

import base64


def create_complex_batch():
    # Get base64 encoded image
    def get_base64_encoded_image(image_path):
        with open(image_path, "rb") as image_file:
            binary_data = image_file.read()
            base_64_encoded_data = base64.b64encode(binary_data)
            base64_string = base_64_encoded_data.decode("utf-8")
            return base64_string

    # Mix of different request types
    batch_requests = [
        {
            "custom_id": "simple-question",
            "params": {
                "model": MODEL_NAME,
                "max_tokens": 1024,
                "messages": [{"role": "user", "content": "What is quantum computing?"}],
            },
        },
        {
            "custom_id": "image-analysis",
            "params": {
                "model": MODEL_NAME,
                "max_tokens": 1024,
                "messages": [
                    {
                        "role": "user",
                        "content": [
                            {
                                "type": "image",
                                "source": {
                                    "type": "base64",
                                    "media_type": "image/jpeg",
                                    "data": get_base64_encoded_image(
                                        "../images/sunset-dawn-nature-mountain-preview.jpg"
                                    ),
                                },
                            },
                            {
                                "type": "text",
                                "text": "Describe this mountain landscape. What time of day does it appear to be, and what weather conditions do you observe?",
                            },
                        ],
                    }
                ],
            },
        },
        {
            "custom_id": "system-prompt",
            "params": {
                "model": MODEL_NAME,
                "max_tokens": 1024,
                "system": "You are a helpful science teacher.",
                "messages": [{"role": "user", "content": "Explain gravity to a 5-year-old."}],
            },
        },
        {
            "custom_id": "multi-turn",
            "params": {
                "model": MODEL_NAME,
                "max_tokens": 1024,
                "messages": [
                    {"role": "user", "content": "What is DNA?"},
                    {
                        "role": "assistant",
                        "content": "DNA is like a blueprint for living things...",
                    },
                    {"role": "user", "content": "How is DNA copied?"},
                ],
            },
        },
    ]

    try:
        response = client.beta.messages.batches.create(requests=batch_requests)
        return response.id
    except Exception as e:
        print(f"Error creating batch: {e}")
        return None


complex_batch_id = create_complex_batch()
print(f"Complex batch ID: {complex_batch_id}")

Complex batch ID: msgbatch_011FAkvqkL8pEskdyS3xdmNW
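
The image request hard-codes "image/jpeg", which only works when the file really is a JPEG. For batches with mixed image files, a small sketch like this one could build the same content block and pick the media type from the file extension. The image_block helper is hypothetical, and the list of accepted formats is an assumption to check against the vision documentation.

```python
import base64
import tempfile
from pathlib import Path

# Assumed set of accepted formats; check the vision documentation.
MEDIA_TYPES = {
    ".jpg": "image/jpeg",
    ".jpeg": "image/jpeg",
    ".png": "image/png",
    ".gif": "image/gif",
    ".webp": "image/webp",
}


def image_block(image_path):
    """Hypothetical helper: build a base64 image content block from a file."""
    path = Path(image_path)
    media_type = MEDIA_TYPES.get(path.suffix.lower())
    if media_type is None:
        raise ValueError(f"Unsupported image extension: {path.suffix}")
    data = base64.b64encode(path.read_bytes()).decode("utf-8")
    return {
        "type": "image",
        "source": {"type": "base64", "media_type": media_type, "data": data},
    }


# Demo with placeholder bytes (not a real image) in a temporary file
with tempfile.TemporaryDirectory() as tmp:
    demo_path = Path(tmp) / "demo.PNG"
    demo_path.write_bytes(b"abc")
    demo_block = image_block(demo_path)

print(demo_block["source"]["media_type"], demo_block["source"]["data"])  # image/png YWJj
```

Trusting the extension keeps the sketch short, but a mislabeled file would still be sent with the wrong media type.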

Now let's wait for the batch to finish and view its results:

# create_complex_batch returns None if the batch could not be created
if complex_batch_id is not None:
    batch_status = monitor_batch(complex_batch_id)
    if batch_status.processing_status == "ended":
        process_results(batch_status.id)

BetaMessageBatch(id='msgbatch_011FAkvqkL8pEskdyS3xdmNW', cancel_initiated_at=None, created_at=datetime.datetime(2024, 10, 8, 0, 23, 58, 507550, tzinfo=datetime.timezone.utc), ended_at=None, expires_at=datetime.datetime(2024, 10, 9, 0, 23, 58, 507550, tzinfo=datetime.timezone.utc), processing_status='in_progress', request_counts=RequestCounts(canceled=0, errored=0, expired=0, processing=4, succeeded=0), results_url=None, type='message_batch')
Status: in_progress
BetaMessageBatch(id='msgbatch_011FAkvqkL8pEskdyS3xdmNW', cancel_initiated_at=None, created_at=datetime.datetime(2024, 10, 8, 0, 23, 58, 507550, tzinfo=datetime.timezone.utc), ended_at=datetime.datetime(2024, 10, 8, 0, 24, 27, 768229, tzinfo=TzInfo(UTC)), expires_at=datetime.datetime(2024, 10, 9, 0, 23, 58, 507550, tzinfo=datetime.timezone.utc), processing_status='ended', request_counts=RequestCounts(canceled=0, errored=0, expired=0, processing=0, succeeded=4), results_url='https://api.anthropic.com/v1/messages/batches/msgbatch_011FAkvqkL8pEskdyS3xdmNW/results', type='message_batch')
Status: ended

Batch msgbatch_011FAkvqkL8pEskdyS3xdmNW Summary:
Status: ended
Created: 2024-10-08 00:23:58.507550+00:00
Ended: 2024-10-08 00:24:27.768229+00:00
Expires: 2024-10-09 00:23:58.507550+00:00

Individual Results:

Result for simple-question:
Status: succeeded
Content: Quantum computing is an advanced form of computing that uses the principles of quantum mechanics to process information. Unlike classical computers that use bits (0s and 1s) to store and process data,...

Result for image-analysis:
Status: succeeded
Content: This image captures a breathtaking mountain landscape at sunset. The sun is visible as a bright orb just dipping behind the distant mountain ranges, casting a warm golden glow across the entire scene....

Result for system-prompt:
Status: succeeded
Content: Sure! Here's how I might explain gravity to a 5-year-old:

Gravity is like a big invisible hug that the Earth gives to everything on it. It's what keeps us stuck to the ground instead of floating away...

Result for multi-turn:
Status: succeeded
Content: DNA replication is the process by which DNA makes a copy of itself during cell division. Here's a basic overview of how it works:

1. Unwinding: The double helix structure of DNA unwinds, and the two ...
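
All four requests succeeded in this run, but in a larger batch some may come back errored or expired. One way to handle that, sketched below, is to collect those requests into a follow-up batch. The build_retry_batch helper and the choice of which result types to retry are assumptions, and the sample data are stand-ins rather than real API output.

```python
from types import SimpleNamespace

# Assumed policy: retry errored and expired requests, but not canceled ones.
RETRYABLE_TYPES = {"errored", "expired"}


def build_retry_batch(original_requests, results):
    """Hypothetical helper: return the original requests worth resubmitting."""
    failed_ids = {
        item.custom_id for item in results if item.result.type in RETRYABLE_TYPES
    }
    # Keep the original order and params so the retry batch mirrors the first one
    return [req for req in original_requests if req["custom_id"] in failed_ids]


# Hypothetical outcomes for the four request IDs used in Example 2
outcomes = {
    "simple-question": "succeeded",
    "image-analysis": "errored",
    "system-prompt": "canceled",
    "multi-turn": "expired",
}
submitted = [{"custom_id": cid, "params": {}} for cid in outcomes]
fake_results = [
    SimpleNamespace(custom_id=cid, result=SimpleNamespace(type=kind))
    for cid, kind in outcomes.items()
]

retry_requests = build_retry_batch(submitted, fake_results)
retry_ids = [req["custom_id"] for req in retry_requests]
print(retry_ids)  # ['image-analysis', 'multi-turn']
```

This needs the original request list, which create_complex_batch keeps as a local variable, so you would return or store it alongside the batch ID. A request that errored because it was malformed will fail again unchanged, so inspect the error and cap the number of retry rounds.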