Claude Cookbook

Generate synthetic test data for your prompt template

Generate synthetic test cases to evaluate and improve your Claude prompt templates effectively.

Anthropic
@Anthropic
Published on August 16, 2024

Generate Synthetic Test Data for Your Prompt Template

Imagine you have a prompt roughly along these lines:

"""Here are some things I want you to analyze:

{{thing1}}

{{thing2}}

These things are [description of things]. Please read them carefully and [do some task]."""

Here, thing1 and thing2 are the "variables", and you want your prompt to behave well across many different possible values of each.
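
As a minimal sketch of what that means in code, here is one template turned into several concrete prompts. The shortened template, the `fill` helper, and the sample values are all hypothetical.

```python
# Hypothetical, shortened template with two variables.
TEMPLATE = "Compare these two things:\n{{thing1}}\n{{thing2}}"


def fill(template, values):
    """Hypothetical helper: replace each {{name}} placeholder with its value."""
    for name, value in values.items():
        template = template.replace("{{" + name + "}}", value)
    return template


# Each dict is one test case: one value per variable (made-up values).
cases = [
    {"thing1": "a cat", "thing2": "a dog"},
    {"thing1": "a one-line review", "thing2": "a three-page review"},
]
prompts = [fill(TEMPLATE, case) for case in cases]
print(prompts[0])
```

The template stays fixed while the values change, so testing the template comes down to having a good supply of realistic values.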

How can you test this prompt template? Maybe you have some real-life values you can substitute in. But maybe you don't, or maybe privacy rules keep you from testing on the ones you do have. No worries: Claude can make them up! This cookbook demonstrates how to generate synthetic test data for your prompts using Claude and the Claude API. It includes functions for extracting variables from templates, constructing example blocks, generating test cases, and iteratively refining the results. The benefits are twofold:

  1. Prompt Evaluation: You can use these test cases to see how Claude performs on realistic examples.

  2. Prompt Improvement with Multishot Examples: Giving Claude examples is perhaps the best way to improve its performance. This notebook can help you generate realistic inputs, which is half the battle in getting ideal input/output pairs.
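
Both uses can draw on the same pool of generated cases. A minimal sketch of one way to organize that pool follows; the `SyntheticCase` class, the `split_cases` helper, and the sample data are hypothetical and are not used elsewhere in this notebook.

```python
from dataclasses import dataclass
from typing import Optional


@dataclass
class SyntheticCase:
    """Hypothetical record: variable values plus an optional ideal output."""
    variables: dict
    golden_answer: Optional[str] = None


def split_cases(cases, n_examples):
    """Use up to n_examples answered cases as multishot examples; keep the rest for evaluation."""
    examples, evals = [], []
    for case in cases:
        if case.golden_answer is not None and len(examples) < n_examples:
            examples.append(case)
        else:
            evals.append(case)
    return examples, evals


# Made-up data for illustration.
pool = [
    SyntheticCase({"thing1": "a", "thing2": "b"}, golden_answer="answer 1"),
    SyntheticCase({"thing1": "c", "thing2": "d"}),
    SyntheticCase({"thing1": "e", "thing2": "f"}, golden_answer="answer 2"),
]
examples, evals = split_cases(pool, n_examples=1)
print(len(examples), len(evals))  # 1 2
```

Keeping the two sets disjoint matters: a case that appears in the prompt as an example tells you little when you also evaluate on it.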

%pip install -q anthropic IPython python-dotenv

import re

import anthropic
from dotenv import load_dotenv

load_dotenv()  # reads ANTHROPIC_API_KEY from .env if present

CLIENT = anthropic.Anthropic()
MODEL_NAME = "claude-sonnet-5-5"

Let's start by defining some helper functions that we'll use throughout this notebook.

# First, we have the `extract_variables` function,
# It takes in a prompt template and extracts the double-mustache-bracketed "variables" contained.
def extract_variables(prompt_template):
"""Extract variables from a prompt template."""
pattern = r"{{([^}]+)}}"
variables = re.findall(pattern, prompt_template)
return set(variables)
# Next, we have `construct_variables_names`, which just joins them together connected by newlines.
def construct_variables_names(prompt_template):
"""Construct a string of variable names from a prompt template."""
variables = extract_variables(prompt_template)
return "\n".join(variables)
# The `construct_variables_block` function takes in the list of variables, and constructs a "variables block"
# The variables block might look like this, if the variables were 'animal' and 'topic':
"""
<animal>
[a full, complete, value for the variable "animal"]
</animal>
<topic>
[a full, complete, value for the variable "topic"]
</topic>
"""
def construct_variables_block(prompt_template):
"""Construct a variables block for the synthetic test data prompt."""
variables = extract_variables(prompt_template)
output = ""
for v in variables:
output += f"<{v}>\n"
output += f'[a full, complete, value for the variable "{v}". (You do not need to repeat the variable name inside the tags.)]\n'
output += f"</{v}>\n"
return output.strip()
# `construct_examples` takes a dictionary of {variable: value} and constructs an XML-formatted example.
# E.g. if the dict is
# {'animal': 'cat', 'topic': 'movement patterns'}, then the example would be
"""
<example>
<variables>
<animal>
cat
</animal>
<topic>
movement patterns
</topic>
</variables>
</example>
"""
def construct_example_block(variable_dict):
"""Construct an example block from a dictionary of variables."""
output = "<example>\n<variables>\n"
for k, v in variable_dict.items():
output += f"<{k}>\n{v}\n</{k}>\n"
output = output.strip()
output += "\n</variables>\n</example>"
return output
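
Because `extract_variables` returns a set, the order of the variable names can differ between Python sessions. If you would rather list them in the order they appear in the template, a minimal sketch might look like this; `extract_variables_ordered` and the sample template are hypothetical, while the regex is the one used above.

```python
import re


def extract_variables_ordered(prompt_template):
    """Hypothetical variant: unique variable names, in order of first appearance."""
    names = re.findall(r"{{([^}]+)}}", prompt_template)
    # dict keys are unique and keep insertion order, so this removes duplicates stably.
    return list(dict.fromkeys(names))


# Made-up template in which {{topic}} appears twice.
template = "Describe the {{topic}} of a {{animal}}. Focus only on {{topic}}."
print(extract_variables_ordered(template))  # ['topic', 'animal']
```

A stable order keeps the generated prompt identical from run to run, which makes runs easier to compare.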

Prompt Template for Generating the Data

These prompt templates take a user-submitted prompt template that contains variables and ask Claude to construct values for those variables.

There are two prompt templates below: one assumes the user has already provided example variable values, and the other does not.

Both templates start by giving Claude context about the situation. They then direct Claude to think carefully about the user-provided prompt template as a whole, and about each variable individually, before outputting a test case.
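
As a rough sketch of that shared structure, both templates can be viewed as the same sequence of sections with one optional examples section. The `build_meta_prompt` helper is hypothetical, and its instruction text is a shortened stand-in for the real wording.

```python
def build_meta_prompt(prompt_template, variable_names, examples_xml=None):
    """Hypothetical outline of the two templates; the wording is abbreviated."""
    sections = [
        # Context: the user's template and its variable names.
        f"<Prompt Template>\n{prompt_template}\n</Prompt Template>",
        "<variables>\n" + "\n".join(variable_names) + "\n</variables>",
    ]
    if examples_xml:
        # Included only when the user supplied example values.
        sections.append(f"<examples>\n{examples_xml}\n</examples>")
    # Instructions: plan first, then output the test case.
    sections.append("First, plan in <planning> tags. Then output a value for each variable.")
    return "\n".join(sections)


without_examples = build_meta_prompt("Describe a {{animal}}.", ["animal"])
with_examples = build_meta_prompt("Describe a {{animal}}.", ["animal"], "<example>cat</example>")
print(with_examples)
```

The real with-examples template also extends the planning instructions, asking Claude to match the distribution of the examples without copying them.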

# Formatting Prompt Templates for Synthetic Evaluations
# This function prepares the prompt template for generating synthetic test data.
def format_prompt_template_for_synth_evals(prompt_template, examples=None):
"""Format a prompt template for synthetic evaluations."""
synth_test_data_prompt_template_with_example = """<Prompt Template>
{{PROMPT_TEMPLATE}}
</Prompt Template>
Your job is to construct a test case for the prompt template above. This template contains "variables", which are placeholders to be filled in later. In this case, the variables are:
<variables>
{{CONSTRUCT_VARIABLES_NAMES}}
</variables>
Here are the example test cases provided by the user.
<examples>
{{EXAMPLES}}
</examples>
First, in <planning> tags, do the following:
1. Summarize the prompt template. What is the goal of the user who created it?
2. For each variable in <variables>, carefully consider what a paradigmatic, realistic example of that variable would look like. You'll want to note who will be responsible "in prod" for supplying values. Written by a human "end user"? Downloaded from a website? Extracted from a database? Think about things like length, format, and tone in addition to semantic content. Use the examples provided by the user to guide this exercise. The goal is to acquire a sense of the statistical distribution the examples are being drawn from. The example you write should be drawn from that same distribution, but sufficiently different from the examples that it provides additional signal. A tricky balancing act, but I have faith in you.
Once you're done, output a test case for this prompt template with a full, complete, value for each variable. The output format should consist of a tagged block for each variable, with the value inside the block, like the below:
<variables>
{{CONSTRUCT_VARIABLES_BLOCK}}
</variables>"""
synth_test_data_prompt_template_without_example = """<Prompt Template>
{{PROMPT_TEMPLATE}}
</Prompt Template>
Your job is to construct a test case for the prompt template above. This template contains "variables", which are placeholders to be filled in later. In this case, the variables are:
<variables>
{{CONSTRUCT_VARIABLES_NAMES}}
</variables>
First, in <planning> tags, do the following:
1. Summarize the prompt template. What is the goal of the user who created it?
2. For each variable in <variables>, carefully consider what a paradigmatic, realistic example of that variable would look like. You'll want to note who will be responsible "in prod" for supplying values. Written by a human "end user"? Downloaded from a website? Extracted from a database? Think about things like length, format, and tone in addition to semantic content.
Then, output a test case for this prompt template with a full, complete, value for each variable. The output format should consist of a tagged block for each variable, with the value inside the block, like the below:
<variables>
{{CONSTRUCT_VARIABLES_BLOCK}}
</variables>"""
if examples:
examples_block = "\n".join([construct_example_block(example) for example in examples])
return (
synth_test_data_prompt_template_with_example.replace(
"{{PROMPT_TEMPLATE}}", prompt_template
)
.replace("{{CONSTRUCT_VARIABLES_NAMES}}", construct_variables_names(prompt_template))
.replace("{{CONSTRUCT_VARIABLES_BLOCK}}", construct_variables_block(prompt_template))
.replace("{{EXAMPLES}}", examples_block)
)
else:
return (
synth_test_data_prompt_template_without_example.replace(
"{{PROMPT_TEMPLATE}}", prompt_template
)
.replace("{{CONSTRUCT_VARIABLES_NAMES}}", construct_variables_names(prompt_template))
.replace("{{CONSTRUCT_VARIABLES_BLOCK}}", construct_variables_block(prompt_template))
)
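
Chained `str.replace` calls also scan text inserted by earlier calls, so the order of replacements matters when an inserted value contains a placeholder of its own. A minimal sketch of a single-pass alternative using `re.sub` follows; `fill_once` and the sample strings are hypothetical.

```python
import re


def fill_once(template, values):
    """Hypothetical helper: substitute all placeholders in one pass over the template."""
    # Inserted values are never rescanned; unknown placeholders are left as they are.
    return re.sub(r"{{([^}]+)}}", lambda m: values.get(m.group(1), m.group(0)), template)


# Made-up case: the user's template has its own variable named EXAMPLES.
meta = "<template>{{PROMPT_TEMPLATE}}</template>\n<examples>{{EXAMPLES}}</examples>"
values = {"PROMPT_TEMPLATE": "Learn from {{EXAMPLES}}", "EXAMPLES": "<example>1</example>"}

chained = meta
for name, value in values.items():
    chained = chained.replace("{{" + name + "}}", value)

single = fill_once(meta, values)
print("{{EXAMPLES}}" in chained)  # False: the user's variable was overwritten
print("{{EXAMPLES}}" in single)  # True: the user's variable survived
```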

Next are two quick helper functions: one fills in the appropriate data-generation template and calls Claude, and the other calls Claude with your own template once its variables are filled in.

def get_test_data(prompt_template, examples, custom_planning=None):
    """Generate test data using the Claude API."""
    synth_eval_prompt_ready = format_prompt_template_for_synth_evals(prompt_template, examples)
    if custom_planning:
        # Hand Claude an edited plan in the user turn so it follows that plan instead of writing
        # its own. (custom_planning already includes the <planning></planning> tags.)
        synth_eval_prompt_ready += (
            "\n\nUse exactly this plan instead of writing your own <planning>:\n"
            + custom_planning
            + "\n\nThen output the <variables> block."
        )
    messages = [
        {
            "role": "user",
            "content": synth_eval_prompt_ready,
        }
    ]
    response = CLIENT.messages.create(
        max_tokens=8000,
        messages=messages,
        model=MODEL_NAME,
    )
    # The response can start with a thinking block, so read the text block rather than content[0].
    message = next(block.text for block in response.content if block.type == "text")
    return message


# We'll use this function to sample Claude's response to the filled-in template,
# once we have our example values/test case.
def call_claude_with_template(prompt_template, variables):
    """Call Claude with a filled prompt template."""
    filled_template = prompt_template
    for var, value in variables.items():
        filled_template = filled_template.replace(f"{{{{{var}}}}}", value)
    response = CLIENT.messages.create(
        max_tokens=8000,
        messages=[
            {
                "role": "user",
                "content": filled_template,
            }
        ],
        model=MODEL_NAME,
    )
    # The response can start with a thinking block, so read the text block rather than content[0].
    message = next(block.text for block in response.content if block.type == "text")
    return message
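
Both helpers use `next(...)` to pick the first text block, which raises a bare `StopIteration` if the response has none. A minimal sketch of a shared helper with a clearer error follows; `response_text` is hypothetical, and the `SimpleNamespace` objects are offline stand-ins that mimic only the `content`, `type`, and `text` attributes used above.

```python
from types import SimpleNamespace


def response_text(response):
    """Hypothetical helper: join all text blocks, skipping other block types."""
    parts = [block.text for block in response.content if block.type == "text"]
    if not parts:
        raise ValueError("Response contained no text block.")
    return "".join(parts)


# Stand-in for an API response that starts with a thinking block (not a real SDK object).
fake_response = SimpleNamespace(
    content=[
        SimpleNamespace(type="thinking"),
        SimpleNamespace(type="text", text="<variables>...</variables>"),
    ]
)
print(response_text(fake_response))  # <variables>...</variables>
```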

Now we can put the pieces together. To start, enter your prompt template here.

# Replace this with your prompt template!
# Use double curly braces to indicate variables.
# Here's an example:
prompt_template = """You are a customer support bot for Acme Corporation.
Here is an FAQ with Acme's relevant policies:
<documents>
{{DOCUMENTS}}
</documents>
Please respond to this customer support question using details from the policies:
<question>
{{QUESTION}}
</question>"""

variables = extract_variables(prompt_template)
print("\nIdentified variables:")
for var in variables:
    print(f"- {var}")

Identified variables:
- DOCUMENTS
- QUESTION
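
Variable names are reused later as XML-style tags and inside regular expressions, so stray spaces or symbols in a name can break parsing. A minimal sketch of a sanity check follows; `find_unsafe_variables` is hypothetical, and the "letters, digits, and underscores" rule is an assumption rather than a requirement of the API.

```python
import re

# Assumption: names limited to letters, digits, and underscores are safe as tags.
VALID_NAME = re.compile(r"[A-Za-z_][A-Za-z0-9_]*")


def find_unsafe_variables(prompt_template):
    """Hypothetical check: return variable names that do not match VALID_NAME."""
    names = re.findall(r"{{([^}]+)}}", prompt_template)
    return [name for name in names if not VALID_NAME.fullmatch(name)]


# Made-up template: padded braces and symbols both end up inside the captured name.
unsafe = find_unsafe_variables("{{DOCUMENTS}} {{ QUESTION }} {{price ($)}}")
print(unsafe)  # [' QUESTION ', 'price ($)']
```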

Next, if you have any "golden examples" of inputs and ideal outputs, you can enter those. The code is commented out for now.

planning_text = None
USER_EXAMPLES = []

# if input("\nDo you want to provide an example value for your variables? (y/n): ").lower() == 'y':
#     example = {}
#     for var in variables:
#         example[var] = input(f"Enter an example value for {var}: ")
#     USER_EXAMPLES.append(example)
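
Since `input()` reads a single line, long values such as policy documents may be easier to supply as a dict. A minimal sketch follows; the `check_example` helper and the sample values are hypothetical, while the variable names come from the template above.

```python
def check_example(example, variables):
    """Hypothetical helper: return the example if its keys match the variables exactly."""
    missing = set(variables) - set(example)
    extra = set(example) - set(variables)
    if missing or extra:
        raise ValueError(f"missing: {sorted(missing)}, unexpected: {sorted(extra)}")
    return example


template_variables = {"DOCUMENTS", "QUESTION"}
# Made-up example values.
examples = [
    check_example(
        {
            "DOCUMENTS": "Returns: accepted within 30 days.\nShipping: free over $50.",
            "QUESTION": "Can I return something after three weeks?",
        },
        template_variables,
    )
]
```

A list built this way has the same shape as `USER_EXAMPLES`: one dict per example, keyed by variable name.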

Next, we can fill in the test case generation prompt with this information and get a test case!

result = get_test_data(prompt_template, USER_EXAMPLES, planning_text)

Now, let's take a look at both the test case and the planning that Claude used to generate it.

planning_match = re.search(r"<planning>(.*?)</planning>", result, re.DOTALL)
if planning_match and not planning_text:
    planning_text = "<planning>\n" + planning_match.group(1).strip() + "\n</planning>"

extracted_variables = {}
for var in variables:
    var_match = re.search(f"<{var}>(.*?)</{var}>", result[result.index("<variables>") :], re.DOTALL)
    if var_match:
        extracted_variables[var] = var_match.group(1).strip()
USER_EXAMPLES.append(extracted_variables)

print("~~~~~~~~~~~\nGenerated test case:\n~~~~~~~~~~~")
for var, value in extracted_variables.items():
    print(f"{var}:\n{value}\n")
print("~~~~~~~~~~~\nPlanning:\n~~~~~~~~~~~")
print(planning_text)
~~~~~~~~~~~
Generated test case:
~~~~~~~~~~~
DOCUMENTS:
**Acme Corporation Customer Policies (Last updated: January 2025)**

**1. Returns and Refunds**
- Most items may be returned within 30 days of delivery for a full refund to the original payment method, provided they are unused and in their original packaging.
- Items marked "Final Sale" or "Clearance" cannot be returned or exchanged, but are still covered by our warranty if defective (see Section 3).
- Customers are responsible for return shipping costs unless the item arrived damaged or defective, or we sent the wrong item. In those cases, Acme will provide a prepaid return label.
- Refunds are processed within 5-7 business days after we receive the returned item. Your bank may take an additional 3-5 business days to post the credit.
- Original shipping fees are non-refundable unless the return is due to an Acme error.
- Opened software, digital downloads, and gift cards are not eligible for return.

**2. Shipping**
- Standard shipping (5-8 business days) is free on orders over $50. Orders under $50 have a flat $5.99 shipping fee.
- Expedited shipping (2-3 business days) costs $14.99. Overnight shipping costs $29.99 and must be ordered before 2:00 PM Eastern Time.
- Acme currently ships to the United States and Canada only. International orders are not available at this time.
- Once your order ships, you will receive a confirmation email with a tracking number. Orders typically ship within 1-2 business days of being placed.
- Acme is not responsible for delays caused by carriers, weather, or incorrect shipping addresses provided by the customer.

**3. Warranty**
- All Acme-branded products include a 1-year limited warranty covering defects in materials and workmanship, starting from the date of delivery.
- The warranty does not cover damage from misuse, accidents, unauthorized modifications, or normal wear and tear.
- To make a warranty claim, contact Customer Support with your order number and a description or photo of the issue. Approved claims will be repaired or replaced at Acme's discretion.
- Extended warranties (2 additional years) can be purchased within 30 days of the original purchase for 15% of the item's price.

**4. Order Changes and Cancellations**
- Orders can be modified or canceled within 1 hour of being placed by visiting the "My Orders" page in your account.
- After 1 hour, orders enter processing and can no longer be changed. If the order has not yet shipped, you may contact Customer Support to request a cancellation, but we cannot guarantee it will be successful.
- Once an order has shipped, it cannot be canceled. You may return it according to our Returns policy.

**5. Contact Information**
- Customer Support is available Monday-Friday, 9:00 AM to 8:00 PM Eastern Time, and Saturday, 10:00 AM to 4:00 PM Eastern Time.
- Email: support@acmecorp.example | Phone: 1-800-555-0142 | Live chat available on acmecorp.example during business hours.
- Please have your order number ready when contacting us. Response time for emails is typically within 24 hours.

QUESTION:
Hi, I bought a Roadrunner Blender from you guys about 3 weeks ago during the clearance sale and now the motor makes a burning smell whenever I turn it on. I'd like to send it back for a refund. Also, who pays for the shipping if I send it back? Thanks

~~~~~~~~~~~
Planning:
~~~~~~~~~~~
<planning>
1. **Summary of the prompt template:** The template sets up a customer support chatbot for Acme Corporation. The bot gets an FAQ or policy document set and a customer's question. It should answer using details from those policies. The creator wants accurate, policy-grounded answers that don't invent information. The bot should handle both questions the policies cover and questions they only partly cover or don't cover.

2. **Variables:**

   - **DOCUMENTS:** In production, the company or a developer would supply this, probably pulled from a knowledge base, CMS, or database of policy pages and inserted by a retrieval system or a static config. A realistic value is a set of FAQ entries or policy sections, such as returns, shipping, warranty, and account or payment policies. It should be fairly long (several hundred words), with headings or Q&A format, concrete details (timeframes, fees, conditions, contact info), and a neutral, professional tone. Including a few edge-case details (exceptions, conditions) makes the test case more useful. Acme Corporation is a generic company, so I'll make it a consumer products seller, in the spirit of the cartoon company.

   - **QUESTION:** In production, a human customer would type this into a chat widget or support form. It should be casual, perhaps with a bit of frustration or missing context, and one to a few sentences long. A good test question needs information from more than one policy section and has a wrinkle, such as an item bought on sale or a return outside the window. That checks whether the bot reads the policies carefully instead of just matching keywords. I'll write a question about returning a product that has an exception in the policy, and ask a related follow-up the documents only partly cover.
</planning>
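
The parsing cell above gets reused for every new test case, so it may be worth wrapping in a function. This is a minimal sketch, not the notebook's own code: `parse_test_case` and the sample response are hypothetical. It searches only the text after the plan, escapes variable names, and raises an error instead of silently skipping a missing variable.

```python
import re


def parse_test_case(result, variables):
    """Hypothetical helper: return (plan or None, {variable: value})."""
    plan_match = re.search(r"<planning>.*?</planning>", result, re.DOTALL)
    plan = plan_match.group(0) if plan_match else None
    # Skip past the plan so tags mentioned while planning are not parsed as values.
    body = result[plan_match.end():] if plan_match else result

    values = {}
    for var in variables:
        tag = re.escape(var)
        match = re.search(f"<{tag}>(.*?)</{tag}>", body, re.DOTALL)
        if match is None:
            raise ValueError(f"No value found for variable {var!r}")
        values[var] = match.group(1).strip()
    return plan, values


# Made-up response whose plan happens to mention the tags.
sample = """<planning>
I will fill <variables> with a <QUESTION> tag.
</planning>
<variables>
<QUESTION>
Who pays for return shipping?
</QUESTION>
</variables>"""
plan, values = parse_test_case(sample, ["QUESTION"])
print(values)  # {'QUESTION': 'Who pays for return shipping?'}
```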

From here, we could generate more test cases, or we could edit Claude's planning logic. Let's edit the planning logic a little. Suppose we know that Acme's documentation numbers its Q&A entries. Some other realistic changes could be:

  • Have Claude tell itself to make the documents longer and more detailed.
  • Have Claude tell itself to make the customer support query more or less formal.

planning_text = planning_text.replace(
    "each with a question and answer format",
    "each with a question and answer format and associated number.",
)
# Planning text varies from run to run, and str.replace silently does nothing if the first
# string is not found. Rewrite it to match a phrase that appears in your own planning text.
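
Because `str.replace` returns the string unchanged when the target phrase is missing, a plan edit can fail without any warning. A minimal sketch of a stricter edit follows; `edit_plan`, the shortened plan, and the replacement wording are hypothetical.

```python
def edit_plan(plan, old, new):
    """Hypothetical helper: replace old with new, failing loudly if old is absent."""
    if old not in plan:
        raise ValueError(f"Phrase not found in plan: {old!r}")
    return plan.replace(old, new)


# Shortened, made-up plan.
plan = "<planning>\nSeveral hundred words, with headings or Q&A format.\n</planning>"
edited = edit_plan(plan, "with headings or Q&A format", "in Q&A format with each entry numbered")
print(edited)
```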

Let's reset our examples, but pass this edited planning text back to Claude. get_test_data appends it to the prompt and tells Claude to follow that plan instead of writing a new one.

USER_EXAMPLES = []
result = get_test_data(prompt_template, USER_EXAMPLES, planning_text)

Now let's see the new results.

# Copied and pasted from a cell above.
planning_match = re.search(r"<planning>(.*?)</planning>", result, re.DOTALL)
if planning_match and not planning_text:
    planning_text = "<planning>\n" + planning_match.group(1).strip() + "\n</planning>"

extracted_variables = {}
for var in variables:
    var_match = re.search(f"<{var}>(.*?)</{var}>", result[result.index("<variables>") :], re.DOTALL)
    if var_match:
        extracted_variables[var] = var_match.group(1).strip()
USER_EXAMPLES.append(extracted_variables)

print("~~~~~~~~~~~\nGenerated test case:\n~~~~~~~~~~~")
for var, value in extracted_variables.items():
    print(f"{var}:\n{value}\n")
print("~~~~~~~~~~~\nPlanning:\n~~~~~~~~~~~")
print(planning_text)
~~~~~~~~~~~
Generated test case:
~~~~~~~~~~~
DOCUMENTS:
ACME CORPORATION CUSTOMER POLICIES (Last updated: January 2024)

SECTION 1: RETURNS AND REFUNDS

Q: What is Acme's standard return policy?
A: Most items purchased from Acme.com may be returned within 30 days of the delivery date for a full refund, provided they are unused, in their original packaging, and accompanied by proof of purchase. Refunds are issued to the original form of payment within 5-7 business days after we receive and inspect the returned item.

Q: Are there items that cannot be returned?
A: Yes. The following items are final sale and cannot be returned or exchanged: items marked "Clearance" or "Final Sale" at the time of purchase, custom or personalized products, perishable goods, and any product containing explosives (including the Acme Rocket Skates and Acme Dehydrated Boulders when opened). Gift cards are also non-refundable.

Q: Who pays for return shipping?
A: Customers are responsible for return shipping costs unless the item arrived damaged or defective, or we sent the wrong item. In those cases, Acme will email you a prepaid return label. A flat $7.95 restocking fee applies to returns of items over 50 lbs that are not defective.

Q: Can I exchange an item instead of returning it?
A: Yes. Exchanges for a different size, color, or model can be requested within 30 days of delivery. If the new item costs more, you will be charged the difference. If it costs less, the difference will be refunded to your original payment method.

SECTION 2: SHIPPING

Q: What shipping options are available?
A: Standard Shipping (5-8 business days) is $5.99 on orders under $50 and free on orders of $50 or more. Expedited Shipping (2-3 business days) is $14.99. Overnight Shipping is $29.99 and must be ordered before 12:00 PM Pacific Time. We currently ship to the United States and Canada only.

Q: How can I track my order?
A: Once your order ships, you will receive an email with a tracking number and a link to the carrier's website. You can also view tracking information by logging in to your Acme account and selecting "Order History."

Q: What if my package arrives damaged?
A: Contact Customer Support within 14 days of delivery with your order number and photos of the damaged item and packaging. We will send a replacement or issue a full refund, at your choice.

SECTION 3: WARRANTY

Q: Does Acme offer a warranty?
A: All Acme products come with a 90-day limited warranty covering defects in materials and workmanship. The warranty does not cover damage caused by misuse, unauthorized modifications, or normal wear and tear. It also does not cover damage resulting from use near cliffs, canyons, or desert highways. To make a warranty claim, contact Customer Support with your order number and a description of the problem.

Q: Can I extend my warranty?
A: Yes. Acme Protect extends your warranty to 2 years and is available for purchase within 30 days of your original order. Pricing varies by product.

SECTION 4: ACCOUNT AND PAYMENT

Q: What payment methods does Acme accept?
A: We accept Visa, Mastercard, American Express, Discover, PayPal, and Acme Gift Cards. We do not accept checks or money orders.

Q: How do I cancel an order?
A: Orders can be canceled within 2 hours of placement by logging in to your account and selecting "Cancel Order." After that window, the order may have already entered processing, and you will need to wait for delivery and submit a return.

SECTION 5: CONTACT INFORMATION

Customer Support is available Monday-Friday, 8:00 AM-6:00 PM Pacific Time.
Email: support@acme-corp.example
Phone: 1-800-555-0142
Live chat: available on Acme.com during business hours.

QUESTION:
hey, i bought a pair of Acme Rocket Skates about 3 weeks ago and they're way too fast for me lol. i already took them out of the box and tried them once. can i still return them? also i think they were on clearance when i bought them. if i can't return them can i at least get my money back some other way? and who pays for shipping if i send them back

~~~~~~~~~~~
Planning:
~~~~~~~~~~~
<planning>
1. **Summary of the prompt template:** The template sets up a customer support chatbot for Acme Corporation. The bot gets an FAQ or policy document set and a customer's question. It should answer using details from those policies. The creator wants accurate, policy-grounded answers that don't invent information. The bot should handle both questions the policies cover and questions they only partly cover or don't cover.

2. **Variables:**

   - **DOCUMENTS:** In production, the company or a developer would supply this, probably pulled from a knowledge base, CMS, or database of policy pages and inserted by a retrieval system or a static config. A realistic value is a set of FAQ entries or policy sections, such as returns, shipping, warranty, and account or payment policies. It should be fairly long (several hundred words), with headings or Q&A format, concrete details (timeframes, fees, conditions, contact info), and a neutral, professional tone. Including a few edge-case details (exceptions, conditions) makes the test case more useful. Acme Corporation is a generic company, so I'll make it a consumer products seller, in the spirit of the cartoon company.

   - **QUESTION:** In production, a human customer would type this into a chat widget or support form. It should be casual, perhaps with a bit of frustration or missing context, and one to a few sentences long. A good test question needs information from more than one policy section and has a wrinkle, such as an item bought on sale or a return outside the window. That checks whether the bot reads the policies carefully instead of just matching keywords. I'll write a question about returning a product that has an exception in the policy, and ask a related follow-up the documents only partly cover.
</planning>

Great, it did the numbered Q and A!
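
Rather than eyeballing the output, you can check a format requirement like this one in code. A minimal sketch follows; `count_questions` and the sample documents are hypothetical, and it assumes numbered entries look like `1. Q:`, `1) Q:`, or `Q1:`.

```python
import re


def count_questions(document):
    """Hypothetical check: return (total questions, numbered questions)."""
    # Assumption: a question line starts with "Q:", optionally numbered as "1. Q:", "1) Q:", or "Q1:".
    total = re.findall(r"^[ \t]*(?:\d+[.)][ \t]*)?Q\d*:", document, re.MULTILINE)
    numbered = re.findall(r"^[ \t]*(?:\d+[.)][ \t]*Q\d*:|Q\d+:)", document, re.MULTILINE)
    return len(total), len(numbered)


# Made-up documents.
unnumbered_doc = "SECTION 1: RETURNS\n\nQ: Can I return it?\nA: Yes.\n\nQ: Who pays?\nA: You do."
numbered_doc = "1. Q: Can I return it?\nA: Yes.\n\n2. Q: Who pays?\nA: You do."
print(count_questions(unnumbered_doc))  # (2, 0)
print(count_questions(numbered_doc))  # (2, 2)
```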

Let's make another example. This call passes in the test case we just generated, and the prompt asks Claude to write something from the same distribution but different from it.

result = get_test_data(prompt_template, USER_EXAMPLES, planning_text)

# Copied and pasted from a cell above.
planning_match = re.search(r"<planning>(.*?)</planning>", result, re.DOTALL)
if planning_match and not planning_text:
    planning_text = "<planning>\n" + planning_match.group(1).strip() + "\n</planning>"

extracted_variables = {}
for var in variables:
    var_match = re.search(f"<{var}>(.*?)</{var}>", result[result.index("<variables>") :], re.DOTALL)
    if var_match:
        extracted_variables[var] = var_match.group(1).strip()
USER_EXAMPLES.append(extracted_variables)

print("~~~~~~~~~~~\nGenerated test case:\n~~~~~~~~~~~")
for var, value in extracted_variables.items():
    print(f"{var}:\n{value}\n")
print("~~~~~~~~~~~\nPlanning:\n~~~~~~~~~~~")
print(planning_text)
~~~~~~~~~~~
Generated test case:
~~~~~~~~~~~
DOCUMENTS:
ACME CORPORATION CUSTOMER POLICIES (Last updated: March 2024)

SECTION 1: ORDERS AND PAYMENT

Q: What payment methods does Acme accept?
A: We accept Visa, Mastercard, American Express, Discover, PayPal, and Acme Gift Cards. We do not accept personal checks, money orders, or cryptocurrency. Sales tax is calculated at checkout based on your shipping address.

Q: Can I change or cancel my order after placing it?
A: Orders can be changed or canceled within 1 hour of placement by logging in to your Acme account, opening "Order History," and selecting "Edit Order" or "Cancel Order." After 1 hour, orders enter our fulfillment process and can no longer be modified. If you no longer want the item, you may refuse delivery or return it once it arrives, subject to our return policy.

Q: Can I use more than one promo code on an order?
A: No. Only one promotional code may be applied per order. Promo codes cannot be applied to gift cards, Acme Protect plans, or items marked "Clearance."

SECTION 2: SHIPPING AND DELIVERY

Q: What are the shipping options and costs?
A: Standard Shipping (5-8 business days) costs $6.49 for orders under $75 and is free for orders of $75 or more. Two-Day Shipping is $15.99. Overnight Shipping is $31.99 and must be ordered by 11:00 AM Pacific Time on a business day. Orders placed after the cutoff or on weekends ship the next business day.

Q: Do you ship internationally?
A: We currently ship to all 50 U.S. states, Puerto Rico, and Canada. We do not ship to P.O. boxes for orders containing oversized items. International shipping outside these regions is not available at this time.

Q: My tracking says "Delivered" but I don't have my package. What should I do?
A: First, check around your property and with neighbors, as carriers sometimes leave packages in unexpected places. Wait 24 hours, as tracking updates can occasionally be early. If the package has still not arrived, contact Customer Support within 7 days of the "Delivered" date and we will open an investigation with the carrier.

Q: What should I do if my item arrives damaged or incorrect?
A: Contact Customer Support within 10 days of delivery with your order number and photos of the item and its packaging. We will send a replacement at no cost or issue a full refund, whichever you prefer. We will email you a prepaid return label if a return is needed.

SECTION 3: RETURNS AND REFUNDS

Q: What is the standard return policy?
A: Most items may be returned within 45 days of the delivery date for a full refund, provided they are unused, in their original packaging, and accompanied by proof of purchase. Refunds are issued to the original form of payment within 7-10 business days after we receive and inspect the item.

Q: Which items are not eligible for return?
A: The following are final sale: items marked "Clearance" or "Final Sale" at the time of purchase, custom-made or engraved products, perishable items, opened software or digital downloads, and gift cards. Items that have been used or damaged by the customer are also ineligible for refund.

Q: Who pays for return shipping?
A: Customers pay return shipping unless the item was defective, damaged in transit, or sent in error. In those cases, Acme provides a prepaid return label. Items over 40 lbs that are returned for reasons other than a defect are subject to a $9.95 restocking fee, which is deducted from the refund.

Q: Can I get store credit instead of a refund?
A: Yes. If you are within the 45-day return window, you may choose to receive Acme store credit instead of a refund to your original payment method. Store credit is issued as an Acme Gift Card by email within 3 business days of our receiving the return. Store credit does not expire.

SECTION 4: WARRANTY AND REPAIRS

Q: What warranty comes with Acme products?
A: All Acme products include a 1-year limited warranty against defects in materials and workmanship, starting from the delivery date. The warranty does not cover accidental damage, misuse, unauthorized repairs or modifications, commercial use, or normal wear and tear. To start a claim, contact Customer Support with your order number, a description of the problem, and photos or video if possible.

Q: Can I extend my warranty?
A: Yes. Acme Protect extends your coverage to 3 years and also covers accidental damage from handling. It must be purchased within 30 days of your original order. Pricing depends on the product and is shown at checkout.

Q: Do you offer repairs outside of warranty?
A: For many products, yes. Contact Customer Support with your order number to request a repair quote. Repair costs and turnaround times vary by product and are not guaranteed to be less than the cost of a replacement.

SECTION 5: CONTACT INFORMATION

Customer Support hours: Monday-Saturday, 7:00 AM-7:00 PM Pacific Time. Closed on Sundays and major U.S. holidays.
Email: help@acme-corp.example (responses within 1 business day)
Phone: 1-800-555-0187
Live chat: available on Acme.com during support hours.

QUESTION:
Hi, I ordered a pair of Acme Anvil Boots (the heavy ones, they're like 45 lbs I think??) about 5 weeks ago and I've worn them around the house a few times. They're not defective, I just realized I don't like how they feel. I know there's a return window but I'm not sure if I'm still in it. Also if I can return them, would I have to pay for shipping, and is there anything else that'd be taken out of my refund? Last thing, could I get a gift card instead of the money back?

~~~~~~~~~~~
Planning:
~~~~~~~~~~~
<planning>
1. **Summary of the prompt template:** The template sets up a customer support chatbot for Acme Corporation. The bot gets an FAQ or policy document set and a customer's question. It should answer using details from those policies. The creator wants accurate, policy-grounded answers that don't invent information. The bot should handle both questions the policies cover and questions they only partly cover or don't cover.

2. **Variables:**

   - **DOCUMENTS:** In production, the company or a developer would supply this, probably pulled from a knowledge base, CMS, or database of policy pages and inserted by a retrieval system or a static config. A realistic value is a set of FAQ entries or policy sections, such as returns, shipping, warranty, and account or payment policies. It should be fairly long (several hundred words), with headings or Q&A format, concrete details (timeframes, fees, conditions, contact info), and a neutral, professional tone. Including a few edge-case details (exceptions, conditions) makes the test case more useful. Acme Corporation is a generic company, so I'll make it a consumer products seller, in the spirit of the cartoon company.

   - **QUESTION:** In production, a human customer would type this into a chat widget or support form. It should be casual, perhaps with a bit of frustration or missing context, and one to a few sentences long. A good test question needs information from more than one policy section and has a wrinkle, such as an item bought on sale or a return outside the window. That checks whether the bot reads the policies carefully instead of just matching keywords. I'll write a question about returning a product that has an exception in the policy, and ask a related follow-up the documents only partly cover.
</planning>

It's still about Acme Corporation, but both the question and the knowledge base are different.
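
With many test cases, it gets harder to judge "different" by eye. One rough proxy, not part of this notebook's method, is Jaccard similarity over word sets. A minimal sketch follows; `word_overlap` and the sample questions are hypothetical.

```python
import re


def word_overlap(a, b):
    """Hypothetical helper: Jaccard similarity of the lowercase word sets of a and b."""
    words_a = set(re.findall(r"\w+", a.lower()))
    words_b = set(re.findall(r"\w+", b.lower()))
    if not words_a and not words_b:
        return 1.0  # treat two wordless strings as identical
    return len(words_a & words_b) / len(words_a | words_b)


# Made-up questions: 4 shared words out of 6 distinct words.
score = word_overlap("Can I return my skates?", "Can I return my boots?")
print(round(score, 2))  # 0.67
```

Word overlap catches near-duplicates but misses paraphrases, so treat a high score as a flag for review rather than a verdict.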

From here, the world is your oyster: you can generate more test cases by running the code in a loop, refine the planning further, evaluate Claude on these test cases, and add them to your prompt, along with golden answers, as multishot examples.
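
A minimal sketch of such a loop follows. `generate_cases`, `max_context`, and `fake_generate` are hypothetical; in real use, `generate_one` would call `get_test_data` and parse the result into a dict of variable values.

```python
def generate_cases(generate_one, n, seed_examples=None, max_context=3):
    """Hypothetical loop: feed recent cases back in as examples (max_context must be >= 1)."""
    context = list(seed_examples or [])
    cases = []
    for _ in range(n):
        # Pass only the most recent examples to keep the prompt from growing without bound.
        case = generate_one(context[-max_context:])
        cases.append(case)
        context.append(case)
    return cases


def fake_generate(examples):
    """Offline stand-in for a Claude call; records how many examples it was given."""
    return {"QUESTION": f"written after seeing {len(examples)} example(s)"}


cases = generate_cases(fake_generate, n=5)
print(cases[-1])  # {'QUESTION': 'written after seeing 3 example(s)'}
```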

To get golden answers, you can either write them yourself from scratch or have Claude write an answer and then edit it to taste. Prompt caching lowers the cost of resending a long, unchanging prompt prefix, so adding plenty of examples to improve performance is more affordable than ever.
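
As a minimal sketch, here is one way to pair test cases with golden answers and mark the examples for caching. It only builds the `messages` list and makes no API call. `build_multishot_messages`, the `<ideal_output>` tag, and the sample data are hypothetical; `cache_control` with type `ephemeral` is the Messages API marker for prompt caching.

```python
def build_multishot_messages(golden_examples, filled_prompt):
    """Hypothetical helper: cacheable examples first, per-request prompt last."""
    blocks = []
    for variables, answer in golden_examples:
        tagged = "\n".join(f"<{k}>\n{v}\n</{k}>" for k, v in variables.items())
        # The <ideal_output> tag name is an assumption for illustration.
        blocks.append(f"<example>\n{tagged}\n<ideal_output>\n{answer}\n</ideal_output>\n</example>")
    examples_text = "<examples>\n" + "\n".join(blocks) + "\n</examples>"
    return [
        {
            "role": "user",
            "content": [
                # The unchanging prefix carries the cache marker.
                {"type": "text", "text": examples_text, "cache_control": {"type": "ephemeral"}},
                # The part that changes on every call comes after it.
                {"type": "text", "text": filled_prompt},
            ],
        }
    ]


# Made-up golden example.
golden = [({"QUESTION": "Who pays for return shipping?"}, "You do, unless the item was defective.")]
messages = build_multishot_messages(golden, "Please answer: can I cancel my order?")
```

The result could be passed as `messages` to `CLIENT.messages.create`. Caching applies only above a minimum prefix length that depends on the model, so a tiny example set like this one would likely not be cached.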
