Claude Cookbook

Prompting Claude for "JSON mode"

Get reliable JSON output from Claude using effective prompting techniques without constrained sampling.

Alex Albert
@alexalbertt
Published on March 3, 2024

Model note: this notebook uses claude-haiku-4-5, a legacy model, because assistant-message prefill (the technique shown below) is only accepted on Claude Haiku 4.5. All current models (Claude Opus 5.5, Claude Sonnet 5.5, Claude Fable 5.1, and Claude Haiku 5.5) return a 400 error for a request that ends with an assistant message. For guaranteed JSON on current models, use structured outputs (output_config.format with a JSON schema) instead. The XML-tag and stop-sequence techniques described later in this notebook work on every model, as long as you drop the prefilled assistant message from the request.

This recipe shows prompting techniques for getting reliable JSON out of Claude without constrained sampling. Structured outputs (output_config.format) are the better choice when the response must match a JSON schema; the techniques here remain useful when you want free-form reasoning around the JSON or can only change the prompt.
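For comparison, here is a minimal sketch of what a structured-outputs request might look like. Only the name output_config.format and the use of a JSON schema come from the text above. The nested "type" and "schema" keys, the schema itself, the build_structured_request helper, and the model placeholder are assumptions, so check them against the current API reference. The block only builds the request and does not call the API.

```python
import json

# Hypothetical schema: an object holding a list of {name, sport} records.
athlete_schema = {
    "type": "object",
    "properties": {
        "athletes": {
            "type": "array",
            "items": {
                "type": "object",
                "properties": {
                    "name": {"type": "string"},
                    "sport": {"type": "string"},
                },
                "required": ["name", "sport"],
                "additionalProperties": False,
            },
        }
    },
    "required": ["athletes"],
    "additionalProperties": False,
}


def build_structured_request(model: str, prompt: str, schema: dict) -> dict:
    """Hypothetical helper: assemble request arguments with no prefill."""
    return {
        "model": model,
        "max_tokens": 1024,
        # The conversation ends with a user message, so no prefill is involved.
        "messages": [{"role": "user", "content": prompt}],
        # Assumption: the keys inside "format" are "type" and "schema".
        "output_config": {"format": {"type": "json_schema", "schema": schema}},
    }


request = build_structured_request(
    "YOUR_MODEL_ID",  # placeholder, not a real model name
    "List famous athletes and their sports.",
    athlete_schema,
)
print(json.dumps(request["output_config"], indent=2))
```

If your SDK version accepts output_config, the dict can be passed along as client.messages.create(**request).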

First, let's look at Claude's default behavior.

%pip install anthropic

import json
import re
from pprint import pprint

from anthropic import Anthropic

client = Anthropic()
# See the model note at the top: prefill (used below) is only accepted on the legacy
# Claude Haiku 4.5; current models, including Claude Haiku 5.5, return a 400 for it.
MODEL_NAME = "claude-haiku-4-5"

message = (
    client.messages.create(
        model=MODEL_NAME,
        max_tokens=1024,
        messages=[
            {
                "role": "user",
                "content": "Give me a JSON dict with names of famous athletes & their sports.",
            },
        ],
    )
    .content[0]
    .text
)
print(message)
Here is a JSON dictionary with names of famous athletes and their respective sports:

{
  "athletes": [
    {
      "name": "Usain Bolt",
      "sport": "Track and Field"
    },
    {
      "name": "Michael Phelps",
      "sport": "Swimming"
    },
    {
      "name": "Serena Williams",
      "sport": "Tennis"
    },
    {
      "name": "LeBron James",
      "sport": "Basketball"
    },
    {
      "name": "Lionel Messi",
      "sport": "Soccer"
    },
    {
      "name": "Simone Biles",
      "sport": "Gymnastics"
    },
    {
      "name": "Tom Brady",
      "sport": "American Football"
    },
    {
      "name": "Muhammad Ali",
      "sport": "Boxing"
    },
    {
      "name": "Nadia Comaneci",
      "sport": "Gymnastics"
    },
    {
      "name": "Michael Jordan",
      "sport": "Basketball"
    },
    {
      "name": "Pelé",
      "sport": "Soccer"
    },
    {
      "name": "Roger Federer",
      "sport": "Tennis"
    }
  ]
}

Claude followed the instructions and produced a well-formed dictionary after a one-line preamble. We can extract the dictionary with code:

def extract_json(response):
    # Parse everything from the first "{" through the last "}".
    json_start = response.index("{")
    json_end = response.rfind("}")
    return json.loads(response[json_start : json_end + 1])

extract_json(message)
{'athletes': [{'name': 'Usain Bolt', 'sport': 'Track and Field'},
  {'name': 'Michael Phelps', 'sport': 'Swimming'},
  {'name': 'Serena Williams', 'sport': 'Tennis'},
  {'name': 'LeBron James', 'sport': 'Basketball'},
  {'name': 'Lionel Messi', 'sport': 'Soccer'},
  {'name': 'Simone Biles', 'sport': 'Gymnastics'},
  {'name': 'Tom Brady', 'sport': 'American Football'},
  {'name': 'Muhammad Ali', 'sport': 'Boxing'},
  {'name': 'Nadia Comaneci', 'sport': 'Gymnastics'},
  {'name': 'Michael Jordan', 'sport': 'Basketball'},
  {'name': 'Pelé', 'sport': 'Soccer'},
  {'name': 'Roger Federer', 'sport': 'Tennis'}]}
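extract_json assumes the only braces in the response belong to the JSON, so a stray "{" or "}" in the surrounding prose breaks it. One possible hardening, swapped in here for the first-brace/last-brace search, is to let the standard library's JSONDecoder.raw_decode find where the object ends. The first_json_object helper and the sample reply are hypothetical.

```python
import json


def first_json_object(text: str) -> dict:
    """Hypothetical helper: return the first parseable JSON object in text."""
    decoder = json.JSONDecoder()
    start = text.find("{")
    while start != -1:
        try:
            # raw_decode parses one value and ignores whatever follows it.
            obj, _ = decoder.raw_decode(text[start:])
            return obj
        except json.JSONDecodeError:
            # This brace did not start valid JSON; try the next one.
            start = text.find("{", start + 1)
    raise ValueError("no JSON object found")


# Made-up reply with stray braces before and after the JSON.
reply = 'Keyed by {name}: {"Usain Bolt": "Track and Field"} Hope that helps :}'
parsed = first_json_object(reply)
print(parsed)  # {'Usain Bolt': 'Track and Field'}
```

One caveat: if the outer object is malformed or cut off, this loop can return an inner object instead, so it is still worth checking that the expected keys are present.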

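But what if we want Claude to skip the preamble and go straight to the JSON? One simple way is to prefill Claude's response with text that ends in a "{" character. Claude continues from where the prefill stops, so its output begins inside the JSON object.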

message = (
    client.messages.create(
        model=MODEL_NAME,
        max_tokens=1024,
        messages=[
            {
                "role": "user",
                "content": "Give me a JSON dict with names of famous athletes & their sports.",
            },
            {"role": "assistant", "content": "Here is the JSON requested:\n{"},
        ],
    )
    .content[0]
    .text
)
print(message)
"athletes":[
      {
         "name":"Michael Jordan",
         "sport":"Basketball"
      },
      {
         "name":"Babe Ruth",
         "sport":"Baseball"
      },
      {
         "name":"Muhammad Ali",
         "sport":"Boxing"
      },
      {
         "name":"Serena Williams",
         "sport":"Tennis"
      },
      {
         "name":"Wayne Gretzky",
         "sport":"Hockey"
      },
      {
         "name":"Michael Phelps",
         "sport":"Swimming"
      },
      {
         "name":"Usain Bolt",
         "sport":"Track and Field"
      },
      {
         "name":"Mia Hamm",
         "sport":"Soccer"
      },
      {
         "name":"Michael Schumacher",
         "sport":"Formula 1 Racing"
      },
      {
         "name":"Simone Biles",
         "sport":"Gymnastics"
      }
   ]
}

The response does not repeat the prefilled text, so we add the "{" back, trim anything after the last "}", and parse the JSON.

output_json = json.loads("{" + message[: message.rfind("}") + 1])
output_json
{'athletes': [{'name': 'Michael Jordan', 'sport': 'Basketball'},
  {'name': 'Babe Ruth', 'sport': 'Baseball'},
  {'name': 'Muhammad Ali', 'sport': 'Boxing'},
  {'name': 'Serena Williams', 'sport': 'Tennis'},
  {'name': 'Wayne Gretzky', 'sport': 'Hockey'},
  {'name': 'Michael Phelps', 'sport': 'Swimming'},
  {'name': 'Usain Bolt', 'sport': 'Track and Field'},
  {'name': 'Mia Hamm', 'sport': 'Soccer'},
  {'name': 'Michael Schumacher', 'sport': 'Formula 1 Racing'},
  {'name': 'Simone Biles', 'sport': 'Gymnastics'}]}
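If the response hits max_tokens before the object closes, the last "}" belongs to an inner record and json.loads fails with a confusing error. Here is a minimal sketch that wraps the same reassembly step and checks the response's stop_reason first. The parse_prefilled_json helper and the sample completion are hypothetical.

```python
import json


def parse_prefilled_json(completion: str, stop_reason: str) -> dict:
    """Hypothetical helper: rebuild JSON whose opening "{" was prefilled."""
    if stop_reason == "max_tokens":
        raise ValueError("response was truncated; raise max_tokens and retry")
    # Restore the prefilled brace and drop any text after the last "}".
    return json.loads("{" + completion[: completion.rfind("}") + 1])


# Made-up completion with a trailing remark after the JSON.
completion = (
    '"athletes": [{"name": "Mia Hamm", "sport": "Soccer"}]}'
    "\n\nLet me know if you want more."
)
result = parse_prefilled_json(completion, stop_reason="end_turn")
print(result)  # {'athletes': [{'name': 'Mia Hamm', 'sport': 'Soccer'}]}
```

To use it with a real call, keep the whole response object and pass response.content[0].text and response.stop_reason.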

For long, complicated prompts that ask for multiple JSON outputs, a string search for "{" and "}" won't do the trick. Instead, you can have Claude wrap each JSON item in XML tags you specify and extract the items by tag afterward.

message = (
    client.messages.create(
        model=MODEL_NAME,
        max_tokens=1024,
        messages=[
            {
                "role": "user",
                "content": """Give me a JSON dict with the names of 5 famous athletes & their sports.
Put this dictionary in <athlete_sports> tags.
Then, for each athlete, output an additional JSON dictionary. In each of these additional dictionaries:
- Include two keys: the athlete's first name and last name.
- For the values, list three words that start with the same letter as that name.
Put each of these additional dictionaries in separate <athlete_name> tags.""",
            },
            {"role": "assistant", "content": "Here is the JSON requested:"},
        ],
    )
    .content[0]
    .text
)
print(message)
<athlete_sports>
{
  "Michael Jordan": "Basketball",
  "Serena Williams": "Tennis",
  "Lionel Messi": "Soccer", 
  "Usain Bolt": "Track and Field",
  "Michael Phelps": "Swimming"
}
</athlete_sports>

<athlete_name>
{
  "first": ["Magnificent", "Motivating", "Memorable"],
  "last": ["Joyful", "Jumping", "Jocular"]
}
</athlete_name>

<athlete_name>
{
  "first": ["Skillful", "Strong", "Superstar"],
  "last": ["Winning", "Willful", "Wise"]
}
</athlete_name>

<athlete_name>
{
  "first": ["Legendary", "Lively", "Leaping"],
  "last": ["Magical", "Marvelous", "Masterful"]  
}
</athlete_name>

<athlete_name>
{
  "first": ["Unbeatable", "Unbelievable", "Unstoppable"],
  "last": ["Brave", "Bold", "Brilliant"]
}
</athlete_name>

<athlete_name>
{
  "first": ["Marvelous", "Methodical", "Medalist"],
  "last": ["Powerful", "Persevering", "Precise"]
}
</athlete_name>
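To see why the brace search fails on output like this, here is a small sketch using a shortened, hand-written version of the response above. The span from the first "{" to the last "}" covers both objects plus the tags between them, which is not a single JSON value.

```python
import json

# Shortened, hand-written stand-in for the multi-object response.
sample = """<athlete_sports>
{"Usain Bolt": "Track and Field"}
</athlete_sports>
<athlete_name>
{"first": ["Unbeatable"], "last": ["Brave"]}
</athlete_name>"""

# Same first-brace/last-brace slice that extract_json uses.
span = sample[sample.index("{") : sample.rfind("}") + 1]

error = None
try:
    json.loads(span)
except json.JSONDecodeError as err:
    # The first object parses, but json.loads rejects the text left over after it.
    error = err.msg
print(error)  # Extra data
```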

Now we can use a regex to pull out the contents of each tag and parse every dictionary separately.

def extract_between_tags(tag: str, string: str, strip: bool = False) -> list[str]:
    # The non-greedy ".+?" stops at the nearest closing tag; DOTALL lets "." match newlines.
    ext_list = re.findall(f"<{tag}>(.+?)</{tag}>", string, re.DOTALL)
    if strip:
        ext_list = [e.strip() for e in ext_list]
    return ext_list

athlete_sports_dict = json.loads(extract_between_tags("athlete_sports", message)[0])
athlete_name_dicts = [json.loads(d) for d in extract_between_tags("athlete_name", message)]

pprint(athlete_sports_dict)
{'Lionel Messi': 'Soccer',
 'Michael Jordan': 'Basketball',
 'Michael Phelps': 'Swimming',
 'Serena Williams': 'Tennis',
 'Usain Bolt': 'Track and Field'}
pprint(athlete_name_dicts, width=1)
[{'first': ['Magnificent',
            'Motivating',
            'Memorable'],
  'last': ['Joyful',
           'Jumping',
           'Jocular']},
 {'first': ['Skillful',
            'Strong',
            'Superstar'],
  'last': ['Winning',
           'Willful',
           'Wise']},
 {'first': ['Legendary',
            'Lively',
            'Leaping'],
  'last': ['Magical',
           'Marvelous',
           'Masterful']},
 {'first': ['Unbeatable',
            'Unbelievable',
            'Unstoppable'],
  'last': ['Brave',
           'Bold',
           'Brilliant']},
 {'first': ['Marvelous',
            'Methodical',
            'Medalist'],
  'last': ['Powerful',
           'Persevering',
           'Precise']}]
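Tags also work without prefill, which suits current models and leaves Claude room to reason before it writes the JSON. Here is a minimal sketch of that variant. The <reasoning> and <answer> tag names, the prompt wording, the parse_answer helper, and the sample reply are all assumptions made for illustration.

```python
import json
import re

# No trailing assistant message, so nothing is prefilled.
# The tag names <reasoning> and <answer> are hypothetical choices.
messages = [
    {
        "role": "user",
        "content": (
            "Pick one famous swimmer. Think it through in <reasoning> tags, "
            'then put a JSON dict with keys "name" and "sport" in <answer> tags.'
        ),
    }
]


def parse_answer(text: str) -> dict:
    """Hypothetical helper: parse the JSON inside the last <answer> tag pair."""
    matches = re.findall(r"<answer>(.+?)</answer>", text, re.DOTALL)
    if not matches:
        raise ValueError("no <answer> tags found")
    return json.loads(matches[-1])


# Made-up reply; the braces in the reasoning are ignored by the tag search.
reply = """<reasoning>The shape should be {name, sport}.</reasoning>
<answer>
{"name": "Michael Phelps", "sport": "Swimming"}
</answer>"""
answer = parse_answer(reply)
print(answer)  # {'name': 'Michael Phelps', 'sport': 'Swimming'}
```

Raising an explicit error when the tags are missing gives the caller a clear point at which to retry.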

So to recap:

  • You can use string parsing to get the JSON, for example by extracting the text between an opening code fence (three backticks followed by "json") and the closing fence (three backticks).
  • You can remove the preamble before the JSON by prefilling a partial Assistant message, on models that accept prefill. (However, this prevents Claude from doing "Chain of Thought" reasoning before it begins to output the JSON.)
  • You can get rid of text that comes after the JSON by using a stop sequence.
  • For more complex prompts, you can instruct Claude to output JSON in XML tags so it is easy to collect afterward.
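The code-fence and stop-sequence points above can be sketched as follows. Both helpers and both sample replies are hypothetical. The sketch relies on the Messages API's stop_sequences parameter, which ends generation at a matching string and leaves that string out of the returned text.

```python
import json
import re

FENCE = "`" * 3  # three backticks


def extract_fenced_json(text: str) -> dict:
    """Hypothetical helper: parse the first json-labeled code fence in text."""
    match = re.search(FENCE + r"json\s*(.+?)\s*" + FENCE, text, re.DOTALL)
    if match is None:
        raise ValueError("no fenced JSON found")
    return json.loads(match.group(1))


def parse_stopped_json(text: str, tag: str) -> dict:
    """Hypothetical helper: parse JSON when the closing tag was the stop sequence."""
    # The closing tag is absent, so parse everything after the opening tag.
    _, found, body = text.partition(f"<{tag}>")
    if not found:
        raise ValueError(f"no <{tag}> tag found")
    return json.loads(body)


# Made-up reply that wraps the JSON in a code fence.
fenced_reply = f'Sure:\n{FENCE}json\n{{"Babe Ruth": "Baseball"}}\n{FENCE}\nEnjoy!'
fenced = extract_fenced_json(fenced_reply)
print(fenced)  # {'Babe Ruth': 'Baseball'}

# Extra argument for messages.create that stops output at the closing tag.
stop_options = {"stop_sequences": ["</athlete_sports>"]}

# Made-up reply as it would look after stopping at that sequence.
stopped_reply = 'Here you go.\n<athlete_sports>\n{"Mia Hamm": "Soccer"}\n'
stopped = parse_stopped_json(stopped_reply, "athlete_sports")
print(stopped)  # {'Mia Hamm': 'Soccer'}
```

A closing tag tends to make a safer stop sequence than "}", since a bare "}" would also end generation at the first nested object.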