Claude Cookbook

How to make SQL queries with Claude

Generate SQL queries from natural language questions using Claude with database schema context.

Alex Albert
@alexalbertt
Published on March 3, 2024

In this notebook, we'll use Claude to generate SQL queries from natural language questions. We'll set up a test database, give Claude its schema, ask a question in plain English, and run the SQL query Claude writes in response.

Setup

First, let's install the necessary libraries and set up our Anthropic client with our API key.

# Install the necessary libraries (sqlite3 ships with Python)
%pip install anthropic

# Import the required libraries
import sqlite3

from anthropic import Anthropic

# Set up the Claude API client (reads the ANTHROPIC_API_KEY environment variable by default)
client = Anthropic()
MODEL_NAME = "claude-opus-5-5"
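
Since no key is passed to Anthropic(), the client looks for it in the ANTHROPIC_API_KEY environment variable. Here is a minimal sketch of a check you could run first to catch a missing key early; api_key_is_set is a hypothetical helper for illustration, not part of the SDK:

```python
import os


def api_key_is_set(env=None):
    """Hypothetical helper: report whether ANTHROPIC_API_KEY has a non-blank value."""
    # Fall back to the real process environment when no mapping is given
    env = os.environ if env is None else env
    return bool(env.get("ANTHROPIC_API_KEY", "").strip())


if not api_key_is_set():
    print("Set ANTHROPIC_API_KEY before calling the API.")
```

This only confirms that a value is present; whether the key is valid is decided when the first request is sent.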

Creating a Test Database

We'll create a test database using SQLite and populate it with sample data:

# Connect to the test database (or create it if it doesn't exist)
conn = sqlite3.connect("test_db.db")
cursor = conn.cursor()
# Create a sample table
cursor.execute("""
CREATE TABLE IF NOT EXISTS employees (
id INTEGER PRIMARY KEY,
name TEXT,
department TEXT,
salary INTEGER
)
""")
# Insert sample data
sample_data = [
(1, "John Doe", "Sales", 50000),
(2, "Jane Smith", "Engineering", 75000),
(3, "Mike Johnson", "Sales", 60000),
(4, "Emily Brown", "Engineering", 80000),
(5, "David Lee", "Marketing", 55000),
]
cursor.executemany("INSERT INTO employees VALUES (?, ?, ?, ?)", sample_data)
conn.commit()
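
Because test_db.db stays on disk, the same rows may get inserted more than once across runs. This small sketch shows how the id primary key reacts in that case, using a throwaway in-memory database (the demo_ names are just for illustration):

```python
import sqlite3

# Throwaway in-memory database with the same columns as the sample table
demo_conn = sqlite3.connect(":memory:")
demo_conn.execute(
    "CREATE TABLE employees (id INTEGER PRIMARY KEY, name TEXT, department TEXT, salary INTEGER)"
)
demo_rows = [(1, "John Doe", "Sales", 50000), (2, "Jane Smith", "Engineering", 75000)]
demo_conn.executemany("INSERT INTO employees VALUES (?, ?, ?, ?)", demo_rows)

# A plain INSERT of the same ids violates the primary key
try:
    demo_conn.executemany("INSERT INTO employees VALUES (?, ?, ?, ?)", demo_rows)
    duplicate_rejected = False
except sqlite3.IntegrityError:
    duplicate_rejected = True

# INSERT OR IGNORE skips the conflicting rows instead of raising
demo_conn.executemany("INSERT OR IGNORE INTO employees VALUES (?, ?, ?, ?)", demo_rows)
row_count = demo_conn.execute("SELECT COUNT(*) FROM employees").fetchone()[0]
demo_conn.close()

print(duplicate_rejected, row_count)  # True 2
```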

Generating SQL Queries with Claude

Now, let's define a function that sends a natural language question and the database schema to Claude and returns the generated SQL query:

# Define a function to send a query to Claude and get the response
def ask_claude(query, schema):
    prompt = f"""Here is the schema for a database:
{schema}
Given this schema, can you output a SQL query to answer the following question? Only output the SQL query and nothing else. Do not wrap it in a code block.
Question: {query}
"""
    response = client.messages.create(
        model=MODEL_NAME, max_tokens=2048, messages=[{"role": "user", "content": prompt}]
    )

    # The response can start with a thinking block, so read the text block rather than content[0].
    sql = next(block.text for block in response.content if block.type == "text").strip()

    # Strip a Markdown code fence if the model added one anyway.
    return sql.removeprefix("```sql").removeprefix("```").removesuffix("```").strip()
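
The cleanup logic at the end of ask_claude can be tried without calling the API. Below is a minimal sketch that applies the same steps to stand-in content blocks; extract_sql and fake_content are hypothetical names, and the SimpleNamespace objects are assumed mocks that only carry the attributes we read:

```python
from types import SimpleNamespace

FENCE = "`" * 3  # the Markdown code fence marker


def extract_sql(content):
    """Hypothetical helper: return the first text block with any code fence removed."""
    # Skip non-text blocks (such as thinking) and take the first text block
    sql = next(block.text for block in content if block.type == "text").strip()
    # removeprefix and removesuffix require Python 3.9 or newer
    return sql.removeprefix(FENCE + "sql").removeprefix(FENCE).removesuffix(FENCE).strip()


# Assumed mock blocks standing in for response.content
fake_content = [
    SimpleNamespace(type="thinking"),
    SimpleNamespace(type="text", text=f"{FENCE}sql\nSELECT name FROM employees;\n{FENCE}"),
]
print(extract_sql(fake_content))  # SELECT name FROM employees;
```

Note that this only handles a fence wrapping the whole reply; any explanation Claude adds before or after the query would be left in place.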

Next, we'll retrieve the table's columns and format them as a CREATE TABLE style string to include in the prompt:

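# Get the database schema
# Each row of table_info is (cid, name, type, notnull, dflt_value, pk)
schema = cursor.execute("PRAGMA table_info(employees)").fetchall()
# Build one "name type" line per column; this string is only used in the prompt, never executed
schema_str = (
    "CREATE TABLE EMPLOYEES (\n" + "\n".join([f"{col[1]} {col[2]}" for col in schema]) + "\n)"
)
print(schema_str)

Output:

CREATE TABLE EMPLOYEES (
id INTEGER
name TEXT
department TEXT
salary INTEGER
)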
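
This string covers a single table and leaves out constraints such as PRIMARY KEY. As an alternative, SQLite stores each table's CREATE statement in sqlite_master, which we can read directly. Here is a minimal sketch; get_schema and the departments table are hypothetical additions for illustration:

```python
import sqlite3


def get_schema(connection):
    """Hypothetical helper: return the stored CREATE TABLE statement for every user table."""
    statements = connection.execute(
        "SELECT sql FROM sqlite_master "
        "WHERE type = 'table' AND name NOT LIKE 'sqlite_%' "  # skip SQLite's internal tables
        "ORDER BY name"
    ).fetchall()
    return "\n".join(sql + ";" for (sql,) in statements)


# Throwaway database; the departments table is an assumption used to show multiple tables
demo_conn = sqlite3.connect(":memory:")
demo_conn.execute("CREATE TABLE employees (id INTEGER PRIMARY KEY, name TEXT)")
demo_conn.execute("CREATE TABLE departments (name TEXT PRIMARY KEY)")
demo_schema = get_schema(demo_conn)
demo_conn.close()

print(demo_schema)
```

Keeping keys and constraints in the prompt may help once questions involve joins across several tables.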

Now, let's provide an example natural language question and send it to Claude:

# Example natural language question
question = "What are the names and salaries of employees in the Engineering department?"

# Send the question to Claude and get the SQL query
sql_query = ask_claude(question, schema_str)
print(sql_query)

Output:

SELECT name, salary
FROM EMPLOYEES
WHERE department = 'Engineering';
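
Before running a generated query, one option is to ask SQLite to compile it with EXPLAIN, which reports syntax errors and unknown tables or columns without reading or changing rows. A minimal sketch, where check_sql is a hypothetical helper and the misspelled query is made up for illustration:

```python
import sqlite3


def check_sql(connection, sql):
    """Hypothetical helper: return None if SQLite can compile the query, else the error text."""
    try:
        # EXPLAIN lists the compiled bytecode instead of running the statement
        connection.execute("EXPLAIN " + sql)
    except (sqlite3.Error, sqlite3.Warning) as exc:
        # Older Python versions raise sqlite3.Warning when given multiple statements
        return str(exc)
    return None


demo_conn = sqlite3.connect(":memory:")
demo_conn.execute(
    "CREATE TABLE employees (id INTEGER PRIMARY KEY, name TEXT, department TEXT, salary INTEGER)"
)
# Table names are case-insensitive in SQLite, so EMPLOYEES matches employees
good = check_sql(demo_conn, "SELECT name, salary FROM EMPLOYEES WHERE department = 'Engineering';")
# Hypothetical bad query: the table has no wage column
bad = check_sql(demo_conn, "SELECT wage FROM employees;")
demo_conn.close()

print(good)  # None
print(bad)
```

A query that compiles can still answer the wrong question, so this check complements reading the SQL rather than replacing it.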

Executing the Generated SQL Query

Finally, we'll execute the generated SQL query on our test database and print the results:

# Execute the SQL query and print the results
results = cursor.execute(sql_query).fetchall()
for row in results:
    print(row)

Output:

('Jane Smith', 75000)
('Emily Brown', 80000)
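
Our cursor can write to the database, so a generated UPDATE or DELETE would be executed just like a SELECT. One way to limit that is to run generated SQL over a read-only connection using SQLite's mode=ro URI parameter. A minimal sketch, assuming a hypothetical run_read_only helper and a temporary demo.db file:

```python
import sqlite3
import tempfile
from contextlib import closing
from pathlib import Path


def run_read_only(db_path, sql):
    """Hypothetical helper: run sql on a read-only connection and return rows as dicts."""
    uri = Path(db_path).resolve().as_uri() + "?mode=ro"
    with closing(sqlite3.connect(uri, uri=True)) as ro_conn:
        cur = ro_conn.execute(sql)
        # description holds one entry per result column; the first item is its name
        columns = [desc[0] for desc in cur.description or ()]
        return [dict(zip(columns, values)) for values in cur.fetchall()]


with tempfile.TemporaryDirectory() as tmp_dir:
    # Hypothetical database file, seeded over a normal read-write connection
    demo_path = Path(tmp_dir) / "demo.db"
    with closing(sqlite3.connect(str(demo_path))) as rw_conn:
        rw_conn.execute("CREATE TABLE employees (name TEXT, salary INTEGER)")
        rw_conn.execute("INSERT INTO employees VALUES ('Jane Smith', 75000)")
        rw_conn.commit()

    selected = run_read_only(demo_path, "SELECT name, salary FROM employees;")

    # Writes fail on the read-only connection
    try:
        run_read_only(demo_path, "DELETE FROM employees;")
        write_blocked = False
    except sqlite3.OperationalError:
        write_blocked = True

print(selected)  # [{'name': 'Jane Smith', 'salary': 75000}]
print(write_blocked)  # True
```

With the objects from this notebook, the equivalent call would be run_read_only("test_db.db", sql_query).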

Don't forget to close the database connection when you're done:

# Close the database connection
conn.close()
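
In a script, you can have the connection closed automatically, even if a query raises an error. A minimal sketch using contextlib.closing on a throwaway in-memory database (the demo_ names are just for illustration):

```python
import sqlite3
from contextlib import closing

# closing() calls demo_conn.close() when the block exits, with or without an exception
with closing(sqlite3.connect(":memory:")) as demo_conn:
    demo_value = demo_conn.execute("SELECT 1").fetchone()[0]

# Using the connection after the block raises ProgrammingError because it is closed
try:
    demo_conn.execute("SELECT 1")
    is_closed = False
except sqlite3.ProgrammingError:
    is_closed = True

print(demo_value, is_closed)  # 1 True
```

Using the connection itself as a context manager (with conn:) commits or rolls back the transaction but does not close the connection, which is why closing() is used here.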