Prompt caching through the Claude API

Cache and reuse prompt context, such as detailed instructions, for lower costs and faster responses.

Alex Albert
@alexalbertt
Published on August 14, 2024

Prompt caching lets you store and reuse context within your prompt. This makes it more practical to include additional information, such as detailed instructions and example responses, that helps improve every response Claude generates.

In addition, by fully leveraging prompt caching within your prompt, you can reduce latency by >2x and costs up to 90%. This can generate significant savings when building solutions that involve repetitive tasks around detailed book_content.
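
To see where a figure like 90% can come from, here is a rough sketch of the input cost of a prompt prefix that is sent many times. It assumes cache writes are billed at 1.25x and cache reads at 0.1x the base input price, that every request after the first hits the cache, and it ignores output tokens. Check current pricing before relying on these multipliers. The helper name is hypothetical.

```python
# Assumed multipliers relative to the base input-token price.
CACHE_WRITE_MULTIPLIER = 1.25
CACHE_READ_MULTIPLIER = 0.10


def input_cost_savings(num_requests):
    """Hypothetical helper: fraction of input cost saved on a reused prefix."""
    # Without caching, every request pays the base price (1.0) for the prefix
    uncached = num_requests * 1.0
    # With caching, the first request writes and the remaining ones read
    cached = CACHE_WRITE_MULTIPLIER + (num_requests - 1) * CACHE_READ_MULTIPLIER
    return 1 - cached / uncached


for n in (1, 2, 10, 100):
    print(f"{n:>3} requests: {input_cost_savings(n):.1%} saved")
```

Under these assumptions, a single request costs 25% more than an uncached one, a second request already more than recovers that premium, and the savings approach 90% as the number of reads grows.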

In this cookbook, we will demonstrate how to use prompt caching in a single turn and across a multi-turn conversation.

Setup

First, let's set up our environment with the necessary imports and initializations:

python
%pip install anthropic bs4 --quiet
Note: you may need to restart the kernel to use updated packages.
python
import time
 
import anthropic
import requests
from bs4 import BeautifulSoup
 
client = anthropic.Anthropic()
MODEL_NAME = "claude-sonnet-4-5"
# Prepended to each prompt so every notebook run starts with a fresh (empty) cache entry
TIMESTAMP = int(time.time())

Now let's fetch some text to use in our examples. We'll use Pride and Prejudice by Jane Austen, which is about 187,000 tokens long.

python
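def fetch_article_content(url):
    """Download a URL and return its text with markup and blank lines removed."""
    response = requests.get(url, timeout=30)
    response.raise_for_status()  # Fail early instead of parsing an error page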
    soup = BeautifulSoup(response.content, "html.parser")
 
    # Remove script and style elements
    for script in soup(["script", "style"]):
        script.decompose()
 
    # Get text
    text = soup.get_text()
 
    # Break into lines and remove leading and trailing space on each
    lines = (line.strip() for line in text.splitlines())
    # Split each line on double spaces so run-together phrases get their own line
    chunks = (phrase.strip() for line in lines for phrase in line.split("  "))
    # Drop blank lines
    text = "\n".join(chunk for chunk in chunks if chunk)
 
    return text
 
 
# Fetch the text of the book from Project Gutenberg
book_url = "https://www.gutenberg.org/cache/epub/1342/pg1342.txt"
book_content = fetch_article_content(book_url)
 
print(f"Fetched {len(book_content)} characters from the book.")
print("First 500 characters:")
print(book_content[:500])

Example 1: Single turn

Let's demonstrate prompt caching with a large document by comparing latency and token usage across non-cached and cached API calls.

Part 1: Non-cached API Call (Baseline)

First, let's make a truly non-cached API call without the cache_control parameter. This will establish our baseline performance.

We'll ask for a short output to keep response generation time low, since prompt caching only affects input processing time.
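
Another way to isolate input processing time is to stream the response and record the time to the first text chunk. The minimal sketch below assumes the SDK's client.messages.stream helper and its text_stream iterator. The names stream_text, time_stream, and fake_stream are hypothetical, and the demo uses a simulated stream so it runs without an API key.

```python
import time


def stream_text(client, **request):
    """Hypothetical helper: lazily yield text chunks from a streaming request."""
    # As a generator, this sends the request only when iteration begins
    with client.messages.stream(**request) as stream:
        yield from stream.text_stream


def time_stream(chunks):
    """Hypothetical helper: return (text, seconds to first chunk, total seconds)."""
    start = time.perf_counter()
    first_chunk_time = None
    parts = []
    for chunk in chunks:
        if first_chunk_time is None:
            first_chunk_time = time.perf_counter() - start
        parts.append(chunk)
    return "".join(parts), first_chunk_time, time.perf_counter() - start


def fake_stream():
    """Simulated stream with made-up delays, used only for this demo."""
    time.sleep(0.05)  # Stands in for input processing
    for word in ("Pride", " and", " Prejudice"):
        yield word
        time.sleep(0.01)  # Stands in for output generation


text, first_chunk, total = time_stream(fake_stream())
print(f"{text!r}: first chunk after {first_chunk:.2f}s, finished after {total:.2f}s")
```

Against the real API, you would pass stream_text(client, model=MODEL_NAME, max_tokens=300, messages=messages) to time_stream. Caching should mainly shorten the time to the first chunk.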

python
def make_non_cached_api_call():
    """Make an API call WITHOUT cache_control - no caching enabled."""
    messages = [
        {
            "role": "user",
            "content": [
                {
                    "type": "text",
                    "text": str(TIMESTAMP) + "<book>" + book_content + "</book>",
                    # Note: No cache_control parameter here - this is truly non-cached
                },
                {"type": "text", "text": "What is the title of this book? Only output the title."},
            ],
        }
    ]
 
    start_time = time.time()
    response = client.messages.create(
        model=MODEL_NAME,
        max_tokens=300,
        messages=messages,
    )
    end_time = time.time()
 
    return response, end_time - start_time
 
 
non_cached_response, non_cached_time = make_non_cached_api_call()
 
print(f"Non-cached API call time: {non_cached_time:.2f} seconds")
print(f"Input tokens: {non_cached_response.usage.input_tokens}")
print(f"Output tokens: {non_cached_response.usage.output_tokens}")
 
print("\nResponse:")
print(non_cached_response.content[0].text)

Non-cached API call time: 6.86 seconds
Input tokens: 187363
Output tokens: 8

Response:
Pride and Prejudice

Part 2: First Cached API Call (Cache Creation)

Now let's enable prompt caching by adding cache_control: {"type": "ephemeral"} to the book content.
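
The only structural difference between the cached and non-cached requests is that one key. The sketch below makes its placement explicit: the stable document comes first and carries the breakpoint, and the question follows it. The build_messages helper is hypothetical and omits the TIMESTAMP prefix for brevity.

```python
def build_messages(document, question, cache):
    """Hypothetical helper: build a single-turn request, optionally cacheable."""
    document_block = {"type": "text", "text": f"<book>{document}</book>"}
    if cache:
        # Marks the end of the prefix to cache (this block and everything before it)
        document_block["cache_control"] = {"type": "ephemeral"}
    # The question sits after the breakpoint, so it can change between calls
    question_block = {"type": "text", "text": question}
    return [{"role": "user", "content": [document_block, question_block]}]


messages = build_messages("It is a truth universally acknowledged", "Who wrote this?", cache=True)
print(messages[0]["content"][0]["cache_control"])  # {'type': 'ephemeral'}
```

A document as short as this one would fall below the model-specific minimum cacheable length, so a real request needs a longer prefix, such as the full book.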

Important: The first call with cache_control will create the cache entry. This initial call will have similar timing to the non-cached call because it still needs to process all tokens. However, it will store them in the cache for future use.

Look for the cache_creation_input_tokens field in the usage stats to see how many tokens were cached.

python
def make_cached_api_call_create():
    """First call WITH cache_control - creates the cache entry."""
    messages = [
        {
            "role": "user",
            "content": [
                {
                    "type": "text",
                    "text": str(TIMESTAMP) + "<book>" + book_content + "</book>",
                    "cache_control": {"type": "ephemeral"},  # This enables caching
                },
                {"type": "text", "text": "What is the title of this book? Only output the title."},
            ],
        }
    ]
 
    start_time = time.time()
    response = client.messages.create(
        model=MODEL_NAME,
        max_tokens=300,
        messages=messages,
    )
    end_time = time.time()
 
    return response, end_time - start_time
 
 
cached_create_response, cached_create_time = make_cached_api_call_create()
 
print(f"First cached API call time: {cached_create_time:.2f} seconds")
print(f"Input tokens: {cached_create_response.usage.input_tokens}")
print(f"Output tokens: {cached_create_response.usage.output_tokens}")
print(
    f"Cache creation tokens: {getattr(cached_create_response.usage, 'cache_creation_input_tokens', 0)}"
)
 
print("\nResponse:")
print(cached_create_response.content[0].text)
 
print(
    "\nNote: This first call creates the cache but doesn't benefit from it yet - timing is similar to non-cached call."
)

First cached API call time: 5.96 seconds
Input tokens: 16
Output tokens: 8
Cache creation tokens: 187347

Response:
Pride and Prejudice

Note: This first call creates the cache but doesn't benefit from it yet - timing is similar to non-cached call.
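
The drop in input_tokens from 187363 to 16 does not mean the prompt shrank: tokens written to or read from the cache are reported in separate fields. As a quick check, this sketch adds the fields back together using the counts printed above. The total_input_tokens helper is hypothetical, and SimpleNamespace stands in for the real usage object.

```python
from types import SimpleNamespace


def total_input_tokens(usage):
    """Hypothetical helper: full prompt size across uncached, written, and read tokens."""
    # "or 0" also covers the case where a cache field is present but set to None
    written = getattr(usage, "cache_creation_input_tokens", 0) or 0
    read = getattr(usage, "cache_read_input_tokens", 0) or 0
    return usage.input_tokens + written + read


# Stand-ins for response.usage, filled with the counts from Parts 1 and 2
baseline_usage = SimpleNamespace(input_tokens=187363)
cache_write_usage = SimpleNamespace(input_tokens=16, cache_creation_input_tokens=187347)

print(total_input_tokens(baseline_usage))  # 187363
print(total_input_tokens(cache_write_usage))  # 187363
```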

Part 3: Second Cached API Call (Cache Hit)

Now let's make another API call with identical book content and the same cache_control breakpoint. Because this prefix matches the cache entry created in Part 2, the call reads those tokens from the cache instead of processing them again.

This is where you see the real performance benefit! Look for the cache_read_input_tokens field in the usage stats.
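
A hit also depends on timing, because ephemeral entries expire. The toy model below assumes a 5-minute lifetime that is refreshed each time the entry is used. It is a simplification for intuition rather than the service's implementation, and simulate_cache is a hypothetical name.

```python
TTL_SECONDS = 300  # Assumed lifetime of an ephemeral cache entry


def simulate_cache(request_times, ttl=TTL_SECONDS):
    """Hypothetical model: label each identical request as a cache write or read."""
    results = []
    last_used = None
    for t in request_times:
        alive = last_used is not None and t - last_used < ttl
        results.append("read" if alive else "write")
        last_used = t  # Both writes and reads restart the lifetime
    return results


# Request times in seconds; only the last gap (380s) exceeds the lifetime
print(simulate_cache([0, 60, 320, 700]))  # ['write', 'read', 'read', 'write']
```

If you wait too long between Part 2 and Part 3, expect to see cache_creation_input_tokens again instead of cache_read_input_tokens.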

python
def make_cached_api_call_hit():
    """Second call WITH cache_control - reads from existing cache."""
    messages = [
        {
            "role": "user",
            "content": [
                {
                    "type": "text",
                    "text": str(TIMESTAMP) + "<book>" + book_content + "</book>",
                    "cache_control": {"type": "ephemeral"},  # Same cache_control as before
                },
                {"type": "text", "text": "What is the title of this book? Only output the title."},
            ],
        }
    ]
 
    start_time = time.time()
    response = client.messages.create(
        model=MODEL_NAME,
        max_tokens=300,
        messages=messages,
    )
    end_time = time.time()
 
    return response, end_time - start_time
 
 
cached_hit_response, cached_hit_time = make_cached_api_call_hit()
 
print(f"Second cached API call time: {cached_hit_time:.2f} seconds")
print(f"Input tokens: {cached_hit_response.usage.input_tokens}")
print(f"Output tokens: {cached_hit_response.usage.output_tokens}")
print(f"Cache read tokens: {getattr(cached_hit_response.usage, 'cache_read_input_tokens', 0)}")
 
print("\nResponse:")
print(cached_hit_response.content[0].text)
 
print("\n" + "=" * 70)
print("PERFORMANCE COMPARISON")
print("=" * 70)
print(f"Non-cached call:       {non_cached_time:.2f}s")
print(f"First cached call:     {cached_create_time:.2f}s (creates cache)")
print(f"Second cached call:    {cached_hit_time:.2f}s (reads from cache)")
print(f"\nSpeedup from caching:  {non_cached_time / cached_hit_time:.1f}x faster!")
print("=" * 70)

Second cached API call time: 3.66 seconds
Input tokens: 16
Output tokens: 8
Cache read tokens: 187347

Response:
Pride and Prejudice

======================================================================
PERFORMANCE COMPARISON
======================================================================
Non-cached call:       6.86s
First cached call:     5.96s (creates cache)
Second cached call:    3.66s (reads from cache)

Speedup from caching:  1.9x faster!
======================================================================

Summary of Example 1

This example demonstrated three distinct scenarios:

  1. Non-cached call - Without cache_control, Claude processes all ~187k tokens normally
  2. First cached call - With cache_control, Claude processes all tokens AND stores them in cache (similar timing to non-cached)
  3. Second cached call - With cache_control, Claude reads from the existing cache (2-10x faster!)

The key insight: Prompt caching needs at least two calls to show benefits

  • The first call with cache_control creates the cache entry
  • Subsequent calls that repeat the same prompt prefix, up to the cache_control breakpoint, read from the cache and skip reprocessing those tokens

Prompt caching is especially valuable for:

  • Large documents or codebases that remain constant across multiple queries
  • System prompts with detailed instructions
  • Multi-turn conversations (as shown in Example 2 below)
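
The write-then-read behavior summarized above can be sketched with a toy cache keyed on everything up to the breakpoint. This is an illustrative model, not the service's implementation: it looks only at the last breakpoint, ignores expiry, and assumes a SHA-256 hash as the key. ToyPrefixCache and make_blocks are hypothetical names.

```python
import hashlib
import json


class ToyPrefixCache:
    """Hypothetical model of exact-prefix cache matching."""

    def __init__(self):
        self._keys = set()

    def request(self, blocks):
        marked = [i for i, block in enumerate(blocks) if "cache_control" in block]
        if not marked:
            return "uncached"
        # The key covers all text up to and including the last marked block
        prefix = [block["text"] for block in blocks[: marked[-1] + 1]]
        key = hashlib.sha256(json.dumps(prefix).encode("utf-8")).hexdigest()
        if key in self._keys:
            return "read"
        self._keys.add(key)
        return "write"


def make_blocks(timestamp, question):
    """Hypothetical helper mirroring the content layout used in Example 1."""
    return [
        {"type": "text", "text": f"{timestamp}<book>text</book>", "cache_control": {"type": "ephemeral"}},
        {"type": "text", "text": question},
    ]


cache = ToyPrefixCache()
print(cache.request(make_blocks(1, "Title?")))  # write
print(cache.request(make_blocks(1, "Author?")))  # read
print(cache.request(make_blocks(2, "Title?")))  # write
```

Changing the question leaves the cached prefix intact, while changing the timestamp alters the prefix and forces a new write.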

Example 2: Multi-turn Conversation with Incremental Caching

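Now let's look at a multi-turn conversation. We keep one cache breakpoint on the system prompt, which holds the book, and move a second breakpoint to the latest user message on every turn, so the cached prefix grows as the conversation progresses.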

python
class ConversationHistory:
    def __init__(self):
        # Initialize an empty list to store conversation turns
        self.turns = []
 
    def add_turn_assistant(self, content):
        # Add an assistant's turn to the conversation history
        self.turns.append({"role": "assistant", "content": [{"type": "text", "text": content}]})
 
    def add_turn_user(self, content):
        # Add a user's turn to the conversation history
        self.turns.append({"role": "user", "content": [{"type": "text", "text": content}]})
 
    def get_turns(self):
        # Return all turns, with a cache breakpoint on the most recent user turn only
        result = []
        user_turns_processed = 0
        # Iterate through turns in reverse order
        for turn in reversed(self.turns):
            if turn["role"] == "user" and user_turns_processed < 1:
                # Add the last user turn with ephemeral cache control
                result.append(
                    {
                        "role": "user",
                        "content": [
                            {
                                "type": "text",
                                "text": turn["content"][0]["text"],
                                "cache_control": {"type": "ephemeral"},
                            }
                        ],
                    }
                )
                user_turns_processed += 1
            else:
                # Add other turns as they are
                result.append(turn)
        # Return the turns in the original order
        return list(reversed(result))
 
 
# Initialize the conversation history
conversation_history = ConversationHistory()
 
# System message containing the book content
# Note: 'book_content' and 'TIMESTAMP' are defined in the Setup section
system_message = f"{TIMESTAMP} <file_contents> {book_content} </file_contents>"
 
# Predefined questions for our simulation
questions = [
    "What is the title of this novel?",
    "Who are Mr. and Mrs. Bennet?",
    "What is Netherfield Park?",
    "What is the main theme of this novel?",
]
 
 
def simulate_conversation():
    for i, question in enumerate(questions, 1):
        print(f"\nTurn {i}:")
        print(f"User: {question}")
 
        # Add user input to conversation history
        conversation_history.add_turn_user(question)
 
        # Record the start time for performance measurement
        start_time = time.time()
 
        # Make an API call to the assistant
        response = client.messages.create(
            model=MODEL_NAME,
            max_tokens=300,
            system=[
                {"type": "text", "text": system_message, "cache_control": {"type": "ephemeral"}},
            ],
            messages=conversation_history.get_turns(),
        )
 
        # Record the end time
        end_time = time.time()
 
        # Extract the assistant's reply
        assistant_reply = response.content[0].text
        print(f"Assistant: {assistant_reply}")
 
        # Print token usage information
        input_tokens = response.usage.input_tokens
        output_tokens = response.usage.output_tokens
        input_tokens_cache_read = getattr(response.usage, "cache_read_input_tokens", "---")
        input_tokens_cache_create = getattr(response.usage, "cache_creation_input_tokens", "---")
        print(f"User input tokens: {input_tokens}")
        print(f"Output tokens: {output_tokens}")
        print(f"Input tokens (cache read): {input_tokens_cache_read}")
        print(f"Input tokens (cache write): {input_tokens_cache_create}")
 
        # Calculate and print the elapsed time
        elapsed_time = end_time - start_time
 
        # Calculate the percentage of input read from the cache
        # Note: this total counts uncached and cache-read tokens, but not cache writes
        total_input_tokens = input_tokens + (
            int(input_tokens_cache_read) if input_tokens_cache_read != "---" else 0
        )
        percentage_cached = (
            int(input_tokens_cache_read) / total_input_tokens * 100
            if input_tokens_cache_read != "---" and total_input_tokens > 0
            else 0
        )
 
        print(f"{percentage_cached:.1f}% of input prompt cached ({total_input_tokens} tokens)")
        print(f"Time taken: {elapsed_time:.2f} seconds")
 
        # Add assistant's reply to conversation history
        conversation_history.add_turn_assistant(assistant_reply)
 
 
# Run the simulated conversation
simulate_conversation()

Turn 1:
User: What is the title of this novel?
Assistant: The title of this novel is **Pride and Prejudice** by Jane Austen.
User input tokens: 3
Output tokens: 22
Input tokens (cache read): 0
Input tokens (cache write): 187360
0.0% of input prompt cached (3 tokens)
Time taken: 5.79 seconds

Turn 2:
User: Who are Mr. and Mrs. Bennet?
Assistant: Mr. and Mrs. Bennet are the parents of five daughters: Jane, Elizabeth, Mary, Kitty, and Lydia. 

**Mr. Bennet** is described as an intelligent, sarcastic man with "quick parts, sarcastic humour, reserve, and caprice." He tends to be detached and ironic, often amusing himself at his wife's expense, and prefers to spend time in his library rather than deal with family matters.

**Mrs. Bennet** is described as "a woman of mean understanding, little information, and uncertain temper." She is nervous, excitable, and foolish, with her main goal in life being to get her daughters married. She lacks the intelligence and social graces of her husband and is often oblivious to her own impropriety.

Their contrasting personalities create much of the domestic tension and comedy in the novel. Mr. Bennet married Mrs. Bennet when he was "captivated by youth and beauty," but her weak understanding soon ended any real affection he had for her, leaving him to cope with his disappointment through ironic detachment.
User input tokens: 3
Output tokens: 247
Input tokens (cache read): 187360
Input tokens (cache write): 36
100.0% of input prompt cached (187363 tokens)
Time taken: 8.29 seconds

Turn 3:
User: What is Netherfield Park?
Assistant: **Netherfield Park** is a large estate in Hertfordshire that is rented by Mr. Bingley at the beginning of the novel. 

It is located about three miles from Longbourn, the Bennet family's home, making it conveniently close for social visits. The estate becomes the center of much excitement and speculation when Mr. Bingley, a wealthy young bachelor, takes up residence there.

Key points about Netherfield:

- It's described as a good house with pleasant grounds
- Mr. Bingley rents it (rather than owning it), as he has not yet purchased an estate of his own
- His sisters, Caroline Bingley and Mrs. Hurst, live with him there, along with Mrs. Hurst's husband
- Mr. Darcy, Bingley's close friend, is a frequent visitor
- The famous ball where Elizabeth and Darcy have their first significant interactions takes place at Netherfield
- Jane Bennet stays there when she falls ill after riding over in the rain, which allows Elizabeth to visit and spend time at the estate

Netherfield Park is important to the plot as it brings the wealthy Mr. Bingley (and Mr. Darcy) into the neighborhood, setting the main romantic storylines in motion.
User input tokens: 3
Output tokens: 293
Input tokens (cache read): 187396
Input tokens (cache write): 258
100.0% of input prompt cached (187399 tokens)
Time taken: 10.14 seconds

Turn 4:
User: What is the main theme of this novel?
Assistant: The main themes of **Pride and Prejudice** include:

**1. Pride and Prejudice (as the title suggests)**
- The novel explores how pride and prejudice create misunderstandings and obstacles to happiness
- **Darcy's pride** in his social status initially leads him to insult Elizabeth and look down on her family
- **Elizabeth's prejudice** against Darcy (based on first impressions and Wickham's lies) blinds her to his true character
- Both must overcome these flaws to find happiness together

**2. Class and Social Status**
- The rigid class distinctions of Regency England and their impact on relationships and marriage prospects
- The tension between wealth, birth, and merit as measures of a person's worth
- Lady Catherine's objections to Elizabeth based on her "inferior" connections

**3. Marriage and Economics**
- The novel examines different motivations for marriage: love (Jane and Bingley), practicality (Charlotte and Mr. Collins), lust and recklessness (Lydia and Wickham), and the ideal combination of respect, affection, and compatibility (Elizabeth and Darcy)
- The economic pressures on women to marry well, especially with the entailment of the Bennet estate

**4. Self-Knowledge and Personal Growth**
- Elizabeth's journey from prejudice to understanding
User input tokens: 3
Output tokens: 300
Input tokens (cache read): 187654
Input tokens (cache write): 305
100.0% of input prompt cached (187657 tokens)
Time taken: 9.53 seconds
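
The printed percentage leaves cache writes out of its total, which is why Turn 1 reports only 3 tokens. The sketch below recomputes the share with writes included, using the counts from this run, and checks that each turn reads what the previous turn had read plus what it wrote. The percent_read helper is hypothetical.

```python
# (uncached input, cache read, cache write) tokens per turn, from the output above
turn_usage = [
    (3, 0, 187360),
    (3, 187360, 36),
    (3, 187396, 258),
    (3, 187654, 305),
]


def percent_read(uncached, read, write):
    """Hypothetical helper: share of the full prompt served from the cache."""
    return read / (uncached + read + write) * 100


for turn, usage in enumerate(turn_usage, 1):
    print(f"Turn {turn}: {percent_read(*usage):.2f}% of {sum(usage)} tokens read from cache")

# Incremental caching: this turn's reads equal last turn's reads plus writes
for previous, current in zip(turn_usage, turn_usage[1:]):
    assert current[1] == previous[1] + previous[2]
```

With writes included, turns 2 through 4 come out at 99.98%, 99.86%, and 99.84%.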

As you can see in this example, response times decreased from nearly 24 seconds to just 7-11 seconds after the initial cache setup, while maintaining the same level of quality across the answers. Most of this remaining latency is due to the time it takes to generate the response, which is not affected by prompt caching.

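Because we moved the cache breakpoint to the latest user message on every turn, nearly 100% of the input tokens in turns 2 through 4 were read from the cache. Each of those turns had to process only the new content (the previous reply and the new question) rather than the whole book.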
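
One rough way to see how much of each turn goes to generation is to divide elapsed time by output tokens, using the figures from this run. This sketch attributes all elapsed time to output, so each value is an upper bound on per-token generation time. The helper name is hypothetical.

```python
# (elapsed seconds, output tokens) per turn, from the conversation output
turn_timings = [(5.79, 22), (8.29, 247), (10.14, 293), (9.53, 300)]


def ms_per_output_token(seconds, output_tokens):
    """Hypothetical helper: elapsed milliseconds per generated token."""
    return seconds * 1000 / output_tokens


for turn, (seconds, tokens) in enumerate(turn_timings, 1):
    print(f"Turn {turn}: {ms_per_output_token(seconds, tokens):.0f} ms per output token")
```

Turn 1 works out to about 263 ms per token, which suggests input processing dominated that call. Turns 2 through 4 fall between 32 and 35 ms per token, consistent with latency that scales mainly with the length of the answer.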
