Claude Cookbook

Summarizing web page content with Claude Haiku

Fetch a web page from its URL and summarize its content with Claude Haiku.

Alex Albert
@alexalbertt
Published on March 13, 2024

Summarizing Web Page Content with Claude Haiku

In this recipe, we'll learn how to fetch the content of a web page given its URL and then use Anthropic's Claude API to generate a summary of the page's content.

Let's start by installing the Anthropic library.

Setup

First, let's install the necessary libraries and set up our Anthropic client with our API key.

# Install the necessary libraries (requests is used to fetch the page)
%pip install anthropic requests

# Import the required libraries
from anthropic import Anthropic

# Set up the Claude API client
client = Anthropic()
MODEL_NAME = "claude-haiku-5-5"
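Notice that no key is passed to Anthropic(): the client reads it from the ANTHROPIC_API_KEY environment variable. If we'd like to confirm the variable is set before making any calls, a minimal sketch might look like this. The has_api_key helper is hypothetical and not part of the Anthropic library.

```python
import os


def has_api_key(env=os.environ):
    """Hypothetical helper: True if ANTHROPIC_API_KEY is set and not blank."""
    return bool(env.get("ANTHROPIC_API_KEY", "").strip())


# Report presence only, so the key itself never ends up in notebook output
print("API key found" if has_api_key() else "Set ANTHROPIC_API_KEY before continuing")
```

This only checks that a value is present; whether the key is valid is only known once the API accepts or rejects a request.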

Step 1: Fetching the Web Page Content

First, we need to download the web page at the given URL. We'll use the requests library to send an HTTP GET request.

import requests
url = "https://en.wikipedia.org/wiki/96th_Academy_Awards"
# Wikimedia asks clients to send an identifying User-Agent; the default python-requests one is refused (403)
headers = {
"User-Agent": "claude-cookbook-example/1.0 (https://github.com/anthropics/claude-cookbooks)"
}
response = requests.get(url, headers=headers, timeout=30)
if response.status_code == 200:
page_content = response.text
else:
print(f"Failed to fetch the web page. Status code: {response.status_code}")
exit(1)
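The recipe sends the page's markup to Claude as is, so tags, scripts, and stylesheets all count as input tokens. If we'd rather send only the readable text, one option is a small filter built on the standard library's html.parser. This is a sketch, not part of the original recipe: TextExtractor, html_to_text, and the sample HTML are hypothetical, and treating only script and style as non-visible is a simplifying assumption.

```python
from html.parser import HTMLParser


class TextExtractor(HTMLParser):
    """Hypothetical helper: collects text found outside skipped tags."""

    # Assumption: these are the only tags whose contents we want to drop
    SKIPPED_TAGS = {"script", "style"}

    def __init__(self):
        super().__init__()
        self._skip_depth = 0
        self._chunks = []

    def handle_starttag(self, tag, attrs):
        if tag in self.SKIPPED_TAGS:
            self._skip_depth += 1

    def handle_endtag(self, tag):
        if tag in self.SKIPPED_TAGS and self._skip_depth > 0:
            self._skip_depth -= 1

    def handle_data(self, data):
        # Keep text only when we are not inside a skipped tag
        if self._skip_depth == 0:
            self._chunks.append(data)

    def get_text(self):
        # Join fragments with spaces, then collapse runs of whitespace
        return " ".join(" ".join(self._chunks).split())


def html_to_text(html):
    """Hypothetical helper: return the text of an HTML string."""
    parser = TextExtractor()
    parser.feed(html)
    parser.close()
    return parser.get_text()


# Hypothetical sample page
sample = (
    "<html><head><style>p {color: red}</style></head>"
    "<body><h1>Awards</h1><p>Held on March 10, 2024.</p>"
    "<script>var x = 1;</script></body></html>"
)
print(html_to_text(sample))  # Awards Held on March 10, 2024.
```

To try it on the fetched page, set page_content = html_to_text(response.text). The trade-off is that table layout and heading structure are flattened, and navigation text is still included.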

Step 2: Preparing the Input for Claude

Next, we'll prepare the input for the Claude API. We'll create a single user message that wraps the page content in <content> tags, which separate the document from our instruction, followed by a prompt asking Claude to summarize it.

prompt = (
    f"<content>{page_content}</content>Please produce a concise summary of the web page content."
)

messages = [{"role": "user", "content": prompt}]
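The whole page goes into one message, so a very long page could exceed the model's context window. A minimal sketch of the same prompt construction with a length cap is below. The build_messages helper and its max_chars parameter are hypothetical, and the 100,000-character default is an arbitrary assumption rather than a documented limit.

```python
def build_messages(page_content, max_chars=100_000):
    """Hypothetical helper: build the summary request from truncated content."""
    # Assumption: max_chars is an illustrative budget, not an API limit
    content = page_content[:max_chars]
    prompt = (
        f"<content>{content}</content>"
        "Please produce a concise summary of the web page content."
    )
    return [{"role": "user", "content": prompt}]


# A tiny cap makes the truncation easy to see
print(build_messages("abcdefghij", max_chars=4)[0]["content"])
# <content>abcd</content>Please produce a concise summary of the web page content.
```

Characters are only a rough proxy for tokens, and anything past the cap will not appear in the summary.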

Step 3: Generating the Summary

Now, we'll call Haiku to generate a summary of the web page content.

response = client.messages.create(model=MODEL_NAME, max_tokens=2048, messages=messages)
# Read the text block by type: the response may start with a thinking block
summary = "".join(block.text for block in response.content if block.type == "text")
print(summary)

Output:

**96th Academy Awards (Wikipedia article)**

The 96th Academy Awards ceremony, presented by the Academy of Motion Picture Arts and Sciences, was held on March 10, 2024, at the Dolby Theatre in Hollywood, Los Angeles. It honored films released in 2023 and was hosted by Jimmy Kimmel, his fourth time hosting. The telecast was produced by Raj Kapoor and Katy Mullan, directed by Hamish Hamilton, and aired on ABC.

Key points:

- **Top winners:** *Oppenheimer* won seven awards, including Best Picture and Best Director (Christopher Nolan). *Poor Things* won four, and *The Zone of Interest* won two. *Oppenheimer* also led in nominations with 13, ahead of *Poor Things* (11).
- **Acting:** Cillian Murphy (Best Actor, *Oppenheimer*), Emma Stone (Best Actress, *Poor Things*), Robert Downey Jr. (Best Supporting Actor, *Oppenheimer*), and Da'Vine Joy Randolph (Best Supporting Actress, *The Holdovers*).
- **Other notable wins:** Billie Eilish and Finneas O'Connell won Best Original Song for "What Was I Made For?" from *Barbie*, and *The Zone of Interest* won Best International Feature Film. *Godzilla Minus One* won Best Visual Effects.
- **Records and firsts:** Martin Scorsese became the oldest Best Director nominee, and three Best Picture nominees were directed by women.
- **Ceremony details:** The show started an hour earlier than usual. Presenters and performers included Ryan Gosling performing "I'm Just Ken." The "In Memoriam" segment featured Andrea Bocelli.
- **Controversy:** Jonathan Glazer's acceptance speech about the Israel–Gaza conflict drew praise and criticism, and led to open letters from both supporters and critics.
- **Reception:** The telecast drew about 19.49 million U.S. viewers, a 4% increase over the previous year. It later won four Primetime Emmys.

The page also covers the Governors Awards (held January 9, 2024), the Academy's new Best Picture diversity standards, and box office performance of the nominees.
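The code in Step 3 filters blocks by type because a thinking block has no text field, so reading response.content[0].text could fail. The sketch below shows that filter on a stand-in response, without calling the API, and also checks stop_reason, which is "max_tokens" when the reply was cut off by the max_tokens limit. The extract_summary helper and the fake_response object (including its contents) are hypothetical.

```python
from types import SimpleNamespace


def extract_summary(response):
    """Hypothetical helper: return (summary text, whether it was truncated)."""
    # Skip non-text blocks such as thinking blocks
    summary = "".join(block.text for block in response.content if block.type == "text")
    truncated = response.stop_reason == "max_tokens"
    return summary, truncated


# Hypothetical stand-in that mimics only the fields used above
fake_response = SimpleNamespace(
    content=[
        SimpleNamespace(type="thinking", thinking="Planning the summary."),
        SimpleNamespace(type="text", text="Oppenheimer won seven awards."),
    ],
    stop_reason="end_turn",
)

print(extract_summary(fake_response))  # ('Oppenheimer won seven awards.', False)
```

If the truncated flag comes back True on a real response, raising max_tokens or asking for a shorter summary are both reasonable next steps.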