Claude Cookbook

Sampling responses from Claude beyond the max tokens limit

Generate responses longer than the max_tokens limit by prefilling the partial output and letting Claude continue the message.

Anthropic
Published on May 8, 2024

Model note: this notebook uses claude-haiku-4-5, a legacy model, because assistant-message prefill (the continuation technique shown below) is only accepted on Claude Haiku 4.5. All current models (Claude Opus 5.5, Claude Sonnet 5.5, Claude Fable 5.1, and Claude Haiku 5.5) return an HTTP 400 error for a request that ends with an assistant message.

Current models also accept much larger max_tokens values (up to 128K output tokens; see the models overview), so a single request usually suffices. If a response is still cut off on a current model, continue with a new user turn such as "Continue exactly where you left off." instead of an assistant prefill.
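
A minimal sketch of that user-turn continuation, assuming create behaves like client.messages.create. The helper continue_with_user_turn, its max_rounds cap, the placeholder model name, and the offline stub make_fake_create are all hypothetical names introduced for illustration.

```python
from types import SimpleNamespace

CONTINUE_PROMPT = "Continue exactly where you left off."


def continue_with_user_turn(create, model, prompt, max_tokens, max_rounds=5):
    """Hypothetical helper: re-request until the reply is no longer truncated."""
    messages = [{"role": "user", "content": prompt}]
    parts = []
    for _ in range(max_rounds):  # assumed cap, so the loop always terminates
        response = create(model=model, max_tokens=max_tokens, messages=messages)
        text = "".join(b.text for b in response.content if b.type == "text")
        parts.append(text)
        if response.stop_reason != "max_tokens":
            break
        # The request must end with a user turn, so the partial reply goes before it.
        messages = messages + [
            {"role": "assistant", "content": response.content},
            {"role": "user", "content": CONTINUE_PROMPT},
        ]
    return "".join(parts)


def make_fake_create(chunks):
    """Hypothetical offline stub that replays canned (text, stop_reason) pairs."""
    calls = []

    def create(model, max_tokens, messages):
        calls.append(messages)
        text, reason = chunks[len(calls) - 1]
        block = SimpleNamespace(type="text", text=text)
        return SimpleNamespace(content=[block], stop_reason=reason)

    return create, calls


fake_create, calls = make_fake_create(
    [("The fox ran", "max_tokens"), (" home.", "end_turn")]
)
result = continue_with_user_turn(fake_create, "placeholder-model", "Tell a story.", 4096)
print(result)  # The fox ran home.
```

The joined output is worth checking at the seam.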

This notebook shows how to get responses longer than a single request's max_tokens limit: we send the truncated response back as an assistant prefill, and Claude continues from where it stopped.

%%capture
%pip install anthropic

First, we'll set max_tokens=4096 and prompt Claude to write something longer than that.

import anthropic

# Reads ANTHROPIC_API_KEY from the environment
client = anthropic.Anthropic()

# See the model note at the top: the prefill continuation below is only accepted on the
# legacy Claude Haiku 4.5; current models, including Claude Haiku 5.5, return a 400 for it.
MODEL_NAME = "claude-haiku-4-5"

message = client.messages.create(
    model=MODEL_NAME,
    max_tokens=4096,
    messages=[
        {
            "role": "user",
            "content": """
Please write five stories. Each should be at least 1000 words. Number the words to make sure you don't lose track. Make each story about a different animal.
Put them in <story_1>, <story_2>, ... tags
""",
        },
    ],
)
print(message.stop_reason)
max_tokens

The stop_reason above shows that Claude stopped sampling because it hit max_tokens. The printed text below confirms it: the message cuts off in the middle of the fifth story.

print(message.content[0].text)
<story_1>
1. Once upon a time, in the vast expanse of the African savanna, there lived a magnificent lion named Mufasa. 2. His golden mane rippled in the warm breeze, and his piercing amber eyes commanded respect from all who laid eyes upon him. 3. Mufasa was the king of the Pride Lands, a realm teeming with diverse wildlife and lush grasslands.

4. As the sun rose each morning, Mufasa would take his daily patrol, surveying his territory with a vigilant gaze. 5. He knew every inch of the Pride Lands, from the towering acacia trees to the winding rivers that sustained life. 6. His powerful roar echoed across the plains, a reminder to all that he was the undisputed ruler of this domain.

7. One day, while leading his pride on a hunt, Mufasa noticed a group of hyenas lurking in the shadows. 8. These scavengers were known for their cunning and ruthlessness, and they posed a constant threat to the delicate balance of the Pride Lands. 9. With a flick of his tail, Mufasa signaled his lionesses to remain alert, ready to defend their territory at any cost.

10. As the days passed, the hyenas grew bolder, encroaching upon the pride's hunting grounds and terrorizing the other animals. 11. Mufasa knew that he had to take decisive action to protect his kingdom. 12. Gathering his strength, he let out a thunderous roar that shook the very foundations of the savanna, a warning to the hyenas to stay away.

13. The hyenas, sensing Mufasa's unwavering determination, retreated for a time, but they were far from defeated. 14. They hatched a devious plan to strike at the heart of the pride, targeting Mufasa's beloved son and heir, Simba. 15. In a harrowing turn of events, Simba found himself caught in a treacherous stampede orchestrated by the hyenas.

16. Mufasa, risking his own life, leapt into the chaos to rescue his son. 17. With unparalleled courage and strength, he fought against the raging herd, shielding Simba from harm. 18. But in a tragic twist of fate, Mufasa was swept away by the relentless stampede, his life tragically cut short.

19. Simba, devastated by the loss of his father, fled the Pride Lands, leaving the kingdom vulnerable to the machinations of the hyenas and their sinister allies. 20. Years passed, and Mufasa's legacy seemed to fade into the distant memory of the pride.

21. However, Mufasa's spirit lived on, guiding Simba from the heavens above. 22. As Simba grew into a formidable lion, he recognized the importance of reclaiming his rightful place as the king of the Pride Lands. 23. With the help of his friends and the wisdom imparted by his father's spirit, Simba embarked on a perilous journey to confront the usurpers and restore balance to the kingdom.

24. In an epic battle against the hyenas and their leader, Simba emerged victorious, honoring his father's memory and taking his rightful place as the new king. 25. As he stood atop Pride Rock, his mane catching the golden rays of the setting sun, Simba vowed to uphold the legacy of Mufasa, ruling with wisdom, courage, and unwavering devotion to the Circle of Life.

26. From that day forward, the Pride Lands flourished under Simba's just and benevolent reign, and the spirit of Mufasa lived on, guiding future generations of lions to protect and cherish the delicate balance of nature. 27. The legend of the brave and noble Mufasa became etched into the hearts of all who called the Pride Lands their home, a testament to the enduring power of a father's love and sacrifice.
</story_1>

<story_2>
1. Deep within the lush rainforests of the Amazon, a family of spider monkeys swung gracefully from branch to branch, their long tails providing perfect balance. 2. Among them was Chico, a mischievous and curious young monkey whose insatiable appetite for adventure often landed him in precarious situations.

3. One morning, as the family foraged for succulent fruits and tender leaves, Chico's attention was drawn to a peculiar sight. 4. A group of brightly colored macaws had descended upon a nearby tree, their vibrant plumage a stark contrast against the emerald canopy. 5. Chico had never seen such magnificent creatures before, and his curiosity got the better of him.

6. Ignoring the warnings of his elders, Chico stealthily approached the macaws, his agile movements barely disturbing the foliage around him. 7. As he drew closer, the macaws took notice of the inquisitive monkey and let out a cacophony of squawks and screeches, their wings flapping furiously.

8. Undeterred, Chico continued his approach, his mischievous grin widening with every step. 9. However, his bold actions did not go unnoticed by the macaws' leader, a magnificent scarlet macaw with a regal crest atop his head. 10. With a deafening screech, the leader issued a warning, causing the rest of the flock to take flight in a whirlwind of vibrant colors.

11. Chico, enthralled by the spectacle, leapt from branch to branch, determined to keep up with the macaws. 12. His family watched in horror as he disappeared into the dense foliage, their calls for him to return lost in the symphony of the rainforest.

13. For hours, Chico followed the macaws, his nimble form weaving through the intricate maze of vines and branches. 14. The macaws, sensing a potential threat, led him deeper and deeper into the heart of the rainforest, their flight seemingly effortless.

15. As night fell, Chico found himself utterly lost, surrounded by unfamiliar sights and sounds. 16. The calls of his family had long faded, replaced by the eerie hoots of owls and the rustling of unseen creatures lurking in the shadows.

17. Exhausted and disoriented, Chico curled up on a sturdy branch, his eyes wide with fear. 18. The night passed slowly, every rustle of leaves sending shivers down his spine. 19. As the first rays of dawn filtered through the canopy, Chico realized the gravity of his situation – he was alone, far from the safety of his family.

20. Mustering his courage, Chico set out to retrace his steps, hoping to find familiar landmarks that would guide him home. 21. However, the rainforest proved to be a treacherous labyrinth, each path seeming to lead him further astray.

22. Days turned into weeks, and Chico's once vibrant coat grew matted and dull. 23. He learned to forage for sustenance, relying on his sharp senses and agility to survive in the unforgiving wilderness.

24. Just when all hope seemed lost, Chico's keen ears picked up a familiar sound – the distinct calls of his family. 25. With renewed determination, he followed the calls, his heart pounding with anticipation.

26. Finally, after what seemed like an eternity, Chico emerged from the dense foliage and was greeted by the joyous cries of his kin. 27. Tears of relief streamed down his face as he embraced his family, vowing never again to stray too far from their loving embrace.

28. From that day forward, Chico's adventurous spirit was tempered by wisdom and caution. 29. He understood the importance of staying close to his family, for in the vast and unpredictable rainforest, their unity was their greatest strength. 30. And whenever he heard the distant squawks of macaws, Chico would smile, remembering the fateful encounter that had taught him a valuable lesson about the wonders and perils of the Amazon jungle.
</story_2>

<story_3>
1. In the icy depths of the Arctic Ocean, a majestic polar bear named Nanuq prowled the frozen landscape, her powerful paws leaving imprints in the crisp snow. 2. She was the undisputed queen of this unforgiving realm, a master hunter whose keen senses and unwavering determination ensured her survival in the harshest of conditions.

3. As the long Arctic winter dragged on, Nanuq's instincts drove her to seek out the best hunting grounds, where the seals congregated in abundance. 4. With each passing day, her hunger grew more insatiable, fueling her relentless pursuit of prey.

5. One frigid morning, Nanuq caught the scent of a nearby seal colony, her nostrils flaring with anticipation. 6. Silently, she stalked her way across the vast expanse of ice, her movements fluid and calculated. 7. The seals, oblivious to the approaching danger, basked in the pale Arctic sun, their sleek bodies glistening against the snow.

8. Nanuq's powerful jaws began to water as she drew closer, her muscles coiled like springs, ready to strike. 9. In a blur of white fur and razor-sharp claws, she pounced upon her unsuspecting prey, her massive paws pinning the struggling seal to the ice.

10. As the hunt unfolded, a curious sight caught Nanuq's eye – a human vessel, cutting through the icy waters with ease. 11. She had encountered humans before, fearless explorers who ventured into her realm with awe and respect. 12. Yet, this time, something felt different, a sense of foreboding that sent a chill down her spine.

13. In the days that followed, Nanuq witnessed the human presence grow stronger, their machines and equipment encroaching upon her hunting grounds. 14. The once-pristine ice began to fracture and melt, disrupting the delicate balance of the Arctic ecosystem.

15. As the ice retreated, so too did the seals, their traditional breeding and resting grounds disappearing before Nanuq's eyes. 16. Desperate to find sustenance, she ventured farther and farther from her familiar territory, her journey becoming increasingly perilous.

17. One fateful day, Nanuq found herself stranded on a rapidly melting ice floe, her powerful body weakened by hunger and exhaustion. 18. The relentless currents tossed her about, separating her from the few remaining seals in the area.

19. As the sun dipped below the horizon, Nanuq let out a mournful roar, her cry echoing across the vast, empty expanse of water. 20. In that moment, she understood the grave threat facing her kind – the inexorable march of climate change, fueled by human activity, was slowly eroding the very foundations of her Arctic home.

21. With a newfound determination, Nanuq embarked on a perilous journey, swimming for days on end, her powerful strokes cutting through the icy waters. 22. She sought out new hunting grounds, adapting to the ever-changing landscape, her resilience and strength pushing her forward.

23. Along the way, she encountered other polar bears, their stories echoing her own struggles. 24. Together, they formed a formidable pack, united in their fight for survival against the forces of nature and humankind.

25. As the years passed, Nanuq's legacy lived on through her offspring, each generation bearing witness to the rapid transformation of the Arctic. 26. Their once-frozen kingdom was now a vast, open ocean, dotted with shrinking ice floes and the remnants of a world that was slowly slipping away.

27. Yet, even in the face of such adversity, the polar bears remained resolute, their unwavering spirit a testament to the resilience of nature itself. 28. And as Nanuq's descendants gazed out across the ever-changing Arctic, they carried within them the memory of their matriarch, a fierce and noble queen who fought to the very end to preserve the delicate balance of life in the great white north.
</story_3>

<story_4>
1. In the heart of the lush Australian outback, a family of kangaroos grazed peacefully on the sun-drenched grasslands. 2. Among them was Kiki, a spirited young joey whose boundless energy and insatiable curiosity often led her into mischievous escapades.

3. One sultry afternoon, as the kangaroo mob rested in the shade of a towering gum tree, Kiki's attention was captured by a strange, slithering creature. 4. Its iridescent scales glistened in the dappled sunlight, and its forked tongue flicked in and out, tasting the warm air.

5. Ignoring the warnings of her elders, Kiki hopped closer, her large feet kicking up clouds of red dust. 6. The snake, sensing the presence of the inquisitive joey, coiled and hissed, its menacing fangs glinting in the sunlight.

7. Undeterred, Kiki continued her approach, her black button nose twitching with excitement. 8. Just as she reached out a paw to touch the serpent, her mother intervened, scooping her up and bounding away to safety.

9. Kiki's curiosity, however, remained unabated. 10. In the days that followed, she became obsessed with the enigmatic snake, spending hours watching it from a safe distance, studying its every move.

11. As the seasons changed and the harsh Australian summer gave way to a cool autumn, Kiki's fascination only grew stronger. 12. She ventured farther and farther from her family, her explorations taking her deep into the rugged outback terrain.

13. One crisp morning, Kiki found herself face-to-face with the snake once more, its hypnotic gaze holding her in place. 14. With a flick of its tongue, the serpent began to slither towards her, its powerful coils rippling across the dusty ground.

15. Kiki's heart raced, her instincts torn between fight and flight. 16. Just as the snake lunged, a booming voice echoed through the bush, startling them both. 17. It was Kiki's father, a powerful buck whose imposing presence commanded respect.

18. With a swift kick of his powerful hind legs, he sent the snake recoiling, its body coiling in defensive strikes. 19. Kiki watched in awe as her father stood his ground, his muscles rippling beneath his sleek coat.

20. In that moment, Kiki understood the true nature of the outback – a land of both beauty and danger, where survival depended on respect for the delicate balance of nature.

21. As the years passed, Kiki's adventurous spirit never waned, but her encounters with the snake had instilled in her a deeper appreciation for the power and resilience of the Australian wildlife.

22. She became a skilled hunter and navigator, her powerful legs propelling her across the vast, sun-baked plains with ease. 23. Her keen senses alerted her to the slightest movements, allowing her to avoid potential threats and seek out the best grazing grounds.

24. And whenever she caught a glimpse of that familiar serpentine form, Kiki would pause, her eyes filled with a mixture of fascination and respect. 25. For in the harsh and unforgiving outback, every creature played a vital role in the intricate web of life.

26. As the seasons cycled and the kangaroo mob grew, Kiki passed on her hard-earned wisdom to the next generation, teaching them the importance of vigilance and respect for the land that sustained them.

27. And on moonlit nights, when the outback came alive with the haunting calls of dingoes and the rustle of nocturnal creatures, Kiki would gaze up at the brilliant tapestry of stars, her heart swelling with gratitude for the magnificent world she called home.
</story_4>

<story_5>
1. Deep within the lush, emerald canopy of the Amazon rainforest, a vibrant family of toucans made their home. 2. Among them was Zico, a mischievous and curious young toucan whose insatiable appetite for adventure often led him astray.

3. One morning, as the family foraged for succulent fruits and juicy insects, Zico's attention was drawn to a peculiar sight. 4. A group of colorful macaws had descended upon a nearby tree, their vibrant plumage a stark contrast against the verdant foliage.

5. Zico had never encountered such magnificent creatures before, and his curiosity piqued. 6. Ignoring the warnings of his elders, he took flight, his powerful wings carrying him closer to the macaws.

7. As he drew nearer, the macaws took notice of the inquisitive toucan, letting out a cacophony of squawks and screeches. 8. Undeterred, Zico continued his approach, his distinctive beak bobbing with every flap of his wings.

9. Suddenly, the leader of the macaw flock, a magnificent scarlet macaw with a regal crest, took to the air, its wings beating furiously. 10. With a deafening screech, the leader issued a warning, causing the rest of the flock

The solution? We send the same user prompt again and add the truncated response as a final assistant message (a prefill). Claude treats that text as the start of its own turn, continues sampling from where it ends, and completes the story. In the output, Claude picks up mid-sentence, right after "the rest of the flock".

message2 = client.messages.create(
model=MODEL_NAME,
max_tokens=4096,
messages=[
{
"role": "user",
"content": """
Please write five stories. Each should be at least 1000 words. Number the words to make sure you don't lose track. Make each story about a different animal.
Put them in <story_1>, <story_2>, ... tags
""",
},
{
"role": "assistant",
"content": message.content[0].text, # The text of Claude's partially completed message.
},
],
)
print(message2.content[0].text)
to disperse in a whirlwind of vibrant colors.

11. Zico, enthralled by the spectacle, followed the macaws deeper into the heart of the rainforest, weaving through the intricate maze of vines and branches. 12. His family's calls for him to return faded into the distance, lost in the symphony of the jungle.

13. For hours, Zico trailed the macaws, his nimble form navigating the treacherous terrain with ease. 14. The macaws, sensing a potential threat, led him on a winding path, their flight seemingly effortless.

15. As dusk fell, Zico found himself utterly lost, surrounded by unfamiliar sights and sounds. 16. The calls of his family had long faded, replaced by the eerie hoots of owls and the rustling of unseen creatures lurking in the shadows.

17. Exhausted and disoriented, Zico alighted on a sturdy branch, his eyes wide with fear. 18. The night passed slowly, every rustle of leaves sending shivers down his spine.

19. As the first rays of dawn filtered through the canopy, Zico realized the gravity of his situation – he was alone, far from the safety of his family's nest.

20. Mustering his courage, Zico took to the air once more, his keen eyes scanning the landscape for familiar landmarks. 21. However, the rainforest proved to be a treacherous labyrinth, each path seeming to lead him further astray.

22. Days turned into weeks, and Zico's once-vibrant feathers grew dull and matted. 23. He learned to forage for sustenance, relying on his sharp senses and agility to survive in the unforgiving wilderness.

24. Just when all hope seemed lost, Zico's keen ears picked up a familiar sound – the distinct calls of his family. 25. With renewed determination, he followed the calls, his heart pounding with anticipation.

26. Finally, after what seemed like an eternity, Zico emerged from the dense foliage and was greeted by the joyous cries of his kin. 27. Tears of relief streamed down his face as he embraced his family, vowing never again to stray too far from their loving embrace.

28. From that day forward, Zico's adventurous spirit was tempered by wisdom and caution. 29. He understood the importance of staying close to his family, for in the vast and unpredictable rainforest, their unity was their greatest strength.

30. And whenever he heard the distant squawks of macaws, Zico would smile, remembering the fateful encounter that had taught him a valuable lesson about the wonders and perils of the Amazon jungle.
</story_5>
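
One continuation was enough here, but a longer task might hit the limit more than once. Here is a minimal sketch of repeating the prefill step until stop_reason is no longer "max_tokens". The helper sample_until_done, its max_rounds cap, and the offline StubClient are hypothetical names introduced for illustration. The sketch assumes a model that accepts prefill (see the model note at the top).

```python
from types import SimpleNamespace


def sample_until_done(client, model, prompt, max_tokens=4096, max_rounds=5):
    """Hypothetical helper: keep prefilling the partial text until Claude stops on its own."""
    text = ""
    for _ in range(max_rounds):  # Hypothetical cap so the loop always terminates.
        messages = [{"role": "user", "content": prompt}]
        # A final assistant message may not end with trailing whitespace.
        text = text.rstrip()
        if text:
            messages.append({"role": "assistant", "content": text})
        response = client.messages.create(
            model=model, max_tokens=max_tokens, messages=messages
        )
        text += "".join(b.text for b in response.content if b.type == "text")
        if response.stop_reason != "max_tokens":
            break
    return text


class StubClient:
    """Hypothetical offline stand-in for anthropic.Anthropic() that replays canned replies."""

    def __init__(self, replies):
        self._replies = iter(replies)
        self.requests = []  # Records the messages list sent on each call.
        self.messages = SimpleNamespace(create=self._create)

    def _create(self, **kwargs):
        self.requests.append(kwargs["messages"])
        text, stop_reason = next(self._replies)
        block = SimpleNamespace(type="text", text=text)
        return SimpleNamespace(content=[block], stop_reason=stop_reason)


# The first canned reply is cut off; the second finishes normally.
stub = StubClient(
    [("causing the rest of the flock", "max_tokens"), (" to disperse.", "end_turn")]
)
full_text = sample_until_done(stub, "claude-haiku-4-5", "Write five stories.")
print(full_text)  # causing the rest of the flock to disperse.
```

To run it against the API, pass this notebook's client and MODEL_NAME in place of the stub. If max_rounds runs out first, the helper returns text that is still truncated, so check the result (for example, for a closing story tag) before relying on it.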

Note that this approach costs more than a single request. Your prompt is billed as input tokens twice, once per request. Claude's first 4096-token response is billed once as output tokens when it is generated, then once more as input tokens when you send it back as the prefill. It is not billed as output tokens a second time.
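
A rough sketch of that accounting, extended to any number of requests. The function billed_tokens and the token counts (a 50-token prompt, an 800-token final chunk) are made-up illustrations, and the estimate assumes no per-message formatting overhead and no prompt caching.

```python
def billed_tokens(prompt_tokens, output_tokens_per_request):
    """Hypothetical estimate of (input, output) tokens billed across a chain of prefills.

    Assumes no per-message overhead and no prompt caching.
    """
    total_input = 0
    generated_so_far = 0
    for output_tokens in output_tokens_per_request:
        # Each request re-reads the prompt plus everything generated before it.
        total_input += prompt_tokens + generated_so_far
        generated_so_far += output_tokens
    # Each generated token is billed as output exactly once.
    return total_input, generated_so_far


# Made-up counts: a 50-token prompt, full 4096-token chunks, an 800-token final chunk.
print(billed_tokens(50, [4096, 800]))        # (4196, 4896)
print(billed_tokens(50, [4096, 4096, 800]))  # (12438, 8992)
```

Because every request re-reads all earlier output, input cost grows faster than the number of requests. For actual counts, read usage.input_tokens and usage.output_tokens on each response.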
