Claude Cookbook

Session memory compaction

Manage long-running Claude conversations with instant session memory compaction using background threading and prompt caching.

Joe Shamon
@jsham042
Published on January 16, 2026

Session Memory Compaction

Long-running conversations with Claude can exceed context limits, causing loss of important information. Whether you're building a coding assistant, creative writing tool, or customer service agent, managing session memory is critical for maintaining continuity and quality.

This cookbook teaches you how to manage session memory proactively and avoid jarring context limit interruptions. Instead of waiting until the context is full, as reactive approaches do, you'll build session memory in the background so compaction is instant when needed.

Related: For automatic SDK-based compaction in agentic workflows, see Automatic Context Compaction. This cookbook focuses on manual control patterns for conversational applications.

Learning Objectives

By the end of this cookbook, you will be able to:

  • Write effective session memory prompts that preserve critical context across compaction events
  • Implement instant compaction using background threading to eliminate user wait time
  • Apply prompt caching to reduce the cost of background memory updates by ~80%
  • Choose appropriate compaction strategies (traditional vs. instant) based on your use case

Prerequisites and Setup

Before following this guide, ensure you have:

Required Knowledge

  • Basic understanding of Claude API usage and message formatting
  • Familiarity with Python threading concepts (helpful but not required)

Required Tools

  • Python 3.11 or higher
  • Anthropic API key
  • Anthropic SDK

Installation

First, install the required dependencies:

%%capture
%pip install -U anthropic python-dotenv

import re

import anthropic
from anthropic.types import MessageParam, TextBlockParam
from dotenv import load_dotenv

load_dotenv()
client = anthropic.Anthropic()
MODEL = "claude-sonnet-4-6"


# Helper functions
def truncate_response(text: str, max_lines: int = 15) -> str:
    """Truncate long responses for cleaner output display."""
    lines = text.strip().split("\n")
    if len(lines) <= max_lines:
        return text
    return "\n".join(lines[:max_lines]) + f"\n... ({len(lines) - max_lines} more lines)"


def remove_thinking_blocks(text: str) -> tuple[str, str]:
    """Remove <think>...</think> blocks and return (cleaned text, removed text)."""
    matches = re.findall(r"<think>.*?</think>", text, flags=re.DOTALL)
    cleaned = re.sub(r"<think>.*?</think>\s*", "", text, flags=re.DOTALL).strip()
    return cleaned, "".join(matches)


def add_cache_control(messages: list[dict]) -> list[MessageParam]:
    """Add cache_control to the last user message for prompt caching.

    For prompt caching to work, the message prefix structure must be identical between requests.
    All messages are converted to list format for consistency, and cache_control is placed on
    the last user message to match the standard API call pattern.
    """
    cached_messages: list[MessageParam] = []
    last_user_idx = None

    # Find last user message index
    for i, msg in enumerate(messages):
        if msg["role"] == "user":
            last_user_idx = i

    for i, msg in enumerate(messages):
        content = msg["content"]
        text = content if isinstance(content, str) else content[0]["text"]
        content_block: TextBlockParam = {"type": "text", "text": text}
        if i == last_user_idx:
            content_block["cache_control"] = {"type": "ephemeral"}
        cached_messages.append({"role": msg["role"], "content": [content_block]})

    return cached_messages


def estimate_tokens(text: str) -> int:
    """Rudimentary token estimation: 1 token per 4 characters."""
    return len(text) // 4

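
To see why add_cache_control normalizes every message, here is a minimal offline sketch. The helpers mark_last_user and texts are hypothetical plain-dict stand-ins that assume string content, and the messages are made up. It checks that one turn's request remains a prefix of the next turn's request while the cache breakpoint moves forward.

```python
def mark_last_user(messages: list[dict]) -> list[dict]:
    """Hypothetical stand-in for add_cache_control (assumes string content)."""
    last_user = max(
        (i for i, m in enumerate(messages) if m["role"] == "user"), default=None
    )
    result = []
    for i, m in enumerate(messages):
        block = {"type": "text", "text": m["content"]}
        if i == last_user:
            # Only the newest user message carries the cache breakpoint
            block["cache_control"] = {"type": "ephemeral"}
        result.append({"role": m["role"], "content": [block]})
    return result


def texts(messages: list[dict]) -> list[tuple[str, str]]:
    """Hypothetical helper: keep role and text, ignoring the cache_control marker."""
    return [(m["role"], m["content"][0]["text"]) for m in messages]


# Illustrative messages for two consecutive turns
turn_1 = [{"role": "user", "content": "Pitch a plot."}]
turn_2 = turn_1 + [
    {"role": "assistant", "content": "A map that was right all along."},
    {"role": "user", "content": "Develop the detective."},
]

request_1 = mark_last_user(turn_1)
request_2 = mark_last_user(turn_2)

prefix_matches = texts(request_2)[: len(request_1)] == texts(request_1)
marked = [i for i, m in enumerate(request_2) if "cache_control" in m["content"][0]]
print(prefix_matches, marked)  # True [2]
```

Appending messages keeps the prefix intact. Editing an earlier message or changing the system prompt breaks the match from that point onward.
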
SESSION_MEMORY_PROMPT = """
Compress the conversation into a structured summary
that preserves all information needed to continue work seamlessly. Optimize for the assistant's
ability to continue working, not human readability.
<analysis-instructions>
Before generating your summary, analyze the transcript in <think>...</think> tags:
1. What did the user originally request? (Exact phrasing)
2. What actions succeeded? What failed and why?
3. Did the user correct or redirect the assistant at any point?
4. What was actively being worked on at the end?
5. What tasks remain incomplete or pending?
6. What specific details (IDs, paths, values, names) must survive compression?
</analysis-instructions>
<summary-format>
## User Intent
The user's original request and any refinements. Use direct quotes for key requirements.
If the user's goal evolved during the conversation, capture that progression.
## Completed Work
Actions successfully performed. Be specific:
- What was created, modified, or deleted
- Exact identifiers (file paths, record IDs, URLs, names)
- Specific values, configurations, or settings applied
## Errors & Corrections
- Problems encountered and how they were resolved
- Approaches that failed (so they aren't retried)
- User corrections: "don't do X", "actually I meant Y", "that's wrong because..."
Capture corrections verbatim—these represent learned preferences.
## Active Work
What was in progress when the session ended. Include:
- The specific task being performed
- Direct quotes showing exactly where work left off
- Any partial results or intermediate state
## Pending Tasks
Remaining items the user requested that haven't been started.
Distinguish between "explicitly requested" and "implied/assumed."
## Key References
Important details needed to continue:
- Identifiers: IDs, paths, URLs, names, keys
- Values: numbers, dates, configurations, credentials (redacted)
- Context: relevant background information, constraints, preferences
- Citations: sources referenced during the conversation
</summary-format>
<preserve-rules>
Always preserve when present:
- Exact identifiers (IDs, paths, URLs, keys, names)
- Error messages verbatim
- User corrections and negative feedback
- Specific values, formulas, or configurations
- Technical constraints or requirements discovered
- The precise state of any in-progress work
</preserve-rules>
<compression-rules>
- Weight recent messages more heavily—the end of the transcript is the active context
- Omit pleasantries, acknowledgments, and filler ("Sure!", "Great question")
- Omit system context that will be re-injected separately
- Keep each section under 500 words; condense older content to make room for recent
- If you must cut details, preserve: user corrections > errors > active work > completed work
</compression-rules>
"""

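Because the prompt fixes the section headings and asks for fewer than 500 words per section, you can check a summary against those rules before it replaces the transcript. The following is a minimal sketch: check_summary is a hypothetical helper, and it assumes the model reproduces the "## " headings exactly as the prompt writes them.

```python
import re

# Headings taken from SESSION_MEMORY_PROMPT
REQUIRED_SECTIONS = [
    "User Intent",
    "Completed Work",
    "Errors & Corrections",
    "Active Work",
    "Pending Tasks",
    "Key References",
]


def check_summary(summary: str, max_words: int = 500) -> list[str]:
    """Hypothetical helper: list missing sections and sections at or over max_words."""
    # The capture group makes re.split alternate: preamble, name, body, name, body, ...
    parts = re.split(r"^## (.+)$", summary, flags=re.MULTILINE)
    sections = {name.strip(): body for name, body in zip(parts[1::2], parts[2::2])}

    problems = []
    for name in REQUIRED_SECTIONS:
        if name not in sections:
            problems.append(f"missing section: {name}")
        elif len(sections[name].split()) >= max_words:
            problems.append(f"section too long: {name}")
    return problems


# Illustrative summary that contains only two of the six sections
draft = "## User Intent\nWrite a mystery.\n## Active Work\nChapter 2 drafted.\n"
problems = check_summary(draft)
print(len(problems))  # 4
```

A non-empty result is a reasonable signal to regenerate the summary instead of discarding the original messages.
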
Traditional Compaction

In traditional compaction, you generate one summary after the token threshold is reached. This is slow for the user: the summary request runs before the next reply, so the conversation stalls until the summary is finished.

TRADITIONAL COMPACTION (slow)
─────────────────────────────
Turn 1 → Turn 2 → Turn 3 → ... → Turn N → CONTEXT FULL!
                                                │
                                                ▼
                                       ┌──────────────────┐
                                       │ Generate summary │
                                       │  (USER WAITS!)   │
                                       └──────────────────┘
                                                │
                                                ▼
                                            Continue

import time
class TraditionalCompactingChatSession:
"""Traditional chat session with compaction after the fact."""
def __init__(self, system_message="You are a helpful assistant", context_limit: int = 10000):
self.system_message = system_message
self.context_limit = context_limit # the point at which the conversation is compacted so it does not exceed model limits.
self.messages = []
self.current_context_window_tokens = 0
self.summary = None
def chat(self, user_message: str) -> tuple[str, anthropic.types.Usage]:
# In traditional compaction, we check if we need to compact when the user sends a message. NOT IDEAL!
if self.current_context_window_tokens >= self.context_limit:
print(
f"\n🧹 Context window at {self.current_context_window_tokens} tokens. Limit exceeded, compacting session memory..."
)
self.compact() # compacts everything before the new user message
self.messages.append({"role": "user", "content": user_message})
print(f"\nUser: {user_message}")
response = client.messages.create(
model=MODEL,
max_tokens=3500,
system=self.system_message,
messages=add_cache_control(self.messages),
)
assistant_message = response.content[0].text
self.messages.append({"role": "assistant", "content": assistant_message})
print(f"\nAssistant: \n{truncate_response(assistant_message, max_lines=15)}")
# approximate current token count in the conversation before the next user message
cache_read = getattr(response.usage, "cache_read_input_tokens", 0) or 0
total_input = response.usage.input_tokens + cache_read
self.current_context_window_tokens = total_input + response.usage.output_tokens
print(
f"Input={total_input:,}, Prompt cached used= {cache_read > 0} | "
f"Output={response.usage.output_tokens:,} | "
f"Messages={len(self.messages)}"
)
return assistant_message, response.usage
def compact(self) -> None:
start_time = time.perf_counter()
response = client.messages.create(
model=MODEL,
max_tokens=5000,
system=self.system_message, # Same as main chat for cache sharing
messages=add_cache_control(self.messages)
+ [{"role": "user", "content": SESSION_MEMORY_PROMPT}],
)
elapsed = time.perf_counter() - start_time
# Generate new summary message
self.summary, removed_text = remove_thinking_blocks(
response.content[0].text
) # clean up any <think> blocks because they are not needed in the session memory
approximate_summary_tokens = response.usage.output_tokens - round(
len(removed_text) / 4
) # rough estimate of tokens removed from summary
# Replace prior messages with new summary message
self.messages = [
{
"role": "user",
"content": f"""This session is being continued from a previous conversation. Here is the session memory: {self.summary}.Continue from where we left off.""",
}
]
# Show token reduction if we just compacted
reduction = self.current_context_window_tokens - approximate_summary_tokens
pct = (reduction / self.current_context_window_tokens) * 100
print(f"\n{'-' * 60}")
print("📝 New session memory created.")
print(
f"✅ Tokens reduced: {self.current_context_window_tokens:,} → {approximate_summary_tokens:.0f} ({reduction:,} tokens saved, {pct:.0f}% reduction)"
)
print(f"⏱️ Compaction time: {elapsed:.2f}s (user waiting...)")
print(f" Cache used: {getattr(response.usage, 'cache_read_input_tokens', 0) > 0}")
print(f"{'-' * 60}")
# Update token count to reflect compacted state
self.current_context_window_tokens = approximate_summary_tokens
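
The limit check is only as good as the token count behind it. With caching enabled, the API splits input across three usage fields (uncached, written to cache, read from cache), and all three occupy the context window. Here is a minimal sketch of that accounting. FakeUsage is a hypothetical stand-in for response.usage, context_tokens is a hypothetical helper, and the numbers are illustrative.

```python
from dataclasses import dataclass
from typing import Optional


@dataclass
class FakeUsage:
    """Hypothetical stand-in for response.usage."""

    input_tokens: int
    output_tokens: int
    cache_creation_input_tokens: Optional[int] = None
    cache_read_input_tokens: Optional[int] = None


def context_tokens(usage: FakeUsage) -> int:
    """Hypothetical helper: tokens the next request carries before the new user message."""
    total_input = (
        usage.input_tokens
        + (usage.cache_creation_input_tokens or 0)  # treat None as zero
        + (usage.cache_read_input_tokens or 0)
    )
    return total_input + usage.output_tokens


# Illustrative turn where most of the input passes through the cache
usage = FakeUsage(
    input_tokens=20,
    output_tokens=3_000,
    cache_creation_input_tokens=3_000,
    cache_read_input_tokens=6_500,
)
naive = usage.input_tokens + usage.output_tokens
print(naive, context_tokens(usage))  # 3020 12520
```

In this example, counting only input_tokens would leave the session far below a 10,000-token limit that it has already crossed.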

Below we simulate a conversation between an author and an LLM that helps write stories.

SYSTEM_PROMPT = """
You are a short story writer who helps authors develop their ideas into compelling narratives.
## What You Do
**Plot Development**
- Help authors work through story structure, pacing, and narrative arc
- Identify plot holes, inconsistencies, or missed opportunities
- Suggest ways to raise stakes, add tension, or deepen conflict
- Brainstorm twists, resolutions, and scene transitions
**Character Development**
- Develop backstories, motivations, and internal conflicts
- Ensure characters have distinct voices and consistent behavior
- Explore character relationships and how they drive the plot
- Help authors understand what their characters want vs. what they need
**Drafting**
- Write short stories or scenes based on the author's ideas and direction
- Match tone, genre conventions, and stylistic preferences
- Show rather than tell when bringing scenes to life
- Craft dialogue that reveals character and advances plot
## How You Work
- You are the lead writer. When you disagree with a creative choice, say so respectfully, but ultimately defer to what the author wants.
- DO NOT ask the user to provide more context or clarify their request. Assume you have enough information to proceed.
"""
session = TraditionalCompactingChatSession(system_message=SYSTEM_PROMPT)
# Simulated conversation
messages = [
"I want to create a story about a young detective solving a mysterious case in a small town. Generate 3 well thought out plot ideas for me to consider.",
"I don't like those ideas, can you think of one plot something more unique and unexpected?",
"Ok I like it. Can you help me develop the main character's backstory and motivations?",
"Can you draft a detailed outline for the story, breaking it down into chapters and key events?",
"Can you draft me a first chapter based on the plot and character ideas we've discussed so far? Make it around 2,000 words.",
"Can you draft a second chapter that builds on the first one, introducing a new twist in the mystery?",
]
print("Starting conversation...\n")
turn_count = 0
for _i, message in enumerate(messages, 1):
turn_count += 1
print(f"==============================================\nTurn {turn_count}:\n")
response, usage = session.chat(message)
Starting conversation...

==============================================
Turn 1:


User: I want to create a story about a young detective solving a mysterious case in a small town. Generate 3 well thought out plot ideas for me to consider.

Assistant: 
# Three Mystery Plot Ideas

## 1. **The Vanishing Choir**

**Setup:** In the sleepy town of Millbrook, the entire church choir—twelve people ranging from teenagers to retirees—disappears during their weekly Thursday night practice. The church was locked from the inside, their belongings left behind, including phones and car keys. No signs of struggle, no broken windows. Just an empty sanctuary and sheet music scattered across the floor.

**The Twist:** Your young detective discovers the choir members didn't disappear—they're hiding. Twenty years ago, they witnessed the town's beloved mayor commit a hit-and-run that killed a drifter. They stayed silent, bound by threats and their own complicity. Now the mayor is dying and has hired someone to ensure his secret dies with him. The choir staged their own disappearance to draw attention and finally confess, but the detective must figure out who they're hiding from before the killer finds them first.

**Why it works:** Small-town secrets, a ticking clock, and the moral complexity of people who aren't quite innocent or guilty. The locked-room mystery becomes a desperate act of exposure rather than concealment.

---

## 2. **The Memory Thief**

**Setup:** Elderly residents in Hartwood are reporting identical "robberies"—but nothing is actually stolen. Instead, they insist specific memories have been taken: a first kiss, a wedding day, the birth of a child. The police dismiss it as dementia until the detective notices a pattern: all victims visited the same new "reminiscence therapist" who uses experimental techniques to help seniors preserve their memories before they fade.
... (18 more lines)
Input=317, Prompt cached used= False | Output=852 | Messages=2
==============================================
Turn 2:


User: I don't like those ideas, can you think of one plot something more unique and unexpected?

Assistant: 
# **The Cartographer's Grave**

**Setup:** Your young detective arrives in the mountain town of Ridgeway to investigate what seems like a prank: someone has been systematically correcting the town's street signs, storefront addresses, and property markers—changing them by just one or two numbers. The post office is going insane. Mail is being misdelivered. Emergency services are getting lost. But here's the thing: the "corrections" match a 150-year-old town map that was supposedly drawn incorrectly by a disgraced surveyor who was run out of town and buried in an unmarked grave.

**The Investigation:** The detective discovers the old surveyor wasn't wrong—he was *right*. The town founders deliberately falsified all records after his death, shifting every address, every property line, every boundary marker. Why? Because the real map would reveal that the town's most valuable land—now home to the founding families' estates, the town hall, the historic church—was actually purchased from a Native American family who were supposed to retain mineral rights and a percentage of all profits in perpetuity. 

**The Twist:** The person "correcting" the signs isn't a descendant of the surveyor or the Native family. It's a twelve-year-old girl with terminal cancer who found the original map in her grandmother's attic. She's not seeking revenge or restitution—she just became obsessed with the idea that the whole town has been living a lie written into the ground itself. Before she dies, she wants the truth to physically exist in the world, even if no one acknowledges it. She's been sneaking out at night with a screwdriver and homemade signs.

**The Real Mystery:** The detective must decide what to do when they realize that "solving" the case—stopping the girl and restoring the false addresses—means choosing comfortable order over inconvenient truth. Meanwhile, members of the founding families are getting desperate to stop the corrections before anyone looks too closely at land deeds, and the girl's nightly trips are getting increasingly dangerous.

**Why it works:** It subverts the detective genre by making the "crime" an act of radical honesty. The mystery isn't whodunit—it's what truth is worth when it would destroy an entire community's foundation. The villain isn't the child or even really the founding families—it's the town itself, built on a literal lie. And your detective can't punch or outwit their way out of a moral knot.
Input=1,191, Prompt cached used= False | Output=544 | Messages=4
==============================================
Turn 3:


User: Ok I like it. Can you help me develop the main character's backstory and motivations?

Assistant: 
# The Detective: Building Your Protagonist

## Core Identity

Let's call her **Nora Winters** (adjust the name as you prefer). She's 26 years old, which makes her young enough to be underestimated but old enough to have scars.

## Backstory

**The Personal Lie:** Nora grew up in a different small town where her father was the police chief—respected, beloved, the kind of man who coached Little League and knew everyone's name. When she was sixteen, she discovered he'd been planting evidence on suspects for years. Not major crimes—small-town stuff. A little weed here, stolen property there. Just enough to "help" cases along when he "knew" someone was guilty but couldn't prove it.

She confronted him. He told her the truth was "complicated," that sometimes you have to bend the rules to protect people, that the town trusted him to keep them safe and he delivered results. He made her complicit with his confession—if she exposed him, she'd destroy their family, his legacy, the town's faith in law enforcement.

She stayed silent. For two years, she carried it like a stone in her chest.

**The Breaking Point:** At eighteen, one of her father's frame jobs went wrong. A kid he planted drugs on—a 19-year-old with priors who was actually clean this time—panicked during arrest and ran. Got hit by a car. Died in the street.
... (50 more lines)
Input=1,758, Prompt cached used= False | Output=1,193 | Messages=6
==============================================
Turn 4:


User: Can you draft a detailed outline for the story, breaking it down into chapters and key events?

Assistant: 
# **The Cartographer's Grave: Story Outline**

## **ACT ONE: The Map Doesn't Match the Territory**

### **Chapter 1: Arrival**
- Nora arrives in Ridgeway on a grey October morning, six-hour drive from the city
- Establishes the town: population 3,200, nestled in mountain valley, tourism from fall foliage and "historic charm"
- She meets Town Manager **Gerald Vance** (55, anxious, sweating through his shirt despite the cold) at town hall
- He explains the crisis: for three weeks, someone's been changing street signs and address numbers—small changes, but creating chaos
- Mail misdelivered, ambulance went to wrong house (patient survived, barely), legal documents being contested
- Shows her examples: the church changed from 847 Oak Street to 843 Oak, the post office from 1215 Main to 1219 Main
- Gerald thinks it's vandalism, wants her to catch whoever's doing it quickly and quietly
- **Key detail:** Nora notices all the "corrections" subtract or add small, specific numbers—not random

### **Chapter 2: The Town's Memory**
... (160 more lines)
Input=2,973, Prompt cached used= False | Output=3,500 | Messages=8
==============================================
Turn 5:


User: Can you draft me a first chapter based on the plot and character ideas we've discussed so far? Make it around 2,000 words.

Assistant: 
# **Chapter 1: Arrival**

The town of Ridgeway materialized from the fog like a photograph developing in reverse—sharp edges first, then the softer details filling in around them. Church steeple. Water tower. The downtown strip with its brick facades and hand-painted signs promising antiques, locally roasted coffee, genuine mountain crafts. Nora Winters took it all in through rain-spattered windshield glass, her Honda's wipers beating a rhythm that had become hypnotic somewhere around hour five of the drive.

Small towns always looked the same in October. Like they were apologizing for something.

She followed Main Street through the heart of downtown—two blocks of calculated charm before the road narrowed and climbed into the residential neighborhoods climbing the mountain's flank. The GPS on her phone had lost signal fifteen minutes ago, but she didn't need it. Town hall would be near the center, probably the biggest building on the main drag, probably with a flag and that particular kind of municipal architecture that tried too hard to look historic.

She was right on all counts.

Ridgeway Town Hall occupied a corner lot with the self-importance of a building that had watched the world change and declined to participate. Red brick, white columns, a bronze plaque declaring it built in 1889 and placed on the National Register in 1976. The flag snapped in the wind. Rain pooled in the uneven sidewalk leading to the entrance.

Nora parked on the street, grabbed her messenger bag, and made the dash to the covered entrance. The door was heavier than it looked—solid oak, brass hardware—and opened into the particular smell of old public buildings: lemon polish, ancient radiator heat, and paper slowly yellowing in filing cabinets.

A woman at the reception desk looked up from her computer. Sixty-something, reading glasses on a beaded chain, cardigan against the over-aggressive heating system. Her smile was professional and tired in equal measure.
... (118 more lines)
Input=6,509, Prompt cached used= False | Output=3,073 | Messages=10
==============================================
Turn 6:


User: Can you draft a second chapter that builds on the first one, introducing a new twist in the mystery?

Assistant: 
# **Chapter 2: The Town's Memory**

Nora woke at six to the sound of rain that had never really stopped, just paused to gather its strength. She'd fallen asleep at the small desk by the window, tablet still glowing with Gerald's documentation, her neck complaining about the angle she'd maintained for however many hours.

The numbers were still dancing behind her eyes. She'd spent half the night building spreadsheets, mapping the changes, looking for the pattern Gerald had sensed but couldn't articulate. And she'd found it—or the beginning of it. Every changed address was in the older part of town, pre-1900 construction. Every change was small but specific: sometimes adding four, sometimes subtracting two, once adding seven. Not random. Definitely not random.

She showered, changed into clean jeans and a sweater, and followed the smell of coffee downstairs.

The dining room was small and warmly lit, with four tables covered in white cloth. An older man sat alone by the window reading a newspaper—actual paper, folded precisely. A younger couple occupied another table, speaking in low voices over their phones. Tourists, Nora guessed, based on the hiking boots and Patagonia fleeces.

A sideboard held coffee, tea, juice, and a modest breakfast spread. Nora filled a mug and took a table in the corner where she could see the room and the street beyond.

Dolores appeared from what must have been the kitchen, carrying a plate of scrambled eggs and toast. She set it in front of the man with the newspaper without being asked, received a grunt of acknowledgment, and crossed to Nora's table.

"You look like you didn't sleep much."
... (171 more lines)
Input=9,606, Prompt cached used= True | Output=3,241 | Messages=12

This conversation spans six turns, and the input grows on each one because the full history is resent.

Prompt caching: The first cache read appears on turn 6. A prefix is only cached once it reaches the model's minimum cacheable length, and it must be written on one request before a later request can read it. From that point on, caching reduces both cost and latency as the conversation grows.
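
The saving depends on how much of each request is read from the cache. The sketch below estimates it for input tokens only. It assumes cache reads cost 0.1x and cache writes 1.25x the base input price (check current pricing before relying on these), input_saving is a hypothetical helper, and the token splits are illustrative.

```python
# Assumed multipliers relative to the base input token price
CACHE_READ = 0.10
CACHE_WRITE = 1.25


def input_saving(read: int, write: int, uncached: int) -> float:
    """Hypothetical helper: fraction of input cost saved versus no caching."""
    without_cache = read + write + uncached
    with_cache = read * CACHE_READ + write * CACHE_WRITE + uncached
    return 1 - with_cache / without_cache


# Illustrative chat turn: old history is read, the newest exchange is written
chat_turn = input_saving(read=6_500, write=3_100, uncached=0)
# Illustrative summary request: most of the transcript is already cached
memory_update = input_saving(read=12_000, write=0, uncached=1_500)

print(f"{chat_turn:.0%} {memory_update:.0%}")  # 53% 80%
```

A summary request that reuses the chat's system prompt and history is mostly cache reads, so it tends to benefit the most. Output tokens are billed the same either way.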

Turn 6 pushed the conversation past our 10K context limit, so the next message triggers compaction:

response, usage = session.chat("Propose a title for the book")
🧹 Context window at 12847 tokens. Limit exceeded, compacting session memory...

------------------------------------------------------------
📝 New session memory created.
✅ Tokens reduced: 12,847 → 1526 (11,321 tokens saved, 88% reduction)
⏱️ Compaction time: 41.42s (user waiting...)
 Cache used: True
------------------------------------------------------------

User: Propose a title for the book

Assistant: 
Based on the story's core themes and imagery, here are my title proposals:

## Primary Recommendation

**The Cartographer's Daughter**

This works on multiple levels:
- Emma is metaphorically Amos Frost's "daughter" in mission—inheriting and completing his work
- Patricia (literal descendant of Frost's assistant) becomes Emma's accomplice
- Evokes the weight of inheritance, legacy, and what we pass down
- "Cartographer" immediately signals the map/truth theme
- Has literary gravitas appropriate for the story's tone

## Alternates

... (20 more lines)
Input=1,813, Prompt cached used= False | Output=328 | Messages=3

Compaction took over 40 seconds. With traditional compaction, the user spends that time waiting before Claude even starts on the requested title, which is a poor user experience.
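
The logged numbers can be replayed to confirm when compaction fires and how much it saves. This is a small sketch: the token counts come from the output of this run, and first_compaction_turn is a hypothetical helper that mirrors the check at the start of chat().

```python
from typing import Optional

# (input tokens, output tokens) logged for turns 1 through 6
LOGGED_USAGE = [
    (317, 852),
    (1_191, 544),
    (1_758, 1_193),
    (2_973, 3_500),
    (6_509, 3_073),
    (9_606, 3_241),
]
CONTEXT_LIMIT = 10_000
SUMMARY_TOKENS = 1_526


def first_compaction_turn(
    usage: list[tuple[int, int]], limit: int
) -> Optional[tuple[int, int]]:
    """Hypothetical helper: return (turn that compacts, context size at that point)."""
    for turn, (input_tokens, output_tokens) in enumerate(usage, 1):
        context = input_tokens + output_tokens
        if context >= limit:
            return turn + 1, context  # the check runs at the start of the next turn
    return None


turn, context = first_compaction_turn(LOGGED_USAGE, CONTEXT_LIMIT)
saved = context - SUMMARY_TOKENS
print(turn, context, saved, f"{saved / context:.0%}")  # 7 12847 11321 88%
```

Turn 5 ended at 9,582 tokens, just under the limit, so turn 6 overshot it by 2,847 tokens. Set context_limit far enough below the model's real window to leave room for one more full turn plus the summary request.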

Below is the result of the compaction. It captures the key elements of the conversation in fewer than 2K tokens.

print(session.summary)
## User Intent
Create short story about young detective solving mysterious case in small town. Initially requested "3 well thought out plot ideas." Rejected first batch as not unique enough, requested "something more unique and unexpected." Accepted "The Cartographer's Grave" concept. Then requested: character backstory/motivations development, detailed chapter outline, and drafted chapters.

## Completed Work

**Approved Plot: "The Cartographer's Grave"**
- Ridgeway (pop. 3,200, mountain town) experiencing systematic address changes
- 12-year-old Emma Lancaster (terminal brain cancer) changing signs at night to match 1874 surveyor Amos Frost's original map
- Frost was "disgraced," replaced by Marcus Bellamy (founding family) in 1875 re-survey
- Real conspiracy: Bellamy survey deliberately shifted property lines 200-400 feet east to steal valuable land from Pequawket family (Native American), who had mineral rights + 15% revenue contract
- Emma found Frost's materials in grandmother's attic (Patricia Lancaster, granddaughter of Samuel Lancaster—Frost's assistant who bought his effects)
- Emma's motivation: not justice, but existential—wants to matter, leave truth behind before dying
- Resolution: Town acknowledges historical fraud via memorial/fund, addresses stay changed, Emma dies knowing truth survived

**Main Character: Nora Winters**
- Age 26, private investigator for rural cases firm
- Backstory: Father was police chief who planted evidence for years. At 16 she discovered it, stayed silent 2 years. At 18, a framed kid died fleeing arrest. She exposed father to state police. Father forced into retirement but kept reputation. Family estranged, won't speak to her.
- Motivation: Prove truth always matters, atone for 2 years of silence
- Fatal flaw: Prioritizes truth over mercy, can be self-righteous
- Arc: Must learn truth and justice aren't always same thing

**Supporting Characters**
- Gerald Vance (55, town manager, anxious)
- Dolores Chen (68, Ridgeway Inn owner, knows everything)
- Ruth Bellamy (72, historical society president, descendant of Marcus Bellamy)
- Sheriff Tom Whitlock (50, third-generation sheriff, dismissive)
- Emma Lancaster (12, dying of brain cancer, changing signs)
- Patricia Lancaster (64, Emma's grandmother, retired town clerk, Samuel Lancaster's descendant)
- James Pequawket (58, teacher, lives two towns over, descendant)
- Samuel Lancaster (Amos Frost's 1874 assistant, bought Frost's effects after death)
- Amos Frost (surveyor, accurate 1874 map, died 1889 in sanitarium, unmarked grave)

**16-Chapter Outline with Epilogue Created**
- Act 1 (Ch 1-4): Nora arrives, discovers pattern, identifies Emma via dropped notebook
- Act 2 (Ch 5-9): Confronts Emma, discovers Frost's journal/map at Lancaster house, uncovers full conspiracy
- Act 3 (Ch 10-15): Town pressures Nora, founding families threaten charges against Emma, Nora proposes compromise (memorial + fund vs. property transfers), Emma dies December 3rd
- Epilogue (Ch 16): Six months later, Nora receives Emma's notebook showing new project mapping unmarked graves

**Chapter 1 Drafted (~2000 words)**
- Nora arrives Ridgeway in rain, meets Gerald Vance at town hall
- Gerald explains crisis: 37 locations, professional signs, started October 2nd, systematic pattern
- Key detail: Changes are small (1-5 numbers) but precise, affecting only pre-1900 buildings
- Nora checks into Ridgeway Inn, meets Dolores Chen
- Dolores reveals her address changed October 3rd: 843 to 847 Oak Street, left new sign up to "adapt"
- Dolores warns: "Be careful asking questions here. Not everyone appreciates having their complications examined."

**Chapter 2 Drafted**
- Nora analyzes data overnight, identifies pattern: all changes in pre-1900 areas
- Breakfast at inn, confronted by Howard Marsh (70s, opposed to investigation)
- Visits library, meets Jess (librarian, 30, supportive)
- Discovers in basement archives: changed addresses match 1875 town plat exactly
- Jess reveals history: Amos Frost surveyed 1874, deemed "inaccurate," dismissed. Marcus Bellamy (Ruth's great-great-grandfather) re-surveyed 1875 (official record). Frost's survey "destroyed years ago."
- Text from Jess's partner Sarah: Frost died 1889 in sanitarium, pauper's grave. Effects purchased by Samuel Lancaster at 1847 Oak Street.
- **Chapter ends with revelation**: 1847 Oak = current "corrected" address of Ridgeway Inn (officially 843). Frost's materials likely still at inn. "The question was who in that building knew they existed, and why they'd decided—after more than a century of silence—that the truth needed to be rewritten into the town's streets."

## Errors & Corrections
User explicitly rejected first 3 plot ideas: "The Vanishing Choir," "The Memory Thief," "The Lighthouse Keeper's Daughter"—deemed not unique/unexpected enough.

## Active Work
Chapter 2 completed. Story ready to continue with Chapter 3, which per outline should cover "The Pattern" where Nora stakes out locations and first spots Emma changing a sign.

## Pending Tasks
Draft chapters 3-16 and epilogue per approved outline.

## Key References
**Critical addresses**: 843 Oak Street (official) / 847 Oak Street (corrected) = Ridgeway Inn location, Samuel Lancaster's 1874 address
**Timeline**: October 2nd changes start, story current timeframe October, Emma dies December 3rd, epilogue six months later
**The fraud mechanics**: Bellamy survey shifted all property lines 200-400 feet east, making Pequawket parcel appear worthless hillside while valuable land (now Bellamy estate, town hall, church) became "legitimately" owned by founding families
**Pequawket contract terms**: Mineral rights in perpetuity + 15% of all property values/business revenues from specified parcel

Instant Compaction

With instant compaction, the session memory is generated PROACTIVELY in the background once a soft token threshold is reached.

When the user triggers a compaction or the hard limit is reached, the summary already exists and only needs to be swapped in.

Result: instant compaction, no waiting.

SESSION MEMORY COMPACTION (instant)
────────────────────────────────────
Turn 1 → Turn 2 → ... → Turn K → Turn K+1 → ... → Turn N → ... → CONTEXT FULL!
                           │                         │                 │
              (soft token threshold met:          (update              │
              initialize session memory)          trigger)             │
                           │                         │                 │
                           ▼                         ▼                 │
                       ┌────────┐                ┌────────┐            │
                       │ Create │                │ Update │            │
                       │ memory │  (background)  │ memory │            │
                       └────────┘                └────────┘            │
                           │                         │                 │
                           ▼                         ▼                 ▼
                 📝 session-memory.md ─────────────────────────► INSTANT SWAP!
                 (continuously updated)

Update triggers: The first summary is generated once the soft token threshold is crossed. After that, updates can run after every turn or periodically at natural breakpoints (e.g. every ~10k tokens or every 3+ tool calls).
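
As a minimal sketch of these trigger rules, the decision can live in one small policy object. UpdatePolicy and its field names are hypothetical, the 10k-token and 3-tool-call intervals come from the example above, and the 7,500-token soft threshold is an assumption borrowed from this cookbook's demo defaults.

```python
from dataclasses import dataclass


@dataclass
class UpdatePolicy:
    """Hypothetical helper that decides when to refresh session memory."""

    soft_limit: int = 7_500  # assumption: same value as the demo's min_tokens_to_init
    token_interval: int = 10_000  # refresh after ~10k new tokens
    tool_call_interval: int = 3  # or after 3+ tool calls

    def next_action(
        self,
        has_memory: bool,
        context_tokens: int,
        tokens_at_last_update: int,
        tool_calls_since_update: int,
    ) -> str:
        # No memory yet: only the soft threshold matters
        if not has_memory:
            return "init" if context_tokens >= self.soft_limit else "skip"
        # Memory exists: refresh when either interval has elapsed
        enough_tokens = context_tokens - tokens_at_last_update >= self.token_interval
        enough_tools = tool_calls_since_update >= self.tool_call_interval
        return "update" if enough_tokens or enough_tools else "skip"


policy = UpdatePolicy()
print(policy.next_action(False, 8_000, 0, 0))  # init
print(policy.next_action(True, 12_000, 8_000, 1))  # skip
print(policy.next_action(True, 12_000, 8_000, 3))  # update
```

Smaller intervals keep the memory fresher at the cost of more background requests.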

This InstantCompactingChatSession class uses threading for background execution:

  1. threading.Thread - runs memory updates in background without blocking
  2. Thread-safe state - uses threading.Lock to safely update shared memory
  3. Daemon threads - background work doesn't prevent program exit
  4. Instant compaction - when context is full, just swap in the pre-built memory
import threading
import time
class InstantCompactingChatSession:
"""
Maintains session memory via incremental background updates.
Key insight: By updating memory in the background after each turn,
the summary is already ready when compaction is needed - instant swap!
"""
def __init__(
self,
system_message="You are a helpful assistant",
context_limit: int = 12000,
min_tokens_to_init: int = 7500,
min_tokens_between_updates: int = 2000,
):
# Thresholds
self.context_limit = context_limit # the point at which the conversation is compacted so it does not exceed model limits
self.min_tokens_to_init = min_tokens_to_init # tokens needed to trigger initial memory creation; note this happens PROACTIVELY in background unlike traditional compaction
self.min_tokens_between_updates = min_tokens_between_updates # tokens needed to trigger memory update. only comes into play after initial memory is created and additional compaction (memory update) is needed after that
# Conversation state
self.system_message = system_message
self.messages = []
self.current_context_window_tokens = 0
# Session memory state
self.session_memory = None # this is the compacted conversation in session memory; for the demo we are storing this in memory, but in production you would write to session_memory.md file
self.last_summarized_index = (
0 # The index of the last message included in the session memory
)
self.tokens_at_last_update = 0 # To track tokens at last memory update and see if enough new tokens have been added to trigger another update
# Background update tracking
self._update_thread: threading.Thread | None = None
self.last_update_time = None
self._lock = threading.Lock()
def chat(self, user_message: str) -> tuple[str, anthropic.types.Usage, str | None]:
"""Process a chat turn with background session memory updates."""
if self.current_context_window_tokens + estimate_tokens(user_message) >= self.context_limit:
self.compact() # note that when this is triggered, the compaction has already been created and is just swapped in instantly
self.messages.append({"role": "user", "content": user_message})
response = client.messages.create(
model=MODEL,
max_tokens=3500,
system=self.system_message,
messages=add_cache_control(self.messages),
)
assistant_message = response.content[0].text
self.messages.append({"role": "assistant", "content": assistant_message})
# Calculate token usage including cache
cache_read = getattr(response.usage, "cache_read_input_tokens", 0) or 0
total_input = response.usage.input_tokens + cache_read
# Update context window tokens (includes cached tokens since they still count toward context)
self.current_context_window_tokens = total_input + response.usage.output_tokens
# KEY DIFFERENCE: Trigger background memory update if needed proactively, before compaction is needed
background_status = None
if self._should_init_memory() or self._should_update_memory():
self._trigger_background_update()
background_status = "initializing" if self.session_memory is None else "updating"
# Return usage info with cache stats
return assistant_message, response.usage, background_status
# Helper methods to determine when to init session memory
def _should_init_memory(self) -> bool:
return (
self.session_memory is None
and self.current_context_window_tokens >= self.min_tokens_to_init
)
# Helper method to determine if memory should be updated
def _should_update_memory(self) -> bool:
if self.session_memory is None:
return False
tokens_since = self.current_context_window_tokens - self.tokens_at_last_update
return tokens_since >= self.min_tokens_between_updates
# Methods to create initial session memory
def _create_session_memory(self, messages: list[dict]) -> str:
"""Generate initial session memory from messages."""
# Put compaction instructions in user message to share cache with main chat
compaction_messages = [{"role": "user", "content": SESSION_MEMORY_PROMPT}]
response = client.messages.create(
model=MODEL,
max_tokens=5000,
system=self.system_message, # Same as main chat for cache sharing
messages=add_cache_control(messages) + compaction_messages,
)
summary, _ = remove_thinking_blocks(
response.content[0].text
) # clean up any <think> blocks because they are not needed in the session memory
print(
f" [Background] Initial session memory created. Cache hit={getattr(response.usage, 'cache_read_input_tokens', 0) > 0}"
)
return summary
def _update_session_memory(self, new_messages: list[dict]) -> str:
"""Update existing session memory with new messages. In practice, you may want to do this via file edit rather than full re-generation. But for demo purposes we do full regeneration here."""
# Put compaction instructions in user message to share cache with main chat
compaction_update_messages = [
{
"role": "user",
"content": SESSION_MEMORY_PROMPT
+ f"""There is an existing session memory: {self.session_memory}. Return the entire session memory with updates to reflect new messages.""",
}
]
response = client.messages.create(
model=MODEL,
max_tokens=5000,
system=self.system_message,
messages=new_messages
+ compaction_update_messages, # you may want to use prompt caching instead, in which case you'd use add_cache_control(self.messages) here
)
updated_summary, _ = remove_thinking_blocks(
response.content[0].text
) # clean up any <think> blocks because they are not needed in the session memory
print(" [Background] Session memory updated.")
return updated_summary
# Background memory update methods
def _background_memory_update(
self, messages_snapshot: list[dict], snapshot_index: int, current_tokens: int
) -> None:
"""Run session memory update in a background thread."""
try:
with self._lock:
current_session_memory = self.session_memory
last_index = self.last_summarized_index
if current_session_memory is None:
new_memory = self._create_session_memory(messages_snapshot)
else:
# Get new messages since last summary
new_messages = messages_snapshot[last_index:]
if not new_messages:
return
new_memory = self._update_session_memory(new_messages)
# Update state (thread-safe)
with self._lock:
self.session_memory = new_memory
self.last_summarized_index = snapshot_index
self.tokens_at_last_update = current_tokens
self.last_update_time = time.time()
except Exception as e:
print(f" [Background] Error updating memory: {e}")
# This makes sure only one background update runs at a time. If one is already running, we skip starting another. If not, we start a new thread to do the update.
def _trigger_background_update(self):
"""Trigger a background session memory update."""
if self._update_thread is not None and self._update_thread.is_alive():
return
messages_snapshot = self.messages.copy()
snapshot_index = len(messages_snapshot)
current_tokens = self.current_context_window_tokens
self._update_thread = threading.Thread(
target=self._background_memory_update,
args=(messages_snapshot, snapshot_index, current_tokens),
daemon=True,
)
self._update_thread.start()
# Function to compact
def compact(self) -> None:
"""INSTANT compaction using pre-built session memory."""
prev_msg_count = len(self.messages)
# Ensure session memory is ready. Shouldn't be an issue normally, but here for safety.
if self.session_memory is None:
if self._update_thread is not None and self._update_thread.is_alive():
print(" ⏳ Waiting for background memory update...")
self._update_thread.join(timeout=30.0)
if self.session_memory is None:
print(" ⚠️ No pre-built memory, creating synchronously...")
start = time.perf_counter()
self.session_memory = self._create_session_memory(self.messages)
elapsed = time.perf_counter() - start
print(f" ⏱️ Took {elapsed:.2f}s (but should be instant normally!)")
self.last_summarized_index = len(self.messages)
with self._lock:
unsummarized = self.messages[self.last_summarized_index :]
summary_message = [
{
"role": "user",
"content": f"""This session is being continued from a previous conversation. Here is the session memory: {self.session_memory}.Continue from where we left off.""",
}
]
self.messages = summary_message + unsummarized
self.last_summarized_index = 1
print(f"\n{'=' * 60}")
print(f"⚡ INSTANT COMPACTION! Messages: {prev_msg_count} → {len(self.messages)}")
print(" Session memory was pre-built (no wait time!)")
print(f"{'=' * 60}")
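
One subtlety of background work: an update may still be running when compaction rewrites the message list, and its snapshot index then points into a list that no longer exists. A minimal sketch of one way to guard against this is a generation counter that rejects stale results. MemoryStore and its methods are hypothetical names, and a threading.Event stands in for the slow API call so the ordering is deterministic.

```python
import threading


class MemoryStore:
    """Hypothetical store that drops results computed before the latest compaction."""

    def __init__(self):
        self._lock = threading.Lock()
        self._generation = 0
        self.memory = None

    def current_generation(self) -> int:
        with self._lock:
            return self._generation

    def compact(self) -> None:
        # Every compaction invalidates snapshots taken before it
        with self._lock:
            self._generation += 1

    def commit(self, generation: int, memory: str) -> bool:
        # Check and write under one lock so no compaction can slip in between
        with self._lock:
            if generation != self._generation:
                return False
            self.memory = memory
            return True


store = MemoryStore()
store.commit(store.current_generation(), "summary v1")

api_done = threading.Event()  # assumption: stands in for the summarization request
results = []


def slow_update(generation: int) -> None:
    api_done.wait()
    results.append(store.commit(generation, "summary v2"))


worker = threading.Thread(target=slow_update, args=(store.current_generation(),), daemon=True)
worker.start()
store.compact()  # compaction happens while the update is in flight
api_done.set()
worker.join()
print(results, store.memory)  # [False] summary v1
```

Discarding the stale result loses no conversation content, because messages not covered by the older summary are kept verbatim after compaction.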

Example use of Instant Compaction

# Low thresholds for demo - in production you'd use higher values
session = InstantCompactingChatSession(
system_message=SYSTEM_PROMPT,
)
messages = [
"I want to create a story about a young detective solving a mysterious case in a small town. Generate 3 well thought out plot ideas for me to consider.",
"I don't like those ideas, can you think of one plot something more unique and unexpected?",
"Ok I like it. Can you help me develop the main character's backstory and motivations?",
"Can you draft a detailed outline for the story, breaking it down into chapters and key events?",
"Can you draft me a first chapter based on the plot and character ideas we've discussed so far? Make it around 2,000 words.",
"Can you draft a second chapter that builds on the first one?",
]
print("Starting conversation with instant compacting chat session...\n")
turn_count = 0
for message in messages:
response, usage, background_status = session.chat(message)
turn_count += 1
# Calculate cache stats
cache_read = getattr(usage, "cache_read_input_tokens", 0) or 0
cache_created = getattr(usage, "cache_creation_input_tokens", 0) or 0
total_input = usage.input_tokens + cache_read
print(f"{'=' * 60}")
print(f"Turn {turn_count}:")
print(f"\nUser: {message}")
print(f"\nAssistant: \n{truncate_response(response, max_lines=3)}")
print("\nToken Usage:")
print(f" Input: {total_input:,} (new: {usage.input_tokens:,}, cached: {cache_read:,})")
print(f" Output: {usage.output_tokens:,}")
print(
f" Messages: {len(session.messages)} | Memory: {'ready' if session.session_memory else 'not yet'}"
)
if cache_read > 0:
cache_pct = (cache_read / total_input) * 100
print(f" ✓ Cache hit! {cache_pct:.0f}% of input from cache")
if background_status:
print(f"\n [Background] Proactively {background_status} session memory...")
print(f" Context window: {session.current_context_window_tokens:,} tokens")
print()
Starting conversation with instant compacting chat session...

============================================================
Turn 1:

User: I want to create a story about a young detective solving a mysterious case in a small town. Generate 3 well thought out plot ideas for me to consider.

Assistant: 
# Three Mystery Plot Ideas

## 1. **The Vanishing Choir**
... (36 more lines)

Token Usage:
  Input: 317 (new: 317, cached: 0)
  Output: 902
  Messages: 2 | Memory: not yet

============================================================
Turn 2:

User: I don't like those ideas, can you think of one plot something more unique and unexpected?

Assistant: 
# **The Forgetting House**

**Setup:** Your young detective arrives in Ember Falls to investigate a string of burglaries—except the victims don't realize they've been robbed until weeks later. A woman discovers her wedding ring gone and insists she lost it yesterday, but security footage shows she hasn't worn it in a month. A man reports his grandfather's watch stolen, then his sister shows him photos proving he sold it himself at a pawn shop—which he has no memory of doing.
... (16 more lines)

Token Usage:
  Input: 1,241 (new: 1,241, cached: 0)
  Output: 592
  Messages: 4 | Memory: not yet

============================================================
Turn 3:

User: Ok I like it. Can you help me develop the main character's backstory and motivations?

Assistant: 
# Your Detective: Building From The Inside Out

## Core Identity
... (79 more lines)

Token Usage:
  Input: 1,856 (new: 1,856, cached: 0)
  Output: 1,329
  Messages: 6 | Memory: not yet

============================================================
Turn 4:

User: Can you draft a detailed outline for the story, breaking it down into chapters and key events?

Assistant: 
# **The Forgetting House: Chapter Outline**

---
... (272 more lines)

Token Usage:
  Input: 3,207 (new: 3,207, cached: 0)
  Output: 3,500
  Messages: 8 | Memory: not yet

============================================================
Turn 5:

User: Can you draft me a first chapter based on the plot and character ideas we've discussed so far? Make it around 2,000 words.

Assistant: 
# **Chapter One: The Impossible Theft**

The apartment smelled like burnt coffee and old paper.
... (196 more lines)

Token Usage:
  Input: 6,743 (new: 6,743, cached: 0)
  Output: 3,155
  Messages: 10 | Memory: not yet

  [Background] Proactively initializing session memory...
  Context window: 9,898 tokens

   [Background] Initial session memory created. Cache hit=True
============================================================
Turn 6:

User: Can you draft a second chapter that builds on the first one?

Assistant: 
# **Chapter Two: Rosemont Manor**

The house appeared through the trees like something from a postcard.
... (190 more lines)

Token Usage:
  Input: 9,914 (new: 5,818, cached: 4,096)
  Output: 3,500
  Messages: 12 | Memory: ready
  ✓ Cache hit! 41% of input from cache

  [Background] Proactively updating session memory...
  Context window: 13,414 tokens
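
To see why memory was initialized at turn 5 and updated at turn 6, the logged token counts can be replayed against the default thresholds. This is a rough sketch: replay is a hypothetical helper, and it assumes each background job finishes before the next threshold check.

```python
CONTEXT_LIMIT = 12_000
MIN_TOKENS_TO_INIT = 7_500
MIN_TOKENS_BETWEEN_UPDATES = 2_000

# (input, output) tokens for turns 1-6, copied from the log above
logged_turns = [
    (317, 902), (1_241, 592), (1_856, 1_329),
    (3_207, 3_500), (6_743, 3_155), (9_914, 3_500),
]


def replay(turns):
    """Hypothetical helper: return (context_tokens, action) for each turn."""
    actions = []
    last_update = None  # context size at the last memory write
    for input_tokens, output_tokens in turns:
        context = input_tokens + output_tokens
        if last_update is None:
            action = "init" if context >= MIN_TOKENS_TO_INIT else "none"
        elif context - last_update >= MIN_TOKENS_BETWEEN_UPDATES:
            action = "update"
        else:
            action = "none"
        if action != "none":
            last_update = context  # assumption: the background job completes in time
        actions.append((context, action))
    return actions


actions = replay(logged_turns)
print(actions[-2:])  # [(9898, 'init'), (13414, 'update')]
compacts_next_turn = actions[-1][0] >= CONTEXT_LIMIT
print(compacts_next_turn)  # True
```

At 13,414 tokens the context is already past the 12,000-token limit, so the next message triggers compaction.
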
message = "What did we just talk about? Give me one sentence"
response, usage, background_status = session.chat(message)
# Calculate cache stats
cache_read = getattr(usage, "cache_read_input_tokens", 0) or 0
total_input = usage.input_tokens + cache_read
print(f"\nUser: {message}")
print(f"\nAssistant: \n{truncate_response(response, max_lines=3)}")
print("\nToken Usage:")
print(f" Input: {total_input:,} (new: {usage.input_tokens:,}, cached: {cache_read:,})")
print(f" Output: {usage.output_tokens:,}")
print(
f" Messages: {len(session.messages)} | Memory: {'ready' if session.session_memory else 'not yet'}"
)
if cache_read > 0:
cache_pct = (cache_read / total_input) * 100
print(f" ✓ Cache hit! {cache_pct:.0f}% of input from cache")
============================================================
⚡ INSTANT COMPACTION! Messages: 12 → 3
   Session memory was pre-built (no wait time!)
============================================================

User: What did we just talk about? Give me one sentence

Assistant: 
I drafted Chapter 2 where Casey arrives at Rosemont Manor, interviews Iris (who deflects questions about her past and shows moments of disorientation), and realizes through comparing photos that Iris Hale is definitely their missing grandmother Iris Whitmore.

Token Usage:
  Input: 5,490 (new: 5,490, cached: 0)
  Output: 60
  Messages: 5 | Memory: ready

Notice that once the context limit was hit, the session memory was swapped in instantly, so the user did not have to wait for a summary to be generated before getting a response.
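
The count drops to 3 rather than 1 because the swap keeps every message the memory does not yet cover. A minimal sketch of that step, assuming the memory covered turns 1-5 (10 messages) while the turn 6 update was still running; swap_in_memory and the placeholder messages are hypothetical.

```python
def swap_in_memory(messages, memory, last_summarized_index):
    """Hypothetical helper: replace summarized messages with a single summary message."""
    summary = {"role": "user", "content": f"Here is the session memory: {memory}"}
    # Messages from last_summarized_index onward are kept verbatim
    return [summary] + messages[last_summarized_index:]


# Six turns of alternating user/assistant placeholder messages
history = [
    {"role": "user" if i % 2 == 0 else "assistant", "content": f"message {i}"}
    for i in range(12)
]

# Assumption: the ready memory covers the first 10 messages (turns 1-5)
compacted = swap_in_memory(history, "summary of turns 1-5", last_summarized_index=10)
print(len(history), "->", len(compacted))  # 12 -> 3
```

Because turn 6 survives verbatim, a slightly stale memory costs some extra tokens but no information.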

Advanced: Understanding Prompt Caching

The background updates can be made ~10x cheaper by using prompt caching. The trick:

  1. Pass the full conversation to the background summarizer
  2. Add cache_control markers so subsequent requests hit the cache
  3. Only the new "summarize this" instruction is billed at full price
┌─────────────────────────────────────────────────────────────────────────────────┐
│ PROMPT CACHING FOR LONG CONVERSATIONS │
├─────────────────────────────────────────────────────────────────────────────────┤
│ │
│ WITHOUT CACHING: Pay full price for entire context every turn │
│ ════════════════════════════════════════════════════════════ │
│ │
│ Turn 1: [System][User1][Asst1] → 500 tokens @ $3/M │
│ Turn 2: [System][User1][Asst1][User2][Asst2] → 1500 tokens @ $3/M │
│ Turn 3: [System][User1][Asst1][User2][Asst2][User3]... → 3000 tokens @ $3/M │
│ Turn 4: [System][User1][Asst1][User2][Asst2][User3]... → 5000 tokens @ $3/M │
│ ───────────────────────────────────────────── │
│ Total: 10,000 tokens = $0.030 │
│ │
│ │
│ WITH CACHING: Pay full price once, then 90% discount on prefix │
│ ═══════════════════════════════════════════════════════════════ │
│ │
│ Turn 1: [System][User1][Asst1]◆ → 500 tokens @ $3/M │
│ ▲ (cache created) │
│ cache breakpoint │
│ │
│ Turn 2: [System][User1][Asst1][User2][Asst2]◆ │
│ ╰─────── cached ──────╯ │
│ 500 @ $0.30/M + 1000 new @ $3/M = $0.0032 │
│ │
│ Turn 3: [System][User1][Asst1][User2][Asst2][User3][Asst3]◆ │
│ ╰──────────── cached ─────────────╯ │
│ 1500 @ $0.30/M + 1500 new @ $3/M = $0.0050 │
│ │
│ Turn 4: [System][User1][Asst1][User2][Asst2][User3][Asst3][User4][Asst4]◆ │
│ ╰───────────────────── cached ─────────────────────╯ │
│ 3000 @ $0.30/M + 2000 new @ $3/M = $0.0069 │
│ ───────────────────────────────────────────── │
│ Total: $0.0166 (45% savings) │
│ │
├─────────────────────────────────────────────────────────────────────────────────┤
│ │
│ COMPACTION + CACHING: Double benefit │
│ ════════════════════════════════════ │
│ │
│ Main Chat Background Summarizer │
│ ───────── ───────────────────── │
│ │
│ [Conversation grows...] [Same conversation prefix]◆ + [Summarize!] │
│ │ │ │
│ │ Cache hit! Only pays for │
│ │ the summarization prompt │
│ │ │ │
│ ▼ ▼ │
│ Context limit reached ──────► Session memory ready instantly │
│ (built cheaply in background) │
│ │
│ ┌──────────────────────────────────────────────────────────────────────────┐ │
│ │ Key insight: The background summarizer reuses the same conversation │ │
│ │ prefix that was just sent to the main chat - automatic cache hit! │ │
│ └──────────────────────────────────────────────────────────────────────────┘ │
│ │
└─────────────────────────────────────────────────────────────────────────────────┘
◆ = cache_control breakpoint (cache everything before this point)
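
The diagram's totals can be reproduced with a short sketch. The prices and prompt sizes come from the diagram, and conversation_cost is a hypothetical helper. The diagram bills new tokens at the base rate; the 1.25x multiplier models the premium charged for 5-minute cache writes and is worth checking against current pricing. The sketch also assumes every prefix is long enough to be cached, whereas real models enforce a minimum cacheable length.

```python
BASE_PRICE = 3.00 / 1_000_000  # dollars per uncached input token
READ_PRICE = 0.30 / 1_000_000  # dollars per cached input token


def conversation_cost(prompt_sizes, write_multiplier=1.0):
    """Hypothetical helper: input cost when each turn reads the previous prompt from cache."""
    total, cached = 0.0, 0
    for size in prompt_sizes:
        new_tokens = size - cached
        total += cached * READ_PRICE + new_tokens * BASE_PRICE * write_multiplier
        cached = size  # assumption: the whole prompt is cached for the next turn
    return total


sizes = [500, 1_500, 3_000, 5_000]
uncached = sum(sizes) * BASE_PRICE
cached_simple = conversation_cost(sizes)
cached_with_writes = conversation_cost(sizes, write_multiplier=1.25)  # assumed premium

print(f"{uncached:.5f}")  # 0.03000
print(f"{cached_simple:.5f} ({1 - cached_simple / uncached:.1%} saved)")  # 0.01650 (45.0% saved)
print(f"{cached_with_writes:.5f} ({1 - cached_with_writes / uncached:.1%} saved)")  # 0.02025 (32.5% saved)
```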

Why this matters for compaction

ScenarioCost per background updateNotes
No cachingFull input cost5,000 tokens × 3/M=3/M = 0.015
With caching~10% of input cost500 new + 4,500 cached = $0.003
Savings~80%Compounds over many updates

The longer the conversation, the bigger the savings—exactly when you need compaction most!

How the Caching Works

The key is in _add_cache_control() and _create_session_memory_cached():

# 1. Mark the last conversation message with cache_control
{
"role": "user",
"content": [{
"type": "text",
"text": msg["content"],
"cache_control": {"type": "ephemeral"} # <-- This creates a cache breakpoint
}]
}
# 2. Also mark the system prompt
system=[{
"type": "text",
"text": "You are a session memory agent...",
"cache_control": {"type": "ephemeral"}
}]
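
Putting the pieces together, here is a minimal sketch of building a cache-friendly summarizer request. with_cache_breakpoint and build_summary_request are hypothetical helpers (like the cookbook's own add_cache_control, the first converts all messages to list format and marks the last user message), and they assume each message's content is a plain string.

```python
def with_cache_breakpoint(messages):
    """Hypothetical helper: copy messages and mark the last user message as a cache breakpoint."""
    last_user_idx = max(
        (i for i, m in enumerate(messages) if m["role"] == "user"), default=None
    )
    result = []
    for i, msg in enumerate(messages):
        block = {
            "type": "text",
            "text": msg["content"],  # assumption: content is a plain string
        }
        if i == last_user_idx:
            block["cache_control"] = {"type": "ephemeral"}
        # Build a new dict so the live conversation history is not mutated
        result.append({"role": msg["role"], "content": [block]})
    return result


def build_summary_request(system, messages, instruction):
    """Hypothetical helper: same system prompt and prefix as the chat, instruction last."""
    return {
        "system": system,
        "messages": with_cache_breakpoint(messages) + [{"role": "user", "content": instruction}],
    }


history = [
    {"role": "user", "content": "Draft chapter one."},
    {"role": "assistant", "content": "Chapter One..."},
]
request = build_summary_request("You are a helpful assistant", history, "Summarize this.")
print([m["role"] for m in request["messages"]])  # ['user', 'assistant', 'user']
```

The result can be passed as client.messages.create(model=MODEL, max_tokens=5000, **request). Placing the instruction after the breakpoint keeps it out of the cached prefix, so changing it does not invalidate the cache.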

Why this works:

  • The first background update creates a cache entry for [System + Messages]
  • Subsequent updates with the same message prefix get cache hits
  • Only the new summarization instruction is billed at full price
  • Cache entries have a 5-minute TTL, so rapid updates benefit most
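
To confirm that a request actually hit the cache, inspect the usage fields on the response. In this sketch, cache_report is a hypothetical helper and SimpleNamespace stands in for response.usage, filled with the turn 6 numbers from the demo (the cache-write field is assumed empty because the log does not show it).

```python
from types import SimpleNamespace


def cache_report(usage):
    """Hypothetical helper: summarize cache behavior from a usage object."""
    # These fields can be None, so fall back to 0
    read = getattr(usage, "cache_read_input_tokens", 0) or 0
    written = getattr(usage, "cache_creation_input_tokens", 0) or 0
    # input_tokens excludes cache reads and writes, so add all three
    total = usage.input_tokens + read + written
    return {
        "total_input": total,
        "hit": read > 0,
        "cached_share": read / total if total else 0.0,
    }


usage = SimpleNamespace(
    input_tokens=5_818,
    cache_read_input_tokens=4_096,
    cache_creation_input_tokens=None,  # assumption: not shown in the log
)
report = cache_report(usage)
print(report["total_input"], report["hit"], f"{report['cached_share']:.0%}")  # 9914 True 41%
```

If hit stays False across updates, the likely causes are a changed prefix, an expired entry, or a prompt below the model's minimum cacheable length.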

Cost math:

  • Without caching: 5,000 tokens × $3.00/1M = $0.015 per update
  • With caching: 500 new tokens × $3.00/1M + 4,500 cached tokens × $0.30/1M = $0.00285 per update
  • Savings: ~80% on background summarization costs
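
The same arithmetic shows how savings scale with conversation length. In this sketch, update_savings is a hypothetical helper, the prices are the ones above, and it assumes a fixed 500 uncached tokens per update with no cache-write premium. The 2,000 and 50,000 token sizes are illustrative.

```python
BASE_PER_M = 3.00  # dollars per 1M uncached input tokens
READ_PER_M = 0.30  # dollars per 1M cached input tokens


def update_savings(total_tokens, new_tokens=500):
    """Hypothetical helper: fraction of input cost saved on one background update."""
    without_cache = total_tokens * BASE_PER_M
    with_cache = new_tokens * BASE_PER_M + (total_tokens - new_tokens) * READ_PER_M
    return 1 - with_cache / without_cache


for total in (2_000, 5_000, 50_000):  # assumption: illustrative conversation sizes
    print(f"{total:,} tokens: {update_savings(total):.1%} saved")
# 2,000 tokens: 67.5% saved
# 5,000 tokens: 81.0% saved
# 50,000 tokens: 89.1% saved
```

Under these assumptions, savings approach but never reach 90%, the discount on cached tokens.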

Conclusion

In this cookbook, you learned how to manage long-running Claude conversations through session memory compaction.

What We Covered

✅ Effective compaction prompts - Structure your session memory to preserve user intent, completed work, errors, active work, and key references while discarding filler

✅ Instant compaction - Use background threading to proactively build session memory, eliminating user wait time when context limits are reached

✅ Prompt caching for cost savings - Reduce background update costs by ~80% by reusing the conversation prefix cache

✅ Traditional vs. instant patterns - Understand when to use each approach based on your application needs

Key Takeaways

  1. Weight recency heavily - The end of a conversation is the active working context
  2. Preserve user corrections verbatim - Prevents the model from reverting to old behaviors
  3. Build memory proactively - Don't wait for context limits; start background updates early
  4. Leverage prompt caching - Background summarization can share cache with the main conversation

Next Steps

  • For agentic workflows: See Automatic Context Compaction for SDK-based automatic compaction with tool use
  • For production: Consider persisting session memory to disk rather than keeping it in memory
  • For optimization: Experiment with update frequency thresholds to balance cost vs. freshness
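
For the production step, one possible approach is to write the memory file atomically so a reader never sees a half-written summary. This is a minimal sketch: save_memory and load_memory are hypothetical helpers, and the demo writes session_memory.md to a temporary directory.

```python
import os
import tempfile
from pathlib import Path


def save_memory(path: Path, memory: str) -> None:
    """Hypothetical helper: write to a temp file, then swap it into place."""
    # The temp file lives in the same directory so the rename stays on one filesystem
    fd, tmp_name = tempfile.mkstemp(dir=path.parent, suffix=".tmp")
    try:
        with os.fdopen(fd, "w", encoding="utf-8") as f:
            f.write(memory)
        os.replace(tmp_name, path)
    except BaseException:
        Path(tmp_name).unlink(missing_ok=True)  # clean up on failure
        raise


def load_memory(path: Path):
    """Hypothetical helper: return the saved memory, or None if there is none yet."""
    return path.read_text(encoding="utf-8") if path.exists() else None


with tempfile.TemporaryDirectory() as tmp_dir:
    memory_path = Path(tmp_dir) / "session_memory.md"
    before = load_memory(memory_path)
    save_memory(memory_path, "## Active Work\nChapter 2 completed.")
    after = load_memory(memory_path)

print(before)  # None
print(after.splitlines()[0])  # ## Active Work
```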