Claude Cookbook

Speculative prompt caching

Reduce time-to-first-token by warming the cache speculatively while users formulate their queries.

Anthropic
@Anthropic
Published on May 15, 2025

Speculative Prompt Caching

This cookbook demonstrates "Speculative Prompt Caching", a pattern that reduces time-to-first-token (TTFT) by writing a large, already-known context to the prompt cache while users are still formulating their queries.

Without Speculative Caching:

  1. User types their question (3 seconds)
  2. User submits question
  3. API processes the full context, writes it to the cache, and only then starts generating the response

With Speculative Caching:

  1. User starts typing (cache warming begins immediately)
  2. User continues typing (cache warming runs in the background and, given enough typing time, completes)
  3. User submits question
  4. API uses warm cache to generate response
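The two timelines above can be summarized with a rough model. The symbols are our own and the additive form is a simplifying assumption: T_warm is the time to process the context and write it to the cache, T_type is the time the user spends typing, and T_hit is the TTFT of a request that hits a warm cache. Both latencies are counted from the moment the user submits.

```latex
% Assumption: a cold request costs the cache write plus a warm-cache request.
\begin{aligned}
T_{\text{standard}}    &\approx T_{\text{warm}} + T_{\text{hit}} \\
T_{\text{speculative}} &\approx \max\left(0,\; T_{\text{warm}} - T_{\text{type}}\right) + T_{\text{hit}} \\
T_{\text{standard}} - T_{\text{speculative}} &\approx \min\left(T_{\text{type}},\; T_{\text{warm}}\right)
\end{aligned}
```

Under this model, the saving is capped by whichever is shorter: the head start the user gives you or the cache write itself.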

Setup

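First, let's install the required packages and define the configuration. The Anthropic client reads your API key from the ANTHROPIC_API_KEY environment variable: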

%pip install anthropic httpx --quiet

Note: you may need to restart the kernel to use updated packages.

import asyncio
import copy
import datetime
import time

import httpx
from anthropic import AsyncAnthropic

# Configuration constants
MODEL = "claude-sonnet-5-5"
SQLITE_SOURCES = {
    "btree.h": "https://sqlite.org/src/raw/18e5e7b2124c23426a283523e5f31a4bff029131b795bb82391f9d2f3136fc50?at=btree.h",
    "btree.c": "https://sqlite.org/src/raw/63ca6b647342e8cef643863cd0962a542f133e1069460725ba4461dcda92b03c?at=btree.c",
}
DEFAULT_CLIENT_ARGS = {
    "system": "You are an expert systems programmer helping analyze database internals.",
    "max_tokens": 4096,
}

Helper Functions

Let's set up the functions to download our large context and prepare messages:

async def get_sqlite_sources() -> dict[str, str]:
    """Download the SQLite B-tree sources concurrently, keyed by filename."""
    print("Downloading SQLite source files...")

    source_files = {}
    start_time = time.time()

    async with httpx.AsyncClient(timeout=30.0) as client:
        tasks = []

        async def download_file(filename: str, url: str) -> tuple[str, str]:
            response = await client.get(url, follow_redirects=True)
            response.raise_for_status()
            print(f"Successfully downloaded {filename}")
            return filename, response.text

        for filename, url in SQLITE_SOURCES.items():
            tasks.append(download_file(filename, url))

        results = await asyncio.gather(*tasks)
        source_files = dict(results)

    duration = time.time() - start_time
    print(f"Downloaded {len(source_files)} files in {duration:.2f} seconds")
    return source_files


async def create_initial_message():
    sources = await get_sqlite_sources()
    # Prepare the initial message with the source code as context.
    # A timestamp is included so that each run starts with a cold cache
    # instead of reusing an entry written by an earlier run.
    initial_message = {
        "role": "user",
        "content": [
            {
                "type": "text",
                "text": f"""
Current time: {datetime.datetime.now().strftime("%Y-%m-%d %H:%M:%S")}
Source to Analyze:
btree.h:
```c
{sources["btree.h"]}
```
btree.c:
```c
{sources["btree.c"]}
```""",
                # Cache breakpoint: the prompt up to and including this block is cached.
                "cache_control": {"type": "ephemeral"},
            }
        ],
    }
    return initial_message


async def sample_one_token(client: AsyncAnthropic, messages: list):
    """Send a single-token request to warm up the cache."""
    args = copy.deepcopy(DEFAULT_CLIENT_ARGS)
    args["max_tokens"] = 1
    await client.messages.create(
        messages=messages,
        model=MODEL,
        **args,
    )


def print_query_statistics(response, query_type: str) -> None:
    print(f"\n{query_type} query statistics:")
    print(f"\tInput tokens: {response.usage.input_tokens}")
    print(f"\tOutput tokens: {response.usage.output_tokens}")
    print(f"\tCache read input tokens: {getattr(response.usage, 'cache_read_input_tokens', '---')}")
    print(
        f"\tCache creation input tokens: {getattr(response.usage, 'cache_creation_input_tokens', '---')}"
    )
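The warm-up request only helps if the real request repeats the same prefix up to the cache_control block. Here is a minimal offline sketch of that check. The helper cached_prefix and the placeholder strings are hypothetical, and it assumes a plain-string system prompt, list-style message content, and no tools.

```python
import copy


def cached_prefix(system: str, messages: list[dict]) -> list[tuple]:
    """Hypothetical helper: everything up to the last cache_control block."""
    flat = [("system", system)]
    prefix_end = 0
    for message in messages:
        for block in message["content"]:  # Assumes content is a list of blocks
            flat.append((message["role"], block))
            if "cache_control" in block:
                prefix_end = len(flat)
    return flat[:prefix_end]


system_prompt = "You are an expert systems programmer."  # Placeholder
warm_message = {
    "role": "user",
    "content": [
        {
            "type": "text",
            "text": "Current time: 10:00:00\n<large context>",  # Placeholder
            "cache_control": {"type": "ephemeral"},
        }
    ],
}
warm_prefix = cached_prefix(system_prompt, [warm_message])

# Appending the question after the breakpoint leaves the prefix unchanged.
real_message = copy.deepcopy(warm_message)
real_message["content"].append({"type": "text", "text": "What is BtShared?"})
print(cached_prefix(system_prompt, [real_message]) == warm_prefix)  # True

# Rebuilding the context with a new timestamp changes the prefix.
rebuilt_message = copy.deepcopy(real_message)
rebuilt_message["content"][0]["text"] = "Current time: 10:00:03\n<large context>"
print(cached_prefix(system_prompt, [rebuilt_message]) == warm_prefix)  # False
```

This is why the speculative demo calls create_initial_message once and copies the result: a second call would likely stamp a different time and miss the cache.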

Example 1: Standard Prompt Caching (Without Speculative Caching)

First, let's see how standard prompt caching works. The user types their question, then we send the entire context + question to the API:

async def standard_prompt_caching_demo():
    client = AsyncAnthropic()

    # Prepare the large context
    initial_message = await create_initial_message()

    # Simulate user typing time (in real app, this would be actual user input)
    print("User is typing their question...")
    await asyncio.sleep(3)  # Simulate 3 seconds of typing
    user_question = "What is the purpose of the BtShared structure?"
    print(f"User submitted: {user_question}")

    # Now send the full request (context + question)
    full_message = copy.deepcopy(initial_message)
    full_message["content"].append(
        {"type": "text", "text": f"Answer the user's question: {user_question}"}
    )

    print("\nSending request to API...")
    start_time = time.time()

    # Measure time to first token
    first_token_time = None
    async with client.messages.stream(
        messages=[full_message],
        model=MODEL,
        **DEFAULT_CLIENT_ARGS,
    ) as stream:
        async for text in stream.text_stream:
            if first_token_time is None and text.strip():
                first_token_time = time.time() - start_time
                print(f"\n🕐 Time to first token: {first_token_time:.2f} seconds")
                break

        # Get the full response
        response = await stream.get_final_message()

    total_time = time.time() - start_time
    print(f"Total response time: {total_time:.2f} seconds")
    print_query_statistics(response, "Standard Caching")

    return first_token_time, total_time


# Run the standard demo
standard_ttft, standard_total = await standard_prompt_caching_demo()

Downloading SQLite source files...
Successfully downloaded btree.h
Successfully downloaded btree.c
Downloaded 2 files in 0.30 seconds
User is typing their question...
User submitted: What is the purpose of the BtShared structure?

Sending request to API...

🕐 Time to first token: 20.87 seconds
Total response time: 28.32 seconds

Standard Caching query statistics:
	Input tokens: 22
	Output tokens: 362
	Cache read input tokens: 0
	Cache creation input tokens: 151629
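Input tokens reads 22 because that field counts only the tokens that were neither read from nor written to the cache; the full prompt size is the sum of the three input counters. A small sketch of that bookkeeping, where summarize_usage is a hypothetical helper and SimpleNamespace stands in for response.usage:

```python
from types import SimpleNamespace


def summarize_usage(usage) -> dict:
    """Hypothetical helper: total prompt size and the share served from cache."""
    # Treat missing or None cache counters as zero.
    read = getattr(usage, "cache_read_input_tokens", None) or 0
    created = getattr(usage, "cache_creation_input_tokens", None) or 0
    total = usage.input_tokens + read + created
    return {"total_input": total, "hit_ratio": read / total if total else 0.0}


# Stand-in for response.usage, filled with the counters from the run above.
cold_usage = SimpleNamespace(
    input_tokens=22,
    cache_read_input_tokens=0,
    cache_creation_input_tokens=151629,
)
print(summarize_usage(cold_usage))  # {'total_input': 151651, 'hit_ratio': 0.0}
```

A hit ratio of zero alongside a large creation count marks a cold request: nearly the whole prompt was processed and written to the cache.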

Example 2: Speculative Prompt Caching

Now let's see how speculative prompt caching improves TTFT by warming the cache while the user is typing:

async def speculative_prompt_caching_demo():
    client = AsyncAnthropic()

    # The user has a large amount of context they want to interact with;
    # in this case it's the SQLite B-tree implementation (~150k tokens).
    initial_message = await create_initial_message()

    # Start speculative caching while user is typing
    print("User is typing their question...")
    print("🔥 Starting cache warming in background...")

    # While the user is typing their question, we warm the cache by sampling a
    # single token from the context they are about to ask about, with explicit
    # prompt caching turned on.
    cache_task = asyncio.create_task(sample_one_token(client, [initial_message]))

    # Simulate user typing time
    await asyncio.sleep(3)  # Simulate 3 seconds of typing
    user_question = "What is the purpose of the BtShared structure?"
    print(f"User submitted: {user_question}")

    # Ensure cache warming is complete
    await cache_task
    print("✅ Cache warming completed!")

    # Prepare the message for the cached query. Reusing the exact initial
    # message that was cached is what produces the cache hit.
    cached_message = copy.deepcopy(initial_message)
    cached_message["content"].append(
        {"type": "text", "text": f"Answer the user's question: {user_question}"}
    )

    print("\nSending request to API (with warm cache)...")
    # The clock starts here, so any time spent in `await cache_task` after the
    # user submitted is not included in the timings.
    start_time = time.time()

    # Measure time to first token
    first_token_time = None
    async with client.messages.stream(
        messages=[cached_message],
        model=MODEL,
        **DEFAULT_CLIENT_ARGS,
    ) as stream:
        async for text in stream.text_stream:
            if first_token_time is None and text.strip():
                first_token_time = time.time() - start_time
                print(f"\n🚀 Time to first token: {first_token_time:.2f} seconds")
                break

        # Get the full response
        response = await stream.get_final_message()

    total_time = time.time() - start_time
    print(f"Total response time: {total_time:.2f} seconds")
    print_query_statistics(response, "Speculative Caching")

    return first_token_time, total_time


# Run the speculative caching demo
speculative_ttft, speculative_total = await speculative_prompt_caching_demo()

Downloading SQLite source files...
Successfully downloaded btree.h
Successfully downloaded btree.c
Downloaded 2 files in 0.36 seconds
User is typing their question...
🔥 Starting cache warming in background...
User submitted: What is the purpose of the BtShared structure?
✅ Cache warming completed!

Sending request to API (with warm cache)...

🚀 Time to first token: 1.94 seconds
Total response time: 8.40 seconds

Speculative Caching query statistics:
	Input tokens: 22
	Output tokens: 330
	Cache read input tokens: 151629
	Cache creation input tokens: 0
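The 1.94 seconds is measured from when the request is sent, after the wait on cache_task. A user feels the delay from the moment they submit. This sketch records both clocks, with asyncio.sleep standing in for the API calls; timed_from_submit and its three durations are hypothetical.

```python
import asyncio
import time


async def timed_from_submit(
    warm_s: float, typing_s: float, hit_s: float
) -> tuple[float, float]:
    """Hypothetical helper: return (TTFT from request sent, TTFT from submit)."""
    # Stand-in for the single-token warm-up request.
    cache_task = asyncio.create_task(asyncio.sleep(warm_s))

    await asyncio.sleep(typing_s)  # The user is typing
    submitted_at = time.perf_counter()

    await cache_task  # Returns immediately only if warming already finished
    sent_at = time.perf_counter()

    await asyncio.sleep(hit_s)  # Stand-in for the TTFT of a warm-cache request
    first_token_at = time.perf_counter()

    return first_token_at - sent_at, first_token_at - submitted_at
```

In a notebook cell, try await timed_from_submit(0.3, 0.05, 0.02) and then await timed_from_submit(0.05, 0.3, 0.02). The two returned values should differ in the first case, where warming outlasts typing, and nearly match in the second.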

Performance Comparison

Let's compare the results to see the benefit of speculative caching:

print("=" * 60)
print("PERFORMANCE COMPARISON")
print("=" * 60)

print("\nStandard Prompt Caching:")
print(f"  Time to First Token: {standard_ttft:.2f} seconds")
print(f"  Total Response Time: {standard_total:.2f} seconds")

print("\nSpeculative Prompt Caching:")
print(f"  Time to First Token: {speculative_ttft:.2f} seconds")
print(f"  Total Response Time: {speculative_total:.2f} seconds")

ttft_improvement = (standard_ttft - speculative_ttft) / standard_ttft * 100
total_improvement = (standard_total - speculative_total) / standard_total * 100

print("\n🎯 IMPROVEMENTS:")
print(
    f"  TTFT Improvement: {ttft_improvement:.1f}% ({standard_ttft - speculative_ttft:.2f}s faster)"
)
print(
    f"  Total Time Improvement: {total_improvement:.1f}% ({standard_total - speculative_total:.2f}s faster)"
)

============================================================
PERFORMANCE COMPARISON
============================================================

Standard Prompt Caching:
  Time to First Token: 20.87 seconds
  Total Response Time: 28.32 seconds

Speculative Prompt Caching:
  Time to First Token: 1.94 seconds
  Total Response Time: 8.40 seconds

🎯 IMPROVEMENTS:
  TTFT Improvement: 90.7% (18.93s faster)
  Total Time Improvement: 70.4% (19.92s faster)
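The 90.7% figure is the best case, reached when warming finishes before the user submits. As a back-of-the-envelope sketch, assume the warm-up takes about as long as the gap between the two measured TTFT values (18.93 seconds); that duration was not measured directly. The helper perceived_ttft and the 10 and 20 second head starts are hypothetical.

```python
def perceived_ttft(cold_ttft: float, warm_ttft: float, head_start: float) -> float:
    """Hypothetical estimate of TTFT counted from the moment of submission."""
    warm_up = cold_ttft - warm_ttft  # Assumption: not a measured duration
    leftover_wait = max(0.0, warm_up - head_start)
    return leftover_wait + warm_ttft


COLD_TTFT, WARM_TTFT = 20.87, 1.94  # Measured values from the comparison above

for head_start in (3, 10, 20):
    estimate = perceived_ttft(COLD_TTFT, WARM_TTFT, head_start)
    reduction = (COLD_TTFT - estimate) / COLD_TTFT * 100
    print(f"{head_start:>2}s head start: {estimate:.2f}s ({reduction:.1f}% lower)")

#  3s head start: 17.87s (14.4% lower)
# 10s head start: 10.87s (47.9% lower)
# 20s head start: 1.94s (90.7% lower)
```

These are estimates rather than measurements, but they suggest why an earlier start matters for a context this large.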

Key Takeaways

  1. Speculative caching dramatically reduces TTFT by warming the cache while users are typing
  2. The pattern is most effective with large contexts (>1000 tokens) that are reused across queries
  3. Implementation is simple - just send a 1-token request while the user is typing
  4. Cache warming happens in parallel with user input, effectively "hiding" the cache creation time
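The context-size takeaway can be turned into a cheap guard that runs before the warm-up request. This is a sketch that uses the takeaway's figure of more than 1,000 tokens and a rough ratio of 2.5 characters per token on the current tokenizer. The names are hypothetical.

```python
MIN_CONTEXT_TOKENS = 1000  # The pattern is most effective above this size
CHARS_PER_TOKEN = 2.5  # Coarse heuristic, not a tokenizer


def worth_warming(context: str) -> bool:
    """Hypothetical guard: skip warm-up when the context looks too small to benefit."""
    estimated_tokens = len(context) // CHARS_PER_TOKEN
    return estimated_tokens > MIN_CONTEXT_TOKENS


print(worth_warming("x" * 400))  # False (about 160 tokens)
print(worth_warming("x" * 600_000))  # True (about 240,000 tokens)
```

A character count is adequate when the context is far from the threshold; near it, a real token count is safer.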

Best Practices

  • Start cache warming as early as possible (e.g., when a user focuses an input field)
  • Use exactly the same context for warming and actual requests to ensure cache hits
  • Monitor cache_read_input_tokens to verify cache hits
  • Add timestamps to prevent unwanted cache sharing across sessions
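One way to wire up the warm-on-focus practice is sketched here. CacheWarmer, its method names, and fake_warm are hypothetical, and the 300 second value assumes the default five-minute cache lifetime. Repeated focus events reuse the same warm-up, and a failed warm-up does not block the real request.

```python
import asyncio
import time
from collections.abc import Callable, Coroutine
from typing import Any


class CacheWarmer:
    """Hypothetical wrapper that runs at most one warm-up per cache lifetime."""

    def __init__(
        self,
        warm: Callable[[], Coroutine[Any, Any, None]],
        ttl_s: float = 300.0,  # Assumption: default five-minute cache lifetime
    ) -> None:
        self._warm = warm
        self._ttl_s = ttl_s
        self._task = None
        self._started_at = 0.0

    def on_focus(self) -> None:
        """Start warming unless a warm-up is running or still recent."""
        expired = time.monotonic() - self._started_at >= self._ttl_s
        if self._task is None or (self._task.done() and expired):
            self._started_at = time.monotonic()
            self._task = asyncio.create_task(self._warm())

    async def before_submit(self) -> bool:
        """Wait for the warm-up and report whether it finished without error."""
        if self._task is None:
            return False
        try:
            await self._task
        except Exception:
            self._task = None  # Let the next focus event retry
            return False
        return True


async def warmer_demo() -> tuple[int, bool]:
    calls = 0

    async def fake_warm() -> None:  # Stand-in for the single-token request
        nonlocal calls
        calls += 1
        await asyncio.sleep(0.01)

    warmer = CacheWarmer(fake_warm)
    warmer.on_focus()
    warmer.on_focus()  # Ignored: the first warm-up is still running
    finished = await warmer.before_submit()
    return calls, finished
```

Running await warmer_demo() in a notebook cell returns (1, True). With the helpers from this cookbook, the warm callable could be lambda: sample_one_token(client, [initial_message]).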