Claude Cookbook

Giving Claude a zoom tool for reading fine image detail

Give Claude a zoom tool that crops a region and magnifies it for detailed analysis of charts, documents, and diagrams.

Nadine Yasser
@nadine-anthropic
Brad Abrams
@bradabrams
Published on November 22, 2025

Introduction

When a detail in an image is too small to make out, you lean in and look closer. Claude can't do that on its own: it sees an image once, at a fixed effective resolution, and when a chart label or a pair of closely spaced lines is too small at that resolution, no amount of prompting recovers it.

The zoom tool gives Claude the lean-in move.

When Claude asks for a closer look at a region, the tool crops that region out of the full-resolution original image and returns it magnified, so the small thing becomes legible. This notebook builds that tool, and on a public chart-reading benchmark it more than doubles accuracy (results below). Why magnification works, in terms of how Claude actually sees images, comes a little later.

By the end of this cookbook, you'll be able to:

  • Pre-resize images with the public docs' resized_size() reference implementation, so the pixel coordinates Claude emits map 1:1 onto the image you hold
  • Define a self-contained zoom tool you can lift into any project: it takes absolute pixel coordinates and returns a crop magnified to fill the image budget
  • Run the agentic loop around it, including the stop-reason handling that keeps long, thinking-heavy turns from silently truncating

Charts are this notebook's running example, but the same pattern applies anywhere detail is small relative to the image: dense documents, UI screenshots, schematics, scanned forms, photos of labels.

Figure: The zoom-tool loop. One user message carries the question and the chart image to Claude; Claude sees the image in 28-by-28-pixel patches, and when a detail is too small it calls zoom(x1, y1, x2, y2) in pixel coordinates; your handle_zoom() implementation crops that region from the full-resolution original and returns it magnified; the exchange repeats until Claude answers (here, that the Widget-E line is higher).

The Results, Up Front

An example problem

Figure: A dense six-series line chart of monthly production by product line, with a tiny peak annotation and several close crossings.

At month 48, which product line has the higher value: Widget-A or Widget-E? At that month the two lines sit about 26 units apart (roughly 8 pixels in this rendering), right next to a genuine crossing. (The notebook generates this demonstration problem itself, in the style of the dense real-world charts the benchmark below uses; the benchmark's own questions are a held-out evaluation set and are not reproduced here.)

With and without the tool

Asked without the tool, the model typically answers Widget-A with confidence, usually narrating the nearby crossing as if it had already happened; it was wrong in 36 of 40 recorded attempts (90%). Given the zoom tool, it zooms in on the crossing repeatedly, each crop tighter than the last, reads the ordering from the magnified view, and correctly answers Widget-E: 40 of 40 recorded attempts (100%), with exactly the code this notebook builds. (Those are repeated runs of this one demonstration problem; the benchmark numbers below are a separate, single-pass measurement.) You will run this exchange yourself later in the notebook.

The numbers

We measured the same pattern on Chartography, a public benchmark from Surge AI of 100 chart-reading questions over dense, real-world charts. Every question was asked twice per model (with and without the tool), and the free-form answers were graded by a model judge per the dataset card. Each bar below is one model's accuracy over all 100 questions in one condition, and the arrows mark what adding the tool changes; mean per-question costs are in the figure note. The tool buys its accuracy with extra tokens: each zoom call re-sends the conversation plus a magnified crop.

Figure: Grouped bar chart of accuracy on Chartography. For each model, a translucent bar shows the no-tool condition and a solid bar the zoom-tool condition, with an arrow marking the improvement. claude-fable-5 rises from 29% to 73% (+44 points); claude-sonnet-5 from 13% to 44% (+31 points). The figure note lists mean cost per question: claude-fable-5 $0.08 without the tool and $0.95 with it; claude-sonnet-5 $0.02 and $0.64.

These numbers come from running the benchmark against the public Claude API with the models named on the chart. Accuracy is over all 100 questions per model per condition (2026-07-18); cost is the mean of a 30-question usage sample (2026-07-19) at public API prices (Sonnet 5 at its introductory price), excluding the judge. The zoom-tool runs used prompt caching, while the no-tool runs were single uncached calls, since caching does not apply to one-shot requests. The loop's wrap-up call misses the cache, so an optimized client runs slightly cheaper.
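
To put accuracy and cost on one scale, here is a back-of-the-envelope calculation over the figure's numbers. It assumes the costs are in US dollars and that the 30-question cost sample is representative of all 100 questions; the derived ratios are illustrative arithmetic, not additional benchmark results, and the helper name is ours.

```python
# (accuracy, mean cost per question) from the figure; cost assumed to be USD.
RESULTS = {
    "claude-fable-5": {"no_tool": (0.29, 0.08), "zoom": (0.73, 0.95)},
    "claude-sonnet-5": {"no_tool": (0.13, 0.02), "zoom": (0.44, 0.64)},
}


def summarize(no_tool, zoom):
    """Hypothetical helper: accuracy multiple and cost per extra correct answer."""
    (acc_before, cost_before), (acc_after, cost_after) = no_tool, zoom
    multiple = acc_after / acc_before
    # Extra spend per question divided by extra correct answers per question.
    cost_per_extra_correct = (cost_after - cost_before) / (acc_after - acc_before)
    return multiple, cost_per_extra_correct


for model, conditions in RESULTS.items():
    multiple, marginal = summarize(**conditions)
    print(f"{model}: {multiple:.2f}x accuracy, ${marginal:.2f} per extra correct answer")
# claude-fable-5: 2.52x accuracy, $1.98 per extra correct answer
# claude-sonnet-5: 3.38x accuracy, $2.00 per extra correct answer
```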

Note: Chartography is a held-out evaluation set, so don't use it for training (the dataset card ships a canary string to help keep it out of training data). Prompts, golden answers, and metadata are © Surge AI, CC BY 4.0. Chart images sourced from the web remain the property of their original rights holders; this cookbook redistributes nothing from the dataset.

Prerequisites

Required Knowledge:

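Required Tools:

  • A Jupyter or IPython environment (the cells use %pip and IPython.display)
  • The anthropic, pillow, and matplotlib packages (installed in Setup)
  • An Anthropic API key, which Anthropic() reads from the ANTHROPIC_API_KEY environment variable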

Setup

%pip install -q anthropic pillow matplotlib
import base64
from collections.abc import Iterable, Mapping
from io import BytesIO
from typing import Any, cast

from anthropic import Anthropic
from IPython.display import Image, display
from PIL import Image as PILImage

client = Anthropic()
MODEL = "claude-fable-5"

Create a Demo Chart

We'll draw the kind of chart the zoom tool exists for: six series, a dense grid, and the answer to our question printed in deliberately tiny type. Generating it ourselves means we know the ground truth exactly — and that the annotation is genuinely too small to read in the full view.

import matplotlib.pyplot as plt
import numpy as np

rng = np.random.default_rng(12)
months = np.arange(60)
fig, ax = plt.subplots(figsize=(16, 9), dpi=100)

series = {}
for name, base, amp in [
    ("Widget-A", 5200, 420),
    ("Widget-B", 4800, 380),
    ("Widget-C", 5600, 450),
    ("Widget-D", 4400, 300),
    ("Widget-E", 5014, 340),
    ("Widget-F", 4600, 410),
]:
    y = base + amp * np.sin(months / 7 + base % 7) + rng.normal(0, 90, months.size).cumsum() / 4
    series[name] = y
    ax.plot(months, y, lw=1.0, label=name)

# The detail our question hinges on: a tiny annotation at Widget-C's peak
peak_x = int(np.argmax(series["Widget-C"]))
peak_y = float(series["Widget-C"][peak_x])
ax.scatter([peak_x], [peak_y], s=12, color="crimson", zorder=3)
ax.annotate(
    f"peak: {peak_y:,.0f} units",
    (peak_x, peak_y),
    textcoords="offset points",
    xytext=(5, 4),
    fontsize=5,
)
ax.set_title("Monthly production by product line")
ax.set_xlabel("Month")
ax.set_ylabel("Units")
ax.grid(True, lw=0.3, alpha=0.6)
ax.legend(fontsize=7, ncols=3)

# Hand the figure to the rest of the notebook as a PIL image
buffer = BytesIO()
fig.savefig(buffer, format="PNG", bbox_inches="tight")
plt.close(fig)
buffer.seek(0)
chart_image = PILImage.open(buffer)

question = "What exact value is annotated at the peak of the Widget-C line?"
answer = f"peak: {peak_y:,.0f} units"
print(f"Chart size: {chart_image.size}")
print(f"Question: {question}")

_buf = BytesIO()
chart_image.save(_buf, format="PNG")
display(Image(data=_buf.getvalue(), width=560))

Output:
Chart size: (1325, 777)
Question: What exact value is annotated at the peak of the Widget-C line?

How Claude Sees Images — and Why Pixel Coordinates

Two facts about how Claude processes images shape the design of the tool:

  1. Images are measured in visual tokens. An image costs one visual token per 28×28-pixel patch, and each model has an image budget: on the standard resolution tier, no side may exceed 1568 pixels and an image may cost at most 1568 visual tokens; high-resolution-tier models (such as claude-fable-5 and claude-sonnet-5) allow 2576 pixels and 4784 visual tokens. Images over the limits are automatically scaled down before Claude sees them — and small details scale down with them.

  2. Claude works best with absolute pixel coordinates. The vision coordinates guide recommends asking for pixel coordinates explicitly, and recommends against normalized (0–1) coordinates. One catch: the coordinates Claude uses are pixel positions in the image Claude saw — after any automatic downscaling. The fix is to resize the image yourself before uploading, so the image you hold is exactly the image Claude sees, and every coordinate maps 1:1.
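
A quick sketch of the token arithmetic, using the patch size and tier limits stated above. The helper names and the two screen sizes are ours, chosen for illustration; 1325×777 is the demo chart. An image that fits its tier is not downscaled, so its coordinates already map 1:1.

```python
import math

PATCH = 28
# tier -> (max edge in pixels, max visual tokens), as stated in the text
TIERS = {"standard": (1568, 1568), "high-resolution": (2576, 4784)}


def visual_tokens(width: int, height: int) -> int:
    """One token per 28x28 patch; partial patches count as whole ones."""
    return math.ceil(width / PATCH) * math.ceil(height / PATCH)


def fits_tier(width: int, height: int, tier: str) -> bool:
    """Hypothetical helper: True if both the edge and token limits hold."""
    max_edge, max_tokens = TIERS[tier]
    padded_edge = math.ceil(max(width, height) / PATCH) * PATCH
    return padded_edge <= max_edge and visual_tokens(width, height) <= max_tokens


for size in [(1325, 777), (1920, 1080), (3840, 2160)]:
    tiers = [tier for tier in TIERS if fits_tier(*size, tier)]
    print(size, visual_tokens(*size), tiers)
# (1325, 777) 1344 ['standard', 'high-resolution']
# (1920, 1080) 2691 ['high-resolution']
# (3840, 2160) 10764 []
```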

The coordinates guide provides a reference implementation, resized_size(), that computes the exact size Claude resizes an image to. We copy it below and use it twice:

  • Before uploading: resize the image we show Claude, so that the zoom coordinates it sends us map 1:1 onto the image we have.
  • When zooming: scale the cropped region up to the largest size within the budget, so every element in it gets as many patches as possible.
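
Both uses can be tried without any image files. This sketch is a condensed restatement of the same search, assuming high-resolution-tier limits; the 5152×2898 source is a hypothetical oversized scan, and 190×45 is a small crop. Because a size that already fits comes back unchanged, zooming first inflates the crop far past the limits so the search lands on the largest size that fits.

```python
import math


def resized_size(width, height, max_edge=2576, max_tokens=4784):
    """Condensed version of the size search (high-resolution tier assumed)."""

    def fits(w, h):
        cols, rows = math.ceil(w / 28), math.ceil(h / 28)
        return max(cols, rows) * 28 <= max_edge and cols * rows <= max_tokens

    if fits(width, height):
        return (width, height)
    if height > width:  # handle portrait images by swapping axes
        h, w = resized_size(height, width, max_edge, max_tokens)
        return (w, h)
    ratio = width / height
    lo, hi = 1, width  # lo fits, hi does not
    while lo + 1 < hi:
        mid = (lo + hi) // 2
        if fits(mid, max(round(mid / ratio), 1)):
            lo = mid
        else:
            hi = mid
    return (lo, max(round(lo / ratio), 1))


# Use 1, before uploading: a hypothetical oversized scan shrinks to fit.
print(resized_size(5152, 2898))  # (2576, 1449)
# Use 2, when zooming: a small crop already fits, so it is returned as is ...
print(resized_size(190, 45))  # (190, 45)
# ... unless we overshoot first and let the search come back down.
print(resized_size(190 * 10_000, 45 * 10_000))  # (2576, 610)
```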

Define the Zoom Tool

The flow for each zoom call:

  1. Claude requests a region as pixel coordinates (x1, y1)–(x2, y2), with the origin (0, 0) at the top-left corner (x increases to the right, y increases downward).
  2. We map those coordinates onto the full-resolution original (which may be larger than the copy Claude saw) and crop the region from it.
  3. We scale the crop up to the largest size the image budget allows and return it.

Cropping from the original rather than from the downscaled copy means the zoom works with every pixel the source image has.
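
A minimal sketch of the coordinate mapping in step 2, assuming a hypothetical 5152×2898 original that Claude saw at 2576×1449 (a 2× downscale). The function names are ours. It shows how many more source pixels the crop keeps when it comes from the original.

```python
def to_original_box(box, view_size, original_size):
    """Hypothetical helper: map a box from view pixels to original pixels."""
    view_w, view_h = view_size
    x1, y1, x2, y2 = box
    # Clamp to the view first, so out-of-range requests stay inside the image.
    x1, x2 = (max(0, min(x, view_w)) for x in (x1, x2))
    y1, y2 = (max(0, min(y, view_h)) for y in (y1, y2))
    # The aspect ratio was preserved, so the width ratio serves both axes.
    scale = original_size[0] / view_w
    return tuple(round(v * scale) for v in (x1, y1, x2, y2))


def area(box):
    x1, y1, x2, y2 = box
    return (x2 - x1) * (y2 - y1)


requested = (100, 200, 300, 300)  # assumed zoom request, in view pixels
mapped = to_original_box(requested, (2576, 1449), (5152, 2898))
print(mapped)  # (200, 400, 600, 600)
print(area(requested), area(mapped))  # 20000 80000
```

With a 2× downscale, cropping the copy would discard three of every four source pixels before magnification even starts.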

One practical detail: zoomed crops are returned as JPEG rather than PNG. Tool results accumulate in the conversation, and a few full-budget PNG crops of a detailed chart can exceed the API's 32 MB request size limit. (For conversations that accumulate many large images, the Files API keeps request payloads small regardless of history length.)
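
To see why the format matters, here is a rough budget sketch. Base64 turns every 3 bytes into 4 characters, and every crop stays in the history. The file sizes (8 MB PNG, 1 MB JPEG), the 0.5 MB reserve, and reading the limit as 32,000,000 bytes are all assumptions for illustration; measure your own crops.

```python
import math

REQUEST_LIMIT = 32_000_000  # assumption: 32 MB read as decimal bytes


def base64_length(raw_bytes: int) -> int:
    """Padded base64 emits 4 characters for every started group of 3 bytes."""
    return 4 * math.ceil(raw_bytes / 3)


def crops_that_fit(crop_bytes: int, reserved: int = 500_000) -> int:
    """Hypothetical helper; `reserved` covers the first image, text, and JSON."""
    return (REQUEST_LIMIT - reserved) // base64_length(crop_bytes)


print(crops_that_fit(8_000_000))  # assumed PNG size  -> 2
print(crops_that_fit(1_000_000))  # assumed JPEG size -> 23
```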

The next cell is self-contained — schema and implementation, no other cells needed — so you can copy it directly into your own project.

# The zoom tool: schema + implementation. This cell is self-contained (it needs
# only Pillow, plus the anthropic SDK for its type annotations), so you can copy it
# straight into your own project.
import base64
import math
from io import BytesIO

from anthropic.types import ImageBlockParam, TextBlockParam, ToolParam
from PIL import Image as PILImage

# Image limits for the model you're using; see "Resolution and token cost":
# https://platform.claude.com/docs/en/build-with-claude/vision#evaluate-image-size
MAX_EDGE = 2576  # high-resolution tier; use 1568 for standard-tier models
MAX_TOKENS = 4784  # high-resolution tier; use 1568 for standard-tier models


def count_image_tokens(width: int, height: int) -> int:
    """Visual tokens consumed by an image: one token per 28x28 pixel patch."""
    return math.ceil(width / 28) * math.ceil(height / 28)


# Reference implementation from the vision coordinates guide ("Resize your image
# before uploading"):
# https://platform.claude.com/docs/en/build-with-claude/vision-coordinates#resize-your-image-before-uploading
def resized_size(
    width: int,
    height: int,
    max_edge: int = MAX_EDGE,
    max_tokens: int = MAX_TOKENS,
) -> tuple[int, int]:
    """The size Claude resizes an image to before padding.

    Images that already fit within the limits are returned unchanged.
    """

    def fits(w: int, h: int) -> bool:
        return (
            math.ceil(w / 28) * 28 <= max_edge
            and math.ceil(h / 28) * 28 <= max_edge
            and count_image_tokens(w, h) <= max_tokens
        )

    if fits(width, height):
        return (width, height)
    if height > width:
        resized_h, resized_w = resized_size(height, width, max_edge, max_tokens)
        return (resized_w, resized_h)

    # Binary search along the long edge for the largest aspect-preserving
    # size that fits.
    aspect_ratio = width / height
    lo, hi = 1, width  # lo always fits; hi never fits
    while lo + 1 < hi:
        mid = (lo + hi) // 2
        if fits(mid, max(round(mid / aspect_ratio), 1)):
            lo = mid
        else:
            hi = mid
    return (lo, max(round(lo / aspect_ratio), 1))


def prepare_image(image: PILImage.Image) -> PILImage.Image:
    """Resize an image to exactly the size Claude will see.

    The pixel coordinates Claude uses refer to the image it saw, after any
    automatic server-side downscaling. Doing the same resize client-side first
    means Claude's coordinates map 1:1 onto the image we hold.
    """
    target = resized_size(image.width, image.height)
    if (image.width, image.height) == target:
        return image
    return image.resize(target, PILImage.Resampling.LANCZOS)


def zoom_size(width: int, height: int) -> tuple[int, int]:
    """The largest aspect-preserving size within the image limits.

    This is the upscale target for a zoomed crop: the larger the crop is drawn,
    the more 28x28 patches each element inside it covers. resized_size() finds
    the largest size that fits whenever its input is over the limits, so we
    scale the crop's size far past the limits and let the search come back down.
    """
    return resized_size(width * 10_000, height * 10_000)


def pil_to_base64(image: PILImage.Image, format: str = "PNG") -> str:
    """Convert PIL Image to base64 string.

    Transparency is composited onto white: a bare .convert("RGB") would
    flatten transparent backgrounds (common in web charts) to black.
    """
    if image.mode != "RGB":
        rgba = image.convert("RGBA")
        background = PILImage.new("RGB", rgba.size, "white")
        background.paste(rgba, mask=rgba.getchannel("A"))
        image = background
    buffer = BytesIO()
    # subsampling=0 keeps full chroma resolution: 4:2:0 subsampling halves color
    # detail, which can smear 1-2px colored chart lines in a magnified crop.
    image.save(
        buffer, format=format, **({"quality": 92, "subsampling": 0} if format == "JPEG" else {})
    )
    return base64.standard_b64encode(buffer.getvalue()).decode("utf-8")


# Tool definition for the Anthropic API
ZOOM_TOOL: ToolParam = {
    "name": "zoom",
    "description": (
        "Zoom into a rectangular region of an image. Returns the region cropped "
        "from the full-resolution original and magnified, so that small details "
        "become legible."
    ),
    "input_schema": {
        "type": "object",
        "properties": {
            "x1": {
                "type": "integer",
                "description": "Left edge of the region, in pixels (the origin is the image's top-left corner)",
            },
            "y1": {
                "type": "integer",
                "description": "Top edge of the region, in pixels",
            },
            "x2": {
                "type": "integer",
                "description": "Right edge of the region, in pixels (must be greater than x1)",
            },
            "y2": {
                "type": "integer",
                "description": "Bottom edge of the region, in pixels (must be greater than y1)",
            },
            "image_index": {
                "type": "integer",
                "description": "Which image to zoom into, counting images in the conversation from 0. Omit when there is only one image.",
            },
        },
        "required": ["x1", "y1", "x2", "y2"],
    },
}


def handle_zoom(
    original: PILImage.Image, view_size: tuple[int, int], x1: int, y1: int, x2: int, y2: int
) -> list[TextBlockParam | ImageBlockParam]:
    """Execute a zoom call and return the tool result content for Claude.

    original is the full-resolution image; view_size is the size of the copy
    Claude saw (the output of prepare_image()), which is the coordinate space
    of x1/y1/x2/y2.
    """
    view_w, view_h = view_size
    x1, x2 = max(0, min(x1, view_w)), max(0, min(x2, view_w))
    y1, y2 = max(0, min(y1, view_h)), max(0, min(y2, view_h))
    if x1 >= x2 or y1 >= y2:
        return [
            {
                "type": "text",
                "text": "Error: invalid region (need x1 < x2 and y1 < y2, within the image)",
            }
        ]

    # Map view coordinates onto the original. The resize preserved the aspect
    # ratio, so one scale factor covers both axes.
    scale = original.width / view_w
    box = (round(x1 * scale), round(y1 * scale), round(x2 * scale), round(y2 * scale))
    cropped = original.crop(box)
    zoomed = cropped.resize(zoom_size(cropped.width, cropped.height), PILImage.Resampling.LANCZOS)

    # Zoomed crops go back as JPEG: every tool result stays in the conversation,
    # and a few full-budget PNGs of detailed charts can exceed the API's 32 MB
    # request size limit. JPEG keeps each zoom to a fraction of that.
    return [
        {
            "type": "text",
            "text": (
                f"Zoomed into ({x1},{y1})-({x2},{y2}) of the image you see at "
                f"{view_w}x{view_h}px: a {cropped.width}x{cropped.height}px region "
                f"of the original, returned magnified to {zoomed.width}x{zoomed.height}px."
            ),
        },
        {
            "type": "image",
            "source": {
                "type": "base64",
                "media_type": "image/jpeg",
                "data": pil_to_base64(zoomed, "JPEG"),
            },
        },
    ]

Let's test the zoom tool manually before handing it to Claude — zooming into the upper region of the chart where the peak annotation sits:

def show_tool_result(blocks: Iterable[Mapping[str, Any]], show_text: bool = True) -> None:
    """Print the text and display the images among a tool result's content blocks.

    A notebook convenience for inspecting what a zoom call returns. It reads the
    blocks loosely (they are plain dicts on their way to the API), so it is not
    part of the tool itself.
    """
    for block in blocks:
        if block.get("type") == "text" and show_text:
            print(block["text"])
        elif block.get("type") == "image":
            display(Image(data=base64.b64decode(block["source"]["data"]), width=400))


view = prepare_image(chart_image)
print(f"Original size: {chart_image.size}, size Claude sees: {view.size}")

# Zoom into the top 30% of the chart, across its full width
result = handle_zoom(chart_image, view.size, x1=0, y1=0, x2=view.width, y2=int(view.height * 0.3))
show_tool_result(result)

Output:
Original size: (1325, 777), size Claude sees: (1325, 777)
Zoomed into (0,0)-(1325,233) of the image you see at 1325x777px: a 1325x233px region of the original, returned magnified to 2576x453px.
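
A full-width band like this one is capped by the 2576-pixel edge limit, so it gains less than 2×. The sketch below estimates what that means for the 5-point annotation at the chart's 100 dpi, treating the nominal font size as the text height (an approximation) and assuming both crops are wide enough to be edge-limited. The 190-pixel width matches the crop Claude picks in the first demo.

```python
MAX_EDGE, PATCH = 2576, 28
# 1 point = 1/72 inch; nominal font size stands in for the glyph height.
text_px = 5 * 100 / 72


def text_height_in_patches(crop_width: int) -> float:
    """Hypothetical helper; assumes the crop's width is scaled to MAX_EDGE."""
    return text_px * (MAX_EDGE / crop_width) / PATCH


print(f"no zoom:         {text_px / PATCH:.2f} patches")  # 0.25
print(f"full-width band: {text_height_in_patches(1325):.2f} patches")  # 0.48
print(f"190 px crop:     {text_height_in_patches(190):.2f} patches")  # 3.36
```

Tighter crops, not bigger ones, are what give small text more patches.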

The Agentic Loop

Now we connect everything: send the image to Claude with the zoom tool available, and let Claude call it until it has an answer. The SDK's tool_runner drives the exchange — it calls our zoom function whenever the model asks, feeds the magnified crop back, and stops when the model answers (or after max_iterations, a guard against runaway loops).

Three details matter here:

  • We keep both the full-resolution original (for the tool to crop from) and the pre-resized copy that Claude actually sees (whose size defines the coordinate space). The zoom function closes over both.
  • The prompt states each image's dimensions and the coordinate convention, so Claude knows exactly which pixel space it is working in.
  • @beta_tool builds the tool's schema from the function's signature and docstring — to add a second tool, decorate another function and add it to the tools list; the runner dispatches by name.
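
The closure and the signature-to-schema idea can be sketched with the standard library alone. This is not how the SDK implements @beta_tool; schema_from_function and make_zoom are hypothetical stand-ins that only show why image_index, having a default, ends up optional, and how dispatch by name works.

```python
import inspect

JSON_TYPES = {int: "integer", float: "number", str: "string", bool: "boolean"}


def schema_from_function(func):
    """Hypothetical stand-in: derive a tool schema from a signature and docstring."""
    properties, required = {}, []
    for name, param in inspect.signature(func).parameters.items():
        properties[name] = {"type": JSON_TYPES[param.annotation]}
        if param.default is inspect.Parameter.empty:
            required.append(name)  # no default value means the model must supply it
    return {
        "name": func.__name__,
        "description": inspect.getdoc(func),
        "input_schema": {"type": "object", "properties": properties, "required": required},
    }


def make_zoom(view_sizes):
    """The returned tool closes over view_sizes, which never appear in its schema."""

    def zoom(x1: int, y1: int, x2: int, y2: int, image_index: int = 0) -> str:
        """Zoom into a rectangular region of an image."""
        width, height = view_sizes[image_index]
        return f"({x1},{y1})-({x2},{y2}) of {width}x{height}"

    return zoom


tools = {tool.__name__: tool for tool in [make_zoom([(1325, 777)])]}
schema = schema_from_function(tools["zoom"])
print(schema["input_schema"]["required"])  # ['x1', 'y1', 'x2', 'y2']
# Dispatch by name, passing the model's arguments as keywords.
print(tools["zoom"](**{"x1": 260, "y1": 35, "x2": 450, "y2": 80}))
# (260,35)-(450,80) of 1325x777
```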

One wrinkle: the API can pause a very long turn server-side (stop_reason == "pause_turn"), and the runner does not yet resume these itself — the small loop around it below replays the transcript and continues when that happens.

from anthropic import beta_tool
from anthropic.types.beta import BetaContentBlockParam, BetaMessageParam


def ask_with_zoom_tool(images, question: str, verbose: bool = True, model: str = MODEL):
    """Ask Claude a question about one or more images, with the zoom tool available."""
    if not isinstance(images, list):
        images = [images]
    originals = images
    views = [prepare_image(image) for image in originals]

    @beta_tool
    def zoom(x1: int, y1: int, x2: int, y2: int, image_index: int = 0) -> list:
        """Zoom into a rectangular region of an image to see it magnified.

        Use this whenever text, numbers, lines, or details are too small to read
        confidently in the full view. The region is cropped from the image's
        full-resolution original and scaled up to fill the image budget, so
        small elements become much easier to read. Coordinates are absolute
        pixels in the image as you see it, origin at the top-left corner.
        Zoom again on the result for even finer detail.

        Args:
            x1: Left edge of the region in pixels (origin is the image's top-left corner).
            y1: Top edge of the region in pixels.
            x2: Right edge of the region in pixels (must be greater than x1).
            y2: Bottom edge of the region in pixels (must be greater than y1).
            image_index: Which image to zoom into (0 for the first image, 1 for the second).
        """
        if not 0 <= image_index < len(originals):
            return [{"type": "text", "text": f"Error: image_index {image_index} is out of range"}]
        return handle_zoom(originals[image_index], views[image_index].size, x1, y1, x2, y2)

    content: list[BetaContentBlockParam] = []
    for i, view in enumerate(views):
        content.append({"type": "text", "text": f"Image {i} ({view.width}x{view.height} pixels):"})
        content.append(
            {
                "type": "image",
                "source": {
                    "type": "base64",
                    "media_type": "image/png",
                    "data": pil_to_base64(view),
                },
            }
        )
    content.append(
        {
            "type": "text",
            "text": (
                f"Answer the following question about the image{'s' if len(views) > 1 else ''} "
                f"above. Coordinates are absolute pixels with the origin at the top-left corner. "
                f"Use the zoom tool to examine any detail that is too small to read confidently."
                f"\n\nThe question is: {question}"
            ),
        }
    )
    messages: list[BetaMessageParam] = [{"role": "user", "content": content}]

    runner = final = None  # bound before the loop for the type checker; the body always runs
    for _reentry in range(5):  # pause_turn re-entries are bounded, like the tool loop itself
        runner = client.beta.messages.tool_runner(
            model=model,
            max_tokens=8192,
            tools=[zoom],
            messages=messages,
            max_iterations=20,
        )
        for message in runner:
            called = [block for block in message.content if block.type == "tool_use"]
            if verbose:
                for block in called:
                    print(f"[Tool] {block.name}({block.input})")
                if called:
                    # The runner caches this response and reuses it internally, so
                    # peeking at it here does not re-run the tool. It is the
                    # tool_result message the runner sends next; its blocks are the
                    # plain dicts handle_zoom() built, so read them as such.
                    peek = cast(Any, runner.generate_tool_call_response())
                    for tool_result in peek["content"] if peek else []:
                        # An errored tool call carries a plain string instead
                        # of blocks; only successful zooms have images to show.
                        if isinstance(tool_result["content"], list):
                            show_tool_result(tool_result["content"], show_text=False)
        final = runner.until_done()
        if final.stop_reason != "pause_turn":
            break
        # The server paused a long turn; the runner doesn't resume these itself,
        # so replay the transcript so far and continue where it left off. The
        # counter records how often that happened.
        globals().setdefault("PAUSE_TURN_RESUMES", []).append(_reentry + 1)
        snapshot = {}
        runner.set_messages_params(lambda params, _out=snapshot: (_out.update(params), params)[1])
        messages = [*snapshot["messages"], {"role": "assistant", "content": final.content}]

    assert runner is not None and final is not None  # the loop ran at least once
    # Join every text block: long answers can arrive in several, and the
    # answer is not always in the last one.
    answer = "\n".join(block.text for block in final.content if block.type == "text")
    if not answer.strip():
        # The run ended without a text answer - usually the iteration budget ran
        # out mid-zoom. Give the model one plain turn to answer from what it has
        # (much like the wrap-up nudge in the appendix's hand-written loop). When
        # the budget ran out, the runner has already appended the final assistant
        # message and its tool results to the transcript, so we only append the
        # wrap-up request itself (appending the final message again would
        # duplicate its tool calls and the API would reject the transcript).
        snapshot = {}
        runner.set_messages_params(lambda params, _out=snapshot: (_out.update(params), params)[1])
        transcript = list(snapshot["messages"])
        if not (transcript and transcript[-1]["role"] == "user"):
            transcript.append({"role": "assistant", "content": final.content})
        transcript.append(
            {
                "role": "user",
                "content": (
                    "You have used your zoom budget. Answer the original question now, "
                    "based on everything you have seen."
                ),
            }
        )
        wrap_up = client.beta.messages.create(model=model, max_tokens=8192, messages=transcript)
        final = wrap_up
        answer = "\n".join(block.text for block in final.content if block.type == "text")

    if verbose:
        for block in final.content:
            if block.type == "text":
                print(f"[Assistant] {block.text}")
    return answer

Demo: Chart Analysis

Let's ask Claude to analyze our chart. Watch how it uses the zoom tool to examine specific regions.

print(f"Question: {question}\n")
print("Claude's analysis:\n")
final_answer = ask_with_zoom_tool(chart_image, question)
print(f"\nGround truth (we drew it): {answer}")

Output:
Question: What exact value is annotated at the peak of the Widget-C line?

Claude's analysis:


[Tool] zoom({'x1': 260, 'y1': 35, 'x2': 450, 'y2': 80})

[Assistant] The annotation at the peak of the Widget-C line reads **"peak: 6,053 units"** — so the exact annotated value is **6,053 units**.

Ground truth (we drew it): peak: 6,053 units

When the Full View Lies

Small text is only half the failure mode; the other half is geometry. At month 48 of this same chart, the Widget-A and Widget-E lines sit about 26 units apart: roughly 8 pixels in this rendering, under a third of one 28×28 patch, with a genuine crossing nearby to confuse matters further. At that separation the full view gives Claude too little resolution to order the two lines reliably.
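
A short calculation shows what a tight zoom does to that gap. It assumes the approximate 8-pixel figure, high-resolution-tier limits, and the 50×50 region from the recorded run's second zoom call (x from 1025 to 1075, y from 270 to 320). For a square crop, the token budget binds before the edge limit does.

```python
import math

PATCH, MAX_EDGE, MAX_TOKENS = 28, 2576, 4784
gap_px = 8  # approximate separation of the two lines in the full view
crop_side = 1075 - 1025  # 50 px square crop

# Largest square in patches: limited by the edge (92) or the token budget (69).
side_patches = min(MAX_EDGE // PATCH, math.isqrt(MAX_TOKENS))
zoomed_side = side_patches * PATCH
magnification = zoomed_side / crop_side

print(zoomed_side, round(magnification, 2))  # 1932 38.64
print(f"gap before: {gap_px / PATCH:.2f} patches")  # 0.29
print(f"gap after: {gap_px * magnification / PATCH:.2f} patches")  # 11.04
```

Since this chart was never downscaled, the zoom adds no new source pixels; it spreads the existing ones over many more patches.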

Ask without the tool, and Claude confidently picks the wrong line — in 36 of 40 recorded runs. With the zoom tool, it magnifies the crossing region (zooming in repeatedly, each crop tighter than the last) and gets it right — in 40 of 40.

Note: this near-tie contrast is tuned for claude-fable-5, the strongest chart reader in the benchmark above. Smaller models miss it much more often even with the tool — in our runs, claude-sonnet-5 called this crossing correctly only once in 10 attempts with the tool available. The zoom recovers the pixels; calling an almost-touching crossing still takes the model's best visual reasoning.

question_2 = "At month 48, which product line has the higher value: Widget-A or Widget-E?"

# Without the tool: one plain Messages call, same image
view = prepare_image(chart_image)
response = client.messages.create(
    model=MODEL,
    max_tokens=8192,
    messages=[
        {
            "role": "user",
            "content": [
                {
                    "type": "text",
                    "text": f"Answer the following question about the image below.\n\nThe question is: {question_2}",
                },
                {
                    "type": "image",
                    "source": {
                        "type": "base64",
                        "media_type": "image/png",
                        "data": pil_to_base64(view),
                    },
                },
            ],
        }
    ],
)
print("WITHOUT the tool:")
print("".join(block.text for block in response.content if block.type == "text"))

print("\nWITH the zoom tool:")
ask_with_zoom_tool(chart_image, question_2)

higher = "Widget-E" if series["Widget-E"][48] > series["Widget-A"][48] else "Widget-A"
gap = abs(series["Widget-E"][48] - series["Widget-A"][48])
print(f"\nGround truth (from the data): {higher} is higher at month 48, by about {gap:.0f} units.")

Output:
WITHOUT the tool:
**Widget-A** has the higher value at month 48. The blue Widget-A line is rising steeply at that point (around ~5,350 units), having just crossed above the purple Widget-E line, which is declining (around ~5,300 units). The two lines cross at roughly month 47, so by month 48 Widget-A is slightly above Widget-E.

WITH the zoom tool:

[Tool] zoom({'x1': 980, 'y1': 230, 'x2': 1120, 'y2': 360})

[Tool] zoom({'x1': 1025, 'y1': 270, 'x2': 1075, 'y2': 320})

[Assistant] **Widget-E** has the higher value at month 48.

Zooming in on that region shows the purple Widget-E line (around ~5,310 units) sits just above the blue Widget-A line (around ~5,290 units) at month 48. The two lines cross shortly after — at roughly month 48–49 — after which Widget-A overtakes Widget-E, but at exactly month 48, Widget-E is still slightly higher.

Ground truth (from the data): Widget-E is higher at month 48, by about 26 units.
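
A single run can go either way, so counts like 36 of 40 come from repeating the question. One way to tally your own repeats is sketched here; it is not the harness behind the recorded numbers. It assumes the first option an answer names is its verdict (true of both answers above, but only a heuristic), and it uses made-up canned answers in place of API calls.

```python
import re
from typing import Callable, Optional, Sequence


def first_choice(text: str, options: Sequence[str]) -> Optional[str]:
    """Heuristic (assumption): the first option mentioned is the verdict."""
    match = re.search("|".join(map(re.escape, options)), text)
    return match.group(0) if match else None


def count_correct(
    ask: Callable[[], str], expected: str, options: Sequence[str], trials: int
) -> int:
    """Hypothetical helper: call ask() repeatedly and count matching verdicts."""
    return sum(first_choice(ask(), options) == expected for _ in range(trials))


# Made-up answers stand in for real model calls.
canned = iter([
    "**Widget-E** is higher; Widget-A overtakes it later.",
    "**Widget-A** has just crossed above Widget-E.",
    "Widget-E, by a small margin.",
])
correct = count_correct(lambda: next(canned), "Widget-E", ["Widget-A", "Widget-E"], 3)
print(f"{correct} of 3")  # 2 of 3
```

For real runs, pass lambda: ask_with_zoom_tool(chart_image, question_2, verbose=False) as the ask argument; each trial is billed.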

Here is that exchange in motion — the full view, the model's zoom call, and the magnified crop where the two lines finally separate:

Figure: Animated walkthrough of the zoom exchange. The full chart appears with the question; without the tool, the model answers Widget-A, marked wrong; the view then zooms in twice, each crop tighter than the last, until the magnified crossing shows the Widget-E line still above Widget-A at month 48; with the tool, the model answers Widget-E, marked correct.

Multi-Image Conversations

When a conversation contains several images, the tool needs to know which one to zoom into. The schema above already includes an optional image_index parameter (0 for the first image, 1 for the second, and so on), and ask_with_zoom_tool() accepts a list (other_chart here stands for any second PIL image you load):

ask_with_zoom_tool([chart_image, other_chart], "Which of the two charts has more categories?")

Each image is labeled with its index and pixel dimensions in the prompt, so Claude can name the image it wants and use the right coordinate space for it.
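
Each image has its own coordinate space, so identical coordinates can point at different source regions. A minimal sketch, assuming the demo chart plus a hypothetical 5152×2898 second image shown at 2576×1449; the helper names are ours.

```python
# (original size, size Claude sees) per image; the second entry is hypothetical.
IMAGES = [((1325, 777), (1325, 777)), ((5152, 2898), (2576, 1449))]


def label(index: int) -> str:
    """The prompt label: index plus the dimensions of the view, not the original."""
    width, height = IMAGES[index][1]
    return f"Image {index} ({width}x{height} pixels):"


def source_box(box, image_index: int = 0):
    """Hypothetical helper: apply the chosen image's own scale factor."""
    if not 0 <= image_index < len(IMAGES):
        raise IndexError(f"image_index {image_index} is out of range")
    original, view = IMAGES[image_index]
    scale = original[0] / view[0]
    return tuple(round(v * scale) for v in box)


print(label(1))  # Image 1 (2576x1449 pixels):
print(source_box((100, 100, 200, 200), 0))  # (100, 100, 200, 200)
print(source_box((100, 100, 200, 200), 1))  # (200, 200, 400, 400)
```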

Summary

The zoom tool pattern:

  1. Pre-resize the image you send with resized_size(), so Claude's pixel coordinates map 1:1 onto the image you have — and state the dimensions and the top-left origin in your prompt.
  2. Define a zoom tool that takes absolute pixel coordinates.
  3. Crop from the full-resolution original, not from the downscaled copy, and scale the crop up to the model's image budget, so small elements get enough visual tokens to be read.
  4. Let Claude decide when and where to zoom.

This works because Claude can see the full image first, identify the regions that need closer inspection, and re-read them magnified. The trade-off: each zoom call adds a model round-trip and the zoomed image costs visual tokens, so expect better accuracy on detail-bound questions in exchange for higher latency and token usage. (And if you run Claude in an agent framework with code execution, you may not need to build any of this: an agent that can run code will typically write its own crop-and-magnify script on demand — the same pattern, self-served.)
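
The token side of that trade-off can be estimated. This simplified model counts image tokens only (text, thinking, and output are ignored) and assumes the 1,344-token demo chart plus worst-case 4,784-token crops. Because every request re-sends the earlier crops, total input grows quadratically with the number of zooms, while the first-time tokens (the part prompt caching cannot reuse) grow linearly.

```python
BASE_TOKENS = 1344  # the 1325x777 demo chart: 48 x 28 patches
CROP_TOKENS = 4784  # assumption: every crop fills the whole image budget


def total_input_tokens(zooms: int) -> int:
    """Request k (k = 0..zooms) carries the base image plus k crops."""
    return sum(BASE_TOKENS + k * CROP_TOKENS for k in range(zooms + 1))


def first_time_tokens(zooms: int) -> int:
    """Each image counted once: the tokens no earlier request contained."""
    return BASE_TOKENS + zooms * CROP_TOKENS


for zooms in (0, 2, 5):
    print(zooms, total_input_tokens(zooms), first_time_tokens(zooms))
# 0 1344 1344
# 2 18384 10912
# 5 79824 25264
```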

Appendix: The Loop, By Hand

tool_runner is a convenience; everything it does can be written out with plain client.messages.create calls, and seeing the mechanics once is worth it. This is also where you control every edge case yourself:

  • Executing tool calls whenever they appear (even on a token-capped turn)
  • Resuming server-paused turns
  • Giving the model one plain turn to answer when a token-capped turn produced neither a tool call nor any text
  • Dispatching tool names explicitly (unknown names get an error result back, so a model that hallucinates a tool can recover)
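
The stop-reason cases reduce to one ordered decision per response. The sketch below isolates it as a pure function so the order is easy to check without an API key; next_action and its return labels are hypothetical names, while the stop reasons and block types are the API's.

```python
def next_action(stop_reason: str, block_types: list, nudged: bool = False) -> str:
    """Hypothetical helper: decide what the loop does with one response."""
    if stop_reason == "pause_turn":
        return "resume"  # hand the turn back unchanged
    if "tool_use" in block_types:
        return "run_tools"  # keyed on the blocks, so token-capped calls still run
    if (
        stop_reason == "max_tokens"
        and block_types
        and "text" not in block_types
        and not nudged
    ):
        return "nudge"  # ask once for a concise final answer
    return "finish"


print(next_action("max_tokens", ["thinking", "tool_use"]))  # run_tools
print(next_action("max_tokens", ["thinking"]))  # nudge
print(next_action("max_tokens", ["thinking"], nudged=True))  # finish
```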

The version below matches the runner version in the common path but deliberately drops its two bounds: the runner version caps iterations at 20 and pause-turn re-entries at 5, while this one runs until the model stops. Add your own cap for production use.

from anthropic.types import (
ContentBlockParam,
ImageBlockParam,
MessageParam,
TextBlockParam,
ToolResultBlockParam,
)
def ask_with_zoom_tool_manual(
images, question: str, verbose: bool = True, model: str = MODEL
) -> str:
"""Ask Claude a question about one or more images, with the zoom tool available.
Accepts a single PIL image or a list of them. Returns Claude's final text.
"""
originals = images if isinstance(images, list) else [images]
views = [prepare_image(image) for image in originals]
content: list[ContentBlockParam] = [
{
"type": "text",
"text": f"Answer the following question about the image below.\n\nThe question is: {question}",
}
]
for i, view in enumerate(views):
label = f"Image {i}" if len(views) > 1 else "The image"
content.append({"type": "text", "text": f"\n{label} is {view.width}x{view.height} pixels:"})
content.append(
{
"type": "image",
"source": {
"type": "base64",
"media_type": "image/png",
"data": pil_to_base64(view),
},
}
)
content.append(
{
"type": "text",
"text": (
"\nPixel coordinates start at (0, 0) in the top-left corner, with x increasing "
"to the right and y increasing downward. Use the zoom tool to examine small "
"details like legends, axis labels, and closely spaced values."
),
}
)
messages: list[MessageParam] = [{"role": "user", "content": content}]
nudged = False
while True:
response = client.messages.create(
model=model, max_tokens=8192, tools=[ZOOM_TOOL], messages=messages
)
if verbose:
for block in response.content:
if block.type == "text":
print(f"[Assistant] {block.text}")
elif block.type == "tool_use":
print(f"[Tool] zoom({block.input})")
if response.stop_reason == "pause_turn":
# The model paused a long turn; hand it back as-is and let it continue.
messages.append({"role": "assistant", "content": response.content})
continue
tool_calls = [block for block in response.content if block.type == "tool_use"]
if tool_calls:
# Execute the tool calls and continue — keyed on the presence of the
# calls rather than on stop_reason, so a turn that emitted a complete
# call and then hit the token cap still gets its tool result.
messages.append({"role": "assistant", "content": response.content})
tool_results: list[ToolResultBlockParam] = []
for block in tool_calls:
if block.name != "zoom":
# Dispatch by name: when you add more tools, route each name
# to its handler here. Unknown names get an error result.
tool_results.append(
{
"type": "tool_result",
"tool_use_id": block.id,
"content": f"Unknown tool: {block.name}",
"is_error": True,
}
)
continue
# block.input is typed loosely; the tool call's arguments arrive as a dict.
inputs = dict(cast(Mapping[str, Any], block.input))
image_index = inputs.pop("image_index", 0)
if not 0 <= image_index < len(originals):
result: list[TextBlockParam | ImageBlockParam] = [
{
"type": "text",
"text": f"Error: image_index {image_index} is out of range",
}
]
else:
try:
result = handle_zoom(
originals[image_index], views[image_index].size, **inputs
)
except TypeError as e:
# A malformed call (e.g. a missing coordinate, possible when a
# turn is cut off mid-call) gets an error result back, so the
# model can correct itself instead of crashing the loop.
result = [{"type": "text", "text": f"Error: invalid zoom arguments ({e})"}]
if verbose:
show_tool_result(result, show_text=False)
tool_results.append(
{"type": "tool_result", "tool_use_id": block.id, "content": result}
)
messages.append({"role": "user", "content": tool_results})
continue
if (
response.stop_reason == "max_tokens"
and not any(block.type == "text" for block in response.content)
and response.content
and not nudged
):
# The turn hit the token cap mid-thought: no answer text, no tool call.
# Hand the partial turn back and ask for a concise wrap-up (once).
nudged = True
messages.append({"role": "assistant", "content": response.content})
messages.append(
{
"role": "user",
"content": "You ran out of output tokens. State your final answer concisely now.",
}
)
continue
# Join every text block of the final turn: models that think can emit
# several, and the answer is not always in the last one.
return "\n".join(block.text for block in response.content if block.type == "text")
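
One possible shape for the production cap is to replace while True with a bounded loop and fall back to a single wrap-up request. In this sketch, step and wrap_up are hypothetical callables standing in for one pass of the loop body and one final tool-free call; the defaults borrow the runner version's limits of 20 and 5.

```python
from typing import Callable, Tuple


def run_capped(
    step: Callable[[], Tuple[str, str]],
    wrap_up: Callable[[], str],
    max_turns: int = 20,
    max_pauses: int = 5,
) -> str:
    """Hypothetical helper: step() returns ("answer" | "tool" | "pause", text)."""
    pauses = 0
    for _ in range(max_turns):
        kind, text = step()
        if kind == "answer":
            return text
        if kind == "pause":
            pauses += 1
            if pauses >= max_pauses:
                break  # too many paused turns; stop resuming
    # Either budget ran out: ask once for an answer from what the model has seen.
    return wrap_up()


# Stubbed model that zooms twice and then answers.
turns = iter([("tool", ""), ("tool", ""), ("answer", "Widget-E")])
print(run_capped(lambda: next(turns), lambda: "wrap-up"))  # Widget-E
# Stubbed model that never stops zooming.
print(run_capped(lambda: ("tool", ""), lambda: "wrap-up"))  # wrap-up
```

When wiring this in, append each turn's tool results before the cap check, so the transcript sent to the wrap-up call has no unanswered tool calls.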