Claude Cookbook

Getting started - how to pass images into Claude

Tutorial on passing images to the Claude API, from a local file or a URL, and prompting Claude about their contents.

Alex Albert
@alexalbertt
Published on March 3, 2024

Claude models accept image inputs through the API. To send a local image, base64-encode the file and include it as an image content block next to your text prompt. Here's how:

%pip install anthropic httpx IPython

from IPython.display import Image

# Preview the local image in the notebook before sending it to Claude
Image(filename="../images/sunset.jpeg")

Output image: ../images/sunset.jpeg
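
The request body is JSON, so the image's raw bytes have to travel as text, which is what base64 provides. Here is a minimal sketch of that encoding step. The ten-byte sample_bytes value is a hypothetical stand-in (the opening bytes of a JFIF-style JPEG), not the contents of sunset.jpeg.

```python
import base64
import math

# Hypothetical stand-in for an image file: the first ten bytes of a JFIF JPEG
sample_bytes = b"\xff\xd8\xff\xe0\x00\x10JFIF"

# b64encode returns bytes; decode them to a str so they can go into JSON
encoded = base64.b64encode(sample_bytes).decode("utf-8")

# Base64 emits 4 characters per 3 input bytes, padding the final group
expected_length = 4 * math.ceil(len(sample_bytes) / 3)

# Decoding recovers the original bytes exactly
round_trip_ok = base64.b64decode(encoded) == sample_bytes

print(encoded)  # /9j/4AAQSkZJRg==
print(len(sample_bytes), len(encoded), round_trip_ok)  # 10 16 True
```

The encoding is lossless, but it makes the image data about a third larger than the file on disk.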

import base64

from anthropic import Anthropic

# Reads the API key from the ANTHROPIC_API_KEY environment variable
client = Anthropic()
MODEL_NAME = "claude-opus-5-5"

# Read the image bytes and base64-encode them as a string
with open("../images/sunset.jpeg", "rb") as image_file:
    binary_data = image_file.read()
    base_64_encoded_data = base64.b64encode(binary_data)
    base64_string = base_64_encoded_data.decode("utf-8")

# One user turn containing the image followed by the text prompt
message_list = [
    {
        "role": "user",
        "content": [
            {
                "type": "image",
                "source": {"type": "base64", "media_type": "image/jpeg", "data": base64_string},
            },
            {"type": "text", "text": "Write a sonnet based on this image."},
        ],
    }
]

response = client.messages.create(model=MODEL_NAME, max_tokens=2048, messages=message_list)

# The response is a list of content blocks; print only the text ones
print("".join(block.text for block in response.content if block.type == "text"))

Output:

**Lighthouse at Dusk**

The sun has slipped below the ocean's rim
And left a band of ember on the sea;
Above, the blue grows deep, the light grows dim,
Where one thin moon hangs pale and silently.
The water, hushed to silk, forgets its spray,
And lies like mist against the pitted stone,
Whose ancient face, worn hollow day by day,
Has borne the tide's long argument alone.
Upon the point, a striped and slender tower
Ignites its lamp against the coming night,
And holds through every slow and darkened hour
A promise kept in one small spark of light.
  So when my own horizon dims to blue,
  May some small light stand watch and guide me through.
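
The example above hard-codes "image/jpeg", which only fits JPEG files. As a minimal sketch, you could instead infer the media type from the file's leading signature bytes and build the same image block for other formats. The helpers detect_media_type, image_block, and image_block_from_file are hypothetical (they are not part of the anthropic SDK), and the sketch assumes JPEG, PNG, GIF, and WebP are the formats you want to allow.

```python
import base64
from pathlib import Path


def detect_media_type(data: bytes) -> str:
    """Hypothetical helper: infer the media type from the file signature."""
    if data.startswith(b"\xff\xd8\xff"):
        return "image/jpeg"
    if data.startswith(b"\x89PNG\r\n\x1a\n"):
        return "image/png"
    if data.startswith((b"GIF87a", b"GIF89a")):
        return "image/gif"
    # WebP is a RIFF container with "WEBP" at byte offset 8
    if data[:4] == b"RIFF" and data[8:12] == b"WEBP":
        return "image/webp"
    # Assumption: anything outside these four formats should be rejected
    raise ValueError("unrecognized image format")


def image_block(data: bytes) -> dict:
    """Hypothetical helper: wrap raw image bytes in a base64 image block."""
    return {
        "type": "image",
        "source": {
            "type": "base64",
            "media_type": detect_media_type(data),
            "data": base64.b64encode(data).decode("utf-8"),
        },
    }


def image_block_from_file(path: str) -> dict:
    """Hypothetical helper: read a local file and build its image block."""
    return image_block(Path(path).read_bytes())
```

With these helpers, image_block_from_file("../images/sunset.jpeg") can replace the hand-written image entry in message_list. Checking the bytes rather than the extension also handles files that were renamed without being converted.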

Passing an image through a URL

If you only have the image's URL, you can still pass it to Claude in a few lines of code: download the bytes, base64-encode them, and send them the same way as a local file.

IMAGE_URL = "https://upload.wikimedia.org/wikipedia/commons/thumb/c/ca/Machu_Picchu%2C_Peru_%282018%29.jpg/1920px-Machu_Picchu%2C_Peru_%282018%29.jpg"
Image(url=IMAGE_URL)

Output image: preview of IMAGE_URL
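
This URL points to a JPEG, but a URL's extension does not guarantee what the server sends back. For arbitrary URLs, one option is to derive the media type from the response's Content-Type header. This is a minimal sketch; media_type_from_header and ALLOWED_MEDIA_TYPES are hypothetical names, and the allowed set is an assumption to check against the current API documentation.

```python
# Assumption: the image formats to allow through
ALLOWED_MEDIA_TYPES = {"image/jpeg", "image/png", "image/gif", "image/webp"}


def media_type_from_header(content_type: str) -> str:
    """Hypothetical helper: normalize a Content-Type value and validate it."""
    # Drop parameters such as "; charset=utf-8"; media types are case-insensitive
    media_type = content_type.split(";", 1)[0].strip().lower()
    if media_type not in ALLOWED_MEDIA_TYPES:
        raise ValueError(f"unexpected content type: {content_type!r}")
    return media_type
```

After downloading with httpx, pass it the response's headers.get("content-type", "") value. This also catches servers that return an HTML page with a 200 status, which raise_for_status() does not flag.
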

import httpx

# Download the image, then base64-encode its bytes
image_response = httpx.get(IMAGE_URL, follow_redirects=True)
image_response.raise_for_status()  # fail loudly instead of base64-encoding an error page
IMAGE_DATA = base64.b64encode(image_response.content).decode("utf-8")

message_list = [
    {
        "role": "user",
        "content": [
            {
                "type": "image",
                "source": {"type": "base64", "media_type": "image/jpeg", "data": IMAGE_DATA},
            },
            {"type": "text", "text": "Describe this image in two sentences."},
        ],
    }
]

response = client.messages.create(model=MODEL_NAME, max_tokens=2048, messages=message_list)
print("".join(block.text for block in response.content if block.type == "text"))

Output:

This image shows the ancient Inca citadel of Machu Picchu in Peru, with its weathered stone buildings, terraced fields, and bright green central plaza perched on a mountain ridge. Behind the ruins rises the steep, vegetation-covered peak of Huayna Picchu, framed by lush Andean mountains under a vivid blue sky with scattered white clouds.
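
If the image is publicly reachable, you may be able to skip the download and let the API fetch it. This minimal sketch assumes your API platform accepts an image source of type "url" (check the current documentation, since support can vary by platform); url_image_messages is a hypothetical helper, not part of the anthropic SDK.

```python
def url_image_messages(image_url: str, prompt: str) -> list:
    """Hypothetical helper: build one user turn that references an image by URL."""
    return [
        {
            "role": "user",
            "content": [
                # Assumption: the API accepts a "url" source and fetches the image itself
                {"type": "image", "source": {"type": "url", "url": image_url}},
                {"type": "text", "text": prompt},
            ],
        }
    ]
```

To try it, pass messages=url_image_messages(IMAGE_URL, "Describe this image in two sentences.") to client.messages.create. Downloading and encoding the image yourself remains the better fit when the URL requires authentication or is only reachable from your network.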