Claude Cookbook

How to transcribe documents with Claude

Extract and structure unstructured text from images and PDFs using Claude's vision.

Alex Albert
@alexalbertt
Published on March 3, 2024

Claude is great at reading unstructured text and information in images and PDFs and turning it into structured text. We'll look at a few examples, but first let's set up the code we need to run the notebook.

%pip install anthropic IPython

import base64

from anthropic import Anthropic

client = Anthropic()
MODEL_NAME = "claude-opus-5-5"


def get_base64_encoded_image(image_path):
    with open(image_path, "rb") as image_file:
        binary_data = image_file.read()
        base_64_encoded_data = base64.b64encode(binary_data)
        base64_string = base_64_encoded_data.decode("utf-8")
        return base64_string


def get_response_text(response):
    # The response may lead with a thinking block, so read text blocks by type, not position.
    return "".join(block.text for block in response.content if block.type == "text")
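
Every request in this notebook has the same shape: one user message holding a base64-encoded file and a text prompt. Here is a minimal sketch of a helper that builds that message and picks the media type from the file extension. The names MEDIA_TYPES, build_file_block, and build_message_list are hypothetical, and the sketch assumes PDFs are sent as a "document" block while images use an "image" block.

```python
import base64
from pathlib import Path

# Hypothetical lookup table: file extension -> media type.
MEDIA_TYPES = {
    ".png": "image/png",
    ".jpg": "image/jpeg",
    ".jpeg": "image/jpeg",
    ".pdf": "application/pdf",
}


def build_file_block(filename, data):
    """Hypothetical helper: wrap raw bytes in a base64 content block."""
    # Raises KeyError for extensions missing from the table above.
    media_type = MEDIA_TYPES[Path(filename).suffix.lower()]
    # Assumption: PDFs use the "document" block type, images use "image".
    block_type = "document" if media_type == "application/pdf" else "image"
    return {
        "type": block_type,
        "source": {
            "type": "base64",
            "media_type": media_type,
            "data": base64.b64encode(data).decode("utf-8"),
        },
    }


def build_message_list(path, prompt):
    """Hypothetical helper: one user turn with the file first, then the prompt."""
    block = build_file_block(path, Path(path).read_bytes())
    return [{"role": "user", "content": [block, {"type": "text", "text": prompt}]}]
```

The return value of build_message_list can be passed as the messages argument of client.messages.create. Deriving the media type from the extension helps avoid slips such as labeling a .jpg file as image/png.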

Transcribing typed text

The advantage of Claude over traditional OCR systems is that you can describe exactly what you want transcribed, and Claude's reasoning capabilities let it pick out that part of the image. For this image, let's transcribe just the code in the answer.

from IPython.display import Image
Image(filename="../images/transcribe/stack_overflow.png")

message_list = [
    {
        "role": "user",
        "content": [
            {
                "type": "image",
                "source": {
                    "type": "base64",
                    "media_type": "image/png",
                    "data": get_base64_encoded_image("../images/transcribe/stack_overflow.png"),
                },
            },
            {"type": "text", "text": "Transcribe the code in the answer. Only output the code."},
        ],
    }
]

response = client.messages.create(model=MODEL_NAME, max_tokens=2048, messages=message_list)
print(get_response_text(response))

Output:
import os
import base64

image = 'test.jpg'

encoded_string = ""
with open(image, "rb") as image_file:
    encoded_string = base64.b64encode(image_file.read())
file = encoded_string
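
Since the transcription is Python, we can cheaply check that it at least parses before using it. This is a minimal sketch, assuming the response might arrive wrapped in a Markdown code fence; extract_code and is_valid_python are hypothetical helpers, and the sample is an excerpt of the output above.

```python
import ast
import re

# Matches a fenced block: three backticks, an optional language tag, then the body.
FENCE = re.compile(r"`{3}[^\n]*\n(.*?)`{3}", re.DOTALL)


def extract_code(text):
    """Hypothetical helper: return the first fenced body, or the whole text if unfenced."""
    match = FENCE.search(text)
    return (match.group(1) if match else text).strip("\n")


def is_valid_python(source):
    """Hypothetical helper: True if the source parses. Nothing is executed."""
    try:
        ast.parse(source)
    except SyntaxError:  # Also covers IndentationError.
        return False
    return True


transcription = '''encoded_string = ""
with open(image, "rb") as image_file:
    encoded_string = base64.b64encode(image_file.read())
file = encoded_string
'''

print(is_valid_python(extract_code(transcription)))  # True
```

A parse check catches lost indentation and unbalanced brackets, but not a misread variable name, so compare important snippets against the image as well.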

Transcribing handwritten text

That's good but let's try something a little harder. Claude excels at transcribing handwritten text as well. Let's ask Claude to transcribe this handwritten prescription note.

Image(filename="../images/transcribe/school_notes.png")

message_list = [
    {
        "role": "user",
        "content": [
            {
                "type": "image",
                "source": {
                    "type": "base64",
                    "media_type": "image/png",
                    "data": get_base64_encoded_image("../images/transcribe/school_notes.png"),
                },
            },
            {
                "type": "text",
                "text": "Transcribe this text. Only output the text and nothing else.",
            },
        ],
    }
]

response = client.messages.create(model=MODEL_NAME, max_tokens=2048, messages=message_list)
print(get_response_text(response))

Output:
Levels of Cellular Organization
1) Cells group together to make tissue.
2) Tissues group together to make an organ.
3) Organs group together to make an organ system
4) Organ systems group together to make an organism

Organism -> a living thing that can
carry out life processes by itself.

- Multicellular organisms have specialized
cells to perform specific functions.
> This makes them more efficient
and typically have a longer life span.

Tissue = a group of similar cells
that perform a common function.
1) Animals are made of four
basic types of tissue
> nervous, epithelial, connective,
and muscle
2) Plants have three types
of tissue
> transport, protective, and
ground
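
Several sentences in this transcription are split across lines. If you want one line per item, a little post-processing can rejoin them. This is a minimal sketch, assuming new items start with a number and parenthesis, a dash, or a ">" as they do in these notes; join_wrapped_lines is a hypothetical helper.

```python
import re

# Assumption: items begin with "1) ", "- ", or "> ".
ITEM_START = re.compile(r"(\d+\)|-|>)\s")


def join_wrapped_lines(text):
    """Hypothetical helper: merge continuation lines into the line before them."""
    joined = []
    for raw in text.splitlines():
        line = raw.strip()
        # Keep the line separate if it is blank, comes first, follows a blank
        # line, or begins with an item marker.
        if not line or not joined or not joined[-1] or ITEM_START.match(line):
            joined.append(line)
        else:
            joined[-1] += " " + line
    return "\n".join(joined)


notes = """1) Animals are made of four
basic types of tissue
> nervous, epithelial, connective,
and muscle"""

print(join_wrapped_lines(notes))
# 1) Animals are made of four basic types of tissue
# > nervous, epithelial, connective, and muscle
```

You could also ask Claude in the prompt to join wrapped lines. Doing it in code keeps the raw transcription available for comparison with the image.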

Transcribing forms

How about a combination of typed and handwritten text? This mix is common in documents such as insurance forms and incident reports.

Image(filename="../images/transcribe/vehicle_form.jpg")

message_list = [
    {
        "role": "user",
        "content": [
            {
                "type": "image",
                "source": {
                    "type": "base64",
                    "media_type": "image/jpeg",
                    "data": get_base64_encoded_image("../images/transcribe/vehicle_form.jpg"),
                },
            },
            {"type": "text", "text": "Transcribe this form exactly."},
        ],
    }
]

response = client.messages.create(model=MODEL_NAME, max_tokens=2048, messages=message_list)
print(get_response_text(response))

Output:
VEHICLE INCIDENT REPORT FORM

Use this form to report accidents, injuries, medical situations, criminal activities, traffic incidents, or student behavior incidents. If possible, a report should be completed within 24 hours of the event.

Date of Report: 02/29, 2024

PERSON INVOLVED

Full Name: John Doe Address: 123 Main St

Identification: ■ Driver's License No. 474921 □ Passport No. ___________
□ Other: ____________________

Phone: (678) 999-8212 E-Mail: john@gmail.com

THE INCIDENT

Date of Incident: 02/29/2024 ■ Time: 9:01 ■ AM □ PM

Location: Corner of 2nd and 3rd

Describe the Incident: Red car t-boned blue car
_______________________________________________________
_______________________________________________________

INJURIES

Was anyone injured? □ Yes ■ No

If yes, describe the injuries: ________________________________________
_______________________________________________________________
_______________________________________________________________

WITNESSES

Were there witnesses to the incident? □ Yes ■ No

If yes, enter the witnesses' names and contact info: __________________________
_______________________________________________________________
_______________________________________________________________

Page 1 of 2
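
Claude rendered the form's checkboxes as ■ (checked) and □ (unchecked), which makes them easy to read back in code. This is a minimal sketch, assuming those two symbols are used and each label follows its box on the same line; the prompt does not specify that format, and parse_checkboxes is a hypothetical helper.

```python
import re

# Assumption: "■" marks a checked box and "□" marks an unchecked one.
# Each match is a box plus the text up to the next box or the end of the line.
CHECKBOX = re.compile(r"([■□])\s*([^■□]+)")


def parse_checkboxes(line):
    """Hypothetical helper: map each checkbox label to True if it is checked."""
    # Strip spaces and the underscores that stand in for blank fields.
    return {label.strip(" _"): box == "■" for box, label in CHECKBOX.findall(line)}


print(parse_checkboxes("Was anyone injured? □ Yes ■ No"))  # {'Yes': False, 'No': True}
```

On the "Date of Incident" line above, a ■ also appears before "Time", so this parser would report "Time: 9:01" as a checked option. Stating the checkbox format you want in the prompt should make the output more predictable.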

Complicated document QA

With Claude, we can go beyond transcription and ask specific questions about the information in our unstructured documents.

Image(filename="../images/transcribe/page.jpeg")

message_list = [
    {
        "role": "user",
        "content": [
            {
                "type": "image",
                "source": {
                    "type": "base64",
                    "media_type": "image/jpeg",
                    "data": get_base64_encoded_image("../images/transcribe/page.jpeg"),
                },
            },
            {"type": "text", "text": "Which is the most critical issue for live rep support?"},
        ],
    }
]

response = client.messages.create(model=MODEL_NAME, max_tokens=2048, messages=message_list)
print(get_response_text(response))

Output:
According to the hierarchy of importance pyramid for Live Rep Support shown in the image, the most critical issue is Product Quality/Liability Issues. This is positioned at the very bottom of the pyramid, indicating it is the most critical or important issue for live rep support to handle.
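
To ask follow-up questions about the same page, you can keep extending the message list with alternating user and assistant turns. This is a minimal sketch of that loop. The ask_questions helper, the second question, and the stub client (which lets the cell run offline and returns placeholder text) are all hypothetical.

```python
from types import SimpleNamespace


def ask_questions(client, model, image_block, questions, max_tokens=2048):
    """Hypothetical helper: ask each question in one growing conversation."""
    messages, answers = [], []
    for index, question in enumerate(questions):
        content = [{"type": "text", "text": question}]
        if index == 0:
            content.insert(0, image_block)  # Attach the image to the first turn only.
        messages.append({"role": "user", "content": content})
        response = client.messages.create(model=model, max_tokens=max_tokens, messages=messages)
        # Read text blocks by type, skipping any thinking block.
        answer = "".join(block.text for block in response.content if block.type == "text")
        answers.append(answer)
        messages.append({"role": "assistant", "content": response.content})
    return answers


def fake_create(model, max_tokens, messages):
    """Hypothetical stand-in for client.messages.create; reports the history length."""
    blocks = [
        SimpleNamespace(type="thinking"),
        SimpleNamespace(type="text", text=f"saw {len(messages)} message(s)"),
    ]
    return SimpleNamespace(content=blocks)


stub_client = SimpleNamespace(messages=SimpleNamespace(create=fake_create))
placeholder_image = {"type": "image"}  # Hypothetical; use a full base64 image block in practice.
questions = [
    "Which is the most critical issue for live rep support?",
    "Which is the least critical?",  # Hypothetical follow-up.
]

answers = ask_questions(stub_client, "stub-model", placeholder_image, questions)
print(answers)  # ['saw 1 message(s)', 'saw 3 message(s)']
```

To run it for real, pass client, MODEL_NAME, and the image block from the request above. The whole history, image included, is sent with each call, so input size grows with every question.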

Unstructured information -> JSON

Let's look at how you can use Claude to turn the unstructured information in an image, here an org chart, into structured JSON.

Image(filename="../images/transcribe/org_chart.jpeg")

message_list = [
    {
        "role": "user",
        "content": [
            {
                "type": "image",
                "source": {
                    "type": "base64",
                    "media_type": "image/jpeg",
                    "data": get_base64_encoded_image("../images/transcribe/org_chart.jpeg"),
                },
            },
            {
                "type": "text",
                "text": "Turn this org chart into JSON indicating who reports to who. Only output the JSON and nothing else.",
            },
        ],
    }
]

response = client.messages.create(model=MODEL_NAME, max_tokens=2048, messages=message_list)
print(get_response_text(response))

Output:
{
  "President": {
    "name": "John Smith",
    "directReports": [
      {
        "name": "Susan Jones",
        "title": "VP Marketing",
        "directReports": [
          {
            "name": "Alice Johnson",
            "title": "Manager"
          },
          {
            "name": "Tim Moore",
            "title": "Manager"
          }
        ]
      },
      {
        "name": "Rachel Parker",
        "title": "VP Sales",
        "directReports": [
          {
            "name": "Michael Gross",
            "title": "Manager"
          },
          {
            "name": "Kim Dole",
            "title": "Manager"
          }
        ]
      },
      {
        "name": "Tom Allen",
        "title": "VP Production",
        "directReports": [
          {
            "name": "Kathy Roberts",
            "title": "Manager"
          },
          {
            "name": "Betsy Foster",
            "title": "Manager"
          }
        ]
      }
    ]
  }
}
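
Once the chart is JSON, ordinary code can work with it. This minimal sketch parses the response and walks the tree to list each employee with their manager. It assumes the response is bare JSON using the keys shown above ("President", "name", "directReports"); reporting_pairs is a hypothetical helper, and the sample is one branch of the output.

```python
import json


def reporting_pairs(person):
    """Hypothetical helper: yield (employee, manager) pairs, depth first."""
    # Assumption: people with no reports omit the "directReports" key.
    for report in person.get("directReports", []):
        yield report["name"], person["name"]
        yield from reporting_pairs(report)


response_text = """{
  "President": {
    "name": "John Smith",
    "directReports": [
      {
        "name": "Susan Jones",
        "title": "VP Marketing",
        "directReports": [
          {"name": "Alice Johnson", "title": "Manager"},
          {"name": "Tim Moore", "title": "Manager"}
        ]
      }
    ]
  }
}"""

# Raises json.JSONDecodeError if the response contains anything besides JSON.
chart = json.loads(response_text)
pairs = list(reporting_pairs(chart["President"]))

for employee, manager in pairs:
    print(f"{employee} reports to {manager}")
# Susan Jones reports to John Smith
# Alice Johnson reports to Susan Jones
# Tim Moore reports to Susan Jones
```

The prompt leaves the key names up to Claude, so they may differ between runs. If downstream code depends on them, spell out the schema you want in the prompt.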