Claude Cookbook

Working with charts, graphs, and slide decks

Extract insights from charts, graphs, and presentations using Claude's vision analysis capabilities.

Alex Albert
@alexalbertt
Published on March 3, 2024

Claude is highly capable of working with charts, graphs, and full slide decks. This recipe shows common patterns for using Claude with these materials, along with tips you may want to apply depending on your use case.

Charts and Graphs

For the most part, using Claude with charts and graphs is simple. Let's walk through how to ingest them and pass them to Claude, then cover some common tips to improve your results.

Ingestion and calling the Claude API

The best way to pass charts and graphs to Claude is to use its vision capabilities through the PDF support feature. That is, give Claude a PDF of the chart or graph along with a text question about it.

# Install the SDK and create the Anthropic client.
%pip install anthropic

import base64

from anthropic import Anthropic

client = Anthropic()
MODEL_NAME = "claude-sonnet-5-5"

# Helper that sends messages to Claude and returns the concatenated text of the reply.
def get_completion(messages):
    response = client.messages.create(model=MODEL_NAME, max_tokens=8192, messages=messages)
    return "".join(block.text for block in response.content if block.type == "text")

# To start, we'll need a PDF. We will use the document at ./documents/cvna_2021_annual_report.pdf.
# Read in the PDF and encode it as base64.
with open("./documents/cvna_2021_annual_report.pdf", "rb") as pdf_file:
    binary_data = pdf_file.read()
    base_64_encoded_data = base64.b64encode(binary_data)
    base64_string = base_64_encoded_data.decode("utf-8")
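
Every PDF goes through the same read-and-encode step, so you may want to wrap it in a helper. Here is a minimal sketch. The names encode_pdf and load_pdf_base64 are hypothetical, and the header check is an added heuristic (it assumes a real PDF has its "%PDF-" marker near the start of the file), not something the API asks for.

```python
import base64


def encode_pdf(pdf_bytes):
    """Hypothetical helper: return PDF bytes as a base64 string."""
    # Assumption: a valid PDF has "%PDF-" within its first 1024 bytes.
    if b"%PDF-" not in pdf_bytes[:1024]:
        raise ValueError("Input does not look like a PDF")
    # b64encode returns bytes; decode to str so it can go in a JSON request.
    return base64.b64encode(pdf_bytes).decode("utf-8")


def load_pdf_base64(path):
    """Hypothetical helper: read a PDF from disk and base64-encode it."""
    with open(path, "rb") as pdf_file:
        return encode_pdf(pdf_file.read())
```

Calling load_pdf_base64("./documents/cvna_2021_annual_report.pdf") yields the same base64_string, and a file that is not a PDF (such as a saved HTML error page) fails locally instead of costing you an API call.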

Let's see how we can pass this document to the model alongside a simple question.

messages = [
    {
        "role": "user",
        "content": [
            {
                "type": "document",
                "source": {
                    "type": "base64",
                    "media_type": "application/pdf",
                    "data": base64_string,
                },
            },
            {"type": "text", "text": "What's in this document? Answer in a single sentence."},
        ],
    }
]
print(get_completion(messages))

This is a page from Carvana's 2021 Annual Report showing four key metrics: retail units sold, total revenue, total markets at year end, and car vending machines, all displaying significant growth from 2014 to 2021.

That's pretty good! Now let's ask it some more useful questions.

questions = [
    "What was CVNA revenue in 2020?",
    "How many additional markets has Carvana added since 2014?",
    "What was 2016 revenue per retail unit sold?",
]

for index, question in enumerate(questions):
    messages = [
        {
            "role": "user",
            "content": [
                {
                    "type": "document",
                    "source": {
                        "type": "base64",
                        "media_type": "application/pdf",
                        "data": base64_string,
                    },
                },
                {"type": "text", "text": question},
            ],
        }
    ]
    print(f"\n----------Question {index + 1}----------")
    print(get_completion(messages))

----------Question 1----------
According to the graph showing Total Revenue ($M), Carvana's revenue in 2020 was $5,587 million (or approximately $5.59 billion).

----------Question 2----------
According to the "TOTAL MARKETS AT YEAR END" graph, Carvana started with 4 markets in 2014 and grew to 311 markets by 2021. Therefore, Carvana added 307 markets since 2014 (311 - 4 = 307 additional markets).

----------Question 3----------
Let me calculate this for you:

2016 Revenue: $365 million
2016 Retail Units Sold: 18,761 units

$365 million ÷ 18,761 units = $19,455 per unit (rounded to nearest dollar)

So in 2016, Carvana's revenue per retail unit sold was approximately $19,455.

As you can see, Claude can answer fairly detailed questions about charts and graphs. A few tips will help you get the most out of it.

  • Arithmetic errors sometimes get in the way. If you sample the third question above repeatedly, Claude will occasionally get the division wrong and give an incorrect final answer. Consider providing Claude with a calculator tool to avoid these mistakes.
  • With very complicated charts and graphs, ask Claude to "First describe every data point you see in the document" to elicit improvements similar to those we see with traditional chain-of-thought prompting.
  • Claude occasionally struggles with charts that rely on many colors to convey information, such as grouped bar charts with many groups. Asking Claude to first identify the colors in your graph using HEX codes can boost its accuracy.
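
The three tips above can be sketched in code. This is one possible setup, assuming the Messages API tool-use flow (pass tools, watch for stop_reason "tool_use", reply with tool_result blocks). The tool name and schema, the helper names, the turn limit, and the wording of the color instruction are all hypothetical choices for illustration.

```python
import ast
import operator

# Hypothetical tool definition: name, description, and schema are illustrative.
CALCULATOR_TOOL = {
    "name": "calculator",
    "description": "Evaluate an arithmetic expression using +, -, *, / and parentheses.",
    "input_schema": {
        "type": "object",
        "properties": {"expression": {"type": "string"}},
        "required": ["expression"],
    },
}

OPS = {ast.Add: operator.add, ast.Sub: operator.sub,
       ast.Mult: operator.mul, ast.Div: operator.truediv}


def calculate(expression):
    """Evaluate basic arithmetic by walking the AST instead of calling eval()."""
    def walk(node):
        if isinstance(node, ast.Constant) and type(node.value) in (int, float):
            return node.value
        if isinstance(node, ast.UnaryOp) and isinstance(node.op, ast.USub):
            return -walk(node.operand)
        if isinstance(node, ast.BinOp) and type(node.op) in OPS:
            return OPS[type(node.op)](walk(node.left), walk(node.right))
        raise ValueError("unsupported expression")
    return walk(ast.parse(expression, mode="eval").body)


def chart_prompt(question, describe_first=True, identify_colors=False):
    """Hypothetical helper: prepend the prompting tips to a question."""
    steps = []
    if identify_colors:
        # Assumed wording; adjust to your chart.
        steps.append("First identify the colors in the graph using HEX codes.")
    if describe_first:
        steps.append("First describe every data point you see in the document.")
    return "\n".join(steps + [question])


def ask_with_calculator(client, model, messages, max_turns=5):
    """Hypothetical loop: run calculator calls until Claude gives a final answer."""
    messages = list(messages)  # Copy so the caller's list is not modified.
    for _ in range(max_turns):
        response = client.messages.create(
            model=model, max_tokens=8192, tools=[CALCULATOR_TOOL], messages=messages
        )
        if response.stop_reason != "tool_use":
            return "".join(b.text for b in response.content if b.type == "text")
        results = []
        for block in response.content:
            if block.type != "tool_use":
                continue
            result = {"type": "tool_result", "tool_use_id": block.id}
            try:
                result["content"] = str(calculate(block.input["expression"]))
            except (ValueError, SyntaxError, ZeroDivisionError) as err:
                # Report the failure to Claude so it can retry.
                result.update(content=str(err), is_error=True)
            results.append(result)
        messages.append({"role": "assistant", "content": response.content})
        messages.append({"role": "user", "content": results})
    raise RuntimeError("No final answer within max_turns")


print(round(calculate("365000000 / 18761")))  # 19455
```

To try it, use chart_prompt(question) as the text block of your message and call ask_with_calculator(client, MODEL_NAME, messages) in place of get_completion(messages). Walking the AST keeps model-generated input from running as arbitrary Python.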

Slide Decks

Now that we know Claude is a charts and graphs wizard, it is only logical to extend it to the true home of charts and graphs: slide decks!

Slides are a critical source of information in many domains, including financial services. You can use packages like PyPDF to extract text from slide decks, but this is often a poor choice: much of a deck's information lives in charts and graphs, which plain text extraction loses, so models struggle to access what they actually need.
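
If you want a rough sense of how much a deck loses to text extraction, one option is to extract the text and flag pages that come back nearly empty. This is a sketch, assuming the pypdf package is installed; the helper names and the 50-character threshold are hypothetical.

```python
def extract_page_texts(path):
    """Hypothetical helper: return the extracted text of each PDF page."""
    # Assumption: pypdf is installed. Imported here so the rest runs without it.
    from pypdf import PdfReader

    return [page.extract_text() or "" for page in PdfReader(path).pages]


def sparse_pages(page_texts, min_chars=50):
    """Return 1-based numbers of pages with fewer than min_chars of text.

    min_chars is an arbitrary, illustrative threshold.
    """
    return [
        number
        for number, text in enumerate(page_texts, start=1)
        if len(text.strip()) < min_chars
    ]


# Placeholder page texts standing in for extract_page_texts(path).
print(sparse_pages(["x" * 200, "Total Revenue ($M)", ""]))  # [2, 3]
```

This is only a coarse signal. A chart page can also yield plenty of text, such as axis labels and numbers, with no indication of which value belongs to which bar.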

The PDF support feature is a great replacement because it uses both extracted text and vision when processing PDF documents. In this section we will go over how to use PDFs with Claude to review slide decks, and how to deal with some common pitfalls of this approach.

The best way to get a typical slide deck into Claude is to download it as a PDF and provide it directly.

# Open the multi-page PDF document the same way we did earlier.
with open("./documents/twilio_q4_2023.pdf", "rb") as pdf_file:
    binary_data = pdf_file.read()
    base_64_encoded_data = base64.b64encode(binary_data)
    base64_string = base_64_encoded_data.decode("utf-8")

# Now let's pass the document directly to Claude.
# Note that Claude will process both the text and visual elements of the document.
question = "What was Twilio y/y revenue growth for fiscal year 2023?"
content = [
    {
        "type": "document",
        "source": {"type": "base64", "media_type": "application/pdf", "data": base64_string},
    },
    {"type": "text", "text": question},
]
messages = [{"role": "user", "content": content}]
print(get_completion(messages))

According to the financial results shown in the presentation, Twilio's year-over-year revenue growth for fiscal year 2023 was 9%. This can be found in the "Total Company Results Highlights" section, which shows FY 2023 revenue growth of 9%.

This approach is a great way to get started, and for some use cases offers the best performance. However, there are some limitations.

  • You can only include a total of 100 pages across all provided documents in a request (we intend to increase this limit over time).
  • If you are using slide content as part of RAG, multimodal PDFs can cause problems in your embedding pipeline, since many embedding models accept only text.
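
For decks over the page limit, one workaround is to split the PDF and send each piece in its own request. Here is a minimal sketch, assuming the pypdf package is installed and that the 100-page figure above still applies; the helper names are hypothetical.

```python
import base64
import io


def page_batches(total_pages, limit=100):
    """Hypothetical helper: split 0-based page indices into ranges of at most `limit`."""
    return [
        range(start, min(start + limit, total_pages))
        for start in range(0, total_pages, limit)
    ]


def split_pdf_base64(path, limit=100):
    """Hypothetical helper: yield one base64-encoded PDF per batch of pages."""
    # Assumption: pypdf is installed. Imported here so page_batches runs without it.
    from pypdf import PdfReader, PdfWriter

    reader = PdfReader(path)
    for batch in page_batches(len(reader.pages), limit):
        writer = PdfWriter()
        for index in batch:
            writer.add_page(reader.pages[index])
        # Write the partial PDF to memory rather than to disk.
        buffer = io.BytesIO()
        writer.write(buffer)
        yield base64.b64encode(buffer.getvalue()).decode("utf-8")


print([(b.start, b.stop) for b in page_batches(230)])  # [(0, 100), (100, 200), (200, 230)]
```

Each request then sees only part of the deck, so questions that span batches need their answers combined afterward. Splitting also does nothing for the RAG limitation.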

Luckily, we can take advantage of Claude's vision capabilities to get a much higher quality representation of the slide deck in text form than normal pdf text extraction allows.

We find the best way to do this is to ask Claude to sequentially narrate the deck from start to finish, passing it the current slide and its prior narration. Let's see how.

# Define a prompt for narrating our slide deck.
# Adjust this prompt to the nature of the deck, but keep the structure largely the same.
prompt = """
You are the Twilio CFO, narrating your Q4 2023 earnings presentation.
The entire earnings presentation document is provided to you.
Please narrate this presentation from Twilio's Q4 2023 Earnings as if you were the presenter. Do not talk about any things, especially acronyms, if you are not exactly sure you know what they mean.
Do not leave any details un-narrated as some of your viewers are vision-impaired, so if you don't narrate every number they won't know the number.
Structure your response like this:
<narration>
<page_narration id=1>
[Your narration for page 1]
</page_narration>
<page_narration id=2>
[Your narration for page 2]
</page_narration>
... and so on for each page
</narration>
Use excruciating detail for each page, ensuring you describe every visual element and number present. Show the full response in a single message.
"""

messages = [
    {
        "role": "user",
        "content": [
            {
                "type": "document",
                "source": {
                    "type": "base64",
                    "media_type": "application/pdf",
                    "data": base64_string,
                },
            },
            {"type": "text", "text": prompt},
        ],
    }
]

# Now we use our prompt to narrate the entire deck. A full narration of this 27-page deck runs well
# past 20K output tokens, so this call gets a much larger max_tokens budget than our helper and
# streams the response (the SDK requires streaming for requests this long). We keep the final
# message so we can check stop_reason below. Note that this may take a few minutes to run.
with client.messages.stream(model=MODEL_NAME, max_tokens=32000, messages=messages) as stream:
    narration_response = stream.get_final_message()
completion = "".join(block.text for block in narration_response.content if block.type == "text")

import re

# Next we'll parse the response from Claude using regex.
pattern = r"<narration>(.*?)</narration>"
match = re.search(pattern, completion.strip(), re.DOTALL)
if match:
    narration = match.group(1)
else:
    raise ValueError(
        f"No complete <narration> block found (stop_reason={narration_response.stop_reason!r}). "
        "If stop_reason is 'max_tokens', the response was truncated: raise max_tokens above."
    )
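
The check above only confirms that the outer narration tags are closed. Since the prompt also asks for one page_narration tag per page, you could go a step further and split the narration by page to confirm none were skipped. This is a sketch with hypothetical helper names; it assumes Claude follows the requested tag format, possibly adding quotes around the id.

```python
import re

# Assumption: tags look like <page_narration id=1> or <page_narration id="1">.
PAGE_PATTERN = re.compile(
    r'<page_narration id="?(\d+)"?>(.*?)</page_narration>', re.DOTALL
)


def split_pages(narration):
    """Hypothetical helper: map each page id to its narration text."""
    return {int(page_id): text.strip() for page_id, text in PAGE_PATTERN.findall(narration)}


def missing_pages(pages, expected_count):
    """Hypothetical helper: list page ids from 1..expected_count with no narration."""
    return [n for n in range(1, expected_count + 1) if n not in pages]


# Placeholder narration in which page 2 was skipped.
sample = """
<page_narration id=1>Welcome.</page_narration>
<page_narration id="3">Guidance.</page_narration>
"""
print(missing_pages(split_pages(sample), 3))  # [2]
```

For this deck, missing_pages(split_pages(narration), 27) should come back empty if every page was narrated.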

Now that we have a text-based narration (far from perfect, but pretty good), we can use this deck in any text-only workflow, including vector search!
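
To show the shape of that workflow, here is a toy retrieval sketch. It swaps in bag-of-words counts with cosine similarity where a real system would call an embedding model, so it only matches shared words rather than meaning. The function names and sample chunks are hypothetical.

```python
import math
import re
from collections import Counter


def embed(text):
    """Stand-in for a real embedding model: count lowercase word tokens."""
    return Counter(re.findall(r"[a-z0-9]+", text.lower()))


def cosine(a, b):
    """Cosine similarity between two sparse count vectors."""
    dot = sum(count * b[token] for token, count in a.items())
    norm = math.sqrt(sum(v * v for v in a.values())) * math.sqrt(sum(v * v for v in b.values()))
    return dot / norm if norm else 0.0


def search(query, chunks, k=1):
    """Hypothetical helper: return the k chunks most similar to the query."""
    query_vector = embed(query)
    return sorted(chunks, key=lambda c: cosine(query_vector, embed(c)), reverse=True)[:k]


# Illustrative chunks, one per slide.
chunks = [
    "Welcome to the earnings call.",
    "Segment revenue in Q4 2023 was $75 million.",
    "Q1 2024 guidance projects growth of 2-3% year-over-year.",
]
print(search("What was Segment revenue?", chunks))
# ['Segment revenue in Q4 2023 was $75 million.']
```

Chunking by slide is a natural fit here: narration.split("</page_narration>") gives roughly one chunk per page, and you can pass only the top matches to Claude instead of the full narration.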

As a final sanity check, let's ask a few questions of our narration-only setup!

questions = [
    "What percentage of q4 total revenue was the Segment business line?",
    "Has the rate of growth of quarterly revenue been increasing or decreasing? Give just an answer.",
    "What was acquisition revenue for the year ended december 31, 2023 (including negative revenues)?",
]

for index, question in enumerate(questions):
    prompt = f"""You are an expert financial analyst analyzing a transcript of Twilio's earnings call.
Here is the transcript:
<transcript>
{narration}
</transcript>
Please answer the following question:
<question>
{question}
</question>"""
    messages = [{"role": "user", "content": [{"type": "text", "text": prompt}]}]
    print(f"\n----------Question {index + 1}----------")
    print(get_completion(messages))

----------Question 1----------
Let me calculate this:

Segment revenue in Q4 2023: $75 million
Total revenue in Q4 2023: $1,076 million

$75M ÷ $1,076M = 0.0697 or approximately 7%

Therefore, the Segment business line represented approximately 7% of Twilio's total Q4 2023 revenue.

----------Question 2----------
Decreasing. The transcript shows Q4 2023 revenue growth was 5% year-over-year, while for the full year 2023 revenue growth was 9% year-over-year, indicating a slowing growth rate. Additionally, the Q1 2024 guidance projects even lower growth of 2-3% year-over-year, confirming the declining trend.

----------Question 3----------
Let me help calculate the acquisition revenue for 2023.

From the transcript, we can see:
- Total revenue for 2023: $4,154 million
- Organic revenue for 2023: $4,146 million

Therefore, acquisition revenue would be:
Total Revenue - Organic Revenue = $4,154M - $4,146M = $8 million

So the acquisition revenue for the year ended December 31, 2023 was $8 million.

This can be verified by the fact that the difference between total revenue growth (9%) and organic revenue growth (10%) also suggests a small contribution from acquisitions.
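
It can help to recompute Claude's arithmetic from the figures it quoted. The sketch below does that and also tests the closing "verification" in answer 3. It assumes each growth rate is this year's revenue divided by the matching prior-year revenue, minus one; because the rates are rounded, the implied prior-year figures are rough estimates, not reported numbers.

```python
# Figures quoted in Claude's answers above, in millions of dollars.
segment_q4, total_q4 = 75, 1076
total_2023, organic_2023 = 4154, 4146

segment_share = segment_q4 / total_q4
gap_2023 = total_2023 - organic_2023
print(f"{segment_share:.1%}")  # 7.0%
print(gap_2023)  # 8

# Assumption: growth = current / prior - 1, so prior = current / (1 + growth).
implied_total_2022 = total_2023 / 1.09
implied_organic_2022 = organic_2023 / 1.10
print(round(implied_total_2022), round(implied_organic_2022))  # 3811 3769
```

The subtraction checks out, but the growth rates do not confirm it. Under this assumption the two rates are measured against different prior-year bases, so organic growth exceeding total growth points to a smaller organic base in the prior year rather than to the $8 million gap.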

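The narration alone gave Claude enough detail to answer all three questions, though derived figures like the $8 million in question 3 are worth checking against the original slides. With these techniques in hand, you are ready to start applying models to chart- and graph-heavy content like slide decks.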
