Claude Cookbook

Using Haiku as a sub-agent

Analyze financial reports using Haiku sub-agents for extraction and Opus for synthesis.

Alex Albert
@alexalbertt
Published on March 13, 2024

In this recipe, we'll analyze Apple's 2023 earnings reports by using Claude Haiku 5.5 sub-agents to extract the relevant information from each earnings release PDF. We'll then use Claude Opus 5.5 to answer our question and create a matplotlib graph to accompany its response.

Step 1: Set up the environment

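First, let's install the required libraries and set up the Claude API client. When created without arguments, the client reads your API key from the ANTHROPIC_API_KEY environment variable.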

%pip install anthropic IPython PyMuPDF matplotlib requests Pillow

# Import the required libraries
import base64
import io
import os
from concurrent.futures import ThreadPoolExecutor

import fitz  # PyMuPDF
import requests
from anthropic import Anthropic
from PIL import Image

# Set up the Claude API client
client = Anthropic()
MODEL_NAME = "claude-haiku-5-5"  # Model used for the sub-agents

Step 2: Gather our documents and ask a question

For this example, we'll use all four of Apple's quarterly financial statements from the 2023 financial year and ask how net sales changed over the year.

# List of Apple's earnings release PDF URLs
pdf_urls = [
    "https://www.apple.com/newsroom/pdfs/fy2023-q4/FY23_Q4_Consolidated_Financial_Statements.pdf",
    "https://www.apple.com/newsroom/pdfs/fy2023-q3/FY23_Q3_Consolidated_Financial_Statements.pdf",
    "https://www.apple.com/newsroom/pdfs/FY23_Q2_Consolidated_Financial_Statements.pdf",
    "https://www.apple.com/newsroom/pdfs/FY23_Q1_Consolidated_Financial_Statements.pdf",
]

# User's question
QUESTION = "How did Apple's net sales change quarter to quarter in the 2023 financial year and what were the key contributors to the changes?"

Step 3: Download and convert PDFs to images

Next, we'll define functions to download the earnings release PDFs and convert them to base64-encoded PNG images. These PDFs are full of tables that traditional PDF parsers struggle to read, so it's easier to convert each page to an image and pass the images to Haiku.

The download_pdf function downloads a PDF file from a given URL and saves it to the specified folder. The pdf_to_base64_pngs function converts a PDF to a list of base64-encoded PNG images.
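
The conversion renders each page at 300 DPI and then shrinks it to fit within 1024 x 1024 pixels, so Haiku sees less detail than the 300 DPI figure suggests. Here is a minimal sketch of that arithmetic, assuming US Letter pages (612 x 792 points). The rendered_size helper is hypothetical and only approximates the rounding done by PyMuPDF and Pillow.

```python
def rendered_size(width_pt, height_pt, dpi=300, max_size=(1024, 1024)):
    """Hypothetical helper: estimate page size before and after the thumbnail step."""
    zoom = dpi / 72  # PDF coordinates use 72 points per inch
    full = (round(width_pt * zoom), round(height_pt * zoom))
    # Keep the aspect ratio and never enlarge, as Image.thumbnail does
    scale = min(max_size[0] / full[0], max_size[1] / full[1], 1.0)
    shrunk = (round(full[0] * scale), round(full[1] * scale))
    return full, shrunk, dpi * scale


# Assumption: US Letter page, 8.5 x 11 inches
full, shrunk, effective_dpi = rendered_size(612, 792)
print(full, shrunk, round(effective_dpi))  # (2550, 3300) (791, 1024) 93
```

Under that assumption the effective resolution is about 93 DPI. If small table digits are misread, max_size is likely the setting to raise rather than the render DPI.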

# Function to download a PDF file from a URL and save it to a specified folder
def download_pdf(url, folder):
response = requests.get(url, timeout=60)
if response.status_code == 200:
file_name = os.path.join(folder, url.split("/")[-1])
with open(file_name, "wb") as file:
file.write(response.content)
return file_name
else:
print(f"Failed to download PDF from {url}")
return None
# Define the function to convert a PDF to a list of base64-encoded PNG images
def pdf_to_base64_pngs(pdf_path, quality=75, max_size=(1024, 1024)):
# Open the PDF file
doc = fitz.open(pdf_path)
base64_encoded_pngs = []
# Iterate through each page of the PDF
for page_num in range(doc.page_count):
# Load the page
page = doc.load_page(page_num)
# Render the page as a PNG image
pix = page.get_pixmap(matrix=fitz.Matrix(300 / 72, 300 / 72))
# Convert the pixmap to a PIL Image
image = Image.frombytes("RGB", [pix.width, pix.height], pix.samples)
# Resize the image if it exceeds the maximum size
if image.size[0] > max_size[0] or image.size[1] > max_size[1]:
image.thumbnail(max_size, Image.Resampling.LANCZOS)
# Convert the PIL Image to base64-encoded PNG
image_data = io.BytesIO()
image.save(image_data, format="PNG", optimize=True, quality=quality)
image_data.seek(0)
base64_encoded = base64.b64encode(image_data.getvalue()).decode("utf-8")
base64_encoded_pngs.append(base64_encoded)
# Close the PDF document
doc.close()
return base64_encoded_pngs
# Folder to save the downloaded PDFs
folder = "../images/using_sub_agents"
# Create the directory if it doesn't exist
os.makedirs(folder, exist_ok=True)
# Download the PDFs concurrently
with ThreadPoolExecutor() as executor:
pdf_paths = list(executor.map(download_pdf, pdf_urls, [folder] * len(pdf_urls)))
# Remove any None values (failed downloads) from pdf_paths
pdf_paths = [path for path in pdf_paths if path is not None]

We use ThreadPoolExecutor to download the PDFs concurrently and store the file paths in pdf_paths.
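
Dropping failed downloads lets the notebook continue with a missing quarter, which would distort a quarter-to-quarter comparison. One possible alternative, sketched here, stops as soon as any PDF is missing. It relies on executor.map returning results in input order. The download_all and fake_download functions are hypothetical; fake_download stands in for download_pdf so the sketch runs offline.

```python
from concurrent.futures import ThreadPoolExecutor


def download_all(urls, folder, download):
    """Hypothetical helper: download concurrently and raise if any file is missing."""
    with ThreadPoolExecutor() as executor:
        # map yields results in input order, so zip can pair each URL with its result
        results = list(executor.map(download, urls, [folder] * len(urls)))
    failed = [url for url, path in zip(urls, results) if path is None]
    if failed:
        raise RuntimeError(f"Missing PDFs: {failed}")
    return results


def fake_download(url, folder):
    """Hypothetical stand-in for download_pdf that pretends Q2 is unavailable."""
    return None if "Q2" in url else f"{folder}/{url}"


paths = download_all(["Q4.pdf", "Q3.pdf"], "pdfs", fake_download)
print(paths)  # ['pdfs/Q4.pdf', 'pdfs/Q3.pdf']
```

In the notebook, the equivalent call would be download_all(pdf_urls, folder, download_pdf).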

Step 4: Generate a specific prompt for Haiku using Opus

Let's use Opus as an orchestrator and have it write a single extraction prompt, based on the user's question, that every Haiku sub-agent will receive.

def generate_haiku_prompt(question):
    messages = [
        {
            "role": "user",
            "content": [
                {
                    "type": "text",
                    "text": f"Based on the following question, please generate a specific prompt for an LLM sub-agent to extract relevant information from an earnings report PDF. Each sub-agent only has access to a single quarter's earnings report. Output only the prompt and nothing else.\n\nQuestion: {question}",
                }
            ],
        }
    ]

    response = client.messages.create(model="claude-opus-5-5", max_tokens=2048, messages=messages)

    # Keep only the text blocks from the response
    return "".join(block.text for block in response.content if block.type == "text")


haiku_prompt = generate_haiku_prompt(QUESTION)
print(haiku_prompt)

You are analyzing a single Apple Inc. earnings document, such as a Form 10-Q, a Form 10-K, or a quarterly earnings press release. Your output will be combined with other agents' extractions from the other quarters of Apple's fiscal year 2023 to answer this question: "How did Apple's net sales change quarter to quarter in the 2023 financial year and what were the key contributors to the changes?"

Apple's fiscal year 2023 ran from September 25, 2022 to September 30, 2023:
- Q1 FY23 ended December 31, 2022
- Q2 FY23 ended April 1, 2023
- Q3 FY23 ended July 1, 2023
- Q4 FY23 ended September 30, 2023 (usually reported in the Form 10-K or the Q4 press release)

Extract only information stated in your document. Do not estimate or use outside knowledge. If something is missing, write "Not reported in this document."

**1. Document identification**
- Document type (10-Q, 10-K, or press release) and filing or release date.
- The fiscal quarter covered and its exact period-end date.
- If the document covers the full year (e.g., a 10-K), note this. Extract any Q4-specific figures stated. If only annual and year-to-date figures appear, report them and clearly label them as such. Do not derive Q4 values yourself.

**2. Total net sales for the quarter**
- Total net sales for the current quarter, with units (e.g., millions of USD).
- Total net sales for the same quarter of the prior year.
- Dollar change and percentage change, exactly as reported.
- Any year-to-date totals, labeled as year-to-date.

**3. Net sales by category (current quarter vs. prior-year quarter, with % change)**
- iPhone
- Mac
- iPad
- Wearables, Home and Accessories
- Services
- Total Products vs. total Services, if reported separately

**4. Net sales by reportable segment (current quarter vs. prior-year quarter, with % change)**
- Americas
- Europe
- Greater China
- Japan
- Rest of Asia Pacific

**5. Key contributors to changes in net sales**
Extract management's stated explanations, quoting or closely paraphrasing the text from MD&A, segment discussion, or press release commentary. Include:
- Drivers of increases or decreases for each product category and Services, such as product launches, product mix, demand, pricing, or growth in advertising, cloud, App Store, or payment services.
- Drivers for each geographic segment.
- Foreign currency impacts, including any quantified effect or constant-currency figures.
- Supply chain disruptions, production constraints, or COVID-related effects (e.g., iPhone 14 Pro production issues in China).
- Macroeconomic factors, such as inflation, interest rates, or consumer spending.
- Comparisons that are difficult because of timing differences (e.g., a 14-week vs. 13-week quarter, or the timing of product launches).
- Any other factor management cites as material to net sales performance.

**6. Supplementary context (if available)**
- Gross margin for Products, Services, and in total, with percentages.
- Any forward-looking commentary or guidance about upcoming net sales.
- Notable product or service launches during the quarter.
- Any sequential (quarter-over-quarter) comparisons the document itself states.

**Output format**
- Use clear headings matching the sections above.
- Present numerical data in tables with the columns: Metric | Current Quarter | Prior-Year Quarter | $ Change | % Change.
- Keep all figures exactly as reported, with units and period labels.
- Include page or section references for key figures and explanations where possible.
- End with a 3–5 sentence summary of the most important net sales drivers for this quarter, based only on the document.
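
Opus never sees the PDFs, so its prompt asks for MD&A commentary and guidance that, as the sub-agents report in Step 5, these statements don't contain. One way to narrow the prompt might be to tell the orchestrator what each document holds. This is a minimal sketch: build_orchestrator_messages and the added wording are hypothetical, and the description of the contents is taken from the sub-agents' own notes.

```python
def build_orchestrator_messages(question, document_description):
    """Hypothetical helper: add a description of the PDFs to the orchestrator request."""
    text = (
        "Based on the following question, please generate a specific prompt for an LLM "
        "sub-agent to extract relevant information from an earnings report PDF. "
        "Each sub-agent only has access to a single quarter's earnings report. "
        # The next two sentences are the illustrative addition
        f"Each PDF contains only: {document_description}. "
        "Do not ask for sections outside that list. "
        "Output only the prompt and nothing else.\n\n"
        f"Question: {question}"
    )
    return [{"role": "user", "content": [{"type": "text", "text": text}]}]


# Assumption: description based on what the sub-agents report finding in the PDFs
messages = build_orchestrator_messages(
    "How did net sales change quarter to quarter?",
    "statements of operations, balance sheets, and statements of cash flows",
)
print(messages[0]["content"][0]["text"])
```

The returned list has the same shape as the messages variable in generate_haiku_prompt, so it could be passed to client.messages.create in its place.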

Step 5: Extract information from PDFs

Now, let's extract information from the PDFs using Haiku sub-agents, each receiving one PDF's page images and the prompt Opus wrote. We wrap each sub-agent's output in an XML tag labeled with its quarter.
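
The quarter label comes from the second underscore-separated field of the file name, which works for these four files but gives a wrong label without warning if the naming changes. A slightly stricter sketch, assuming file names contain a token like _Q4_, could match the quarter explicitly. The quarter_label and wrap_info helpers are hypothetical.

```python
import os
import re


def quarter_label(pdf_path):
    """Hypothetical helper: read a label such as Q4 from the file name."""
    # Assumption: the name contains _Q1_ through _Q4_, as Apple's FY23 files do
    match = re.search(r"_(Q[1-4])_", os.path.basename(pdf_path))
    if match is None:
        raise ValueError(f"No quarter found in {pdf_path}")
    return match.group(1)


def wrap_info(text, pdf_path):
    """Hypothetical helper: wrap one sub-agent's output in a labeled info tag."""
    return f'<info quarter="{quarter_label(pdf_path)}">{text}</info>\n'


path = "../images/using_sub_agents/FY23_Q4_Consolidated_Financial_Statements.pdf"
print(quarter_label(path))  # Q4
```

Raising on an unrecognized name keeps a mislabeled quarter from reaching Opus.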

def extract_info(pdf_path, haiku_prompt):
base64_encoded_pngs = pdf_to_base64_pngs(pdf_path)
messages = [
{
"role": "user",
"content": [
*[
{
"type": "image",
"source": {
"type": "base64",
"media_type": "image/png",
"data": base64_encoded_png,
},
}
for base64_encoded_png in base64_encoded_pngs
],
{"type": "text", "text": haiku_prompt},
],
}
]
response = client.messages.create(model=MODEL_NAME, max_tokens=2048, messages=messages)
return "".join(block.text for block in response.content if block.type == "text"), pdf_path
def process_pdf(pdf_path):
return extract_info(pdf_path, haiku_prompt)
# Process the PDFs concurrently with Haiku sub-agent models
with ThreadPoolExecutor() as executor:
extracted_info_list = list(executor.map(process_pdf, pdf_paths))
extracted_info = ""
# Display the extracted information from each model call
for info in extracted_info_list:
extracted_info += (
'<info quarter="' + info[1].split("/")[-1].split("_")[1] + '">' + info[0] + "</info>\n"
)
print(extracted_info)
<info quarter="Q4"># Apple Inc. Earnings Analysis: Q4 FY23 (Three Months Ended September 30, 2023)

## 1. Document Identification

**Document Type:** Condensed Consolidated Statements of Operations and Balance Sheets (Unaudited) and Condensed Consolidated Statements of Cash Flows (Unaudited)

**Filing/Release Date:** Not explicitly stated in the provided document pages. The document shows financial data as of and for periods ended September 30, 2023 and September 24, 2022.

**Fiscal Quarter Covered:** Q4 FY23 (Three Months Ended September 30, 2023)

**Period-End Date:** September 30, 2023

**Full-Year Data:** The document also presents twelve-month data ended September 30, 2023 and September 24, 2022, representing the full fiscal year 2023.

**Note:** This appears to be extracted from a Form 10-K or earnings release, as it presents both quarterly and full-year financial statements.

---

## 2. Total Net Sales for the Quarter

| Metric | Q4 FY23 (Sept 30, 2023) | Q4 FY22 (Sept 24, 2022) | $ Change | % Change |
|--------|-------------------------|-------------------------|-----------|-----------|
| **Total Net Sales** | $89,498 million | $90,146 million | $(648) million | (0.7%) |

**Year-to-Date (Full Fiscal Year 2023):**

| Metric | FY 2023 (12 months ended Sept 30, 2023) | FY 2022 (12 months ended Sept 24, 2022) | $ Change | % Change |
|--------|------------------------------------------|------------------------------------------|-----------|-----------|
| **Total Net Sales** | $383,285 million | $394,328 million | $(11,043) million | (2.8%) |

---

## 3. Net Sales by Category (Current Quarter vs. Prior-Year Quarter)

### Q4 FY23 vs. Q4 FY22 (Three Months Ended September 30, 2023 vs. September 24, 2022)

| Product Category | Q4 FY23 | Q4 FY22 | $ Change | % Change |
|------------------|---------|---------|-----------|-----------|
| **iPhone** | $43,805 million | $42,626 million | $1,179 million | 2.8% |
| **Mac** | $7,614 million | $11,508 million | $(3,894) million | (33.8%) |
| **iPad** | $6,443 million | $7,174 million | $(731) million | (10.2%) |
| **Wearables, Home and Accessories** | $9,322 million | $9,650 million | $(328) million | (3.4%) |
| **Services** | $22,314 million | $19,188 million | $3,126 million | 16.3% |
| **Total Net Sales** | $89,498 million | $90,146 million | $(648) million | (0.7%) |

### Products vs. Services Breakdown (Q4 FY23 vs. Q4 FY22)

| Category | Q4 FY23 | Q4 FY22 | $ Change | % Change |
|----------|---------|---------|-----------|-----------|
| **Total Products** | $67,184 million | $70,958 million | $(3,774) million | (5.3%) |
| **Total Services** | $22,314 million | $19,188 million | $3,126 million | 16.3% |

### Full Fiscal Year 2023 by Category (12 Months Ended Sept 30, 2023 vs. Sept 24, 2022)

| Product Category | FY 2023 | FY 2022 | $ Change | % Change |
|------------------|---------|---------|-----------|-----------|
| **iPhone** | $200,583 million | $205,489 million | $(4,906) million | (2.4%) |
| **Mac** | $29,357 million | $40,177 million | $(10,820) million | (26.9%) |
| **iPad** | $28,300 million | $29,292 million | $(992) million | (3.4%) |
| **Wearables, Home and Accessories** | $39,845 million | $41,241 million | $(1,396) million | (3.4%) |
| **Services** | $85,200 million | $78,129 million | $7,071 million | 9.1% |
| **Total Net Sales** | $383,285 million | $394,328 million | $(11,043) million | (2.8%) |

### Products vs. Services Breakdown (Full Year FY 2023 vs. FY 2022)

| Category | FY 2023 | FY 2022 | $ Change | % Change |
|----------|---------|---------|-----------|-----------|
| **Total Products** | $298,085 million | $316,199 million | $(18,114) million | (5.7%) |
| **Total Services** | $85,200 million | $78,129 million | $7,071 million | 9.1% |

---

## 4. Net Sales by Reportable Segment (Current Quarter vs. Prior-Year Quarter)

### Q4 FY23 vs. Q4 FY22 (Three Months Ended September 30, 2023 vs. September 24, 2022)

| Geographic Segment | Q4 FY23 | Q4 FY22 | $ Change | % Change |
|--------------------|---------|---------|-----------|-----------|
| **Americas** | $40,115 million | $39,808 million | $307 million | 0.8% |
| **Europe** | $22,463 million | $22,795 million | $(332) million | (1.5%) |
| **Greater China** | $15,084 million | $15,470 million | $(386) million | (2.5%) |
| **Japan** | $5,505 million | $5,700 million | $(195) million | (3.4%) |
| **Rest of Asia Pacific** | $6,331 million | $6,373 million | $(42) million | (0.7%) |
| **Total Net Sales** | $89,498 million | $90,146 million | $(648) million | (0.7%) |

### Full Fiscal Year 2023 by Segment (12 Months Ended Sept 30, 2023 vs. Sept 24, 2022)

| Geographic Segment | FY 2023 | FY 2022 | $ Change | % Change |
|--------------------|---------|---------|-----------|-----------|
| **Americas** | $162,560 million | $169,658 million | $(7,098) million | (4.2%) |
| **Europe** | $94,294 million | $95,118 million | $(824) million | (0.9%) |
| **Greater China** | $72,559 million | $74,200 million | $(1,641) million | (2.2%) |
| **Japan** | $24,257 million | $25,977 million | $(1,720) million | (6.6%) |
| **Rest of Asia Pacific** | $29,615 million | $29,375 million | $240 million | 0.8% |
| **Total Net Sales** | $383,285 million | $394,328 million | $(11,043) million | (2.8%) |

---

## 5. Key Contributors to Changes in Net Sales

**Not reported in this document.**

The extracted pages contain only the condensed consolidated financial statements (Statement of Operations, Balance Sheet, and Cash Flows). These pages do not include Management's Discussion and Analysis (MD&A), segment commentary, or management's narrative explanations of the drivers behind the changes in net sales. 

To obtain the key contributors and drivers for Q4 FY23 and the full fiscal year 2023, the MD&A section of the Form 10-K or the earnings press release would need to be reviewed.

---

## 6. Supplementary Context

### Gross Margin Analysis

**Q4 FY23 vs. Q4 FY22 (Three Months</info>
<info quarter="Q3"># Apple Inc. Earnings Analysis – Q3 FY2023

## 1. Document Identification

**Document Type:** Condensed Consolidated Statements (10-Q excerpt)  
**Filing/Release Date:** Not explicitly stated in the provided document excerpt  
**Fiscal Quarter Covered:** Q3 FY2023  
**Period-End Date:** July 1, 2023  
**Document Scope:** Quarterly statements (unaudited); also includes nine-month year-to-date comparisons

---

## 2. Total Net Sales for the Quarter

| Metric | Q3 FY2023 (Jul 1, 2023) | Q3 FY2022 (Jun 25, 2022) | $ Change | % Change |
|--------|------------------------|------------------------|----------|----------|
| **Total Net Sales** | $81,797 million | $82,959 million | $(1,162) million | (1.4%) |

**Year-to-Date (Nine Months Ended):**

| Metric | 9M FY2023 (Jul 1, 2023) | 9M FY2022 (Jun 25, 2022) | $ Change | % Change |
|--------|------------------------|------------------------|----------|----------|
| **Total Net Sales** | $293,787 million | $304,182 million | $(10,395) million | (3.4%) |

**Key Observation:** Q3 FY2023 net sales declined slightly year-over-year, with nine-month sales also down compared to the prior-year period.

---

## 3. Net Sales by Category (Current Quarter vs. Prior-Year Quarter)

| Category | Q3 FY2023 (Jul 1, 2023) | Q3 FY2022 (Jun 25, 2022) | $ Change | % Change |
|----------|------------------------|------------------------|----------|----------|
| **iPhone** | $39,669 million | $40,665 million | $(996) million | (2.4%) |
| **Mac** | $6,840 million | $7,382 million | $(542) million | (7.3%) |
| **iPad** | $5,791 million | $7,224 million | $(1,433) million | (19.8%) |
| **Wearables, Home and Accessories** | $8,284 million | $8,084 million | $200 million | 2.5% |
| **Services** | $21,213 million | $19,604 million | $1,609 million | 8.2% |
| **Total Products** | $60,584 million | $63,355 million | $(2,771) million | (4.4%) |

**Year-to-Date (Nine Months Ended):**

| Category | 9M FY2023 (Jul 1, 2023) | 9M FY2022 (Jun 25, 2022) | $ Change | % Change |
|----------|------------------------|------------------------|----------|----------|
| **iPhone** | $156,778 million | $162,863 million | $(6,085) million | (3.7%) |
| **Mac** | $21,743 million | $28,669 million | $(6,926) million | (24.2%) |
| **iPad** | $21,857 million | $22,118 million | $(261) million | (1.2%) |
| **Wearables, Home and Accessories** | $30,523 million | $31,591 million | $(1,068) million | (3.4%) |
| **Services** | $62,886 million | $58,941 million | $3,945 million | 6.7% |
| **Total Products** | $230,901 million | $245,241 million | $(14,340) million | (5.9%) |

---

## 4. Net Sales by Reportable Segment (Current Quarter vs. Prior-Year Quarter)

| Segment | Q3 FY2023 (Jul 1, 2023) | Q3 FY2022 (Jun 25, 2022) | $ Change | % Change |
|---------|------------------------|------------------------|----------|----------|
| **Americas** | $35,383 million | $37,472 million | $(2,089) million | (5.6%) |
| **Europe** | $20,205 million | $19,287 million | $918 million | 4.8% |
| **Greater China** | $15,758 million | $14,604 million | $1,154 million | 7.9% |
| **Japan** | $4,821 million | $5,446 million | $(625) million | (11.5%) |
| **Rest of Asia Pacific** | $5,630 million | $6,150 million | $(520) million | (8.5%) |
| **Total Net Sales** | $81,797 million | $82,959 million | $(1,162) million | (1.4%) |

**Year-to-Date (Nine Months Ended):**

| Segment | 9M FY2023 (Jul 1, 2023) | 9M FY2022 (Jun 25, 2022) | $ Change | % Change |
|---------|------------------------|------------------------|----------|----------|
| **Americas** | $122,445 million | $129,850 million | $(7,405) million | (5.7%) |
| **Europe** | $71,831 million | $72,323 million | $(492) million | (0.7%) |
| **Greater China** | $57,475 million | $58,730 million | $(1,255) million | (2.1%) |
| **Japan** | $18,752 million | $20,277 million | $(1,525) million | (7.5%) |
| **Rest of Asia Pacific** | $23,284 million | $23,002 million | $282 million | 1.2% |
| **Total Net Sales** | $293,787 million | $304,182 million | $(10,395) million | (3.4%) |

---

## 5. Key Contributors to Changes in Net Sales

**Not reported in this document.**

The provided excerpts contain only the Condensed Consolidated Statements of Operations, Balance Sheets, and Cash Flows. They do not include the Management's Discussion and Analysis (MD&A) section, segment commentary, or press release narrative where management typically explains the drivers of changes in net sales by category and geography.

To identify the specific factors contributing to the year-over-year declines in iPhone, Mac, iPad, and the overall product category—as well as the 8.2% growth in Services and the mixed geographic performance—reference to the full Form 10-Q or earnings release commentary would be required.

---

## 6. Supplementary Context

### Gross Margin

| Metric | Q3 FY2023 | Q3 FY2022 | 9M FY2023 | 9M FY2022 |
|--------|-----------|-----------|----------|-----------|
| **Total Gross Margin (%)** | 44.5% | 43.3% | 43.9% | 43.6% |

**Calculation:** Gross margin = (Total net sales − Total cost of sales) / Total net sales

- Q3 FY2023: ($81,797 − $45,384) / $81,797 = 44.5%
- Q3 FY2022: ($82,959 − $47,074) / $82,959 = 43.3%

**Forward-Looking Commentary, Product Launches, or Guidance:**

**Not reported in this document.**

The provided statements do not contain MD&A commentary, forward guidance, or product launch information.

---

## Summary

In Q3 FY2023 (ended July 1, 2023), Apple's total net sales declined 1.4% year-over-year to $81,797 million, driven primarily by weakness in Products (down 4.4%), particularly iPad (−19.8%), Mac (−7.3%), and iPhone (−2.4%), which were only partially offset by strong Services growth of 8.2%. Geographically, the Americas and Japan declined significantly (−5.6% and −11.5%, respectively), while Greater China and Europe showed growth (7.9% and 4.8%, respectively). Gross margin expanded to 44.5% from 43.3% in the prior-year quarter. The nine-month year</info>
<info quarter="Q2"># Apple Inc. – Q2 FY2023 Earnings Document Analysis

## 1. Document Identification

**Document Type:** Form 10-Q (Condensed Consolidated Financial Statements and related disclosures)

**Filing Date:** The document is dated as of April 1, 2023 (quarter end)

**Fiscal Quarter Covered:** Q2 FY2023, ended April 1, 2023
- Apple's fiscal year 2023 runs from September 25, 2022 to September 30, 2023
- This quarter covers the period from January 1, 2023 (or the end of Q1 FY23 on December 31, 2022) through April 1, 2023

**Full-Year Note:** This document contains only six-month (year-to-date) and quarterly data; it is not a full-year 10-K. Q4 FY2023 figures are not available in this document.

---

## 2. Total Net Sales for the Quarter

| Metric | Q2 FY2023 (Apr 1, 2023) | Q2 FY2022 (Mar 26, 2022) | $ Change | % Change |
|--------|-------------------------|-------------------------|----------|----------|
| **Total Net Sales** | $94,836 million | $97,278 million | $(2,442) million | (2.5%) |

**Year-to-Date (Six Months Ended):**

| Metric | Six Months Ended Apr 1, 2023 | Six Months Ended Mar 26, 2022 | $ Change | % Change |
|--------|------------------------------|------------------------------|----------|----------|
| **Total Net Sales** | $211,990 million | $221,223 million | $(9,233) million | (4.2%) |

---

## 3. Net Sales by Category (Current Quarter vs. Prior-Year Quarter)

| Category | Q2 FY2023 | Q2 FY2022 | $ Change | % Change |
|----------|-----------|-----------|----------|----------|
| **iPhone** | $51,334 million | $50,570 million | $764 million | 1.5% |
| **Mac** | $7,168 million | $10,435 million | $(3,267) million | (31.3%) |
| **iPad** | $6,670 million | $7,646 million | $(976) million | (12.8%) |
| **Wearables, Home and Accessories** | $8,757 million | $8,806 million | $(49) million | (0.6%) |
| **Services** | $20,907 million | $19,821 million | $1,086 million | 5.5% |
| **Total Net Sales** | $94,836 million | $97,278 million | $(2,442) million | (2.5%) |

**Products vs. Services Breakdown:**

| Category | Q2 FY2023 | Q2 FY2022 | $ Change | % Change |
|----------|-----------|-----------|----------|----------|
| **Total Products** | $73,929 million | $77,457 million | $(3,528) million | (4.6%) |
| **Total Services** | $20,907 million | $19,821 million | $1,086 million | 5.5% |

**Year-to-Date (Six Months Ended):**

| Category | Six Months Ended Apr 1, 2023 | Six Months Ended Mar 26, 2022 | $ Change | % Change |
|----------|------------------------------|------------------------------|----------|----------|
| **iPhone** | $117,109 million | $122,198 million | $(5,089) million | (4.2%) |
| **Mac** | $14,903 million | $21,287 million | $(6,384) million | (30.0%) |
| **iPad** | $16,066 million | $14,894 million | $1,172 million | 7.9% |
| **Wearables, Home and Accessories** | $22,239 million | $23,507 million | $(1,268) million | (5.4%) |
| **Services** | $41,673 million | $39,337 million | $2,336 million | 5.9% |
| **Total Net Sales** | $211,990 million | $221,223 million | $(9,233) million | (4.2%) |

---

## 4. Net Sales by Reportable Segment (Current Quarter vs. Prior-Year Quarter)

| Segment | Q2 FY2023 | Q2 FY2022 | $ Change | % Change |
|---------|-----------|-----------|----------|----------|
| **Americas** | $37,784 million | $40,882 million | $(3,098) million | (7.6%) |
| **Europe** | $23,945 million | $23,287 million | $658 million | 2.8% |
| **Greater China** | $17,812 million | $18,343 million | $(531) million | (2.9%) |
| **Japan** | $7,176 million | $7,724 million | $(548) million | (7.1%) |
| **Rest of Asia Pacific** | $8,119 million | $7,042 million | $1,077 million | 15.3% |
| **Total Net Sales** | $94,836 million | $97,278 million | $(2,442) million | (2.5%) |

**Year-to-Date (Six Months Ended):**

| Segment | Six Months Ended Apr 1, 2023 | Six Months Ended Mar 26, 2022 | $ Change | % Change |
|---------|------------------------------|------------------------------|----------|----------|
| **Americas** | $87,062 million | $92,378 million | $(5,316) million | (5.8%) |
| **Europe** | $51,626 million | $53,036 million | $(1,410) million | (2.7%) |
| **Greater China** | $41,717 million | $44,126 million | $(2,409) million | (5.5%) |
| **Japan** | $13,931 million | $14,831 million | $(900) million | (6.1%) |
| **Rest of Asia Pacific** | $17,654 million | $16,852 million | $802 million | 4.8% |
| **Total Net Sales** | $211,990 million | $221,223 million | $(9,233) million | (4.2%) |

---

## 5. Key Contributors to Changes in Net Sales

**Important Note:** The provided document contains **condensed consolidated financial statements** (balance sheet, income statement, and cash flow statement) but does **not include Management's Discussion and Analysis (MD&A)** section or management commentary that typically explains the drivers of sales changes. Therefore, the specific qualitative factors cited by management are **not available in this document**.

Based on the financial data presented:

### Product Category Performance:
- **iPhone:** Modest growth of 1.5% in Q2 FY2023 vs. Q2 FY2022 ($51.3B vs. $50.6B), despite overall net sales decline. Year-to-date, iPhone sales declined 4.2% to $117.1B.
- **Mac:** Significant decline of 31.3% in Q2 ($7.2B vs. $10.4B) and 30.0% year-to-date ($14.9B vs. $21.3B). This is the largest driver of the overall net sales decline.
- **iPad:** Declined 12.8% in Q2 ($6.7B vs. $7.6B) but showed recovery year-to-date with 7.9% growth ($16.1B vs. $14.9B).
- **Wearables, Home and Accessories:** Relatively flat in Q2 (down 0.6%) and down 5.4% year-to-date.
- **Services:** Positive growth of 5.5% in Q2 ($20.9B vs. $19.8B) and 5.9% year-to-date ($41.7B vs. $39.3B).

### Geographic Segment Performance:
- **Americas:** Declined 7.6% in Q2 ($37.8B vs. $40.</info>
<info quarter="Q1"># Apple Inc. Earnings Extract – Q1 FY2023

## 1. Document Identification

- **Document type:** Unaudited Condensed Consolidated Statements (quarterly earnings report)
- **Filing/release date:** Not explicitly stated in the provided documents; however, the statements are dated for the three months ended December 31, 2022
- **Fiscal quarter covered:** Q1 FY2023
- **Period-end date:** December 31, 2022
- **Prior-year comparison period:** Three months ended December 25, 2021
- **Note:** This document does not cover the full fiscal year. It presents only Q1 FY2023 results and does not include Q4 FY2023 or full-year figures.

---

## 2. Total Net Sales for the Quarter

| Metric | Current Quarter (Dec 31, 2022) | Prior-Year Quarter (Dec 25, 2021) | $ Change | % Change |
|--------|--------------------------------|-----------------------------------|----------|----------|
| **Total net sales** | $117,154 million | $123,945 million | $(6,791) million | (5.5%) |

**Source:** Condensed Consolidated Statements of Operations (Unaudited), three months ended December 31, 2022 and December 25, 2021.

---

## 3. Net Sales by Category (Current Quarter vs. Prior-Year Quarter)

| Product/Service Category | Current Quarter (Dec 31, 2022) | Prior-Year Quarter (Dec 25, 2021) | $ Change | % Change |
|--------------------------|--------------------------------|-----------------------------------|----------|----------|
| **iPhone** | $65,775 million | $71,628 million | $(5,853) million | (8.2%) |
| **Mac** | $7,735 million | $10,852 million | $(3,117) million | (28.7%) |
| **iPad** | $9,396 million | $7,248 million | $2,148 million | 29.6% |
| **Wearables, Home and Accessories** | $13,482 million | $14,701 million | $(1,219) million | (8.3%) |
| **Services** | $20,766 million | $19,516 million | $1,250 million | 6.4% |
| **Total Products** | $96,388 million | $104,429 million | $(8,041) million | (7.7%) |
| **Total Services** | $20,766 million | $19,516 million | $1,250 million | 6.4% |
| **Total net sales** | $117,154 million | $123,945 million | $(6,791) million | (5.5%) |

**Source:** Net sales by category, Condensed Consolidated Statements of Operations (Unaudited).

---

## 4. Net Sales by Reportable Segment (Current Quarter vs. Prior-Year Quarter)

| Geographic Segment | Current Quarter (Dec 31, 2022) | Prior-Year Quarter (Dec 25, 2021) | $ Change | % Change |
|--------------------|--------------------------------|-----------------------------------|----------|----------|
| **Americas** | $49,278 million | $51,496 million | $(2,218) million | (4.3%) |
| **Europe** | $27,681 million | $29,749 million | $(2,068) million | (6.9%) |
| **Greater China** | $23,905 million | $25,783 million | $(1,878) million | (7.3%) |
| **Japan** | $6,755 million | $7,107 million | $(352) million | (5.0%) |
| **Rest of Asia Pacific** | $9,535 million | $9,810 million | $(275) million | (2.8%) |
| **Total net sales** | $117,154 million | $123,945 million | $(6,791) million | (5.5%) |

**Source:** Net sales by reportable segment, Condensed Consolidated Statements of Operations (Unaudited).

---

## 5. Key Contributors to Changes in Net Sales

**Not reported in this document.**

The provided financial statements contain only the condensed consolidated statements of operations, balance sheet, and cash flows. They do not include management discussion and analysis (MD&A) commentary, segment discussion, or explanations of the drivers behind net sales changes. The statements present the financial data but do not provide qualitative explanations for the year-over-year declines or category-specific performance drivers.

---

## 6. Supplementary Context

### Gross Margin

| Margin Category | Current Quarter (Dec 31, 2022) | Prior-Year Quarter (Dec 25, 2021) |
|-----------------|--------------------------------|-----------------------------------|
| **Total gross margin** | $50,332 million (42.9% of net sales) | $54,243 million (43.8% of net sales) |

**Calculation:** Gross margin = Total net sales minus Total cost of sales ($117,154 − $66,822 = $50,332 for current quarter; $123,945 − $69,702 = $54,243 for prior-year quarter).

### Operating Income and Net Income

| Metric | Current Quarter (Dec 31, 2022) | Prior-Year Quarter (Dec 25, 2021) |
|--------|--------------------------------|-----------------------------------|
| **Operating income** | $36,016 million | $41,488 million |
| **Net income** | $29,998 million | $34,630 million |
| **Diluted EPS** | $1.88 | $2.10 |

**Source:** Condensed Consolidated Statements of Operations (Unaudited).

### Notable Observations from Financial Statements

- **Earnings per share:** Diluted EPS declined from $2.10 in the prior-year quarter to $1.88 in the current quarter, a decrease of $0.22 or 10.5%.
- **Share count:** Diluted shares outstanding decreased from 16,519,291 thousand to 15,955,718 thousand, reflecting share repurchases.
- **No forward-looking guidance or commentary** is provided in the financial statements presented.
- **No product launches or strategic initiatives** are mentioned in these financial statement pages.

---

## Summary

Apple's Q1 FY2023 (ended December 31, 2022) total net sales declined 5.5% year-over-year to $117.2 billion, driven primarily by declines in iPhone (down 8.2%) and Mac (down 28.7%), partially offset by growth in iPad (up 29.6%) and Services (up 6.4%). All five geographic segments experienced sales declines, with Europe and Greater China showing the largest percentage drops at 6.9% and 7.3%, respectively. The financial statements alone do not provide management's explanations for these changes; such commentary would be found in accompanying MD&A sections not included in this document extract.</info>
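
It can be worth re-deriving the percentages in code before handing them to Opus. Here is a minimal sketch of that check, using the Q1 FY23 figures from the extraction above. The names `segments`, `reported_total`, and `pct_change` are hypothetical and only for illustration.

```python
# Figures in $ millions, copied from the Q1 FY23 extraction: (current, prior-year).
# All names in this sketch are hypothetical.
segments = {
    "Americas": (49_278, 51_496),
    "Europe": (27_681, 29_749),
    "Greater China": (23_905, 25_783),
    "Japan": (6_755, 7_107),
    "Rest of Asia Pacific": (9_535, 9_810),
}
reported_total = (117_154, 123_945)


def pct_change(current, prior):
    """Percentage change from prior to current, rounded to one decimal place."""
    return round((current - prior) / prior * 100, 1)


# The segments should add up to the reported totals for both quarters.
segment_totals = tuple(sum(column) for column in zip(*segments.values()))
print("Segments match reported totals:", segment_totals == reported_total)

# Recompute each year-over-year change from the dollar figures.
yoy = {name: pct_change(current, prior) for name, (current, prior) in segments.items()}
print(yoy)

# Gross margin as a share of net sales for the current quarter.
gross_margin_pct = round(50_332 / reported_total[0] * 100, 1)
print(gross_margin_pct)  # 43.0
```

The segment figures add up to the reported totals, but two of the extracted percentages are off by a tenth of a point: Europe's decline is 6.95%, which rounds to 7.0% rather than 6.9%, and the gross margin is 42.96%, which rounds to 43.0% rather than 42.9%.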

The Haiku sub-agents process the PDFs concurrently, and we combine their results into a single block of extracted information. In the next step, we send that information to the more powerful model along with the question and ask it for a written response and matplotlib code.
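
Stripped of the API calls, this fan-out and combine pattern is short. The sketch below assumes a hypothetical `fake_extract` function in place of the Haiku call, and the `fan_out` helper, the file names, and the `source` attribute on the `<info>` tag are also illustrative.

```python
from concurrent.futures import ThreadPoolExecutor


def fake_extract(pdf_name):
    # Hypothetical stand-in for a Haiku sub-agent call on one PDF.
    return f"facts from {pdf_name}"


def fan_out(pdf_names, extract):
    """Run extract on every PDF in parallel and join the tagged results (hypothetical helper)."""
    with ThreadPoolExecutor() as executor:
        # map() yields results in input order, regardless of which call finishes first.
        results = list(executor.map(extract, pdf_names))
    # The source attribute is an assumption; it tells the reader which PDF each block came from.
    return "\n".join(
        f'<info source="{name}">{text}</info>' for name, text in zip(pdf_names, results)
    )


demo = fan_out(["q1.pdf", "q2.pdf"], fake_extract)
print(demo)
```

Threads suit this job because each sub-agent spends most of its time waiting on the network, and the preserved ordering keeps every result paired with the right document.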

Step 6: Pass the information to Opus to generate a response

Now that the sub-agents have extracted the information from each PDF, let's call Opus to answer the question and write code for a graph to accompany the answer.

# Prepare the messages for the powerful model
messages = [
    {
        "role": "user",
        "content": [
            {
                "type": "text",
                "text": f"Based on the following extracted information from Apple's earnings releases, please provide a response to the question: {QUESTION}\n\nAlso, please generate Python code using the matplotlib library to accompany your response. Enclose the code within <code> tags.\n\nExtracted Information:\n{extracted_info}",
            }
        ],
    }
]

# Generate the matplotlib code using the powerful model
response = client.messages.create(model="claude-opus-5-5", max_tokens=4096, messages=messages)
generated_response = "".join(block.text for block in response.content if block.type == "text")

print("Generated Response:")
print(generated_response)
Generated Response:
# Apple's Quarter-to-Quarter Net Sales Changes in Fiscal 2023

## Summary

Apple's net sales fell for two quarters in a row and then recovered partly in Q4:

| Quarter (period end) | Net Sales | QoQ $ Change | QoQ % Change | YoY % Change |
|---|---|---|---|---|
| Q1 FY23 (Dec 31, 2022) | $117,154M | n/a | n/a | (5.5%) |
| Q2 FY23 (Apr 1, 2023) | $94,836M | $(22,318)M | (19.1%) | (2.5%) |
| Q3 FY23 (Jul 1, 2023) | $81,797M | $(13,039)M | (13.7%) | (1.4%) |
| Q4 FY23 (Sep 30, 2023) | $89,498M | +$7,701M | +9.4% | (0.7%) |
| **FY23 Total** | **$383,285M** | | | **(2.8%)** |

The four quarters add up exactly to the reported full-year total of $383,285M.

**Key takeaways:**
- **Seasonality drives the pattern.** Q1 is the holiday quarter and the peak. Sales then fell through Q3 and rebounded in Q4.
- **Year-over-year declines narrowed every quarter**, from −5.5% to −2.5% to −1.4% to −0.7%. Even as the business shrank versus FY22, the trend was improving.
- **Q1 had an extra week.** Based on the period dates (Sept 25 to Dec 31, 2022), Q1 FY23 covered about 14 weeks versus 13 in the other quarters. Q1 sales still declined 5.5% year over year despite this.

> **Important caveat:** All four source documents say management's explanations (MD&A / press release commentary) are **not included**. The "contributors" below are therefore derived from the reported category and segment figures, not from management's stated reasons.

---

## Contributors by Product Category ($ millions)

| Category | Q1 | Q2 | Q3 | Q4 | Q1→Q2 | Q2→Q3 | Q3→Q4 |
|---|---|---|---|---|---|---|---|
| iPhone | 65,775 | 51,334 | 39,669 | 43,805 | (14,441) / −22.0% | (11,665) / −22.7% | +4,136 / +10.4% |
| Mac | 7,735 | 7,168 | 6,840 | 7,614 | (567) / −7.3% | (328) / −4.6% | +774 / +11.3% |
| iPad | 9,396 | 6,670 | 5,791 | 6,443 | (2,726) / −29.0% | (879) / −13.2% | +652 / +
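
This response stops partway through a table row, before any `<code>` block appears, most likely because it reached the `max_tokens` limit. The Messages API sets `stop_reason` to `"max_tokens"` in that case, so we can catch the truncation early. A minimal sketch, where `is_truncated` and `response_text` are hypothetical helpers and the `SimpleNamespace` objects stand in for real API responses:

```python
from types import SimpleNamespace


def is_truncated(response):
    """True if generation stopped at the max_tokens limit (hypothetical helper)."""
    return response.stop_reason == "max_tokens"


def response_text(response):
    """Join the text blocks of a response, refusing truncated output (hypothetical helper)."""
    if is_truncated(response):
        raise RuntimeError("Response was cut off; retry with a larger max_tokens.")
    return "".join(block.text for block in response.content if block.type == "text")


# Stand-ins with the same attribute names as a real API response (assumed test data).
text_block = SimpleNamespace(type="text", text="All done.")
complete = SimpleNamespace(stop_reason="end_turn", content=[text_block])
cut_off = SimpleNamespace(stop_reason="max_tokens", content=[text_block])

print(response_text(complete))  # All done.
print(is_truncated(cut_off))  # True
```

Calling `response_text(response)` on the Opus response would raise an error on a cut-off answer instead of silently passing it to the next step.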

Step 7: Extract response and execute Matplotlib code

Finally, let's extract the matplotlib code from the generated response and execute it to visualize the revenue growth trend.

We define the extract_code_and_response function to extract the matplotlib code and non-code response from the generated response. We print the non-code response and execute the matplotlib code if it is found.

Note that it is not good practice to use exec on model-written code outside of a sandbox but for the purposes of this demo we are doing it :)
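
If a full sandbox is not available, one partial mitigation is to run the generated code in a separate process with a timeout, a scratch directory, and no API key in its environment. This is not a real sandbox, since the child process can still reach the file system and the network. The `run_generated_code` helper and the 30-second timeout in this sketch are assumptions.

```python
import os
import subprocess
import sys
import tempfile


def run_generated_code(code, timeout_s=30):
    """Run code in a child Python process (hypothetical helper, NOT a security sandbox)."""
    # Scratch working directory for any files the code writes with relative paths.
    workdir = tempfile.mkdtemp()
    # Use matplotlib's non-interactive backend, since the child process has no notebook to draw in.
    env = {**os.environ, "MPLBACKEND": "Agg"}
    # Keep the API key out of the child's environment.
    env.pop("ANTHROPIC_API_KEY", None)
    # Raises subprocess.TimeoutExpired if the code runs longer than timeout_s (assumed limit).
    result = subprocess.run(
        [sys.executable, "-c", code],
        cwd=workdir,
        env=env,
        capture_output=True,
        text=True,
        timeout=timeout_s,
    )
    return result, workdir


result, workdir = run_generated_code("print(1 + 1)")
print(result.stdout.strip())  # 2
```

With this approach the prompt would also need to ask Opus to save the figure to a file with `plt.savefig`, because a chart drawn in a child process does not appear in the notebook.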

# Extract the matplotlib code from the response
# Function to extract the code and non-code parts from the response
def extract_code_and_response(response):
start_tag = "<code>"
end_tag = "</code>"
start_index = response.find(start_tag)
end_index = response.find(end_tag)
if start_index != -1 and end_index != -1:
code = response[start_index + len(start_tag) : end_index].strip()
non_code_response = response[:start_index].strip()
return code, non_code_response
else:
return None, response.strip()
matplotlib_code, non_code_response = extract_code_and_response(generated_response)
print(non_code_response)
if matplotlib_code:
# Execute the extracted matplotlib code
# Note: exec is used here for demonstration purposes to run model-generated visualization code.
# In production, use a sandboxed environment for executing untrusted code.
exec(matplotlib_code) # noqa: S102
else:
print("No matplotlib code found in the response.")
No matplotlib code found in the response.
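
No chart was drawn in this run because the response ended before Opus wrote its `<code>` block. As a rough idea of what such a chart could look like, here is a hand-written sketch (not model output) that plots the quarterly totals from the summary table in Step 6. The names `net_sales`, `qoq_changes`, and `plot_net_sales` are hypothetical, and `bar_label` assumes matplotlib 3.4 or later.

```python
# Quarterly net sales in $ millions, from the summary table in Step 6.
# All names in this sketch are hypothetical.
net_sales = {
    "Q1 FY23": 117_154,
    "Q2 FY23": 94_836,
    "Q3 FY23": 81_797,
    "Q4 FY23": 89_498,
}


def qoq_changes(sales):
    """Quarter-over-quarter percentage changes, rounded to one decimal place."""
    values = list(sales.values())
    return [round((cur - prev) / prev * 100, 1) for prev, cur in zip(values, values[1:])]


def plot_net_sales(sales):
    """Bar chart of net sales with the QoQ change written above each bar."""
    # Imported here so the arithmetic above also works without matplotlib installed.
    import matplotlib.pyplot as plt

    fig, ax = plt.subplots()
    bars = ax.bar(list(sales), [value / 1_000 for value in sales.values()])
    # The first quarter has no earlier quarter in this data, so its label is blank.
    labels = [""] + [f"{change:+.1f}%" for change in qoq_changes(sales)]
    ax.bar_label(bars, labels=labels)  # assumes matplotlib 3.4+
    ax.set_ylabel("Net sales ($ billions)")
    ax.set_title("Apple FY2023 net sales by quarter")
    plt.show()


print(qoq_changes(net_sales))  # [-19.1, -13.7, 9.4]
```

Calling `plot_net_sales(net_sales)` draws the chart. The computed changes match the QoQ percentages that Opus reported.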