Claude Cookbook

Trace Claude API requests and Managed Agents sessions with OpenTelemetry

Read the OpenTelemetry spans the Python SDK emits for Messages API requests, streams, tool-runner loops, and Managed Agents sessions, attribute by attribute. Then export to an OTLP backend and add a Console destination so the API's server-side spans join the same trace.

CJ Avilla
@cj-ant
Published on October 13, 2026

A slow or expensive Claude request doesn't tell you where the time and tokens went. OpenTelemetry (OTel) spans do, and they come from two places. The Claude SDK emits spans inside your process, one per request it sends. The Claude API emits spans on Anthropic's side for the work inside each request, and delivers them straight to your observability backend. The SDK tags every request with a traceparent header and the API attaches its spans under it, so both land in one trace next to your own handler and database spans.

This notebook prints the SDK spans live. The API's spans never pass through your process, so they appear here as reference trees. Both halves are in beta: span names and attributes can change between versions.

A span is one timed step with a name, a kind, a status, and key-value attributes. A trace is the tree of spans that share a trace ID.
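
To make those two definitions concrete, here is a minimal sketch using plain Python records. The Span class, the ancestry() helper, the handle_request name, and the short IDs are hypothetical stand-ins, not OTel SDK types. It shows that a shared trace ID plus a parent span ID is all a backend needs to place the API's span under the SDK's.

```python
from dataclasses import dataclass, field
from typing import Optional


@dataclass
class Span:
    """Hypothetical, simplified span record (not the OTel SDK's span class)."""

    name: str
    kind: str
    trace_id: str
    span_id: str
    parent_id: Optional[str] = None
    status: str = "UNSET"
    attributes: dict = field(default_factory=dict)


def ancestry(span: Span, spans: list[Span]) -> list[str]:
    """Return the path from the trace's root down to `span`."""
    # Only spans with the same trace ID can be ancestors.
    by_id = {s.span_id: s for s in spans if s.trace_id == span.trace_id}
    path = [f"{span.name} [{span.kind}]"]
    while span.parent_id in by_id:
        span = by_id[span.parent_id]
        path.append(f"{span.name} [{span.kind}]")
    return path[::-1]


# Made-up IDs: your handler, the SDK's request span, and the API's request span.
handler = Span("handle_request", "INTERNAL", "t1", "a")
sdk = Span("anthropic.messages.create", "CLIENT", "t1", "b", parent_id="a")
api = Span("anthropic.messages.create", "SERVER", "t1", "c", parent_id="b")

print(" > ".join(ancestry(api, [handler, sdk, api])))
```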

| | SDK spans | API spans |
| --- | --- | --- |
| Emitted by | The anthropic package, inside your process | The Claude API, inside Anthropic |
| Covers | Each request the SDK sends, and each tool its tool-runner helper executes (section 5) | What the API does inside a request: each model run, each server-side tool such as web_search, each context compaction, and each Managed Agents turn (section 6) |
| Span kind | CLIENT for requests, INTERNAL for tools | SERVER for requests, INTERNAL for the steps inside |
| How you receive them | Your own OTel exporter (section 7) | A destination: your backend's OTLP (OpenTelemetry Protocol) HTTPS endpoint and auth header, registered once in the Console (section 8) |
| Joined by | The traceparent header on each request | The API reads that header and parents its span under the SDK's |
| Available on | Claude API, Amazon Bedrock, Google Vertex AI, Microsoft Foundry | Claude API only |

Both halves use the OpenTelemetry GenAI semantic conventions, so a backend that understands gen_ai.* attributes renders models, token counts, and messages without custom mapping. The span names and attributes are the same across the official SDKs.

By the end you'll be able to:

  • read an SDK span attribute by attribute and know which attributes to alert on, group by, and sum
  • nest SDK spans under your own for a request, a stream, a tool loop, and a Managed Agents session
  • export to an OTLP backend and add the Console destination that puts the API's spans in the same trace

1. Set up

Prerequisites

  • Claude API credentials: either ANTHROPIC_API_KEY (in the environment or a .env file next to this notebook) or a profile from ant auth login. anthropic.Anthropic() picks up either one without arguments
  • Python 3.11+
  • Familiarity with the Messages API. Section 6 assumes Managed Agents basics, needs Managed Agents beta access, and creates a cloud environment and one short session
  • Optional, for section 7: an OTLP endpoint and its auth header
  • Optional, for section 8: the admin role in your Anthropic organization

The anthropic package depends only on opentelemetry-api, the interface package, which records nothing by itself. Install opentelemetry-sdk and an exporter alongside it:

%%capture
%pip install -qU "anthropic>=1.14.0" opentelemetry-sdk opentelemetry-exporter-otlp-proto-http python-dotenv

A tracer provider creates spans and hands them to span processors, which pass them to exporters. This notebook registers up to two processors on one provider, each feeding its own exporter:

  • a simple processor with an in-memory exporter, so each section can print the spans it produced
  • a batch processor with an OTLP exporter, added only when OTEL_EXPORTER_OTLP_ENDPOINT is set, so the same spans also reach your backend (section 7)

trace.set_tracer_provider() makes the provider global. The SDK emits into the global provider, so anthropic.Anthropic() needs no tracing arguments. Register the provider before the first call you want traced.

import json
import os
from collections import defaultdict

import anthropic
from dotenv import load_dotenv
from opentelemetry import trace
from opentelemetry.exporter.otlp.proto.http.trace_exporter import OTLPSpanExporter
from opentelemetry.sdk.resources import Resource
from opentelemetry.sdk.trace import TracerProvider
from opentelemetry.sdk.trace.export import BatchSpanProcessor, SimpleSpanProcessor
from opentelemetry.sdk.trace.export.in_memory_span_exporter import InMemorySpanExporter

load_dotenv()

MODEL = os.environ.get("COOKBOOK_MODEL", "claude-sonnet-5-5")
BETAS = ["managed-agents-2026-04-01"]  # beta header for the Managed Agents calls in section 6

# service.name is how your backend labels these spans. The API's spans arrive as "claude-platform".
provider = TracerProvider(resource=Resource.create({"service.name": "otel-cookbook"}))

memory_exporter = InMemorySpanExporter()
provider.add_span_processor(SimpleSpanProcessor(memory_exporter))

if os.environ.get("OTEL_EXPORTER_OTLP_ENDPOINT"):
    # Reads OTEL_EXPORTER_OTLP_ENDPOINT and OTEL_EXPORTER_OTLP_HEADERS from the environment.
    provider.add_span_processor(BatchSpanProcessor(OTLPSpanExporter()))

trace.set_tracer_provider(provider)
tracer = trace.get_tracer("otel-cookbook")

client = anthropic.Anthropic()
print("anthropic", anthropic.__version__)
client.open_telemetry

anthropic 1.13.0

{'propagation': True,
 'traces': {'enabled': True,
  'content_mode': 'metadata_only',
  'max_content_bytes': 750000}}

client.open_telemetry shows the effective tracing settings, after constructor arguments and the ANTHROPIC_OPEN_TELEMETRY* environment variables are merged. Here tracing and traceparent propagation are on, and content_mode is metadata_only: spans carry identifiers, timing, token counts, and the names and descriptions of your tools and agents, but not prompts or responses. The SDK guide lists every option, including open_telemetry=False to turn spans off for one client.

The next cell defines print_traces(), which prints the collected spans as a tree with the attributes listed in KEY_ATTRIBUTES, then clears the buffer. Pass show="all" to print every attribute.

KEY_ATTRIBUTES = [
    "gen_ai.operation.name",
    "gen_ai.request.model",
    "gen_ai.request.stream",
    "gen_ai.response.model",
    "gen_ai.conversation.id",
    "gen_ai.agent.id",
    "gen_ai.agent.name",
    "anthropic.session.id",
    "anthropic.session.environment.id",
    "anthropic.environment.id",
    "gen_ai.tool.name",
    "gen_ai.tool.call.id",
    "anthropic.message.stop_reason",
    "gen_ai.usage.input_tokens",
    "gen_ai.usage.cache_read.input_tokens",
    "gen_ai.usage.output_tokens",
    "gen_ai.response.time_to_first_chunk",
    "anthropic.request.id",
    "http.response.status_code",
    "error.type",
    "gen_ai.system_instructions",
    "gen_ai.input.messages",
    "gen_ai.output.messages",
    "gen_ai.tool.call.arguments",
    "anthropic.tool_result.content",
    "anthropic.content.truncated",
]


def print_traces(show: str = "key") -> None:
    """Print the buffered spans as one tree per root span, then clear the buffer."""
    spans = sorted(memory_exporter.get_finished_spans(), key=lambda s: s.start_time or 0)
    memory_exporter.clear()

    # A span whose parent isn't in the buffer is printed as a root.
    span_ids = {s.context.span_id for s in spans}
    children = defaultdict(list)
    roots = []
    for s in spans:
        parent_id = s.parent.span_id if s.parent else None
        (children[parent_id] if parent_id in span_ids else roots).append(s)

    def walk(span, depth):
        pad = "    " * depth
        seconds = (span.end_time - span.start_time) / 1e9  # timestamps are in nanoseconds
        kind, status = span.kind.name, span.status.status_code.name
        print(f"{pad}{span.name}  [{kind}  {status}  {seconds:.2f}s]")
        if show == "all":
            keys = list(span.attributes)
        else:
            keys = [k for k in KEY_ATTRIBUTES if k in span.attributes]
        for k in keys:
            print(f"{pad}  │ {k} = {span.attributes[k]}")
        for child in children[span.context.span_id]:
            walk(child, depth + 1)

    for root in roots:
        print(f"── trace {root.context.trace_id:032x}")
        walk(root, 0)
        print()

2. Trace a Messages API request

Send one request and print every attribute on its span. with_raw_response is here only to show the traceparent header the SDK attached. A plain client.messages.create() produces the same span.

raw = client.messages.with_raw_response.create(
    model=MODEL,
    max_tokens=100,
    messages=[{"role": "user", "content": "In one word, what is the capital of France?"}],
)
message = raw.parse()

print("Claude:", message.content[0].text)
print("traceparent sent:", raw.http_response.request.headers["traceparent"])
print()
print_traces(show="all")

Claude: Paris
traceparent sent: 00-1d5dcf464f37ba0cf3357bef68d5319e-a33e2f3d458804bc-03

── trace 1d5dcf464f37ba0cf3357bef68d5319e
anthropic.messages.create  [CLIENT  OK  0.69s]
  │ server.address = api.anthropic.com
  │ server.port = 443
  │ http.request.method = POST
  │ http.route = /v1/messages
  │ gen_ai.provider.name = anthropic
  │ gen_ai.operation.name = chat
  │ gen_ai.request.model = claude-sonnet-5-5
  │ gen_ai.request.max_tokens = 100
  │ url.scheme = https
  │ url.path = /v1/messages
  │ url.full = https://api.anthropic.com/v1/messages
  │ anthropic.request.id = req_011Cg1MqD5J9qv8hW8Nr9hJ6
  │ anthropic.organization.id = xxxxxxxx-xxxx-xxxx-xxxx-xxxxxxxxxxxx
  │ anthropic.workspace.id = wrkspc_xxxxxxxxxxxxxxxxxxxxxxxx
  │ gen_ai.response.id = msg_011Cg1MqDLRghkLPbApauf2r
  │ gen_ai.response.model = claude-sonnet-5-5
  │ anthropic.message.stop_reason = end_turn
  │ gen_ai.usage.input_tokens = 20
  │ gen_ai.usage.cache_write.input_tokens = 0
  │ gen_ai.usage.cache_read.input_tokens = 0
  │ anthropic.usage.cache_creation.ephemeral_5m_input_tokens = 0
  │ anthropic.usage.cache_creation.ephemeral_1h_input_tokens = 0
  │ anthropic.response.service_tier = standard
  │ gen_ai.usage.output_tokens = 5
  │ gen_ai.usage.reasoning.output_tokens = 0
  │ http.response.status_code = 200

How to read this span

Name and kind. The name is the prefix "anthropic." followed by the dotted API method path, with the beta segment dropped: client.messages.create() becomes anthropic.messages.create, and client.beta.sessions.events.send() becomes anthropic.sessions.events.send. The kind is CLIENT because this is the SDK's view of an outbound request. The API's span for the same request has the same name with kind SERVER and sits directly under this one once it reaches your backend (section 8).
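
When you write a backend query, it helps to predict the name from the call in your code. A minimal sketch of the naming rule, where span_name() is a hypothetical helper and not part of the SDK:

```python
def span_name(call: str) -> str:
    """Hypothetical helper: predict the span name for a call like 'client.x.y()'."""
    # Drop the trailing parentheses and the leading client variable.
    path = call.removesuffix("()").split(".")[1:]
    # Keep every segment except "beta".
    return ".".join(["anthropic", *(p for p in path if p != "beta")])


print(span_name("client.messages.create()"))  # anthropic.messages.create
print(span_name("client.beta.sessions.events.send()"))  # anthropic.sessions.events.send
```

The sketch covers direct API methods only. Helpers that wrap a method, such as with_raw_response or messages.stream(), still report anthropic.messages.create.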

Status. OK means the call returned. ERROR means it raised, and error.type says why: an API error type such as rate_limit_error or overloaded_error, an HTTP status such as 502, or connection_error / client_timeout_error for transport failures. One span covers the whole call including retries, and http.request.resend_count appears when the SDK retried.
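
One way to turn status and error.type into alert buckets is sketched here for request spans. The classify() function and the bucket names are hypothetical.

```python
TRANSPORT_ERRORS = {"connection_error", "client_timeout_error"}


def classify(status: str, attributes: dict) -> str:
    """Hypothetical bucketing of one request span for alerting."""
    if status != "ERROR":
        # The resend count is present only when the SDK resent the request, such as on a retry.
        retried = attributes.get("http.request.resend_count", 0) > 0
        return "ok_after_retry" if retried else "ok"
    error_type = str(attributes.get("error.type", ""))
    if not error_type:
        return "unknown"
    if error_type in TRANSPORT_ERRORS:
        return "transport"
    if error_type.isdigit():  # an HTTP status such as "502"
        return "http"
    return "api"  # rate_limit_error, overloaded_error, and other API error types


print(classify("ERROR", {"error.type": "rate_limit_error"}))  # api
print(classify("OK", {"http.request.resend_count": 2}))  # ok_after_retry
```

The ok_after_retry bucket is worth charting on its own: those calls succeeded, but the failed attempts are folded into the span's duration.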

The traceparent header is how the API finds this span. Its format is 00-<trace id>-<span id>-<flags>. The trace ID matches the one printed under it and the span ID is this span's, so the API parents its SERVER span here. In flags, bit 0 is the sampled flag and bit 1 marks the trace ID as random, so 03 means both are set. The SDK writes the header through your application's global propagator (the OTel component that serializes trace context into headers). If the rest of your system is configured for a different format such as B3, add the W3C trace-context propagator as well, or the API can't read the trace context.
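
A minimal sketch that unpacks the header printed in this section. parse_traceparent() is a hypothetical helper: it handles version 00 only and skips the specification's extra validity checks, such as rejecting all-zero IDs.

```python
import re

# Version 00: 32 hex digits of trace ID, 16 of span ID, 2 of flags.
TRACEPARENT = re.compile(r"00-([0-9a-f]{32})-([0-9a-f]{16})-([0-9a-f]{2})")


def parse_traceparent(header: str) -> dict:
    """Hypothetical helper: split a version-00 traceparent header into its fields."""
    match = TRACEPARENT.fullmatch(header)
    if match is None:
        raise ValueError(f"not a version-00 traceparent: {header!r}")
    trace_id, span_id, flags_hex = match.groups()
    flags = int(flags_hex, 16)
    return {
        "trace_id": trace_id,
        "span_id": span_id,
        "sampled": bool(flags & 0x01),  # bit 0
        "random_trace_id": bool(flags & 0x02),  # bit 1
    }


parsed = parse_traceparent("00-1d5dcf464f37ba0cf3357bef68d5319e-a33e2f3d458804bc-03")
print(parsed["sampled"], parsed["random_trace_id"])  # True True
```

To emit both formats in a B3 system, one option is the standard OTEL_PROPAGATORS environment variable, for example OTEL_PROPAGATORS=tracecontext,baggage,b3 with the opentelemetry-propagator-b3 package installed.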

Attributes, by group:

| Group | Attributes | What they tell you |
| --- | --- | --- |
| Operation | gen_ai.operation.name=chat, gen_ai.provider.name=anthropic | GenAI-convention markers that backends use to recognize an LLM call |
| Request | gen_ai.request.model, gen_ai.request.max_tokens, and when you set them gen_ai.request.temperature, gen_ai.request.top_p, gen_ai.request.top_k, gen_ai.request.stream, gen_ai.request.reasoning.level (the effort setting), anthropic.thinking.type, anthropic.beta | What you asked for |
| Response | gen_ai.response.id (the msg_ ID), gen_ai.response.model, anthropic.message.stop_reason, anthropic.response.service_tier | What came back. response.model differs from request.model when you passed an alias or a fallback model served the request. Alert on stop_reason=max_tokens to catch truncated answers |
| Usage | gen_ai.usage.input_tokens, gen_ai.usage.output_tokens, gen_ai.usage.cache_read.input_tokens, gen_ai.usage.cache_write.input_tokens, anthropic.usage.cache_creation.ephemeral_5m_input_tokens and ephemeral_1h_input_tokens, gen_ai.usage.reasoning.output_tokens | Token counts. gen_ai.usage.input_tokens is usage.input_tokens + cache_read_input_tokens + cache_creation_input_tokens from the Message object, so it already includes the cache attributes and you must not add them again. Reasoning (thinking) tokens are part of output_tokens |
| Correlation | anthropic.request.id, anthropic.organization.id, anthropic.workspace.id | anthropic.request.id is the request-id response header: quote it to support, and join on it to pair this span with the API's SERVER span. The organization and workspace IDs let you split traffic per workspace in a shared backend |
| HTTP | http.request.method, http.route, http.response.status_code, url.full, and the other url.* and server.* client attributes | Standard HTTP client semantics, so generic HTTP dashboards work too |
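
The usage attributes overlap, so adding them all double-counts. A minimal sketch that splits them into non-overlapping buckets by subtracting instead. token_breakdown(), its bucket names, and the sample counts are hypothetical; the attribute names come from the Usage row.

```python
def token_breakdown(attrs: dict) -> dict:
    """Hypothetical helper: split span usage into buckets that don't overlap."""
    total_input = attrs["gen_ai.usage.input_tokens"]  # already includes both cache counts
    cache_read = attrs.get("gen_ai.usage.cache_read.input_tokens", 0)
    cache_write = attrs.get("gen_ai.usage.cache_write.input_tokens", 0)
    output = attrs["gen_ai.usage.output_tokens"]  # already includes reasoning tokens
    reasoning = attrs.get("gen_ai.usage.reasoning.output_tokens", 0)
    return {
        "uncached_input": total_input - cache_read - cache_write,
        "cache_read": cache_read,
        "cache_write": cache_write,
        "reasoning_output": reasoning,
        "other_output": output - reasoning,
    }


# Made-up counts for illustration.
sample = {
    "gen_ai.usage.input_tokens": 2100,
    "gen_ai.usage.cache_read.input_tokens": 1800,
    "gen_ai.usage.cache_write.input_tokens": 250,
    "gen_ai.usage.output_tokens": 120,
    "gen_ai.usage.reasoning.output_tokens": 80,
}
buckets = token_breakdown(sample)
print(buckets["uncached_input"], sum(buckets.values()))  # 50 2220
```

The five buckets add back up to input_tokens + output_tokens, which is a quick check for any cost query built on them.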

3. Nest SDK spans under your own, and record content

Compared with section 2:

  1. The call runs inside tracer.start_as_current_span("answer_question"), so the SDK span becomes its child. In production the outer span is your request handler or background job.
  2. A second client sets traces.content_mode to content. Its spans add gen_ai.system_instructions, gen_ai.input.messages, and gen_ai.output.messages. The environment variable ANTHROPIC_OPEN_TELEMETRY_TRACES_CONTENT_MODE=content does the same for every client.
  3. with_options() tags the call with a conversation_id, which lands in gen_ai.conversation.id. Give every request in a multi-turn conversation the same ID so your backend can group them. The ID is exported even in metadata_only mode, so don't put user data in it. with_options() replaces the whole open_telemetry option rather than merging, so spread the client's current value into the new one, as the cell does with content_client.open_telemetry.

content_client = anthropic.Anthropic(open_telemetry={"traces": {"content_mode": "content"}})
conversation = content_client.with_options(
    open_telemetry={**content_client.open_telemetry, "conversation_id": "conv_sky_0001"}
)

with tracer.start_as_current_span("answer_question"):
    reply = conversation.messages.create(
        model=MODEL,
        max_tokens=200,
        system="Answer in one short sentence.",
        messages=[{"role": "user", "content": "Why is the sky blue?"}],
    )

print("Claude:", reply.content[0].text)
print()
print_traces()

Claude: The sky looks blue because air molecules scatter short-wavelength blue light from the sun much more strongly than longer-wavelength red light, sending blue light to our eyes from every direction.

── trace 52022f8b623ba8736bbe49dd41134822
answer_question  [INTERNAL  UNSET  0.93s]
    anthropic.messages.create  [CLIENT  OK  0.93s]
      │ gen_ai.operation.name = chat
      │ gen_ai.request.model = claude-sonnet-5-5
      │ gen_ai.response.model = claude-sonnet-5-5
      │ gen_ai.conversation.id = conv_sky_0001
      │ anthropic.message.stop_reason = end_turn
      │ gen_ai.usage.input_tokens = 28
      │ gen_ai.usage.cache_read.input_tokens = 0
      │ gen_ai.usage.output_tokens = 61
      │ anthropic.request.id = req_011Cg1MqGVBR9wQkir7ZK9Qf
      │ http.response.status_code = 200
      │ gen_ai.system_instructions = [{"type":"text","content":"Answer in one short sentence."}]
      │ gen_ai.input.messages = [{"role":"user","parts":[{"type":"text","content":"Why is the sky blue?"}]}]
      │ gen_ai.output.messages = [{"role":"assistant","parts":[{"type":"text","content":"The sky looks blue because air molecules scatter short-wavelength blue light from the sun much more strongly than longer-wavelength red light, sending blue light to our eyes from every direction."}]}]

Your answer_question span has status UNSET because your code didn't set one. UNSET is the default, non-error status and backends treat it as success, so it's harmless.
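
The ** spread in the cell is shallow. That's enough to add conversation_id, but overriding a key under traces replaces the whole nested dict. A minimal sketch with plain dicts, assuming the settings have the shape client.open_telemetry printed in section 1; with_overrides() is a hypothetical helper, not an SDK function.

```python
def with_overrides(current: dict, conversation_id=None, **trace_options) -> dict:
    """Hypothetical helper: copy the settings, merging the nested "traces" dict too."""
    merged = {**current, "traces": {**current["traces"], **trace_options}}
    if conversation_id is not None:
        merged["conversation_id"] = conversation_id
    return merged


# Assumed shape, modeled on the printed value of client.open_telemetry.
current = {
    "propagation": True,
    "traces": {"enabled": True, "content_mode": "content", "max_content_bytes": 750_000},
}

# A one-level spread swaps out "traces" entirely, so content_mode is lost.
shallow = {**current, "traces": {"max_content_bytes": 50_000}}
print("content_mode" in shallow["traces"])  # False

merged = with_overrides(current, conversation_id="conv_sky_0001", max_content_bytes=50_000)
print(merged["traces"]["content_mode"])  # content
```

You would pass the result as with_options(open_telemetry=merged).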

The three content attributes are JSON strings in the GenAI conventions' message format, not the Messages API format. Each message is {"role", "parts": [...]} and each part has a type:

| Messages API block | Part in the span |
| --- | --- |
| text | {"type": "text", "content": "..."} |
| thinking | {"type": "reasoning", "content": "..."} (the block's signature field is dropped) |
| tool_use, server_tool_use, mcp_tool_use | {"type": "tool_call", "id", "name", "arguments"} |
| tool_result and server tool results | {"type": "tool_call_response", "id", "response": [...]} |
| image, document, anything else | {"type": "anthropic_image"} and so on: the type only, never the data |
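
The same mapping written as code, useful for predicting what a request exports in content mode. This is a sketch, not the SDK's implementation: to_part() is hypothetical, and it covers only result blocks whose content is a list.

```python
def to_part(block: dict) -> dict:
    """Hypothetical sketch: map a Messages API content block to a span message part."""
    kind = block["type"]
    if kind == "text":
        return {"type": "text", "content": block["text"]}
    if kind == "thinking":
        return {"type": "reasoning", "content": block["thinking"]}  # signature is not copied
    if kind in ("tool_use", "server_tool_use", "mcp_tool_use"):
        return {
            "type": "tool_call",
            "id": block["id"],
            "name": block["name"],
            "arguments": block["input"],
        }
    if kind.endswith("tool_result"):  # also matches server tool results such as web_search_tool_result
        content = block.get("content", [])
        return {"type": "tool_call_response", "id": block["tool_use_id"], "response": content}
    return {"type": f"anthropic_{kind}"}  # type only, never the data


print(to_part({"type": "image", "source": {"type": "base64", "data": "..."}}))
# {'type': 'anthropic_image'}
```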

The SDK caps content at 750,000 bytes per span (traces.max_content_bytes). Over the cap it keeps the latest turns, which are the ones you debug: it removes the system prompt and the earliest messages first and sets anthropic.content.truncated=true. A backend with small field limits needs a lower cap, for example {"traces": {"max_content_bytes": 50_000}} for Honeycomb's 64 KB fields.

Prompts and responses often hold user data, and once exported they live under your backend's retention policy, not Anthropic's. Keep production on metadata_only unless your data-handling policy covers exporting prompts. metadata_only still exports tool names and descriptions, agent names, MCP (Model Context Protocol) server names, and your conversation_id.
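
Because an environment variable can switch content mode on for every client, a startup check is one way to catch it before prompts leave the process. A minimal sketch, assuming the settings have the shape client.open_telemetry printed in section 1; require_metadata_only() and the "production" label are hypothetical.

```python
def require_metadata_only(settings: dict, environment: str) -> None:
    """Hypothetical guard: refuse to export prompt content from production."""
    if environment != "production":  # assumed environment label
        return
    traces = settings.get("traces", {})
    if traces.get("enabled") and traces.get("content_mode") != "metadata_only":
        raise RuntimeError(f"content_mode={traces.get('content_mode')!r} exports prompts")


safe = {"traces": {"enabled": True, "content_mode": "metadata_only"}}
risky = {"traces": {"enabled": True, "content_mode": "content"}}

require_metadata_only(safe, "production")  # passes
require_metadata_only(risky, "development")  # passes
try:
    require_metadata_only(risky, "production")
except RuntimeError as err:
    print(err)  # content_mode='content' exports prompts
```

Call it once per client with client.open_telemetry, since that value reflects both constructor arguments and environment variables.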

4. Trace a stream

A streamed request uses the same span name with two extra attributes: gen_ai.request.stream=true, and gen_ai.response.time_to_first_chunk, the seconds from sending the request to the first content_block_delta event. Use the latter as your time-to-first-token metric. When extended thinking streams, that first delta is a thinking delta rather than visible text.
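
That distinction matters if you care about when the user first sees text. A minimal sketch over timestamped stream events that reports both moments. first_delta_times() and the timings are hypothetical; the event and delta type names follow the Messages API streaming format.

```python
def first_delta_times(events):
    """Hypothetical helper: return (first delta of any kind, first text delta) in seconds."""
    first_chunk = first_text = None
    for elapsed, event in events:
        if event["type"] != "content_block_delta":
            continue
        if first_chunk is None:
            first_chunk = elapsed  # the moment time_to_first_chunk measures
        if event["delta"]["type"] == "text_delta":
            first_text = elapsed  # the moment visible text starts
            break
    return first_chunk, first_text


# Made-up (seconds since request, event) pairs for a response that thinks first.
events = [
    (0.30, {"type": "message_start"}),
    (0.31, {"type": "content_block_start"}),
    (0.46, {"type": "content_block_delta", "delta": {"type": "thinking_delta"}}),
    (1.20, {"type": "content_block_delta", "delta": {"type": "text_delta"}}),
]
print(first_delta_times(events))  # (0.46, 1.2)
```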

with tracer.start_as_current_span("stream_haiku"):
    with content_client.messages.stream(
        model=MODEL,
        max_tokens=2000,
        messages=[{"role": "user", "content": "Write a haiku about distributed tracing."}],
    ) as stream:
        for text in stream.text_stream:
            print(text, end="", flush=True)

print("\n")
print_traces()

A request departs,
spans bloom through a hundred hops,
one trace ID binds.

── trace 0876bf2b7afa9308edae081812829315
stream_haiku  [INTERNAL  UNSET  1.47s]
    anthropic.messages.create  [CLIENT  OK  1.47s]
      │ gen_ai.operation.name = chat
      │ gen_ai.request.model = claude-sonnet-5-5
      │ gen_ai.request.stream = True
      │ gen_ai.response.model = claude-sonnet-5-5
      │ anthropic.message.stop_reason = end_turn
      │ gen_ai.usage.input_tokens = 22
      │ gen_ai.usage.cache_read.input_tokens = 0
      │ gen_ai.usage.output_tokens = 167
      │ gen_ai.response.time_to_first_chunk = 0.459185962
      │ anthropic.request.id = req_011Cg1MqL8CWWD7WAudzj5UY
      │ http.response.status_code = 200
      │ gen_ai.input.messages = [{"role":"user","parts":[{"type":"text","content":"Write a haiku about distributed tracing."}]}]
      │ gen_ai.output.messages = [{"role":"assistant","parts":[{"type":"reasoning","content":"Haiku 5-7-5. Let me write.\n\n\"A request departs—\" count: A(1) re-quest(2) de-parts(2) =5. \n\"spans bloom through a hundred hops,\" spans(1) bloom(1) through(1) a(1) hun-dred(2) hops(1) =7.\n\"one trace ID binds.\" one(1) trace(1) I-D(2) binds(1)=5.\n\nGood."},{"type":"text","content":"A request departs,\nspans bloom through a hundred hops,\none trace ID binds."}]}]

If the model thought before answering, gen_ai.output.messages has a reasoning part ahead of the text part. That's the thinking block in span form (the table in section 3), and its tokens are inside gen_ai.usage.output_tokens, which is why a 17-syllable haiku can cost over a hundred output tokens.
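
To separate the two when you read spans back, decode the JSON string and group parts by type. A minimal sketch: split_output() is a hypothetical helper, and the sample value is a shortened stand-in for the attribute printed in this section.

```python
import json


def split_output(raw: str) -> dict:
    """Hypothetical helper: collect reasoning and text from gen_ai.output.messages."""
    collected = {"reasoning": [], "text": []}
    for message in json.loads(raw):  # the attribute value is a JSON string
        for part in message["parts"]:
            if part["type"] in collected:  # other part types, such as tool_call, are skipped
                collected[part["type"]].append(part["content"])
    return {kind: "".join(chunks) for kind, chunks in collected.items()}


# Shortened sample in the same shape as the span attribute.
raw = json.dumps([{
    "role": "assistant",
    "parts": [
        {"type": "reasoning", "content": "Haiku 5-7-5. Let me write."},
        {"type": "text", "content": "A request departs,"},
    ],
}])
print(split_output(raw)["text"])  # A request departs,
```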

Rules for stream spans:

  • The span ends when the stream is read to the end or closed, not when headers arrive. Its duration is the wall-clock time of the whole response. If you stop reading early, close the stream (the with block does) or the span stays open. A stream closed early ends with status UNSET rather than OK.
  • Only messages.stream() records gen_ai.output.messages, because it accumulates the final message. messages.create(stream=True) yields raw events, so its span has usage and stop reason but no output content.
  • Spans you start inside the read loop are siblings of the SDK span, not children, because the SDK span isn't the current span while your loop body runs. To group per-chunk work with the request, wrap both the call and the loop in your own span, as stream_haiku does here.
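
The sibling rule follows from how OTel picks a parent: a new span attaches to whichever span is current, and starting a span doesn't make it current. A toy model of that rule, with no OTel dependency; the two functions only mimic the tracer methods of the same name, and handle_chunk is a hypothetical span name.

```python
from contextlib import contextmanager
from contextvars import ContextVar

current = ContextVar("current_span", default=None)
parents = {}  # span name -> parent span name


def start_span(name: str) -> None:
    """Toy model: record the current span as parent without becoming current."""
    parents[name] = current.get()


@contextmanager
def start_as_current_span(name: str):
    """Toy model: start a span and make it current for the duration of the block."""
    start_span(name)
    token = current.set(name)
    try:
        yield
    finally:
        current.reset(token)


with start_as_current_span("stream_haiku"):
    start_span("anthropic.messages.create")  # open, but not current during the loop
    for i in range(2):
        with start_as_current_span(f"handle_chunk {i}"):  # hypothetical per-chunk span
            pass

print(parents["handle_chunk 0"])  # stream_haiku
```

Remove the outer with block and every parent becomes None, so each span would start its own trace.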

5. Trace the tool runner

client.beta.messages.tool_runner() loops between Claude and your tools until Claude stops asking for one. With tracing on, the loop, each request, and each tool execution get their own spans. The tree shows how many round trips a question took and where the time went.

from anthropic import beta_tool


@beta_tool
def get_weather(city: str) -> str:
    """Get the current weather for a city."""
    # A real tool would call a weather API here. With HTTP client instrumentation
    # installed, that call would get its own span under this tool's span.
    return json.dumps({"city": city, "temp_c": 18, "conditions": "fog"})


with tracer.start_as_current_span("weather_question"):
    runner = content_client.beta.messages.tool_runner(
        model=MODEL,
        max_tokens=500,
        tools=[get_weather],
        messages=[{"role": "user", "content": "Weather in San Francisco? One sentence."}],
    )
    final = runner.until_done()

print("Claude:", final.content[-1].text)
print()
print_traces()

Claude: San Francisco is foggy right now, with a temperature of 18°C (about 64°F).

── trace de0633442f5078398a8c8dec46514cf4
weather_question  [INTERNAL  UNSET  1.94s]
    anthropic.messages.tool_runner  [INTERNAL  OK  1.94s]
      │ gen_ai.operation.name = invoke_agent
      │ gen_ai.request.model = claude-sonnet-5-5
        anthropic.messages.create  [CLIENT  OK  1.31s]
          │ gen_ai.operation.name = chat
          │ gen_ai.request.model = claude-sonnet-5-5
          │ gen_ai.response.model = claude-sonnet-5-5
          │ anthropic.message.stop_reason = tool_use
          │ gen_ai.usage.input_tokens = 397
          │ gen_ai.usage.cache_read.input_tokens = 0
          │ gen_ai.usage.output_tokens = 52
          │ anthropic.request.id = req_011Cg1MqSatuPgV7MCvqiegX
          │ http.response.status_code = 200
          │ gen_ai.input.messages = [{"role":"user","parts":[{"type":"text","content":"Weather in San Francisco? One sentence."}]}]
          │ gen_ai.output.messages = [{"role":"assistant","parts":[{"type":"tool_call","id":"toolu_01Fco8q4hEyZ4QFHvejscxZP","name":"get_weather","arguments":{"city":"San Francisco"}}]}]
        anthropic.custom_tool_use get_weather  [INTERNAL  OK  0.00s]
          │ gen_ai.operation.name = execute_tool
          │ gen_ai.tool.name = get_weather
          │ gen_ai.tool.call.id = toolu_01Fco8q4hEyZ4QFHvejscxZP
          │ gen_ai.tool.call.arguments = {"city":"San Francisco"}
          │ anthropic.tool_result.content = [{"type":"text","text":"{\"city\": \"San Francisco\", \"temp_c\": 18, \"conditions\": \"fog\"}"}]
        anthropic.messages.create  [CLIENT  OK  0.59s]
          │ gen_ai.operation.name = chat
          │ gen_ai.request.model = claude-sonnet-5-5
          │ gen_ai.response.model = claude-sonnet-5-5
          │ anthropic.message.stop_reason = end_turn
          │ gen_ai.usage.input_tokens = 484
          │ gen_ai.usage.cache_read.input_tokens = 0
          │ gen_ai.usage.output_tokens = 31
          │ anthropic.request.id = req_011Cg1MqYBVGjkuKxFDq79LQ
          │ http.response.status_code = 200
          │ gen_ai.input.messages = [{"role":"user","parts":[{"type":"text","content":"Weather in San Francisco? One sentence."}]},{"role":"assistant","parts":[{"type":"tool_call","id":"toolu_01Fco8q4hEyZ4QFHvejscxZP","name":"get_weather","arguments":{"city":"San Francisco"}}]},{"role":"user","parts":[{"type":"tool_call_response","id":"toolu_01Fco8q4hEyZ4QFHvejscxZP","response":[{"type":"text","text":"{\"city\": \"San Francisco\", \"temp_c\": 18, \"conditions\": \"fog\"}"}]}]}]
          │ gen_ai.output.messages = [{"role":"assistant","parts":[{"type":"text","content":"San Francisco is foggy right now, with a temperature of 18°C (about 64°F)."}]}]

  • anthropic.messages.tool_runner (INTERNAL, gen_ai.operation.name=invoke_agent) covers the whole loop. Its duration is the end-to-end latency of the question. It has no usage attributes, so for cost, sum the usage on its child anthropic.messages.create spans. If you stop a runner you won't resume, call runner.close(), which also ends this span.
  • The first anthropic.messages.create ends with anthropic.message.stop_reason=tool_use, and in content mode its gen_ai.output.messages holds one tool_call part with the arguments Claude chose.
  • anthropic.custom_tool_use get_weather (INTERNAL, gen_ai.operation.name=execute_tool) is your function running. Tool span names are the tool kind, a space, then the tool name. gen_ai.tool.call.id is the join key across the three spans: the same toolu_ ID is on the tool_call part in the previous request's output and on the tool_call_response part in the next request's input. In content mode, gen_ai.tool.call.arguments and anthropic.tool_result.content hold the input and output. If the function raises, this span gets status ERROR with error.type=tool_error and the loop continues with the error text as the tool result.
  • The second anthropic.messages.create ends with end_turn. Its gen_ai.usage.input_tokens grew by the tool call and result, which is the visible cost of the round trip.
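
Both operations, summing the children and joining on the tool call ID, can be sketched over the three child spans from this trace. The token counts and the toolu_ ID come from the output; the dicts are trimmed to the fields used, and loop_usage() and mentions_call() are hypothetical helpers.

```python
import json

CALL_ID = "toolu_01Fco8q4hEyZ4QFHvejscxZP"


def as_messages(role: str, part_type: str) -> str:
    """Build a trimmed messages attribute holding one part with CALL_ID."""
    return json.dumps([{"role": role, "parts": [{"type": part_type, "id": CALL_ID}]}])


children = [
    {
        "gen_ai.usage.input_tokens": 397,
        "gen_ai.usage.output_tokens": 52,
        "gen_ai.output.messages": as_messages("assistant", "tool_call"),
    },
    {"gen_ai.tool.call.id": CALL_ID},  # the tool span carries no usage
    {
        "gen_ai.usage.input_tokens": 484,
        "gen_ai.usage.output_tokens": 31,
        "gen_ai.input.messages": as_messages("user", "tool_call_response"),
    },
]


def loop_usage(spans: list) -> tuple:
    """Hypothetical helper: total (input, output) tokens across the runner's children."""
    return (
        sum(s.get("gen_ai.usage.input_tokens", 0) for s in spans),
        sum(s.get("gen_ai.usage.output_tokens", 0) for s in spans),
    )


def mentions_call(attrs: dict, call_id: str) -> bool:
    """Hypothetical helper: True if the span ran, requested, or answered this tool call."""
    if attrs.get("gen_ai.tool.call.id") == call_id:
        return True
    return any(
        part.get("id") == call_id
        for key in ("gen_ai.input.messages", "gen_ai.output.messages")
        for message in json.loads(attrs.get(key, "[]"))
        for part in message["parts"]
    )


print(loop_usage(children))  # (881, 83)
print(sum(mentions_call(s, CALL_ID) for s in children))  # 3
```

The join through the two request spans needs content mode, because metadata_only spans carry no message attributes.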

Tool spans come in three kinds:

  • anthropic.custom_tool_use <name>: a tool you defined and an SDK tool runner ran. SDK spans only.
  • anthropic.mcp_tool_use <name>: a tool from an MCP server, run by the SDK's MCP helpers or by the API's MCP connector.
  • anthropic.tool_use <name>: a server tool such as web_search, or a tool from the Managed Agents prebuilt toolset such as bash, run by the API. API spans only, under the request's SERVER span on the Messages API and under the turn span in a Managed Agents session.
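
Since a tool span's name is the kind, a space, then the tool name, you can recover both with one split. A minimal sketch that also looks up which side can emit each kind; parse_tool_span() and the "sdk" and "api" labels are hypothetical.

```python
# Which side can emit each kind of tool span ("sdk" and "api" are made-up labels).
EMITTERS = {
    "anthropic.custom_tool_use": ("sdk",),
    "anthropic.mcp_tool_use": ("sdk", "api"),
    "anthropic.tool_use": ("api",),
}


def parse_tool_span(span_name: str):
    """Hypothetical helper: return (kind, tool name, emitters), or None for other spans."""
    kind, _, tool = span_name.partition(" ")
    if kind not in EMITTERS or not tool:
        return None
    return kind, tool, EMITTERS[kind]


print(parse_tool_span("anthropic.custom_tool_use get_weather"))
# ('anthropic.custom_tool_use', 'get_weather', ('sdk',))
print(parse_tool_span("anthropic.messages.create"))  # None
```

For MCP tools the name alone doesn't say who ran the tool, so check service.name: the API's spans arrive as claude-platform.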

6. Trace a Managed Agents session

A Managed Agents session runs the agent loop on Anthropic's infrastructure, inside an environment (the container where the agent's tools execute), so the turn, model-request, and toolset-tool spans are API spans. The SDK contributes one span per Sessions API request, and its traceparent headers pull the API's turn spans into your trace. A custom tool you run locally gets the span you give it.

This example defines an agent with the prebuilt toolset (agent_toolset_20260401: bash, file read/write/edit, and search tools) plus one custom tool, then passes initial_events to sessions.create so the session and its first turn start in one request. The API parents a turn under the request that started it, so the first anthropic.session.turn span sits under anthropic.sessions.create. Without initial_events, it would sit under the first sessions.events.send instead.

agent = client.beta.agents.create(
    name="release-notes-helper",
    description="Looks up a package version and reports on it.",
    model=MODEL,
    system="You are concise. Use tools when they help. Reply in two sentences or fewer.",
    tools=[
        {"type": "agent_toolset_20260401"},
        {
            "type": "custom",
            "name": "get_latest_version",
            "description": "Return the latest released version of a package on the internal registry.",
            "input_schema": {
                "type": "object",
                "properties": {"package": {"type": "string"}},
                "required": ["package"],
            },
        },
    ],
    betas=BETAS,
)

environment = client.beta.environments.create(
    name="otel-cookbook",
    config={
        "type": "anthropic_cloud",
        "networking": {"type": "limited"},  # no outbound network needed
    },
    betas=BETAS,
)

print(f"agent {agent.id} v{agent.version}, environment {environment.id}")
print_traces()

agent agent_01Rn9W7qwgEHGV6cNc9Kmgpx v1, environment env_01KqmS21fqFhcjWuufz33532
── trace ff57054bb43bf540b4baeb9ace55354f
anthropic.agents.create  [CLIENT  OK  0.16s]
  │ gen_ai.agent.id = agent_01Rn9W7qwgEHGV6cNc9Kmgpx
  │ anthropic.request.id = req_011Cg1Mqad5pkAMgdir3L3mq
  │ http.response.status_code = 200

── trace f45b9758bf9bbe4925326bb443a9fb01
anthropic.environments.create  [CLIENT  OK  0.29s]
  │ anthropic.environment.id = env_01KqmS21fqFhcjWuufz33532
  │ anthropic.request.id = req_011Cg1MqbJ1hyVqRJiQNUVTE
  │ http.response.status_code = 200

Resource-creating calls put the new ID on their span (gen_ai.agent.id, anthropic.environment.id), so you can find the request that created any resource.
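
The ID alone isn't enough, because other spans can carry it too: anthropic.sessions.create also has gen_ai.agent.id. A minimal sketch that filters on the span name as well, using IDs from this section's output; creation_requests() is a hypothetical helper.

```python
# Creating span name -> attribute that holds the new resource's ID.
CREATE_SPANS = {
    "anthropic.agents.create": "gen_ai.agent.id",
    "anthropic.environments.create": "anthropic.environment.id",
}


def creation_requests(spans: list) -> dict:
    """Hypothetical helper: map each resource ID to the request ID that created it."""
    index = {}
    for name, attrs in spans:
        id_key = CREATE_SPANS.get(name)
        if id_key in attrs:  # skips spans that only reference the resource
            index[attrs[id_key]] = attrs["anthropic.request.id"]
    return index


AGENT = "agent_01Rn9W7qwgEHGV6cNc9Kmgpx"
spans = [
    (
        "anthropic.agents.create",
        {"gen_ai.agent.id": AGENT, "anthropic.request.id": "req_011Cg1Mqad5pkAMgdir3L3mq"},
    ),
    (
        "anthropic.sessions.create",
        {"gen_ai.agent.id": AGENT, "anthropic.request.id": "req_011Cg1MqcedDcVaVnDndVcnP"},
    ),
]
print(creation_requests(spans)[AGENT])  # req_011Cg1Mqad5pkAMgdir3L3mq
```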

The following cell wraps the session in one handle_ticket span, the way a web handler or queue consumer would. Inside it:

  1. sessions.create with initial_events creates the session already running.
  2. The loop reads the event stream until session.status_idle. When the stop reason is requires_action, the agent is waiting on the custom tool, so the code runs it inside its own span and sends a user.custom_tool_result. That events.send request starts the second turn, and the loop reopens the stream to read it, which is why the output has two events.stream spans.
  3. On any other stop reason (end_turn, retries_exhausted), the loop exits.

import datetime


def get_latest_version(package: str) -> str:
    released = datetime.date.today() - datetime.timedelta(days=3)
    return json.dumps({"package": package, "version": "4.2.0", "released": released.isoformat()})


with tracer.start_as_current_span("handle_ticket") as span:
    session = client.beta.sessions.create(
        agent=agent.id,
        environment_id=environment.id,
        title="OTel cookbook demo",
        initial_events=[
            {
                "type": "user.message",
                "content": [
                    {
                        "type": "text",
                        "text": "Find the latest version of the `acme-billing` package with your tool, "
                        f"then use bash to compute how many days ago it was released (today is {datetime.date.today()}).",
                    }
                ],
            }
        ],
        betas=BETAS,
    )
    span.set_attribute("anthropic.session.id", session.id)
    print(f"session {session.id} is {session.status}\n")

    pending_tool_calls = {}
    done = False
    while not done:
        with client.beta.sessions.events.stream(session.id, betas=BETAS) as events:
            for event in events:
                if event.type == "agent.custom_tool_use":
                    pending_tool_calls[event.id] = event
                elif event.type == "agent.tool_use":
                    print(f"[{event.name}] {json.dumps(event.input)[:80]}")
                elif event.type == "agent.message":
                    print("".join(b.text for b in event.content if b.type == "text"))
                elif event.type == "session.status_idle":
                    if event.stop_reason.type != "requires_action":
                        done = True
                        break
                    results = []
                    for event_id in event.stop_reason.event_ids:
                        call = pending_tool_calls.pop(event_id)
                        with tracer.start_as_current_span(
                            f"run_tool {call.name}",
                            attributes={
                                "gen_ai.operation.name": "execute_tool",
                                "gen_ai.tool.name": call.name,
                                "gen_ai.tool.call.id": call.id,
                                "anthropic.session.id": session.id,
                            },
                        ):
                            output = get_latest_version(**call.input)
                        print(f"[{call.name}] {call.input} -> {output}")
                        results.append(
                            {
                                "type": "user.custom_tool_result",
                                "custom_tool_use_id": call.id,
                                "content": [{"type": "text", "text": output}],
                            }
                        )
                    client.beta.sessions.events.send(session.id, events=results, betas=BETAS)
                    break  # reopen the stream for the next turn

print()
print_traces()

session sesn_01DDAMC6SZFVHAnsWqExd4kN is running

[get_latest_version] {'package': 'acme-billing'} -> {"package": "acme-billing", "version": "4.2.0", "released": "2026-10-11"}
[bash] {"command": "echo $(( ($(date -d 2026-10-14 +%s) - $(date -d 2026-10-11 +%s)) / 
The latest `acme-billing` is version 4.2.0, released on 2026-10-11, which is 3 days before today (2026-10-14).

── trace 784c6c3872a0dffcd06983f6d5aa40a3
handle_ticket  [INTERNAL  UNSET  5.29s]
  │ anthropic.session.id = sesn_01DDAMC6SZFVHAnsWqExd4kN
    anthropic.sessions.create  [CLIENT  OK  0.56s]
      │ gen_ai.request.model = claude-sonnet-5-5
      │ gen_ai.agent.id = agent_01Rn9W7qwgEHGV6cNc9Kmgpx
      │ gen_ai.agent.name = release-notes-helper
      │ anthropic.session.id = sesn_01DDAMC6SZFVHAnsWqExd4kN
      │ anthropic.session.environment.id = env_01KqmS21fqFhcjWuufz33532
      │ anthropic.request.id = req_011Cg1MqcedDcVaVnDndVcnP
      │ http.response.status_code = 200
    anthropic.sessions.events.stream  [CLIENT  UNSET  1.24s]
      │ anthropic.session.id = sesn_01DDAMC6SZFVHAnsWqExd4kN
      │ anthropic.request.id = req_011Cg1Mqf3VbYzhzc5cmAHzL
      │ http.response.status_code = 200
    run_tool get_latest_version  [INTERNAL  UNSET  0.00s]
      │ gen_ai.operation.name = execute_tool
      │ anthropic.session.id = sesn_01DDAMC6SZFVHAnsWqExd4kN
      │ gen_ai.tool.name = get_latest_version
      │ gen_ai.tool.call.id = sevt_01Eif9fEB6vLWRZM7RtZiTon
    anthropic.sessions.events.send  [CLIENT  OK  0.28s]
      │ anthropic.session.id = sesn_01DDAMC6SZFVHAnsWqExd4kN
      │ anthropic.request.id = req_011Cg1MqjNgj8NCyuWASXWpt
      │ http.response.status_code = 200
    anthropic.sessions.events.stream  [CLIENT  UNSET  3.48s]
      │ anthropic.session.id = sesn_01DDAMC6SZFVHAnsWqExd4kN
      │ anthropic.request.id = req_011Cg1MqkMitp9XvBeBvSf3t
      │ http.response.status_code = 200

How to read a session trace

The SDK spans under handle_ticket:

  • anthropic.sessions.create carries anthropic.session.id, gen_ai.agent.id, gen_ai.agent.name, gen_ai.request.model, and anthropic.session.environment.id. Later spans for this session, SDK and API, carry the same anthropic.session.id. Group by it to see one session across requests and traces. Set it on your own spans too (the cell sets it on handle_ticket) so the same query finds them. The request returns as soon as the turn starts, so the API's turn span runs longer than the request span it hangs under.
  • anthropic.sessions.events.stream has status UNSET, not OK. An event stream has no natural end, so closing it is a cancel rather than a success (the same rule as section 4). Expect UNSET on every events.stream span and alert only on ERROR.
  • run_tool get_latest_version is your span. The SDK didn't run this tool, so naming and attributes are up to you. The cell copies the SDK's convention (gen_ai.operation.name=execute_tool, gen_ai.tool.name, gen_ai.tool.call.id, anthropic.session.id) so it lines up with tool-runner spans in dashboards. The client.beta.sessions.events.tool_runner() helper runs tools for you and emits anthropic.custom_tool_use <name> spans with these attributes.
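
Grouping by anthropic.session.id is a query you would normally run in your backend. As a minimal sketch, assuming spans exported as plain dicts (the name, trace_id, start, and attributes keys, the group_by_session helper, and the sample IDs are all hypothetical), it looks like this:

```python
from collections import defaultdict


def group_by_session(spans):
    """Bucket span dicts by anthropic.session.id, oldest first (hypothetical helper)."""
    sessions = defaultdict(list)
    for span in spans:
        session_id = span["attributes"].get("anthropic.session.id")
        if session_id is not None:  # spans without the attribute are left out
            sessions[session_id].append(span)
    for bucket in sessions.values():
        bucket.sort(key=lambda s: s["start"])
    return dict(sessions)


# Hypothetical export rows: one session spread over two traces, plus an untagged span.
tagged = {"anthropic.session.id": "sesn_example"}
sample_spans = [
    {"name": "anthropic.sessions.events.send", "trace_id": "t2", "start": 9.0, "attributes": tagged},
    {"name": "handle_ticket", "trace_id": "t1", "start": 0.0, "attributes": tagged},
    {"name": "anthropic.sessions.create", "trace_id": "t1", "start": 0.1, "attributes": tagged},
    {"name": "db_query", "trace_id": "t1", "start": 0.05, "attributes": {}},
]

by_session = group_by_session(sample_spans)
for s in by_session["sesn_example"]:
    print(s["trace_id"], s["name"])
```

The untagged db_query span drops out of the result, which is why your own spans need the attribute too.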

Once you add a destination (section 8), the API contributes its own spans to this trace. A thread is one agent's conversation inside a session: a single-agent session has one, and a multi-agent session has one per subagent. The API's spans arrive with service.name=claude-platform and attach under the SDK spans by traceparent:

handle_ticket                             INTERNAL  (yours)
├── anthropic.sessions.create             CLIENT    (SDK)
│   └── anthropic.sessions.create         SERVER    (API)
│       └── anthropic.session.turn        INTERNAL  stop_reason=requires_action
│           └── anthropic.model_request   INTERNAL  gen_ai.usage.* (asks for get_latest_version)
├── anthropic.sessions.events.stream      CLIENT    (SDK)
│   └── anthropic.sessions.events.stream  SERVER    (API)
├── run_tool get_latest_version           INTERNAL  (yours)
├── anthropic.sessions.events.send        CLIENT    (SDK)
│   └── anthropic.sessions.events.send    SERVER    (API)
│       └── anthropic.session.turn        INTERNAL  stop_reason=end_turn
│           ├── anthropic.model_request   INTERNAL  gen_ai.usage.*
│           ├── anthropic.tool_use bash   INTERNAL  gen_ai.tool.call.id
│           └── anthropic.model_request   INTERNAL  gen_ai.usage.* (final answer)
└── anthropic.sessions.events.stream      CLIENT    (SDK)
    └── anthropic.sessions.events.stream  SERVER    (API)

  • anthropic.session.turn (gen_ai.operation.name=invoke_agent) is one agent turn on one thread, from running to idle. Its parent is the request that started it: sessions.create for initial_events, sessions.events.send for later messages and tool results. anthropic.session.turn.stop_reason is the same stop reason the loop read from the idle event (end_turn, requires_action, retries_exhausted). When the destination's content mode is Full content, the turn carries gen_ai.input.messages and gen_ai.output.messages, and a thread's first turn also carries gen_ai.system_instructions. The SDK client's content_mode has no effect on API spans.
  • anthropic.model_request is one model call inside the turn, with the gen_ai.usage.* attributes. To total a session's tokens, sum its anthropic.model_request spans (plus anthropic.session.outcome_evaluation spans if you use outcomes). Turn spans carry no usage attributes, so a sum over the trace never double counts.
  • anthropic.tool_use <name> is a prebuilt-toolset tool the API ran in the environment. anthropic.mcp_tool_use <name> is an MCP tool, with anthropic.mcp.server.name.
  • gen_ai.conversation.id on the API's turn, model-request, and tool spans is the thread ID. Group by it and sort by start time to read one thread as a transcript. In a multi-agent session, a turn on another thread nests under the turn that called it, and a turn that starts because another thread replied has no parent request, so it begins a new trace that you find by anthropic.session.id. This thread ID is separate from the conversation_id you set in section 3, which tags SDK spans only.
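
The token total and the per-thread transcript can be sketched over exported spans. This assumes a hypothetical dict shape (name, service, start, attributes), numeric gen_ai.usage.* values, and gen_ai.usage.input_tokens as one of those keys. The helper names, IDs, and counts are made up for illustration.

```python
from collections import Counter, defaultdict

# The only session spans to sum: turn spans carry no usage.
USAGE_SPANS = {"anthropic.model_request", "anthropic.session.outcome_evaluation"}


def session_usage(spans, session_id):
    """Sum each gen_ai.usage.* attribute for one session (hypothetical helper)."""
    totals = Counter()
    for span in spans:
        attrs = span["attributes"]
        if span["name"] in USAGE_SPANS and attrs.get("anthropic.session.id") == session_id:
            for key, value in attrs.items():
                if key.startswith("gen_ai.usage."):
                    totals[key] += value
    return dict(totals)


def thread_transcripts(spans):
    """Map thread ID to span names in start order, API spans only (hypothetical helper)."""
    threads = defaultdict(list)
    for span in sorted(spans, key=lambda s: s["start"]):
        thread_id = span["attributes"].get("gen_ai.conversation.id")
        if span["service"] == "claude-platform" and thread_id is not None:
            threads[thread_id].append(span["name"])
    return dict(threads)


def api_span(name, start, input_tokens=None):
    """Build a hypothetical API span row for the sample data."""
    attrs = {"anthropic.session.id": "sesn_example", "gen_ai.conversation.id": "thread_a"}
    if input_tokens is not None:
        attrs["gen_ai.usage.input_tokens"] = input_tokens  # assumed key name
    return {"name": name, "service": "claude-platform", "start": start, "attributes": attrs}


sample_spans = [
    api_span("anthropic.model_request", 3.0, input_tokens=250),
    api_span("anthropic.session.turn", 1.0),
    api_span("anthropic.model_request", 1.1, input_tokens=100),
    api_span("anthropic.tool_use bash", 2.0),
]

print(session_usage(sample_spans, "sesn_example"))  # {'gen_ai.usage.input_tokens': 350}
print(thread_transcripts(sample_spans))
```

The service filter in thread_transcripts keeps thread IDs apart from any conversation ID set on your SDK spans.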

7. Send spans to your backend

The SDK has no exporter settings of its own. It emits into whatever provider you registered, so shipping spans is standard OTel configuration. Set the OTLP environment variables before starting the kernel, and the setup cell's BatchSpanProcessor(OTLPSpanExporter()) exports every span this notebook produces:

export OTEL_EXPORTER_OTLP_ENDPOINT="http://localhost:4318" # base URL, the exporter appends /v1/traces
export OTEL_EXPORTER_OTLP_HEADERS="authorization=Bearer <token>" # comma-separated key=value pairs, if your backend needs auth
export OTEL_SERVICE_NAME="ticket-service" # optional, overrides the Resource in code
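
To make the endpoint and header formats concrete, here is a simplified imitation of how those two variables are read. It is a sketch, not the exporter's code: traces_url and parse_headers are hypothetical helpers, and the token and tenant header are placeholders.

```python
from urllib.parse import unquote


def traces_url(env):
    """Append the traces path to the base endpoint (hypothetical helper)."""
    base = env.get("OTEL_EXPORTER_OTLP_ENDPOINT", "http://localhost:4318")
    return base.rstrip("/") + "/v1/traces"


def parse_headers(raw):
    """Split comma-separated key=value pairs and percent-decode them (hypothetical helper)."""
    headers = {}
    for pair in filter(None, raw.split(",")):
        key, _, value = pair.partition("=")  # split on the first "=" only
        headers[unquote(key.strip())] = unquote(value.strip())
    return headers


print(traces_url({"OTEL_EXPORTER_OTLP_ENDPOINT": "http://localhost:4318/"}))
# http://localhost:4318/v1/traces
print(parse_headers("authorization=Bearer%20abc123,x-tenant=demo"))  # placeholder values
# {'authorization': 'Bearer abc123', 'x-tenant': 'demo'}
```

Because the path is appended, an endpoint that already ends in /v1/traces would get it twice.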

http://localhost:4318 is the default OTLP/HTTP port of a local OpenTelemetry Collector, the vendor-neutral proxy that batches, retries, redacts, and fans spans out to one or more backends. Every major backend also documents a direct OTLP/HTTP endpoint and auth header. In production, put a Collector between your services and the vendor so application code never holds vendor credentials, use BatchSpanProcessor rather than SimpleSpanProcessor, and call provider.shutdown() on exit so the last batch flushes.

if os.environ.get("OTEL_EXPORTER_OTLP_ENDPOINT"):
    provider.force_flush()
    print("Flushed SDK spans to", os.environ["OTEL_EXPORTER_OTLP_ENDPOINT"])
else:
    print("OTEL_EXPORTER_OTLP_ENDPOINT is not set, spans stayed in memory.")
OTEL_EXPORTER_OTLP_ENDPOINT is not set, spans stayed in memory.

8. Add the API's spans to the same trace

SDK spans stop at the network boundary. Model runs, server tools, compactions, and Managed Agents turns happen inside the API. The API exports those as its own spans to a destination: an OTLP/HTTP endpoint plus headers that you register in your organization (up to 10, each scoped to all or some workspaces). A destination needs no code changes and covers every client in the organization, SDK or not.

To add one (organization admins only), go to Settings > Telemetry destinations in the Console, choose Add destination, pick your provider or Custom, and fill in:

| Field | Value |
| --- | --- |
| OTLP endpoint URL | The HTTPS base URL of your backend's OTLP/HTTP endpoint: port 443, a hostname rather than an IP, no redirects. The API delivers only to public HTTPS hosts so a destination can't point at internal infrastructure. Don't append /v1/traces |
| Request headers | Your backend's auth header. Values are write-only after save |
| Content mode | Metadata only or Full content. Independent of the SDK's traces.content_mode, so set each deliberately |
| Workspaces | All, selected, or all except |
| Maximum content size | Optional. Empty means up to 8 MiB per span. Lower it for backends with small field limits |
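
Most of the endpoint URL rules can be checked from the string alone before you paste it into the Console. This is a sketch of such a pre-check, not the Console's validation: destination_url_problems and the sample URLs are hypothetical.

```python
import ipaddress
from urllib.parse import urlsplit


def destination_url_problems(url):
    """List the URL rules this string breaks (hypothetical helper, no network calls)."""
    parts = urlsplit(url)
    problems = []
    if parts.scheme != "https":
        problems.append("scheme must be https")
    if parts.port not in (None, 443):  # None means no explicit port
        problems.append("port must be 443")
    if not parts.hostname:
        problems.append("hostname is missing")
    else:
        try:
            ipaddress.ip_address(parts.hostname)
        except ValueError:
            pass  # not an IP literal, so it is a hostname
        else:
            problems.append("use a hostname, not an IP")
    if parts.path.rstrip("/").endswith("/v1/traces"):
        problems.append("drop the /v1/traces suffix")
    return problems


print(destination_url_problems("https://otlp.example.com"))  # []
print(destination_url_problems("http://10.0.0.5:4318/v1/traces"))
```

Redirects and hostnames that resolve to a private IP need a network lookup, so this check can't see them.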

The API delivers OTLP/HTTP protobuf with gzip, at least once (dedupe on trace ID plus span ID), and marks the destination Healthy within about a minute of the first span. The API disables a destination that redirects, resolves to a private IP, or fails for 24 hours straight.
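
At-least-once delivery means the same span can arrive more than once. A minimal dedupe sketch, assuming spans as dicts with hypothetical trace_id and span_id keys:

```python
def dedupe(spans):
    """Yield the first copy of each span (hypothetical helper)."""
    seen = set()
    for span in spans:
        # The pair identifies a span, so both IDs form the key.
        key = (span["trace_id"], span["span_id"])
        if key not in seen:
            seen.add(key)
            yield span


# Hypothetical deliveries: the third row repeats the first.
delivered = [
    {"trace_id": "t1", "span_id": "a"},
    {"trace_id": "t1", "span_id": "b"},
    {"trace_id": "t1", "span_id": "a"},
    {"trace_id": "t2", "span_id": "a"},
]

unique = list(dedupe(delivered))
print(len(unique))  # 3
```

The set grows with every span, so a long-running consumer would bound it to a time window or leave deduplication to a uniqueness constraint in storage.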

Pair API spans with SDK spans

Filter your backend on service.name = claude-platform to see only API spans. For a Messages API request the API emits a SERVER span with the same name as the SDK span, and under it one span per step it ran:

anthropic.messages.create          SERVER    parented under the SDK CLIENT span by traceparent
├── anthropic.model_request        INTERNAL  one per model run, with gen_ai.usage.*
├── anthropic.tool_use web_search  INTERNAL  one per server-tool use (anthropic.mcp_tool_use <name> for the MCP connector)
├── anthropic.model_request        INTERNAL  the run after the tool result
└── anthropic.compaction           INTERNAL  when context compaction ran, with its own usage
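
The parenting works because traceparent, defined by W3C Trace Context, carries the trace ID, the sending span's ID, and a sampled flag. A minimal parsing sketch for version 00 headers, where parse_traceparent is a hypothetical helper and the header is a sample value rather than one from this notebook:

```python
def parse_traceparent(header):
    """Split a version 00 traceparent: version-traceid-parentid-flags (hypothetical helper)."""
    version, trace_id, parent_id, flags = header.split("-")
    if version != "00" or len(trace_id) != 32 or len(parent_id) != 16 or len(flags) != 2:
        raise ValueError(f"unexpected traceparent: {header!r}")
    return {
        "trace_id": trace_id,  # shared by the CLIENT span and the API's spans
        "parent_id": parent_id,  # the sending span, which the SERVER span nests under
        "sampled": bool(int(flags, 16) & 0x01),  # lowest bit of the flags byte
    }


# Sample header value, for illustration only.
context = parse_traceparent("00-4bf92f3577b34da6a3ce929d0e0e4736-00f067aa0ba902b7-01")
print(context["parent_id"], context["sampled"])  # 00f067aa0ba902b7 True
```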

With a destination configured and web_search added to the runner's tools, the tool-runner trace from section 5 becomes:

weather_question                               INTERNAL  (yours)
└── anthropic.messages.tool_runner             INTERNAL  (SDK)
    ├── anthropic.messages.create              CLIENT    (SDK)
    │   └── anthropic.messages.create          SERVER    (API)
    │       ├── anthropic.model_request        INTERNAL
    │       ├── anthropic.tool_use web_search  INTERNAL
    │       └── anthropic.model_request        INTERNAL  asks for get_weather
    ├── anthropic.custom_tool_use get_weather  INTERNAL  (SDK)
    └── anthropic.messages.create              CLIENT    (SDK)
        └── anthropic.messages.create          SERVER    (API)
            └── anthropic.model_request        INTERNAL  final answer
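
The two sources deliver separately, and the backend joins them using the shared trace ID and parent span IDs. A sketch of that join for one trace, assuming a hypothetical dict shape (span_id, parent_id, start, kind) and made-up IDs:

```python
from collections import defaultdict


def render_tree(spans):
    """Return indented lines for one trace's spans (hypothetical helper)."""
    known_ids = {s["span_id"] for s in spans}
    children = defaultdict(list)
    for span in spans:
        # A span whose parent hasn't arrived is shown as a root.
        parent = span["parent_id"] if span["parent_id"] in known_ids else None
        children[parent].append(span)

    lines = []

    def walk(parent, depth):
        for span in sorted(children[parent], key=lambda s: s["start"]):
            lines.append(f"{'  ' * depth}{span['name']} [{span['kind']}]")
            walk(span["span_id"], depth + 1)

    walk(None, 0)
    return lines


def row(name, kind, span_id, parent_id, start):
    """Build a hypothetical span row."""
    return {"name": name, "kind": kind, "span_id": span_id, "parent_id": parent_id, "start": start}


sdk_rows = [
    row("weather_question", "INTERNAL", "1", None, 0.0),
    row("anthropic.messages.create", "CLIENT", "2", "1", 0.1),
]
api_rows = [
    row("anthropic.model_request", "INTERNAL", "4", "3", 0.3),
    row("anthropic.messages.create", "SERVER", "3", "2", 0.2),  # parent is the CLIENT span
]

print("\n".join(render_tree(sdk_rows + api_rows)))
```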

Four rules keep queries correct when both sources are on:

  • Tell the pair apart by kind or service. The SDK span is CLIENT from your service.name. The API span is SERVER from claude-platform. Both carry the same anthropic.request.id.
  • Count tokens from one source per request. The CLIENT span, the SERVER span, and the anthropic.model_request spans under it all report the same usage. Sum the SERVER spans or their anthropic.model_request children, never both, and add anthropic.compaction spans if present. For Managed Agents, sum anthropic.model_request and anthropic.session.outcome_evaluation.
  • Your sampler controls API span volume. If your sampler drops a trace, the sampled bit in traceparent is off and the API emits nothing for that request. A request with no traceparent gets API spans in a new trace.
  • Don't bill from spans. Delivery is at least once, so duplicates happen, and a disabled destination or an unsampled trace drops spans. Use the Usage and Cost API for accounting.
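
The first two rules can be sketched for a single Messages API request. The dict shape, the flat tokens field standing in for one gen_ai.usage.* attribute, the helper names, and the numbers are all hypothetical.

```python
from collections import defaultdict


def pair_by_request(spans):
    """Map request ID to its CLIENT and SERVER spans (hypothetical helper)."""
    pairs = defaultdict(dict)
    for span in spans:
        if span["kind"] in ("CLIENT", "SERVER"):
            pairs[span["request_id"]][span["kind"]] = span
    return dict(pairs)


def messages_tokens(spans):
    """Count one source: SERVER spans, plus compaction's own usage (hypothetical helper)."""
    return sum(
        span["tokens"]
        for span in spans
        if span["kind"] == "SERVER" or span["name"] == "anthropic.compaction"
    )


# Hypothetical rows: CLIENT, SERVER, and the two model runs all describe the same 1200 tokens.
request_spans = [
    {"name": "anthropic.messages.create", "kind": "CLIENT", "request_id": "req_a", "tokens": 1200},
    {"name": "anthropic.messages.create", "kind": "SERVER", "request_id": "req_a", "tokens": 1200},
    {"name": "anthropic.model_request", "kind": "INTERNAL", "request_id": None, "tokens": 700},
    {"name": "anthropic.model_request", "kind": "INTERNAL", "request_id": None, "tokens": 500},
    {"name": "anthropic.compaction", "kind": "INTERNAL", "request_id": None, "tokens": 300},
]

print(sorted(pair_by_request(request_spans)["req_a"]))  # ['CLIENT', 'SERVER']
print(sum(s["tokens"] for s in request_spans))  # 3900, counts the request three times
print(messages_tokens(request_spans))  # 1500
```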

9. Clean up

Archiving is permanent. Skip this cell to keep the agent and environment for reuse. provider.shutdown() ends tracing for this kernel, so restart the kernel before re-running earlier cells.

client.beta.sessions.archive(session.id, betas=BETAS)
client.beta.agents.archive(agent.id, betas=BETAS)
client.beta.environments.archive(environment.id, betas=BETAS)
memory_exporter.clear()
provider.shutdown() # flushes the OTLP batch processor if one was added
print("archived and flushed")
archived and flushed

Taking this to production

  • Wrap each unit of work (request handler, queue message, cron run) in one span of your own and call the SDK inside it, so SDK and API spans land under the operation that caused them.
  • Export through an OpenTelemetry Collector with BatchSpanProcessor, keep content_mode on metadata_only until your data policy says otherwise, and register one Console destination per backend.
  • Alert on ERROR status and on anthropic.message.stop_reason=max_tokens. Treat UNSET on stream and event-stream spans as normal.
  • Build cost views from one source per request: SERVER spans or anthropic.model_request, never stacked on the CLIENT span. Reconcile against the Usage and Cost API.
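
The alerting rule fits in one predicate. A minimal sketch, assuming the status is exported as a string and anthropic.message.stop_reason as a plain string attribute (should_alert and the sample rows are hypothetical):

```python
def should_alert(span):
    """Alert on ERROR or a max_tokens stop, and on nothing else (hypothetical helper)."""
    if span["status"] == "ERROR":
        return True
    # UNSET and OK both fall through: neither is a failure by itself.
    return span["attributes"].get("anthropic.message.stop_reason") == "max_tokens"


# Hypothetical rows: normal event stream, truncated response, failed request.
candidates = [
    {"name": "anthropic.sessions.events.stream", "status": "UNSET", "attributes": {}},
    {
        "name": "anthropic.messages.create",
        "status": "OK",
        "attributes": {"anthropic.message.stop_reason": "max_tokens"},
    },
    {"name": "anthropic.messages.create", "status": "ERROR", "attributes": {}},
]

print([should_alert(s) for s in candidates])  # [False, True, True]
```

Matching on ERROR rather than "not OK" is what keeps normal event-stream spans from paging anyone.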
