Usage & Cost Admin API Cookbook
A practical guide to programmatically accessing your Claude API usage and cost data
What You Can Do
Usage Tracking:
- Monitor token consumption (uncached input, output, cache creation/reads)
- Track usage across models, workspaces, and API keys
- Analyze cache efficiency and server tool usage
Cost Analysis:
- Retrieve detailed cost breakdowns by service type
- Monitor spending trends across workspaces
- Generate reports for finance and chargeback scenarios
Common Use Cases:
- Usage Monitoring: Track consumption patterns and optimize costs
- Cost Attribution: Allocate expenses across teams/projects by workspace
- Cache Analysis: Measure and improve cache efficiency
- Financial Reporting: Generate executive summaries and budget reports
API Overview
Two main endpoints:
- Messages Usage API: Token-level usage data with flexible grouping
- Cost API: Financial data in USD with service breakdowns
Prerequisites & Security
- Admin API Key: Get one from the Claude Console (format: `sk-ant-admin...`)
- Security: Store keys in environment variables, rotate them regularly, and never commit them to version control
import os
from datetime import datetime, time, timedelta
from datetime import timezone
from typing import Any

import requests
class AnthropicAdminAPI:
"""Secure wrapper for Anthropic Admin API endpoints."""
def __init__(self, api_key: str | None = None):
self.api_key = api_key or os.getenv("ANTHROPIC_ADMIN_API_KEY")
if not self.api_key:
raise ValueError(
"Admin API key required. Set ANTHROPIC_ADMIN_API_KEY environment variable."
)
if not self.api_key.startswith("sk-ant-admin"):
raise ValueError("Invalid Admin API key format.")
self.base_url = "https://api.anthropic.com/v1/organizations"
self.headers = {
"anthropic-version": "2023-06-01",
"x-api-key": self.api_key,
"Content-Type": "application/json",
}
def _make_request(self, endpoint: str, params: dict[str, Any]) -> dict[str, Any]:
"""Make authenticated request with basic error handling."""
url = f"{self.base_url}/{endpoint}"
try:
response = requests.get(url, headers=self.headers, params=params, timeout=30)
response.raise_for_status()
return response.json()
except requests.exceptions.HTTPError as e:
if response.status_code == 401:
raise ValueError("Invalid API key or insufficient permissions") from e
elif response.status_code == 429:
raise requests.exceptions.RequestException(
"Rate limit exceeded - try again later"
) from e
else:
raise requests.exceptions.RequestException(f"API error: {e}") from e
# Test connection
def test_connection():
    """Build a client and issue a minimal usage query to verify access.

    Returns:
        The working AnthropicAdminAPI client, or None if construction or the
        test request failed (the error is printed rather than raised).
    """
    try:
        client = AnthropicAdminAPI()
        # Simple test query - snap to start of day to align with bucket boundaries.
        # The clock is read once so both ends of the window use the same day.
        end_time = datetime.combine(datetime.now(timezone.utc), time.min)
        start_time = end_time - timedelta(days=1)
        params = {
            "starting_at": start_time.strftime("%Y-%m-%dT%H:%M:%SZ"),
            "ending_at": end_time.strftime("%Y-%m-%dT%H:%M:%SZ"),
            "bucket_width": "1d",
            "limit": 1,
        }
        client._make_request("usage_report/messages", params)
    except Exception as e:
        # Best effort: later examples are skipped when the client is None
        print(f"❌ Connection failed: {e}")
        return None

    print("✅ Connection successful!")
    return client


client = test_connection()
Basic Usage & Cost Tracking
Understanding Usage Data
The Messages Usage API provides token consumption in time buckets - fixed intervals containing aggregated usage.
Key Metrics:
- uncached_input_tokens: New input tokens (prompts, system messages)
- output_tokens: Claude's responses
- cache_creation: Tokens cached for reuse
- cache_read_input_tokens: Previously cached tokens reused
Basic Usage Query
def get_daily_usage(client, days_back=7):
    """Get usage data for the last N days.

    The window ends at the most recent UTC midnight, so today is excluded.

    Args:
        client: Object providing ``_make_request(endpoint, params)``.
        days_back: Number of full days to include.

    Returns:
        The last API response, with ``data`` holding the buckets of every
        page that was fetched.
    """
    max_buckets = 31  # Max 1d buckets per request
    end_time = datetime.combine(datetime.now(timezone.utc), time.min)
    start_time = end_time - timedelta(days=days_back)
    params = {
        "starting_at": start_time.strftime("%Y-%m-%dT%H:%M:%SZ"),
        "ending_at": end_time.strftime("%Y-%m-%dT%H:%M:%SZ"),
        "bucket_width": "1d",
        "limit": min(days_back, max_buckets),
    }

    response = client._make_request("usage_report/messages", params)
    buckets = list(response.get("data") or [])

    # Ranges longer than one page need follow-up requests; range() bounds the loop
    for _ in range(days_back // max_buckets):
        next_page = response.get("next_page")
        if not (response.get("has_more") and next_page):
            break
        response = client._make_request("usage_report/messages", {**params, "page": next_page})
        buckets.extend(response.get("data") or [])

    return {**response, "data": buckets}
def analyze_usage_data(response):
"""Process and display usage data."""
if not response or not response.get("data"):
print("No usage data found.")
return
total_uncached_input = total_output = total_cache_creation = 0
total_cache_reads = total_web_searches = 0
daily_data = []
for bucket in response["data"]:
date = bucket["starting_at"][:10]
# Sum all results in bucket
bucket_uncached = bucket_output = bucket_cache_creation = 0
bucket_cache_reads = bucket_web_searches = 0
for result in bucket["results"]:
bucket_uncached += result.get("uncached_input_tokens", 0)
bucket_output += result.get("output_tokens", 0)
cache_creation = result.get("cache_creation", {})
bucket_cache_creation += cache_creation.get(
"ephemeral_1h_input_tokens", 0
) + cache_creation.get("ephemeral_5m_input_tokens", 0)
bucket_cache_reads += result.get("cache_read_input_tokens", 0)
server_tools = result.get("server_tool_use", {})
bucket_web_searches += server_tools.get("web_search_requests", 0)
daily_data.append(
{
"date": date,
"uncached_input_tokens": bucket_uncached,
"output_tokens": bucket_output,
"cache_creation": bucket_cache_creation,
"cache_reads": bucket_cache_reads,
"web_searches": bucket_web_searches,
"total_tokens": bucket_uncached + bucket_output,
}
)
# Add to totals
total_uncached_input += bucket_uncached
total_output += bucket_output
total_cache_creation += bucket_cache_creation
total_cache_reads += bucket_cache_reads
total_web_searches += bucket_web_searches
# Calculate cache efficiency
total_input_tokens = total_uncached_input + total_cache_creation + total_cache_reads
cache_efficiency = (
(total_cache_reads / total_input_tokens * 100) if total_input_tokens > 0 else 0
)
# Display summary
print("📊 Usage Summary:")
print(f"Uncached input tokens: {total_uncached_input:,}")
print(f"Output tokens: {total_output:,}")
print(f"Cache creation: {total_cache_creation:,}")
print(f"Cache reads: {total_cache_reads:,}")
print(f"Cache efficiency: {cache_efficiency:.1f}%")
print(f"Web searches: {total_web_searches:,}")
return daily_data
# Example usage: summarize the past week (skipped when no client was created)
if client is not None:
    usage_response = get_daily_usage(client=client, days_back=7)
    daily_usage = analyze_usage_data(response=usage_response)
📊 Usage Summary:
Uncached input tokens: 267,751
Output tokens: 2,848,746
Cache creation: 0
Cache reads: 0
Cache efficiency: 0.0%
Web searches: 0
Basic Cost Tracking
Note: Priority Tier costs use a different billing model and will never appear in the cost endpoint. You can track Priority Tier usage in the usage endpoint, but not costs.
def get_daily_costs(client, days_back=7):
"""Get cost data for the last N days."""
end_time = datetime.combine(datetime.utcnow(), time.min)
start_time = end_time - timedelta(days=days_back)
params = {
"starting_at": start_time.strftime("%Y-%m-%dT%H:%M:%SZ"),
"ending_at": end_time.strftime("%Y-%m-%dT%H:%M:%SZ"),
"bucket_width": "1d", # Only 1d supported for cost API
"limit": min(days_back, 31), # Max 31 days per request
}
return client._make_request("cost_report", params)
def analyze_cost_data(response):
    """Process and display cost data.

    Amounts are treated as minor units and divided by 100 to get dollars.
    Missing or null amounts count as zero; unparseable amounts are reported
    and skipped.

    Args:
        response: Cost report whose ``data`` is a list of buckets, each with
            ``starting_at`` and ``results``.

    Returns:
        A list with one dict per bucket (date, cost_minor_units, cost_usd),
        or None when the response contains no data.
    """
    if not response or not response.get("data"):
        print("No cost data found.")
        return None

    daily_costs = []
    for bucket in response["data"]:
        date = bucket["starting_at"][:10]

        # Sum all costs in this bucket
        bucket_cost = 0
        for result in bucket["results"]:
            raw_amount = result.get("amount")
            try:
                # float() accepts both string and numeric amounts
                bucket_cost += float(raw_amount or 0)
            except (ValueError, TypeError):
                # Surface the problem: a dropped amount understates the totals
                print(f"⚠️ Skipping unparseable amount {raw_amount!r} on {date}")

        daily_costs.append(
            {
                "date": date,
                "cost_minor_units": bucket_cost,
                "cost_usd": bucket_cost / 100,  # Convert to dollars
            }
        )

    total_cost_usd = sum(day["cost_minor_units"] for day in daily_costs) / 100

    print("💰 Cost Summary:")
    print(f"Total cost: ${total_cost_usd:.4f}")
    print(f"Average daily cost: ${total_cost_usd / len(daily_costs):.4f}")

    return daily_costs
# Example usage: summarize the past week's spend (skipped when no client was created)
if client is not None:
    cost_response = get_daily_costs(client=client, days_back=7)
    daily_costs = analyze_cost_data(response=cost_response)
💰 Cost Summary:
Total cost: $83.7574
Average daily cost: $11.9653
Grouping, Filtering & Pagination
Time Granularity Options
Usage API supports three granularities:
- `1m` (1 minute): High-resolution analysis, max 1440 buckets per request
- `1h` (1 hour): Medium-resolution analysis, max 168 buckets per request
- `1d` (1 day): Daily analysis, max 31 buckets per request
Cost API supports:
- `1d` (1 day): Only option available, max 31 buckets per request
Grouping and Filtering
def get_usage_by_model(client, days_back=7):
"""Get usage data grouped by model, handling pagination automatically."""
end_time = datetime.combine(datetime.utcnow(), time.min)
start_time = end_time - timedelta(days=days_back)
params = {
"starting_at": start_time.strftime("%Y-%m-%dT%H:%M:%SZ"),
"ending_at": end_time.strftime("%Y-%m-%dT%H:%M:%SZ"),
"group_by[]": ["model"],
"bucket_width": "1d",
}
# Aggregate across all pages of data
model_usage = {}
page_count = 0
max_pages = 10 # Reasonable limit to avoid infinite loops
try:
next_page = None
while page_count < max_pages:
current_params = params.copy()
if next_page:
current_params["page"] = next_page
response = client._make_request("usage_report/messages", current_params)
page_count += 1
# Process this page's data
for bucket in response.get("data", []):
for result in bucket.get("results", []):
model = result.get("model", "Unknown")
uncached = result.get("uncached_input_tokens", 0)
output = result.get("output_tokens", 0)
cache_creation = result.get("cache_creation", {})
cache_creation_tokens = cache_creation.get(
"ephemeral_1h_input_tokens", 0
) + cache_creation.get("ephemeral_5m_input_tokens", 0)
cache_reads = result.get("cache_read_input_tokens", 0)
tokens = uncached + output + cache_creation_tokens + cache_reads
if model not in model_usage:
model_usage[model] = 0
model_usage[model] += tokens
# Check if there's more data
if not response.get("has_more", False):
break
next_page = response.get("next_page")
if not next_page:
break
except Exception as e:
print(f"❌ Error retrieving usage data: {e}")
return {}
# Display results
print("📊 Usage by Model:")
if not model_usage:
print(f" No usage data found in the last {days_back} days")
print(" 💡 Try increasing the time range or check if you have recent API usage")
else:
for model, tokens in sorted(model_usage.items(), key=lambda x: x[1], reverse=True):
print(f" {model}: {tokens:,} tokens")
return model_usage
def filter_usage_example(client):
"""Example of filtering usage data."""
params = {
"starting_at": (datetime.combine(datetime.utcnow(), time.min) - timedelta(days=7)).strftime(
"%Y-%m-%dT%H:%M:%SZ"
),
"ending_at": datetime.combine(datetime.utcnow(), time.min).strftime("%Y-%m-%dT%H:%M:%SZ"),
"models[]": ["claude-sonnet-5-5"], # Filter to specific model
"service_tiers[]": ["standard"], # Filter to standard tier
"bucket_width": "1d",
}
response = client._make_request("usage_report/messages", params)
print(f"Found {len(response.get('data', []))} days of filtered usage data")
return response
# Example usage: per-model totals, then a filtered query (skipped when no client was created)
if client is not None:
    model_usage = get_usage_by_model(client=client, days_back=14)
    filtered_usage = filter_usage_example(client=client)
📊 Usage by Model:
 claude-3-5-haiku-20241022: 995,781 tokens
 claude-sonnet-4-6: 861,880 tokens
 claude-opus-4-1: 394,646 tokens
 claude-sonnet-4-6: 356,766 tokens
 claude-opus-4-20250514: 308,223 tokens
 claude-opus-4-1: 199,201 tokens
Found 7 days of filtered usage data
Pagination for Large Datasets
def fetch_all_usage_data(client, params, max_pages=10):
"""Fetch all paginated usage data."""
all_data = []
page_count = 0
next_page = None
print("📥 Fetching paginated data...")
while page_count < max_pages:
current_params = params.copy()
if next_page:
current_params["page"] = next_page
try:
response = client._make_request("usage_report/messages", current_params)
if not response or not response.get("data"):
break
page_data = response["data"]
all_data.extend(page_data)
page_count += 1
print(f" Page {page_count}: {len(page_data)} time buckets")
if not response.get("has_more", False):
print(f"✅ Complete: Retrieved all data in {page_count} pages")
break
next_page = response.get("next_page")
if not next_page:
break
except Exception as e:
print(f"❌ Error on page {page_count + 1}: {e}")
break
print(f"📊 Total retrieved: {len(all_data)} time buckets")
return all_data
def large_dataset_example(client, days_back=3):
"""Example of handling a large dataset with pagination."""
# Use recent time range to ensure we have data
start_time = datetime.combine(datetime.utcnow(), time.min) - timedelta(days=days_back)
end_time = datetime.combine(datetime.utcnow(), time.min)
params = {
"starting_at": start_time.strftime("%Y-%m-%dT%H:%M:%SZ"),
"ending_at": end_time.strftime("%Y-%m-%dT%H:%M:%SZ"),
"bucket_width": "1h", # Hourly data for more buckets
"group_by[]": ["model"],
"limit": 24, # One day per page
}
all_buckets = fetch_all_usage_data(client, params, max_pages=5)
# Process the large dataset
if all_buckets:
total_tokens = sum(
sum(
result.get("uncached_input_tokens", 0) + result.get("output_tokens", 0)
for result in bucket["results"]
)
for bucket in all_buckets
)
print(f"📈 Total tokens across all data: {total_tokens:,}")
return all_buckets
# Example usage: a short window keeps the query on recent data (skipped without a client)
if client is not None:
    large_dataset = large_dataset_example(client=client, days_back=3)
📥 Fetching paginated data...
 Page 1: 24 time buckets
 Page 2: 24 time buckets
 Page 3: 24 time buckets
✅ Complete: Retrieved all data in 3 pages
📊 Total retrieved: 72 time buckets
📈 Total tokens across all data: 1,336,287
Simple Data Export
CSV Export for External Analysis
import csv
def export_usage_to_csv(client, output_file="usage_data.csv", days_back=30):
"""Export usage data to CSV for external analysis."""
end_time = datetime.combine(datetime.utcnow(), time.min)
start_time = end_time - timedelta(days=days_back)
params = {
"starting_at": start_time.strftime("%Y-%m-%dT%H:%M:%SZ"),
"ending_at": end_time.strftime("%Y-%m-%dT%H:%M:%SZ"),
"group_by[]": ["model", "service_tier", "workspace_id"],
"bucket_width": "1d",
}
try:
# Collect all data across pages
rows = []
page_count = 0
max_pages = 20 # Allow more pages for export
next_page = None
while page_count < max_pages:
current_params = params.copy()
if next_page:
current_params["page"] = next_page
response = client._make_request("usage_report/messages", current_params)
page_count += 1
# Process this page's data
for bucket in response.get("data", []):
date = bucket["starting_at"][:10]
for result in bucket["results"]:
rows.append(
{
"date": date,
"model": result.get("model", ""),
"service_tier": result.get("service_tier", ""),
"workspace_id": result.get("workspace_id", ""),
"uncached_input_tokens": result.get("uncached_input_tokens", 0),
"output_tokens": result.get("output_tokens", 0),
"cache_creation_tokens": (
result.get("cache_creation", {}).get("ephemeral_1h_input_tokens", 0)
+ result.get("cache_creation", {}).get(
"ephemeral_5m_input_tokens", 0
)
),
"cache_read_tokens": result.get("cache_read_input_tokens", 0),
"web_search_requests": result.get("server_tool_use", {}).get(
"web_search_requests", 0
),
}
)
# Check if there's more data
if not response.get("has_more", False):
break
next_page = response.get("next_page")
if not next_page:
break
# Write CSV
if rows:
with open(output_file, "w", newline="") as csvfile:
writer = csv.DictWriter(csvfile, fieldnames=rows[0].keys())
writer.writeheader()
writer.writerows(rows)
print(f"✅ Exported {len(rows)} rows to {output_file}")
else:
print(f"No usage data to export for the last {days_back} days")
print("💡 Try increasing days_back or check if you have recent API usage")
except Exception as e:
print(f"❌ Export failed: {e}")
def export_costs_to_csv(client, output_file="cost_data.csv", days_back=30):
"""Export cost data to CSV."""
end_time = datetime.combine(datetime.utcnow(), time.min)
start_time = end_time - timedelta(days=days_back)
params = {
"starting_at": start_time.strftime("%Y-%m-%dT%H:%M:%SZ"),
"ending_at": end_time.strftime("%Y-%m-%dT%H:%M:%SZ"),
"group_by[]": ["workspace_id", "description"],
}
try:
# Collect all data across pages
rows = []
page_count = 0
max_pages = 20
next_page = None
while page_count < max_pages:
current_params = params.copy()
if next_page:
current_params["page"] = next_page
response = client._make_request("cost_report", current_params)
page_count += 1
# Process this page's data
for bucket in response.get("data", []):
date = bucket["starting_at"][:10]
for result in bucket["results"]:
# Handle both string and numeric amounts
amount = result.get("amount", 0)
if isinstance(amount, str):
try:
amount = float(amount)
except (ValueError, TypeError):
amount = 0
rows.append(
{
"date": date,
"workspace_id": result.get(
"workspace_id", ""
), # null for default workspace
"description": result.get("description", ""),
"currency": result.get("currency", "USD"),
"amount_usd": amount / 100,
}
)
# Check if there's more data
if not response.get("has_more", False):
break
next_page = response.get("next_page")
if not next_page:
break
if rows:
with open(output_file, "w", newline="") as csvfile:
writer = csv.DictWriter(csvfile, fieldnames=rows[0].keys())
writer.writeheader()
writer.writerows(rows)
print(f"✅ Exported {len(rows)} cost records to {output_file}")
else:
print(f"No cost data to export for the last {days_back} days")
print("💡 Try increasing days_back or check if you have recent API usage")
except Exception as e:
print(f"❌ Cost export failed: {e}")
# Example usage: export two weeks of usage and cost rows (skipped when no client was created)
if client is not None:
    export_usage_to_csv(client=client, output_file="my_usage_data.csv", days_back=14)
    export_costs_to_csv(client=client, output_file="my_cost_data.csv", days_back=14)
✅ Exported 36 rows to my_usage_data.csv
✅ Exported 72 cost records to my_cost_data.csv
Wrapping Up
This cookbook covers the essential patterns for working with the Usage & Cost Admin API:
- Basic queries for usage and cost data
- Grouping and filtering for detailed analysis
- Pagination for large datasets
- Cost description parsing for categorization
- Common gotchas to avoid issues
- Simple CSV export for external tools
Next Steps
- Check the official API documentation for the latest field definitions
- Test your integration with small date ranges first
- Consider data retention needs for your use case
- Monitor for new API features that may enhance your analysis
Important Notes
- Field names and available options may evolve as the API matures
- Always handle unknown values gracefully in production code
- The API is designed for historical analysis, not real-time monitoring
- Priority Tier costs use a different billing model and don't appear in cost endpoints
Happy analyzing! 📊
