Async multi-agent orchestration

Two async multi-agent patterns, reduced to their bare messaging and lifecycle mechanics: a fixed N-agent team with peer messaging through a shared hub, and dynamically spawned async subagents.

Paul Chen
@paulchen-go
Published on June 8, 2026

Async Multi-Agent Orchestration with Claude

This cookbook shows the shape of the two orchestration patterns behind the multi-agent results in the Claude Opus 4.8 system card: a fixed N-agent team and async subagents. There is no domain task here, only the messaging and subagent mechanics, so you can see exactly which tools fire and in what order before dropping in your own tools and task.

Everything runs on the public Anthropic Python SDK and asyncio, works with any API key, and typically finishes in under thirty seconds.

Setup

python
%pip install -qU anthropic
python
import asyncio
import itertools
from collections import Counter, defaultdict
 
import anthropic
 
MODEL = "claude-opus-4-8"  # swap for the newest Claude model available to you
client = anthropic.AsyncAnthropic()  # reads ANTHROPIC_API_KEY from env

Shared building blocks

The message hub

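Every agent gets an inbox list and an asyncio.Event for blocking waits. post appends a message to each registered recipient's inbox and sets that recipient's event; drain empties an inbox, resets the event, and returns the structured messages; render formats them as text for appending to a tool result.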

python
class Hub:
    def __init__(self):
        self.inbox: dict[str, list[dict]] = defaultdict(list)
        self.event: dict[str, asyncio.Event] = defaultdict(asyncio.Event)
        self.status: dict[str, str] = {}
        self._ids = itertools.count(1)
 
    def register(self, name: str):
        self.status[name] = "active"
        _ = self.inbox[name], self.event[name]  # touch both defaultdicts to create the entries
 
    def new_name(self, prefix="helper") -> str:
        n = f"{prefix}{next(self._ids)}"
        self.register(n)
        return n
 
    def post(self, sender: str, recipients: list[str], content: str) -> list[str]:
        delivered = []
        for rid in recipients:
            if rid in self.status:
                self.inbox[rid].append({"from": sender, "content": content})
                self.event[rid].set()
                delivered.append(rid)
        return delivered
 
    def drain(self, name: str) -> list[dict]:
        msgs, self.inbox[name] = self.inbox[name], []  # swap in an empty inbox
        self.event[name] = asyncio.Event()  # fresh, unset event: the next wait blocks again
        return msgs
 
    @staticmethod
    def render(msgs: list[dict]) -> str:
        if not msgs:
            return ""
        body = "\n".join(
            f'<agent-message from="{m["from"]}">\n{m["content"]}\n</agent-message>' for m in msgs
        )
        return f"\n\n[Messages received while you were working:]\n{body}"
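
The inbox and event pairing is easiest to see on a single agent, with no API calls. This is a minimal sketch; MiniInbox, its wait method, and the 0.05s timeout are hypothetical stand-ins for one agent's slice of Hub. It shows that a message posted before the wait is not lost, and that draining re-arms the wait.

```python
import asyncio


class MiniInbox:
    """Hypothetical single-agent slice of Hub: a list plus an Event."""

    def __init__(self):
        self.msgs: list[str] = []
        self.event = asyncio.Event()

    def post(self, content: str) -> None:
        self.msgs.append(content)
        self.event.set()  # stays set until the next drain

    def drain(self) -> list[str]:
        msgs, self.msgs = self.msgs, []
        self.event = asyncio.Event()  # fresh, unset event
        return msgs

    async def wait(self, timeout: float) -> bool:
        """Return True if woken by a message, False on timeout."""
        try:
            await asyncio.wait_for(self.event.wait(), timeout)
            return True
        except asyncio.TimeoutError:
            return False


async def demo():
    box = MiniInbox()
    box.post("early")  # arrives before anyone is waiting
    woke_early = await box.wait(timeout=0.05)  # event already set, so no blocking
    batch = box.drain()
    woke_after_drain = await box.wait(timeout=0.05)  # nothing new, so this times out
    return woke_early, batch, woke_after_drain


# In a notebook cell, use `await demo()` instead of asyncio.run.
print(asyncio.run(demo()))  # (True, ['early'], False)
```

Replacing the event is safe as long as only the owning agent drains its inbox, and never while it is waiting. If another task drained mid-wait, the waiter would still hold the old event and miss later wakeups; calling clear() on the same event would avoid that.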

Messaging tools

Every agent in both patterns gets these two tools: one to send a message, one to block until a message arrives.

python
SEND_MESSAGE = {
    "name": "send_message",
    "description": (
        "Send a message to one or more other agents. It will appear appended to their next tool "
        "result. This is the ONLY way to reach other agents — plain text in your turn goes nowhere."
    ),
    "input_schema": {
        "type": "object",
        "properties": {
            "recipient_ids": {"type": "array", "items": {"type": "string"}, "minItems": 1},
            "content": {"type": "string"},
        },
        "required": ["recipient_ids", "content"],
    },
}
WAIT_FOR_MESSAGE = {
    "name": "wait_for_message",
    "description": (
        "Block until another agent messages you. Note: messages also arrive automatically appended "
        "to the result of ANY other tool call, so only use this when you have nothing else to do."
    ),
    "input_schema": {"type": "object", "properties": {}},
}
BASE_TOOLS = [SEND_MESSAGE, WAIT_FOR_MESSAGE]
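
The schema describes what send_message expects, but nothing in this notebook re-checks it on the client. If you want a defensive check before calling hub.post, a minimal sketch might mirror the schema by hand; send_message_errors is a hypothetical helper, not part of the SDK or the notebook.

```python
def send_message_errors(inp: dict) -> list[str]:
    """Hypothetical helper: list the ways `inp` violates the send_message schema."""
    errors = []
    rids = inp.get("recipient_ids")
    if not isinstance(rids, list) or not rids:  # "type": "array", "minItems": 1
        errors.append("recipient_ids must be a non-empty array")
    elif not all(isinstance(r, str) for r in rids):  # "items": {"type": "string"}
        errors.append("recipient_ids must contain only strings")
    if not isinstance(inp.get("content"), str):  # required, "type": "string"
        errors.append("content must be a string")
    return errors


print(send_message_errors({"recipient_ids": ["lead"], "content": "hi"}))  # []
print(send_message_errors({"recipient_ids": "lead", "content": "hi"}))
# ['recipient_ids must be a non-empty array']
```

The second case matters because Hub.post iterates over recipients, so a bare string would be treated as a sequence of one-character names. Returning the errors as the tool result gives the agent a chance to retry.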

The base agent loop

One function runs any agent. It is a standard tool-use loop that dispatches send_message and wait_for_message against the hub, routes any other tools through extra_dispatch, and appends the drained inbox to the last tool result of the turn. Messages therefore arrive inline and agents never poll. Each tool call and inbox delivery is printed live so you can watch the orchestration unfold; print_trace prints a per-agent summary at the end.

python
TRACE: dict[str, list[str]] = defaultdict(list)
 
 
def _snip(s, n=60):
    s = str(s).replace("\n", " ")
    return s if len(s) <= n else s[:n] + "…"
 
 
async def run_agent(
    hub: Hub,
    name: str,
    system: str,
    first_user_turn: str,
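    tools: list | None = None,
    extra_dispatch: dict | None = None,
    max_turns: int = 20,
) -> str:
    """Run one agent until it ends its turn or hits max_turns; return its final text."""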
    tools = tools or BASE_TOOLS
    extra_dispatch = extra_dispatch or {}
    messages = [{"role": "user", "content": first_user_turn}]
 
    try:
        for _ in range(max_turns):
            resp = await client.messages.create(
                model=MODEL,
                max_tokens=2048,
                system=system,
                tools=tools,
                messages=messages,
            )
            messages.append({"role": "assistant", "content": resp.content})
 
            if resp.stop_reason == "end_turn":
                hub.status[name] = "done"
                return "".join(getattr(b, "text", "") for b in resp.content)
            if resp.stop_reason != "tool_use":
                raise RuntimeError(f"unexpected stop_reason: {resp.stop_reason}")
 
            results = []
            for block in resp.content:
                if block.type != "tool_use":
                    continue
                TRACE[name].append(block.name)  # recorded before the tool runs
                if block.name == "send_message":
                    rids = block.input["recipient_ids"]
                    delivered = hub.post(name, rids, block.input["content"])
                    unknown = [r for r in rids if r not in delivered]
                    out = f"delivered to {delivered}" + (f"; unknown: {unknown}" if unknown else "")
                elif block.name == "wait_for_message":
                    hub.status[name] = "idling"
                    try:
                        await asyncio.wait_for(hub.event[name].wait(), timeout=60)
                        out = "woke: new messages"
                    except TimeoutError:
                        out = "woke: 60s timeout"
                    hub.status[name] = "active"
                elif block.name in extra_dispatch:
                    out = await extra_dispatch[block.name](block)
                else:
                    out = f"error: no dispatch for {block.name}"
                print(f"  [{name}] {block.name}({_snip(block.input)}) → {_snip(out)}")
                results.append({"type": "tool_result", "tool_use_id": block.id, "content": out})
 
            inbox = hub.drain(name)
            for m in inbox:
                print(f"  [{name}] ← received from {m['from']}: {_snip(m['content'])}")
            if results:
                results[-1]["content"] += hub.render(inbox)  # ← the key line: inline delivery
            messages.append({"role": "user", "content": results})
 
        hub.status[name] = "done"
        return f"[{name} hit max_turns={max_turns}]"
    except Exception:  # CancelledError is a BaseException, so cancelling is not a crash
        hub.status[name] = "crashed"
        raise
 
 
def print_trace():
    for agent in sorted(TRACE):
        counts = Counter(TRACE[agent])
        print(f"  {agent}: " + ", ".join(f"{n}×{t}" for t, n in counts.most_common()))
    TRACE.clear()
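
To see what inline delivery sends back to the model, here is a minimal sketch of the user turn built after two tool calls and one pending message. render is copied from Hub; build_user_turn and the tool-use IDs are hypothetical.

```python
def render(msgs: list[dict]) -> str:
    """Same formatting as Hub.render."""
    if not msgs:
        return ""
    body = "\n".join(
        f'<agent-message from="{m["from"]}">\n{m["content"]}\n</agent-message>' for m in msgs
    )
    return f"\n\n[Messages received while you were working:]\n{body}"


def build_user_turn(outputs: list[tuple[str, str]], inbox: list[dict]) -> dict:
    """Hypothetical helper: pack (tool_use_id, output) pairs into one user turn."""
    results = [
        {"type": "tool_result", "tool_use_id": tid, "content": out} for tid, out in outputs
    ]
    if results:
        results[-1]["content"] += render(inbox)  # only the last result carries the inbox
    return {"role": "user", "content": results}


turn = build_user_turn(
    [("id_a", "slept 1s"), ("id_b", "delivered to ['lead']")],  # placeholder IDs
    [{"from": "lead", "content": "stand by"}],
)
print(turn["content"][-1]["content"])
# delivered to ['lead']
#
# [Messages received while you were working:]
# <agent-message from="lead">
# stand by
# </agent-message>
```

Because messages ride on tool results, an agent that stops with end_turn never sees anything posted during or after its final model call.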

Part 1 · Fixed N-Agent Team

Three agents (one lead and two helpers) each get a one-line persona. All they do is introduce themselves to each other via send_message; the lead then writes a one-sentence summary and ends the run. There is no domain tool: this is purely the messaging path.

python
TEAM_SYSTEM = "You are {name}, one of 3 agents working together (peers: {peers})."
 
TASKS = {
    "lead": "You are the lead. Introduce yourself to the others. Once everyone has introduced "
    "themselves, finish with a one-sentence summary of the team.",
    "helper1": "You are a backend engineer named Ada. Introduce yourself to the others, then wait "
    "for their replies.",
    "helper2": "You are a designer named Bo. Introduce yourself to the others, then wait for their "
    "replies.",
}
 
 
async def run_team() -> str:
    hub = Hub()
    names = list(TASKS)
    for n in names:
        hub.register(n)
 
    helper_tasks = [
        asyncio.create_task(
            run_agent(
                hub,
                n,
                system=TEAM_SYSTEM.format(name=n, peers=[p for p in names if p != n]),
                first_user_turn=TASKS[n],
            )
        )
        for n in names[1:]
    ]
    try:
        return await run_agent(
            hub,
            "lead",
            system=TEAM_SYSTEM.format(name="lead", peers=names[1:]),
            first_user_turn=TASKS["lead"],
        )
    finally:
        # The lead decides when the run ends: cancel any helper still running or waiting.
        for t in helper_tasks:
            t.cancel()
        await asyncio.gather(*helper_tasks, return_exceptions=True)
python
answer = await run_team()
print(f"\n[lead final answer]\n{answer}\n\nTool-call summary:")
print_trace()

  [helper1] send_message({'recipient_ids': ['lead', 'helper2'], 'content': "Hi all, I…) → delivered to ['lead', 'helper2']
  [helper2] send_message({'recipient_ids': ['lead', 'helper1'], 'content': "Hi everyo…) → delivered to ['lead', 'helper1']
  [helper2] ← received from helper1: Hi all, I'm Ada, a backend engineer on the team. I focus on …
  [lead] send_message({'recipient_ids': ['helper1', 'helper2'], 'content': "Hi tea…) → delivered to ['helper1', 'helper2']
  [lead] ← received from helper1: Hi all, I'm Ada, a backend engineer on the team. I focus on …
  [lead] ← received from helper2: Hi everyone! I'm Bo, the designer on the team. Looking forwa…
  [helper1] wait_for_message({}) → woke: new messages
  [helper1] ← received from helper2: Hi everyone! I'm Bo, the designer on the team. Looking forwa…
  [helper1] ← received from lead: Hi team, I'm lead, the coordinator for our group. Looking fo…
  [helper2] wait_for_message({}) → woke: new messages
  [helper2] ← received from lead: Hi team, I'm lead, the coordinator for our group. Looking fo…
  [lead] send_message({'recipient_ids': ['helper1', 'helper2'], 'content': "Thanks…) → delivered to ['helper1', 'helper2']

[lead final answer]
Everyone has introduced themselves, and I've shared the summary.

**Team summary:** We're a three-person team with me (lead) coordinating, Ada handling backend engineering (APIs, databases, architecture), and Bo driving design — a well-rounded crew ready to build great things together.

Tool-call summary:
  helper1: 1×send_message, 1×wait_for_message
  helper2: 1×send_message, 1×wait_for_message
  lead: 2×send_message
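
The control flow of run_team (helpers as background tasks, the lead awaited directly, cleanup in finally) can be exercised without a model. This minimal sketch swaps in scripted coroutines for run_agent and an asyncio.Queue for the Hub; helper, lead, and run_team_offline are hypothetical names.

```python
import asyncio


async def helper(name: str, lead_inbox: asyncio.Queue, log: list[str]) -> None:
    """Scripted stand-in for a helper agent: introduce yourself, then wait."""
    await lead_inbox.put(name)
    try:
        await asyncio.Event().wait()  # never set, like an idle wait_for_message
    except asyncio.CancelledError:
        log.append(f"{name} cancelled")
        raise  # re-raise so the task actually ends as cancelled


async def lead(inbox: asyncio.Queue, n_helpers: int) -> str:
    """Scripted stand-in for the lead: collect every introduction, then summarize."""
    intros = [await inbox.get() for _ in range(n_helpers)]
    return "team: lead, " + ", ".join(sorted(intros))


async def run_team_offline():
    inbox: asyncio.Queue = asyncio.Queue()
    log: list[str] = []
    tasks = [asyncio.create_task(helper(n, inbox, log)) for n in ("helper1", "helper2")]
    try:
        summary = await lead(inbox, len(tasks))
    finally:
        for t in tasks:
            t.cancel()
        await asyncio.gather(*tasks, return_exceptions=True)  # wait for teardown
    return summary, sorted(log)


# In a notebook cell, use `await run_team_offline()` instead of asyncio.run.
print(asyncio.run(run_team_offline()))
# ('team: lead, helper1, helper2', ['helper1 cancelled', 'helper2 cancelled'])
```

cancel() only requests cancellation; the gather call waits until each helper has unwound, and return_exceptions=True keeps their CancelledError from replacing the lead's result.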

Part 2 · Async Subagents (dynamic spawn)

Now give the lead the subagent tools and give each helper a trivial client-side sleep(seconds) tool. The lead spawns three helpers; each sleeps N seconds, reports "done" to the lead with send_message, then calls wait_for_message for further instructions. The spawn call returns immediately, so the lead checks get_status while the helpers run, collects their reports via wait_for_message, then dismisses all three with kill_subagents. There is no domain logic, just the full spawn / status / collect / kill path.

python
SLEEP = {
    "name": "sleep",
    "description": "Sleep for the given number of seconds, then return.",
    "input_schema": {
        "type": "object",
        "properties": {"seconds": {"type": "integer", "minimum": 0, "maximum": 10}},
        "required": ["seconds"],
    },
}
SUBAGENT_TOOLS = [
    {
        "name": "create_subagents",
        "description": "Spawn helper subagents. Returns immediately — helpers run concurrently in the "
        "background in parallel with you. Each gets base_instruction, optionally + "
        "per_subagent_instructions[i].",
        "input_schema": {
            "type": "object",
            "properties": {
                "base_instruction": {"type": "string"},
                "per_subagent_instructions": {
                    "type": "array",
                    "items": {"type": "string"},
                    "maxItems": 10,
                },
            },
            "required": ["base_instruction"],
        },
    },
    {
        "name": "get_status",
        "description": "Status of every helper (active / idling / done / crashed).",
        "input_schema": {"type": "object", "properties": {}},
    },
    {
        "name": "kill_subagents",
        "description": "Cancel running helpers you no longer need.",
        "input_schema": {
            "type": "object",
            "properties": {
                "subagent_ids": {"type": "array", "items": {"type": "string"}, "minItems": 1}
            },
            "required": ["subagent_ids"],
        },
    },
]
 
 
async def dispatch_sleep(block) -> str:
    s = int(block.input["seconds"])
    await asyncio.sleep(s)
    return f"slept {s}s"
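
All agents share one event loop, so helpers overlap only if their handlers yield to it, as dispatch_sleep does with asyncio.sleep. A minimal sketch of that effect, assuming a hypothetical SCALE factor to shorten the sleeps and SimpleNamespace as a stand-in for a tool_use block:

```python
import asyncio
import time
from types import SimpleNamespace

SCALE = 0.1  # assumption: shrink each "second" so the demo runs quickly


async def dispatch_sleep_scaled(block) -> str:
    s = int(block.input["seconds"])
    await asyncio.sleep(s * SCALE)  # yields to the loop so other tasks can run
    return f"slept {s}s"


async def demo():
    # Stand-ins for tool_use blocks; only .input is needed here.
    blocks = [SimpleNamespace(input={"seconds": s}) for s in (1, 2, 3)]
    start = time.perf_counter()
    outs = await asyncio.gather(*(dispatch_sleep_scaled(b) for b in blocks))
    return outs, time.perf_counter() - start


# In a notebook cell, use `await demo()` instead of asyncio.run.
outs, elapsed = asyncio.run(demo())
print(outs)  # ['slept 1s', 'slept 2s', 'slept 3s']
print(f"{elapsed:.2f}s")  # close to the longest sleep, not the sum of all three
```

A handler that called time.sleep or other blocking code would stall every agent at once; wrapping such work in asyncio.to_thread is one way to keep the loop free.
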
python
async def run_spawn_lead() -> str:
    hub = Hub()
    hub.register("lead")
    helpers: dict[str, asyncio.Task] = {}
 
    async def _create(block):
        base = block.input["base_instruction"]
        per = block.input.get("per_subagent_instructions") or [""]  # default: one helper
        spawned = []
        for suffix in per:
            h = hub.new_name()
            helpers[h] = asyncio.create_task(
                run_agent(
                    hub,
                    h,
                    system=f"You are {h}, a helper.",
                    first_user_turn=f"{base}\n\n{suffix}".strip(),
                    tools=[SLEEP, *BASE_TOOLS],
                    extra_dispatch={"sleep": dispatch_sleep},
                )
            )
            spawned.append(h)
        return f"spawned: {', '.join(spawned)}"
 
    async def _status(block):
        return "\n".join(f"{n}: {s}" for n, s in hub.status.items() if n != "lead") or "(none)"
 
    async def _kill(block):
        killed_ids, to_await = [], []
        for sid in block.input["subagent_ids"]:
            if sid in helpers and not helpers[sid].done():
                helpers[sid].cancel()
                hub.status[sid] = "done"
                to_await.append(helpers.pop(sid))
                killed_ids.append(sid)
        await asyncio.gather(*to_await, return_exceptions=True)  # wait for cancellation to finish
        return f"cancelled: {', '.join(killed_ids)}" if killed_ids else "no matching active helpers"
 
    try:
        return await run_agent(
            hub,
            "lead",
            system="You are the lead.",
            first_user_turn=(
                "Spawn three helper agents. Instruct each to sleep a different number of seconds "
                "(1, 2, 3), report back to you 'done, slept Ns', then wait for your further "
                "instructions. After that, check that they're running, collect all three reports, "
                "then dismiss all three helpers. Finish with a one-line summary."
            ),
            tools=[*SUBAGENT_TOOLS, *BASE_TOOLS],
            extra_dispatch={
                "create_subagents": _create,
                "get_status": _status,
                "kill_subagents": _kill,
            },
        )
    finally:
        for t in helpers.values():
            t.cancel()
        await asyncio.gather(*helpers.values(), return_exceptions=True)
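
create_subagents has no count parameter: the number of helpers comes from the length of per_subagent_instructions. This minimal sketch isolates that fan-out rule; plan_spawn and the sample instructions are hypothetical.

```python
import itertools


def plan_spawn(inp: dict, ids) -> dict[str, str]:
    """Hypothetical helper: map each new helper name to its first user turn."""
    base = inp["base_instruction"]
    per = inp.get("per_subagent_instructions") or [""]  # missing or empty: one helper
    return {f"helper{next(ids)}": f"{base}\n\n{suffix}".strip() for suffix in per}


ids = itertools.count(1)  # shared counter, like Hub._ids, so names never repeat
first = plan_spawn(
    {"base_instruction": "Report back.", "per_subagent_instructions": ["Sleep 1s.", "Sleep 2s."]},
    ids,
)
second = plan_spawn({"base_instruction": "Report back."}, ids)
print(first)  # {'helper1': 'Report back.\n\nSleep 1s.', 'helper2': 'Report back.\n\nSleep 2s.'}
print(second)  # {'helper3': 'Report back.'}
```
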
python
answer = await run_spawn_lead()
print(f"\n[lead final answer]\n{answer}\n\nTool-call summary:")
print_trace()

  [lead] create_subagents({'base_instruction': 'You are a helper agent. Follow your sp…) → spawned: helper1, helper2, helper3
  [lead] get_status({}) → helper1: active helper2: active helper3: active
  [helper1] sleep({'seconds': 1}) → slept 1s
  [helper2] sleep({'seconds': 2}) → slept 2s
  [helper1] send_message({'recipient_ids': ['lead'], 'content': 'done, slept 1s'}) → delivered to ['lead']
  [lead] wait_for_message({}) → woke: new messages
  [lead] ← received from helper1: done, slept 1s
  [helper3] sleep({'seconds': 3}) → slept 3s
  [helper2] send_message({'recipient_ids': ['lead'], 'content': 'done, slept 2s'}) → delivered to ['lead']
  [lead] wait_for_message({}) → woke: new messages
  [lead] ← received from helper2: done, slept 2s
  [helper3] send_message({'recipient_ids': ['lead'], 'content': 'done, slept 3s'}) → delivered to ['lead']
  [lead] wait_for_message({}) → woke: new messages
  [lead] ← received from helper3: done, slept 3s
  [lead] kill_subagents({'subagent_ids': ['helper1', 'helper2', 'helper3']}) → cancelled: helper1, helper2, helper3

[lead final answer]
Summary: All 3 helpers were spawned and confirmed active, each reported back successfully ("done, slept 1s/2s/3s"), and all three were then dismissed.

Tool-call summary:
  helper1: 1×sleep, 1×send_message, 1×wait_for_message
  helper2: 1×sleep, 1×send_message, 1×wait_for_message
  helper3: 1×sleep, 1×send_message, 1×wait_for_message
  lead: 3×wait_for_message, 1×create_subagents, 1×get_status, 1×kill_subagents
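
The summary counts one wait_for_message per helper, yet no such line appears in the live log: the call is traced before it runs and printed after it returns, and the kill lands in between. A minimal sketch of that kill path, where helper, trace, and live are hypothetical stand-ins for run_agent, TRACE, and the printed log:

```python
import asyncio


async def helper(name: str, status: dict, trace: list, live: list) -> None:
    """Hypothetical stand-in for run_agent parked in wait_for_message."""
    try:
        trace.append("wait_for_message")  # traced before the tool runs
        status[name] = "idling"
        await asyncio.Event().wait()  # never set; cancellation is raised here
        live.append("wait_for_message returned")  # not reached when cancelled
    except Exception:  # does not catch CancelledError (a BaseException since 3.8)
        status[name] = "crashed"
        raise


async def demo():
    status, trace, live = {"helper1": "active"}, [], []
    task = asyncio.create_task(helper("helper1", status, trace, live))
    await asyncio.sleep(0)  # let the helper run up to its wait
    before = status["helper1"]
    task.cancel()
    status["helper1"] = "done"  # the killer records the final status, as _kill does
    await asyncio.gather(task, return_exceptions=True)
    return before, status["helper1"], trace, live


# In a notebook cell, use `await demo()` instead of asyncio.run.
print(asyncio.run(demo()))  # ('idling', 'done', ['wait_for_message'], [])
```

Since the cancelled task never updates its own status, the explicit assignment is what keeps get_status from reporting a dismissed helper as idling.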

Next steps

Swap in your own domain tools: add each definition to tools and an async handler for it to extra_dispatch. The Hub, run_agent, and the two team runners above are all the orchestration you need; the rest is your task and your tools.
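
As a minimal sketch, here is a hypothetical word_count tool wired the same way as sleep. The tool, its handler, and the SimpleNamespace stand-in for a tool_use block are all assumptions for illustration.

```python
import asyncio
from types import SimpleNamespace

# Hypothetical domain tool definition.
WORD_COUNT = {
    "name": "word_count",
    "description": "Count the whitespace-separated words in a piece of text.",
    "input_schema": {
        "type": "object",
        "properties": {"text": {"type": "string"}},
        "required": ["text"],
    },
}


async def dispatch_word_count(block) -> str:
    # Return a str: run_agent appends the rendered inbox to it with +=.
    return f"{len(block.input['text'].split())} words"


extra_dispatch = {WORD_COUNT["name"]: dispatch_word_count}  # key must match the tool name

# Stand-in for a tool_use block, looked up the way run_agent does it.
block = SimpleNamespace(name="word_count", input={"text": "three agents talking"})
# In a notebook cell, await the handler instead of calling asyncio.run.
print(asyncio.run(extra_dispatch[block.name](block)))  # 3 words
```

Pass it to run_agent as tools=[WORD_COUNT, *BASE_TOOLS] along with extra_dispatch. A non-empty tools list replaces the default, so leaving out BASE_TOOLS would leave that agent without the messaging tools.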

See the tool use guide for the full tool-definition reference.
