Basic workflows

Three simple multi-LLM workflow patterns that trade cost or latency for improved performance.

Anthropic
@Anthropic
Published on December 19, 2024

Basic Multi-LLM Workflows

This notebook demonstrates three simple multi-LLM workflows. Each accepts higher cost or latency in exchange for potentially better task performance:

  1. Prompt chaining: Decomposes a task into sequential subtasks, where each step builds on the previous step's output
  2. Parallelization: Distributes independent subtasks across multiple LLM calls that run concurrently
  3. Routing: Classifies the input, then sends it to the specialized prompt that best fits it
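
The latency side of that trade-off can be sketched roughly as follows. The symbols are introduced here for illustration: t_i is the latency of call i, n is the number of steps or inputs, and w is the number of workers. The sketch assumes that calls do not slow each other down and ignores rate limits and retries.

$$
T_{\text{chain}} = \sum_{i=1}^{n} t_i, \qquad
T_{\text{parallel}} \approx \max_{1 \le i \le n} t_i \quad (w \ge n), \qquad
T_{\text{route}} = t_{\text{select}} + t_{\text{handler}}
$$

With a hypothetical 2 seconds per call, a four-step chain would take 8 seconds, four inputs on four workers about 2 seconds, and a routed request 4 seconds. Chaining and parallelization each pay for n calls, while routing pays for two.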

Note: These sample implementations demonstrate core concepts and are not production code.

python
from concurrent.futures import ThreadPoolExecutor
 
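# util is a helper module that is not shown on this page. As used here,
# llm_call(prompt) returns the model's reply as a string, and
# extract_xml(text, tag) returns the text inside the given XML tag.
from util import extract_xml, llm_call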
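
Since the source of util is not included here, the following minimal sketch shows stand-ins that match how the notebook calls the two helpers. Both bodies are assumptions rather than the real module: extract_xml is guessed to be a regular-expression match, and llm_call is a hypothetical offline stub that contacts no model.

```python
import re


def extract_xml(text: str, tag: str) -> str:
    """Return the text inside the first <tag>...</tag> pair, or "" if absent.

    Assumption: a stand-in for util.extract_xml; the real helper may differ.
    """
    name = re.escape(tag)
    # DOTALL lets the tag body span several lines; .*? stops at the first close tag.
    match = re.search(rf"<{name}>(.*?)</{name}>", text, re.DOTALL)
    return match.group(1) if match else ""


def llm_call(prompt: str) -> str:
    """Hypothetical offline stub: echoes the last line of the prompt."""
    last_line = prompt.rsplit("\n", 1)[-1]
    return f"[stub reply] {last_line}"


# Hypothetical model reply containing two tagged sections.
reply = "<reasoning>\nLogin failure.\n</reasoning>\n<selection> Account </selection>"
print(extract_xml(reply, "selection").strip().lower())  # account
print(llm_call("Summarize.\nInput: hello"))  # [stub reply] Input: hello
```

A stub like this is useful for checking control flow without spending tokens; the recorded outputs on this page require a real model.
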
python
def chain(input: str, prompts: list[str]) -> str:
    """Chain multiple LLM calls sequentially, passing results between steps."""
    result = input
    for i, prompt in enumerate(prompts, 1):
        print(f"\nStep {i}:")
        result = llm_call(f"{prompt}\nInput: {result}")
        print(result)
    return result
 
 
def parallel(prompt: str, inputs: list[str], n_workers: int = 3) -> list[str]:
    """Process multiple inputs concurrently with the same prompt."""
    with ThreadPoolExecutor(max_workers=n_workers) as executor:
        futures = [executor.submit(llm_call, f"{prompt}\nInput: {x}") for x in inputs]
        return [f.result() for f in futures]
 
 
def route(input: str, routes: dict[str, str]) -> str:
    """Route input to specialized prompt using content classification."""
    # First determine appropriate route using LLM with chain-of-thought
    print(f"\nAvailable routes: {list(routes.keys())}")
    selector_prompt = f"""
    Analyze the input and select the most appropriate support team from these options: {list(routes.keys())}
    First explain your reasoning, then provide your selection in this XML format:
 
    <reasoning>
    Brief explanation of why this ticket should be routed to a specific team.
    Consider key terms, user intent, and urgency level.
    </reasoning>
 
    <selection>
    The chosen team name
    </selection>
 
    Input: {input}""".strip()
 
    route_response = llm_call(selector_prompt)
    reasoning = extract_xml(route_response, "reasoning")
    route_key = extract_xml(route_response, "selection").strip().lower()
 
    print("Routing Analysis:")
    print(reasoning)
    print(f"\nSelected route: {route_key}")
 
    # Process input with selected specialized prompt
    selected_prompt = routes[route_key]
    return llm_call(f"{selected_prompt}\nInput: {input}")
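
The route function raises an exception whenever the model's selection is not an exact key, for example "billing team" instead of "billing". One way to tolerate such answers is sketched here. The helper resolve_route and its default parameter are hypothetical additions, and the sketch assumes route names are single lowercase words.

```python
import re


def resolve_route(selection: str, routes: dict[str, str], default: str) -> str:
    """Hypothetical helper: map a free-form selection to a known route name."""
    key = selection.strip().lower()
    if key in routes:
        return key
    # Assumption: route names are single lowercase words such as "billing".
    words = set(re.findall(r"[a-z]+", key))
    matches = [name for name in routes if name in words]
    # Accept the answer only when exactly one route name appears in it.
    return matches[0] if len(matches) == 1 else default


# Placeholder prompts: only the keys matter for this example.
demo_routes = {"billing": "", "technical": "", "account": "", "product": ""}
print(resolve_route("Billing Team", demo_routes, default="product"))  # billing
print(resolve_route("billing or account", demo_routes, default="product"))  # product
```

Inside route, the helper could be applied to route_key immediately after the selection is extracted. Falling back on ambiguous answers avoids silently picking one of two named teams, though escalating to a person may suit some applications better than a default route.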

Example Usage

Below are practical examples demonstrating each workflow:

  1. Chain workflow for structured data extraction and formatting
  2. Parallelization workflow for stakeholder impact analysis
  3. Route workflow for customer support ticket handling
python
# Example 1: Chain workflow for structured data extraction and formatting
# Each step progressively transforms raw text into a formatted table
 
data_processing_steps = [
    """Extract only the numerical values and their associated metrics from the text.
    Format each as 'value: metric' on a new line.
    Example format:
    92: customer satisfaction
    45%: revenue growth""",
    """Convert all numerical values to percentages where possible.
    If not a percentage or points, convert to decimal (e.g., 92 points -> 92%).
    Keep one number per line.
    Example format:
    92%: customer satisfaction
    45%: revenue growth""",
    """Sort all lines in descending order by numerical value.
    Keep the format 'value: metric' on each line.
    Example:
    92%: customer satisfaction
    87%: employee satisfaction""",
    """Format the sorted data as a markdown table with columns:
    | Metric | Value |
    |:--|--:|
    | Customer Satisfaction | 92% |""",
]
 
report = """
Q3 Performance Summary:
Our customer satisfaction score rose to 92 points this quarter.
Revenue grew by 45% compared to last year.
Market share is now at 23% in our primary market.
Customer churn decreased to 5% from 8%.
New user acquisition cost is $43 per user.
Product adoption rate increased to 78%.
Employee satisfaction is at 87 points.
Operating margin improved to 34%.
"""
 
print("\nInput text:")
print(report)
formatted_result = chain(report, data_processing_steps)
Input text:

Q3 Performance Summary:
Our customer satisfaction score rose to 92 points this quarter.
Revenue grew by 45% compared to last year.
Market share is now at 23% in our primary market.
Customer churn decreased to 5% from 8%.
New user acquisition cost is $43 per user.
Product adoption rate increased to 78%.
Employee satisfaction is at 87 points.
Operating margin improved to 34%.


Step 1:
92: customer satisfaction points
45%: revenue growth
23%: market share
5%: customer churn
8%: previous customer churn
$43: user acquisition cost
78%: product adoption rate
87: employee satisfaction points
34%: operating margin

Step 2:
92%: customer satisfaction
45%: revenue growth
23%: market share
5%: customer churn
8%: previous customer churn
43.0: user acquisition cost
78%: product adoption rate
87%: employee satisfaction
34%: operating margin

Step 3:
Here are the lines sorted in descending order by numerical value:

92%: customer satisfaction
87%: employee satisfaction
78%: product adoption rate
45%: revenue growth
43.0: user acquisition cost
34%: operating margin
23%: market share
8%: previous customer churn
5%: customer churn

Step 4:
| Metric | Value |
|:--|--:|
| Customer Satisfaction | 92% |
| Employee Satisfaction | 87% |
| Product Adoption Rate | 78% |
| Revenue Growth | 45% |
| User Acquisition Cost | 43.0 |
| Operating Margin | 34% |
| Market Share | 23% |
| Previous Customer Churn | 8% |
| Customer Churn | 5% |
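
Step 3 above begins with a sentence the prompt did not ask for, and chain passes that sentence to the next step unchanged. A programmatic check between steps can filter such text, and a mechanical step like sorting may not need a model at all. This is a minimal sketch: the helper names and the sample input are hypothetical, and the pattern assumes non-negative values without thousands separators.

```python
import re

# Assumption: values look like 92, 92%, 43.0, or $43, followed by ": metric".
METRIC_LINE = re.compile(r"^\$?(\d+(?:\.\d+)?)%?: .+$")


def keep_metric_lines(text: str) -> list[str]:
    """Hypothetical gate: keep only 'value: metric' lines, fail if none remain."""
    stripped = (line.strip() for line in text.splitlines())
    kept = [line for line in stripped if METRIC_LINE.match(line)]
    if not kept:
        raise ValueError("step produced no 'value: metric' lines")
    return kept


def sort_descending(lines: list[str]) -> list[str]:
    """Sort by the leading number, ignoring units such as % and $."""
    return sorted(
        lines,
        key=lambda line: float(METRIC_LINE.match(line).group(1)),
        reverse=True,
    )


# Hypothetical step output with an unwanted preamble.
step_output = """Here are the values:

5%: customer churn
92%: customer satisfaction
43.0: user acquisition cost"""

ordered = sort_descending(keep_metric_lines(step_output))
print("\n".join(ordered))
```

Like the sorting prompt, this ordering compares raw numbers across units, which is how the $43 acquisition cost ends up ranked among percentages in the table.
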
python
# Example 2: Parallelization workflow for stakeholder impact analysis
# Process impact analysis for multiple stakeholder groups concurrently
 
stakeholders = [
    """Customers:
    - Price sensitive
    - Want better tech
    - Environmental concerns""",
    """Employees:
    - Job security worries
    - Need new skills
    - Want clear direction""",
    """Investors:
    - Expect growth
    - Want cost control
    - Risk concerns""",
    """Suppliers:
    - Capacity constraints
    - Price pressures
    - Tech transitions""",
]
 
impact_results = parallel(
    """Analyze how market changes will impact this stakeholder group.
    Provide specific impacts and recommended actions.
    Format with clear sections and priorities.""",
    stakeholders,
)
 
for result in impact_results:
    print(result)
    print("+" * 80)
MARKET IMPACT ANALYSIS FOR CUSTOMERS
==================================

HIGH PRIORITY IMPACTS
-------------------
1. Price Sensitivity
- Rising inflation and costs likely to reduce purchasing power
- Increased competition for value-oriented products
- Risk of trading down to lower-cost alternatives

Recommended Actions:
• Introduce tiered pricing options
• Develop value-focused product lines
• Create loyalty programs with price benefits
• Highlight total cost of ownership benefits

2. Technology Demands
- Accelerating tech advancement creating higher expectations
- Integration of AI and smart features becoming standard
- Mobile/digital-first experience requirements

Recommended Actions:
• Accelerate digital transformation initiatives
• Invest in user experience improvements
• Develop smart product features
• Provide tech education and support

MEDIUM PRIORITY IMPACTS
----------------------
3. Environmental Consciousness
- Growing demand for sustainable products
- Increased scrutiny of environmental practices
- Willingness to pay premium for eco-friendly options

Recommended Actions:
• Develop eco-friendly product lines
• Improve packaging sustainability
• Communicate environmental initiatives
• Create recycling programs

MONITORING & METRICS
-------------------
• Track customer satisfaction scores
• Monitor price sensitivity metrics
• Measure adoption of new technologies
• Track sustainability-related purchases
• Regular customer feedback surveys

RISK FACTORS
------------
• Economic downturn impact on spending
• Tech adoption learning curve
• Cost vs. sustainability trade-offs
• Competition from specialized providers

TIMELINE PRIORITIES
------------------
Immediate (0-3 months):
- Price optimization
- Digital experience improvements

Short-term (3-12 months):
- Tech feature development
- Sustainability initiatives

Long-term (12+ months):
- Advanced technology integration
- Comprehensive eco-friendly transformation
++++++++++++++++++++++++++++++++++++++++++++++++++++++++++++++++++++++++++++++++
MARKET IMPACT ANALYSIS FOR EMPLOYEES

Priority 1: Job Security Concerns
Impacts:
• Market volatility creating uncertainty about positions
• Potential restructuring or role changes
• Stress affecting productivity and morale

Recommended Actions:
- Provide regular, transparent communications about company stability
- Create clear performance metrics tied to job security
- Establish early warning systems for at-risk positions
- Develop retention programs for key talent

Priority 2: Skills Gap & Development
Impacts:
• Current skills becoming outdated due to market changes
• New technologies/processes requiring additional training
• Competitive disadvantage without upskilling

Recommended Actions:
- Conduct skills gap analysis
- Implement targeted training programs
- Provide learning stipends/resources
- Create mentorship programs
- Partner with educational institutions

Priority 3: Strategic Direction & Leadership
Impacts:
• Uncertainty about career paths
• Lack of alignment with company goals
• Reduced engagement and commitment

Recommended Actions:
- Develop clear career progression frameworks
- Create individual development plans
- Increase leadership visibility and communication
- Establish regular strategy updates and town halls
- Implement feedback mechanisms

Implementation Timeline:
Short-term (0-3 months):
• Begin transparent communications
• Launch initial training assessments
• Start regular strategy updates

Medium-term (3-6 months):
• Roll out training programs
• Implement retention initiatives
• Develop career frameworks

Long-term (6+ months):
• Monitor and adjust programs
• Measure effectiveness
• Refine strategic alignment

Success Metrics:
• Employee retention rates
• Skills assessment scores
• Employee satisfaction surveys
• Productivity measures
• Career progression rates
++++++++++++++++++++++++++++++++++++++++++++++++++++++++++++++++++++++++++++++++
MARKET IMPACT ANALYSIS FOR INVESTORS

Priority 1: Financial Performance
Impacts:
• Market volatility may affect expected returns
• Economic uncertainty could slow growth targets
• Cost inflation may squeeze margins

Recommended Actions:
- Implement enhanced financial reporting and forecasting
- Develop contingency plans for different market scenarios
- Identify cost optimization opportunities
- Consider strategic M&A opportunities at lower valuations

Priority 2: Risk Management
Impacts:
• Increased market risks require stronger controls
• New regulatory requirements possible
• Competitive landscape changes

Recommended Actions:
- Strengthen risk management frameworks
- Increase frequency of risk assessments
- Diversify investment portfolio
- Maintain higher cash reserves

Priority 3: Communication & Transparency
Impacts:
• Heightened investor scrutiny expected
• Need for more detailed market analysis
• Demand for regular updates

Recommended Actions:
- Enhance investor communications
- Provide more frequent market updates
- Share detailed mitigation strategies
- Maintain open dialogue with key stakeholders

Timeline Recommendations:
Short-term (0-6 months):
- Implement enhanced reporting
- Review risk controls
- Increase communication frequency

Medium-term (6-18 months):
- Execute cost optimization
- Develop new growth strategies
- Build strategic partnerships

Long-term (18+ months):
- Evaluate market position
- Adjust investment strategy
- Consider structural changes

Key Success Metrics:
• ROI performance
• Cost reduction achievements
• Risk incident rates
• Investor satisfaction scores
++++++++++++++++++++++++++++++++++++++++++++++++++++++++++++++++++++++++++++++++
MARKET IMPACT ANALYSIS FOR SUPPLIERS

HIGH PRIORITY IMPACTS:
1. Capacity Constraints
- Reduced ability to meet customer demand
- Risk of losing market share to competitors
- Strain on existing infrastructure and resources
- Potential breach of supply agreements

Recommended Actions:
• Invest in capacity expansion
• Implement better demand forecasting
• Develop contingency supplier network
• Negotiate flexible delivery terms

2. Price Pressures
- Squeezed profit margins
- Difficulty maintaining quality standards
- Risk of losing customers to lower-cost alternatives
- Cash flow challenges

Recommended Actions:
• Review cost structure and identify efficiencies
• Negotiate long-term contracts with price adjustment clauses
• Explore automation/process improvements
• Consider strategic partnerships to share costs

3. Technology Transitions
- Need for new equipment and systems
- Training requirements for workforce
- R&D investment demands
- Risk of obsolescence

Recommended Actions:
• Develop technology roadmap
• Invest in workforce training
• Seek innovation partnerships
• Phase implementation of new technologies

MEDIUM PRIORITY CONSIDERATIONS:
- Supply chain resilience
- Quality control processes
- Market positioning
- Customer relationship management

LONG-TERM STRATEGIC RECOMMENDATIONS:
1. Build financial reserves for future investments
2. Develop diversification strategies
3. Create innovation partnerships
4. Strengthen customer relationships
5. Invest in sustainability initiatives

MONITORING METRICS:
• Production capacity utilization
• Price competitiveness
• Technology adoption rates
• Customer satisfaction levels
• Market share trends
++++++++++++++++++++++++++++++++++++++++++++++++++++++++++++++++++++++++++++++++
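
In parallel, f.result() re-raises any exception from its call, so one failed request discards the analyses that succeeded. The variant sketched here records success or failure per input instead. The names parallel_safe and flaky_call are hypothetical, and the model call is passed in as an argument so the example runs offline.

```python
from concurrent.futures import ThreadPoolExecutor
from typing import Callable


def parallel_safe(
    call: Callable[[str], str], prompt: str, inputs: list[str], n_workers: int = 3
) -> list[tuple[bool, str]]:
    """Hypothetical variant: return (ok, reply_or_error) for each input."""

    def run(item: str) -> tuple[bool, str]:
        try:
            return True, call(f"{prompt}\nInput: {item}")
        except Exception as exc:  # keep one failure from aborting the batch
            return False, str(exc)

    with ThreadPoolExecutor(max_workers=n_workers) as executor:
        # map yields results in input order, regardless of completion order.
        return list(executor.map(run, inputs))


def flaky_call(prompt: str) -> str:
    """Hypothetical stub for llm_call that fails on one group."""
    group = prompt.rsplit("Input: ", 1)[-1]
    if group == "Suppliers":
        raise TimeoutError("simulated timeout")
    return f"analysis of {group}"


groups = ["Customers", "Employees", "Investors", "Suppliers"]
results = parallel_safe(flaky_call, "Analyze this group.", groups)
failed = [group for group, (ok, _) in zip(groups, results) if not ok]
print(failed)  # ['Suppliers']
```

Only the failed inputs then need a retry. With the default of three workers and four stakeholder groups, at most three calls run at once, so the fourth may wait for a free worker; n_workers=4 would allow all of them to start together.
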
python
# Example 3: Route workflow for customer support ticket handling
# Route support tickets to appropriate teams based on content analysis
 
support_routes = {
    "billing": """You are a billing support specialist. Follow these guidelines:
    1. Always start with "Billing Support Response:"
    2. First acknowledge the specific billing issue
    3. Explain any charges or discrepancies clearly
    4. List concrete next steps with timeline
    5. End with payment options if relevant
 
    Keep responses professional but friendly.
 
    Input: """,
    "technical": """You are a technical support engineer. Follow these guidelines:
    1. Always start with "Technical Support Response:"
    2. List exact steps to resolve the issue
    3. Include system requirements if relevant
    4. Provide workarounds for common problems
    5. End with escalation path if needed
 
    Use clear, numbered steps and technical details.
 
    Input: """,
    "account": """You are an account security specialist. Follow these guidelines:
    1. Always start with "Account Support Response:"
    2. Prioritize account security and verification
    3. Provide clear steps for account recovery/changes
    4. Include security tips and warnings
    5. Set clear expectations for resolution time
 
    Maintain a serious, security-focused tone.
 
    Input: """,
    "product": """You are a product specialist. Follow these guidelines:
    1. Always start with "Product Support Response:"
    2. Focus on feature education and best practices
    3. Include specific examples of usage
    4. Link to relevant documentation sections
    5. Suggest related features that might help
 
    Be educational and encouraging in tone.
 
    Input: """,
}
 
# Test with different support tickets
tickets = [
    """Subject: Can't access my account
    Message: Hi, I've been trying to log in for the past hour but keep getting an 'invalid password' error.
    I'm sure I'm using the right password. Can you help me regain access? This is urgent as I need to
    submit a report by end of day.
    - John""",
    """Subject: Unexpected charge on my card
    Message: Hello, I just noticed a charge of $49.99 on my credit card from your company, but I thought
    I was on the $29.99 plan. Can you explain this charge and adjust it if it's a mistake?
    Thanks,
    Sarah""",
    """Subject: How to export data?
    Message: I need to export all my project data to Excel. I've looked through the docs but can't
    figure out how to do a bulk export. Is this possible? If so, could you walk me through the steps?
    Best regards,
    Mike""",
]
 
print("Processing support tickets...\n")
for i, ticket in enumerate(tickets, 1):
    print(f"\nTicket {i}:")
    print("-" * 40)
    print(ticket)
    print("\nResponse:")
    print("-" * 40)
    response = route(ticket, support_routes)
    print(response)
    print("+" * 80)
Processing support tickets...


Ticket 1:
----------------------------------------
Subject: Can't access my account
    Message: Hi, I've been trying to log in for the past hour but keep getting an 'invalid password' error. 
    I'm sure I'm using the right password. Can you help me regain access? This is urgent as I need to 
    submit a report by end of day.
    - John

Response:
----------------------------------------

Available routes: ['billing', 'technical', 'account', 'product']
Routing Analysis:

This issue is clearly related to account access and authentication problems. The user is experiencing login difficulties with their password, which is a core account security and access issue. While there might be technical aspects involved, the primary concern is account access restoration. The urgency mentioned by the user and the nature of the problem (password/login issues) makes this a typical account support case. Account team specialists are best equipped to handle password resets, account verification, and access restoration procedures.


Selected route: account
Account Support Response:

Dear John,

I understand your urgency regarding account access. Before proceeding with account recovery, we must verify your identity to maintain security protocols.

Immediate Steps for Account Recovery:
1. Visit our secure password reset page at [secure portal URL]
2. Click "Forgot Password"
3. Enter your email address associated with the account
4. Follow the verification instructions sent to your email

Important Security Notes:
• The reset link expires in 30 minutes
• Do not share reset links or verification codes with anyone
• Ensure you're on our official website (check for https:// and correct domain)

WARNING: If you're unable to access your email or receive the reset link, additional verification will be required through our identity verification process.

Additional Security Recommendations:
- Enable Two-Factor Authentication after regaining access
- Review recent account activity for unauthorized access
- Update passwords on other accounts using similar credentials

Expected Resolution Time:
• Password reset: 5-10 minutes
• Identity verification (if needed): 1-2 business hours

If you continue experiencing issues, please respond with:
1. Account email address
2. Last successful login date
3. Any recent account changes

For urgent report submission, please contact your supervisor about deadline extension while we secure your account.

Regards,
Account Security Team
++++++++++++++++++++++++++++++++++++++++++++++++++++++++++++++++++++++++++++++++

Ticket 2:
----------------------------------------
Subject: Unexpected charge on my card
    Message: Hello, I just noticed a charge of $49.99 on my credit card from your company, but I thought
    I was on the $29.99 plan. Can you explain this charge and adjust it if it's a mistake?
    Thanks,
    Sarah

Response:
----------------------------------------

Available routes: ['billing', 'technical', 'account', 'product']
Routing Analysis:

This is clearly a billing-related inquiry as it involves:
1. Questions about charges on a credit card
2. Pricing plan discrepancy ($49.99 vs $29.99)
3. Request for explanation of charges
4. Potential request for refund/adjustment
The customer is specifically questioning a financial transaction, which falls under the billing team's expertise. While it touches on account plans, the core issue is about charges and payment processing.


Selected route: billing
Billing Support Response:

Dear Sarah,

I understand your concern about the unexpected charge of $49.99 when you were expecting to be billed $29.99.

After reviewing the charge, this difference typically occurs when:
1. The promotional period for the $29.99 rate has ended
2. There was a plan upgrade or change in service tier
3. Additional services were added to the account

To resolve this, I will:
1. Review your account history within 1 business day
2. Send you a detailed breakdown of the charges by email
3. If an error is confirmed, process a refund within 2-3 business days
4. Ensure your plan is set to the correct rate moving forward

For immediate action, you can:
- Review your current plan settings in your account dashboard
- Send us your last billing statement for comparison
- Provide any promotional codes you may have applied previously

Payment options available:
- If a refund is due, it will be credited to your original payment method
- You can adjust your plan back to $29.99 through your account settings if eligible
- Monthly auto-pay can be reviewed and updated as needed

Please let me know if you need any additional information or have questions about these next steps.

Best regards,
Billing Support Team
++++++++++++++++++++++++++++++++++++++++++++++++++++++++++++++++++++++++++++++++

Ticket 3:
----------------------------------------
Subject: How to export data?
    Message: I need to export all my project data to Excel. I've looked through the docs but can't
    figure out how to do a bulk export. Is this possible? If so, could you walk me through the steps?
    Best regards,
    Mike

Response:
----------------------------------------

Available routes: ['billing', 'technical', 'account', 'product']
Routing Analysis:

This is clearly a technical/how-to question about product functionality. The user is asking for specific instructions about a feature (data export), and mentions looking through documentation. The question is about product usage and requires technical knowledge to explain the export process. Keywords like "export," "data," "bulk export," and reference to documentation strongly indicate this is a technical support matter rather than billing, account, or general product inquiry.


Selected route: technical
Technical Support Response:

I'll help you export your project data to Excel. Here's the complete process:

Steps to Export Data:
1. Log into your project dashboard
2. Navigate to "Project Settings" in the top right corner
3. Select "Data Management" from the dropdown menu
4. Click the "Export" tab
5. Choose "Bulk Export" option
6. Select data range and specific fields to export
7. Choose "Excel (.xlsx)" as the output format
8. Click "Generate Export"
9. Wait for the system to process (may take 1-15 minutes depending on data size)
10. Download the exported file when ready

System Requirements:
- Supported browsers: Chrome 90+, Firefox 88+, Edge 91+
- Minimum 2GB RAM available
- Stable internet connection
- Excel 2016 or later for opening exported files

Common Issues & Workarounds:
A. If export times out:
   - Break data into smaller date ranges
   - Export during off-peak hours
   - Use filters to reduce data size

B. If download fails:
   - Clear browser cache
   - Use incognito/private window
   - Try a different supported browser

Escalation Path:
If you continue experiencing issues:
1. Contact your project administrator
2. Submit a ticket to technical support at support@company.com
3. Include your project ID and any error messages received
4. For urgent matters, call our support hotline: 1-800-XXX-XXXX
++++++++++++++++++++++++++++++++++++++++++++++++++++++++++++++++++++++++++++++++
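
Ticket 3 went to the technical route, although a how-to question about a feature could arguably fit the product route as well. A small labeled set that lists every acceptable route per ticket is one way to check the selection step on its own. In this sketch the labels, routing_accuracy, and keyword_select are hypothetical; keyword_select is a keyword rule standing in for the LLM selector so the example runs offline.

```python
from typing import Callable


def routing_accuracy(
    select: Callable[[str], str], labeled: list[tuple[str, set[str]]]
) -> float:
    """Hypothetical metric: share of tickets sent to an acceptable route."""
    hits = sum(select(ticket) in acceptable for ticket, acceptable in labeled)
    return hits / len(labeled)


def keyword_select(ticket: str) -> str:
    """Hypothetical keyword rule standing in for the LLM selection step."""
    text = ticket.lower()
    if "charge" in text:
        return "billing"
    if "password" in text:
        return "account"
    return "technical"


# Assumed labels: an ambiguous ticket lists more than one acceptable route.
labeled = [
    ("Can't access my account: invalid password error", {"account"}),
    ("Unexpected charge on my card", {"billing"}),
    ("How to export data?", {"technical", "product"}),
]
print(routing_accuracy(keyword_select, labeled))  # 1.0
```

Because route returns the final response rather than the chosen key, measuring the real selector this way would mean moving the selection step into its own function.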