Evaluator optimizer

A workflow pattern that uses one LLM call for generation and another for evaluation in a feedback loop.

Anthropic
@Anthropic
Published on December 19, 2024

Evaluator-Optimizer Workflow

In this workflow, one LLM call generates a response while another provides evaluation and feedback in a loop.
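
One way to write the loop down, using notation assumed here for illustration: x is the task, G the generator call, E the evaluator call, y_t the attempt at round t, v_t the verdict, and f_t the feedback.

```latex
% Illustrative notation: G = generator, E = evaluator, x = task
\begin{aligned}
y_0 &= G(x) \\
(v_t, f_t) &= E(x, y_t) \\
y_{t+1} &= G(x,\; y_0, \dots, y_t,\; f_t) \quad \text{if } v_t \neq \text{PASS}
\end{aligned}
```

The loop returns y_t at the first round where v_t is PASS. In this formulation the evaluator sees only the latest attempt, while the generator sees every earlier attempt plus the latest feedback.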

When to use this workflow

This workflow is particularly effective when:

  • The evaluation criteria are clear
  • Iterative refinement adds value over a single attempt

The two signs of a good fit are:

  • LLM responses demonstrably improve when feedback is provided
  • The LLM can provide meaningful feedback itself
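
Both signs can be checked empirically before building the full loop. Here is a minimal sketch, assuming you have a handful of sample tasks and some scoring function. `feedback_uplift` and the `toy_*`, `specific_critic`, and `vague_critic` functions are hypothetical stand-ins, not part of any library.

```python
from typing import Callable


def feedback_uplift(
    tasks: list[str],
    generate: Callable[[str, str], str],  # (task, feedback) -> response
    critique: Callable[[str, str], str],  # (task, draft) -> feedback
    score: Callable[[str, str], float],  # (task, response) -> quality score
) -> float:
    """Hypothetical helper: mean score change after one round of feedback."""
    deltas = []
    for task in tasks:
        draft = generate(task, "")
        revised = generate(task, critique(task, draft))
        deltas.append(score(task, revised) - score(task, draft))
    return sum(deltas) / len(deltas)


# Hypothetical deterministic stand-ins for the LLM calls and the scorer.
def toy_generate(task: str, feedback: str) -> str:
    return task.upper() if "uppercase" in feedback else task.lower()


def toy_score(task: str, response: str) -> float:
    return 1.0 if response.isupper() else 0.0


def specific_critic(task: str, draft: str) -> str:
    return "use uppercase"


def vague_critic(task: str, draft: str) -> str:
    return "make it better"


tasks = ["stack", "queue"]
print(feedback_uplift(tasks, toy_generate, specific_critic, toy_score))  # 1.0
print(feedback_uplift(tasks, toy_generate, vague_critic, toy_score))  # 0.0
```

Passing human-written feedback as `critique` probes the first sign, and passing an LLM critic probes the second. With a real model, it may also help to compare against regenerating with no feedback, since sampling alone can move the score.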
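
python
# util is a local helper module (not shown here): llm_call sends a prompt to the
# model and returns its reply, and extract_xml returns the contents of a named tag.
from util import extract_xml, llm_call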
 
 
def generate(prompt: str, task: str, context: str = "") -> tuple[str, str]:
    """Generate and improve a solution based on feedback."""
    full_prompt = f"{prompt}\n{context}\nTask: {task}" if context else f"{prompt}\nTask: {task}"
    response = llm_call(full_prompt)
    thoughts = extract_xml(response, "thoughts")
    result = extract_xml(response, "response")
 
    print("\n=== GENERATION START ===")
    print(f"Thoughts:\n{thoughts}\n")
    print(f"Generated:\n{result}")
    print("=== GENERATION END ===\n")
 
    return thoughts, result
 
 
def evaluate(prompt: str, content: str, task: str) -> tuple[str, str]:
    """Evaluate if a solution meets requirements."""
    full_prompt = f"{prompt}\nOriginal task: {task}\nContent to evaluate: {content}"
    response = llm_call(full_prompt)
    evaluation = extract_xml(response, "evaluation")
    feedback = extract_xml(response, "feedback")
 
    print("=== EVALUATION START ===")
    print(f"Status: {evaluation}")
    print(f"Feedback: {feedback}")
    print("=== EVALUATION END ===\n")
 
    return evaluation, feedback
 
 
def loop(task: str, evaluator_prompt: str, generator_prompt: str) -> tuple[str, list[dict]]:
    """Keep generating and evaluating until requirements are met."""
    memory = []
    chain_of_thought = []
 
    thoughts, result = generate(generator_prompt, task)
    memory.append(result)
    chain_of_thought.append({"thoughts": thoughts, "result": result})
 
    while True:
        evaluation, feedback = evaluate(evaluator_prompt, result, task)
        if evaluation == "PASS":
            return result, chain_of_thought
 
        context = "\n".join(
            ["Previous attempts:", *[f"- {m}" for m in memory], f"\nFeedback: {feedback}"]
        )
 
        thoughts, result = generate(generator_prompt, task, context)
        memory.append(result)
        chain_of_thought.append({"thoughts": thoughts, "result": result})
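
`loop` never stops if the evaluator keeps withholding PASS, and its prompt grows with every attempt. A minimal sketch of a bounded variant follows. `bounded_loop`, `max_rounds`, and `keep_last` are hypothetical names, this `extract_xml` is an assumed regex version rather than the one in `util`, and scripted replies stand in for a real model so the block runs offline.

```python
import re
from typing import Callable


def extract_xml(text: str, tag: str) -> str:
    """Assumed version: return the first <tag>...</tag> body, or "" if absent."""
    t = re.escape(tag)
    match = re.search(rf"<{t}>(.*?)</{t}>", text, re.DOTALL)
    return match.group(1) if match else ""


def bounded_loop(
    task: str,
    evaluator_prompt: str,
    generator_prompt: str,
    llm_call: Callable[[str], str],
    max_rounds: int = 5,  # hypothetical cap on generate/evaluate rounds
    keep_last: int = 2,  # hypothetical limit on attempts replayed as context
) -> tuple[str, bool]:
    """Hypothetical variant of loop(): return (last attempt, whether it passed)."""
    if max_rounds < 1 or keep_last < 1:
        raise ValueError("max_rounds and keep_last must be at least 1")

    attempts: list[str] = []
    context = ""
    for _ in range(max_rounds):
        reply = llm_call(f"{generator_prompt}\n{context}\nTask: {task}")
        attempts.append(extract_xml(reply, "response").strip())

        review = llm_call(
            f"{evaluator_prompt}\nOriginal task: {task}\n"
            f"Content to evaluate: {attempts[-1]}"
        )
        if extract_xml(review, "evaluation").strip() == "PASS":
            return attempts[-1], True

        # Replay only the most recent attempts so the prompt size stays bounded.
        recent = "\n".join(f"- {a}" for a in attempts[-keep_last:])
        feedback = extract_xml(review, "feedback")
        context = f"Previous attempts:\n{recent}\n\nFeedback: {feedback}"

    return attempts[-1], False


# Scripted replies alternate generator, evaluator, generator, evaluator.
replies = iter([
    "<response>v1</response>",
    "<evaluation>NEEDS_IMPROVEMENT</evaluation><feedback>add tests</feedback>",
    "<response>v2</response>",
    "<evaluation>\nPASS\n</evaluation><feedback></feedback>",
])
outcome = bounded_loop("demo", "EVALUATE", "GENERATE", lambda _prompt: next(replies))
print(outcome)  # ('v2', True)
```

Returning a flag instead of raising lets the caller decide whether an unapproved final attempt is still usable.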

Example Use Case: Iterative coding loop

python
evaluator_prompt = """
Evaluate the following code implementation for:
1. code correctness
2. time complexity
3. style and best practices
 
You should be evaluating only and not attemping to solve the task.
Only output "PASS" if all criteria are met and you have no further suggestions for improvements.
Output your evaluation concisely in the following format.
 
<evaluation>PASS, NEEDS_IMPROVEMENT, or FAIL</evaluation>
<feedback>
What needs improvement and why.
</feedback>
"""
 
generator_prompt = """
Your goal is to complete the task based on <user input>. If there are feedback
from your previous generations, you should reflect on them to improve your solution
 
Output your answer concisely in the following format:
 
<thoughts>
[Your understanding of the task and feedback and how you plan to improve]
</thoughts>
 
<response>
[Your code implementation here]
</response>
"""
 
task = """
<user input>
Implement a Stack with:
1. push(x)
2. pop()
3. getMin()
All operations should be O(1).
</user input>
"""
 
loop(task, evaluator_prompt, generator_prompt)

Output:

=== GENERATION START ===
Thoughts:

The task requires implementing a Stack with constant time operations including finding minimum. 
To achieve O(1) for getMin(), we need to maintain a second stack that keeps track of minimums.
Each time we push, if the value is smaller than current min, we add it to minStack.
When we pop, if the popped value equals current min, we also pop from minStack.


Generated:

```python
class MinStack:
    def __init__(self):
        self.stack = []
        self.minStack = []
        
    def push(self, x: int) -> None:
        self.stack.append(x)
        if not self.minStack or x <= self.minStack[-1]:
            self.minStack.append(x)
            
    def pop(self) -> None:
        if not self.stack:
            return
        if self.stack[-1] == self.minStack[-1]:
            self.minStack.pop()
        self.stack.pop()
        
    def getMin(self) -> int:
        if not self.minStack:
            return None
        return self.minStack[-1]
```

=== GENERATION END ===

=== EVALUATION START ===
Status: NEEDS_IMPROVEMENT
Feedback: 
While the implementation is generally correct and achieves O(1) time complexity for all operations, there are several areas for improvement:

1. Error Handling:
- pop() should raise an exception when stack is empty rather than silently returning
- getMin() should raise an exception when stack is empty rather than returning None
- These behaviors should be consistent with standard stack implementations

2. Type Hints:
- Return type hint for pop() should be None or void
- Missing type hints for class variables stack and minStack

3. Documentation:
- Missing docstrings for class and methods
- Missing parameter descriptions

4. Edge Cases:
- No explicit handling of invalid input types for push()

The core algorithm is correct and efficient, but the implementation could be more robust and better documented for production use.

=== EVALUATION END ===


=== GENERATION START ===
Thoughts:

Based on the feedback, I'll improve the implementation by:
1. Adding proper error handling with exceptions
2. Including type hints and docstrings
3. Adding input validation
4. Maintaining O(1) time complexity for all operations


Generated:

```python
from typing import List

class MinStack:
    """A stack that supports push, pop, and getting minimum element in O(1) time."""
    
    def __init__(self):
        """Initialize empty stack with two internal lists."""
        self.stack: List[int] = []
        self.minStack: List[int] = []
        
    def push(self, x: int) -> None:
        """
        Push element onto stack and update minimum stack.
        
        Args:
            x: Integer to push onto stack
            
        Raises:
            TypeError: If x is not an integer
        """
        if not isinstance(x, int):
            raise TypeError("Input must be an integer")
            
        self.stack.append(x)
        if not self.minStack or x <= self.minStack[-1]:
            self.minStack.append(x)
            
    def pop(self) -> None:
        """
        Remove and return top element from stack.
        
        Raises:
            IndexError: If stack is empty
        """
        if not self.stack:
            raise IndexError("Cannot pop from empty stack")
            
        if self.stack[-1] == self.minStack[-1]:
            self.minStack.pop()
        self.stack.pop()
        
    def getMin(self) -> int:
        """
        Get minimum element in stack.
        
        Returns:
            int: Minimum element in stack
            
        Raises:
            IndexError: If stack is empty
        """
        if not self.minStack:
            raise IndexError("Cannot get minimum from empty stack")
        return self.minStack[-1]
```

=== GENERATION END ===
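
The recorded output ends before the second attempt is evaluated, and that attempt still has a mismatch: the `pop()` docstring says "Remove and return top element", but the method returns `None`. Behavioral gaps like this can often be caught by running the code rather than reading it. Below is a minimal sketch, assuming `pop()` should return the removed value. It pairs the same two-stack design with `check_min_stack`, a hypothetical deterministic checker that compares against a plain list and reuses the evaluator's verdict labels.

```python
import random


class MinStack:
    """Two-stack design; assumes pop() should return the removed value."""

    def __init__(self) -> None:
        self.stack: list[int] = []
        self.minStack: list[int] = []

    def push(self, x: int) -> None:
        self.stack.append(x)
        # <= keeps duplicate minimums, so popping one copy leaves the other.
        if not self.minStack or x <= self.minStack[-1]:
            self.minStack.append(x)

    def pop(self) -> int:
        if not self.stack:
            raise IndexError("Cannot pop from empty stack")
        value = self.stack.pop()
        if value == self.minStack[-1]:
            self.minStack.pop()
        return value

    def getMin(self) -> int:
        if not self.minStack:
            raise IndexError("Cannot get minimum from empty stack")
        return self.minStack[-1]


def check_min_stack(cls: type, steps: int = 1000, seed: int = 0) -> tuple[str, str]:
    """Hypothetical checker: replay random operations against a plain list."""
    rng = random.Random(seed)
    stack, model = cls(), []
    for step in range(steps):
        if model and rng.random() < 0.4:
            got, want = stack.pop(), model.pop()
            if got != want:
                return "NEEDS_IMPROVEMENT", f"step {step}: pop() gave {got!r}, expected {want!r}"
        else:
            x = rng.randint(-5, 5)  # a small range makes duplicate values likely
            stack.push(x)
            model.append(x)
        if model and stack.getMin() != min(model):
            return "NEEDS_IMPROVEMENT", f"step {step}: getMin() expected {min(model)}"
    return "PASS", ""


print(check_min_stack(MinStack))  # ('PASS', '')
```

A check like this covers correctness only, so it would complement the LLM evaluator rather than replace its review of time complexity and style.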