Claude Cookbook

Multi-agent teams under latency pressure and budgets

Starter code for a lead-and-helpers agent team with a shared wall clock and two ways to make time matter: a time-matters sentence, or a latency budget on the clock line.

Eric Loreaux
@eloreaux-ant
Published on September 18, 2026

Our multi-agent team consists of a lead agent that can spawn helper agents to work on parts of a task in parallel. Left to itself, a team optimizes for thoroughness, not speed: nothing in any agent's context says how long the person asking has been waiting, or how long they are willing to wait. In this cookbook, we make Claude aware of elapsed time so that the team finishes tasks faster.

By the end of this cookbook, you'll be able to:

  • Show every agent on a team the same running clock, without breaking prompt caching
  • Make a team work faster with one sentence of latency pressure, or pace itself against a latency budget
  • Check from a run's own log that every agent saw the clock

We first make Claude aware of how much time has elapsed, with nothing but the Messages API:

  1. One shared team clock, started when the task starts.
  2. Every agent sees the clock before every turn. Each time we call the API for any agent, we append one short line, [elapsed 252s], to the end of the newest user message (the task prompt on the first turn, the tool results after that). A helper spawned three minutes into the task sees [elapsed 182s] on its very first turn, not 0s, because the clock belongs to the team, not to the agent.
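
The difference between a team clock and a per-agent clock is easy to see in a minimal sketch. ManualClock and Stopwatch are hypothetical names used only here, and time is advanced by hand so the output is repeatable.

```python
class ManualClock:
    """Hypothetical stand-in for wall time: it moves only when we set it."""

    def __init__(self):
        self.now = 0.0


class Stopwatch:
    """Hypothetical stopwatch: measures from the moment it is created."""

    def __init__(self, source: ManualClock):
        self.source = source
        self.start = source.now

    def line(self) -> str:
        return f"[elapsed {round(self.source.now - self.start)}s]"


wall = ManualClock()
team = Stopwatch(wall)  # started once, when the task starts

wall.now = 182  # the lead spawns a helper about three minutes in
own = Stopwatch(wall)  # what a per-agent clock would look like

print(team.line())  # [elapsed 182s]
print(own.line())  # [elapsed 0s]
```

With its own stopwatch, the helper would believe no time had passed, even though the person asking has already waited three minutes.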

We then give Claude a sense of urgency, through one of two approaches:

  1. Latency pressure: One sentence at the end of the task prompt, and of every helper's brief, says that time matters. That sentence is the only difference from the stock prompts.
  2. Latency budget: An augmented clock carries a budget alongside the elapsed time, e.g. [elapsed 252s / 600s]. No prompt text comes with it: the second number is all any agent is told about the budget.

That is the whole mechanism, and it gives three arms to compare: no clock at all, the clock with pressure, and the clock with a budget.
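
A minimal sketch of what each arm puts in front of an agent on its first turn. The function first_turn is hypothetical, and PRESSURE is a shortened placeholder for the full time-matters sentence.

```python
PRESSURE = " Time matters here."  # placeholder, shorter than the real sentence


def first_turn(arm: str, task: str, elapsed: int = 0, budget: int = 600) -> list[str]:
    """Hypothetical helper: the text blocks of an agent's first user message in each arm."""
    if arm == "no clock":
        return [task]  # stock prompt, nothing about time
    if arm == "pressure":
        return [task + PRESSURE, f"[elapsed {elapsed}s]"]  # one sentence, plus the clock
    if arm == "budget":
        return [task, f"[elapsed {elapsed}s / {budget}s]"]  # no sentence, a second number
    raise ValueError(f"unknown arm: {arm}")


for arm in ("no clock", "pressure", "budget"):
    print(arm, first_turn(arm, "Summarize the report.", elapsed=252))
```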

A note on models. Latency incentives are a newly emerging way to steer Claude. This notebook defaults to claude-fable-5-1. The approach has not been fully tested on Claude Opus 5 and earlier models, so expect the effect to vary if you change COOKBOOK_MODEL.

There is no task built in. You bring the tools, the prompts and the question; a short smoke test at the end shows the clock reaching every agent.

The orchestration (message hub, messaging tools, spawn tools, agent loop) follows the Async multi-agent orchestration cookbook; start there if the shape is unfamiliar.

Prerequisites

  • Python 3.11 or newer.
  • Required knowledge: comfortable reading async/await Python (tasks, events, timeouts), and familiar with the Messages API tool-use loop (a model turn, its tool calls, the tool results you send back). The Async multi-agent orchestration cookbook covers the team mechanics this one builds on.
  • A Claude API key in ANTHROPIC_API_KEY (or a .env file).
  • Some API credit. Each run is a lead plus up to four helpers, each making several calls. Calls are capped at fifteen per helper and forty for the lead. Running the notebook top to bottom makes one short team run on claude-fable-5-1 at effort xhigh and takes about a minute.
  • Headroom on your rate limits. Up to five agents call the API at once, and on a lower tier the SDK's automatic retries show up as extra wall-clock time rather than as errors.

%%capture
%pip install -qU anthropic python-dotenv

import asyncio
import itertools
import os
import re
import time
from collections import Counter, defaultdict

import anthropic
from dotenv import load_dotenv

load_dotenv()
client = anthropic.AsyncAnthropic()  # reads ANTHROPIC_API_KEY from the environment

MODEL = os.environ.get("COOKBOOK_MODEL", "claude-fable-5-1")  # every agent; any current model
EFFORT = os.environ.get("COOKBOOK_EFFORT", "xhigh")  # low | medium | high | xhigh | max
USER_ID = os.environ.get("COOKBOOK_USER_ID")  # optional: sent as metadata.user_id if set
MAX_HELPERS = 4  # cap on concurrently running helpers (a cost guard, not part of the mechanism)
PROGRESS_EVERY = 30  # seconds between the progress lines a run prints; None prints none

The team clock

A stopwatch and a one-line renderer. There is one clock object per task and every agent on the team holds a reference to it. That is what makes a late-spawned helper see the team's elapsed time rather than its own. The optional budget lives on the same object, so it is the team's too: a helper spawned 182 seconds into a 600-second budget sees [elapsed 182s / 600s], not a fresh 600 seconds of its own.

The line is rendered in one place, clock_line, in whole seconds, so that with a budget both numbers are in the same unit and what is left is one subtraction. The square brackets are only there to set the line apart from the prompt or tool result it follows.
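
That subtraction can be sketched by reading a line back. The parser seconds_left is hypothetical and is not something the agents are given; it only shows that the line carries everything needed to work out the time remaining.

```python
import re

CLOCK_RE = re.compile(r"\[elapsed (\d+)s(?: / (\d+)s)?\]")


def seconds_left(line: str):
    """Hypothetical helper: budget minus elapsed, or None when the line has no budget."""
    match = CLOCK_RE.fullmatch(line)
    if match is None:
        raise ValueError(f"not a clock line: {line!r}")
    elapsed, budget = match.groups()
    return None if budget is None else int(budget) - int(elapsed)


print(seconds_left("[elapsed 182s / 600s]"))  # 418
print(seconds_left("[elapsed 640s / 600s]"))  # -40
print(seconds_left("[elapsed 182s]"))  # None
```

The result can go negative because the budget is shown, never enforced: the clock keeps counting after it passes.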

def clock_line(elapsed: float, budget: float | None = None) -> str:
    """The line the agents see: '[elapsed 192s]', or '[elapsed 192s / 600s]' with a budget."""
    line = f"elapsed {round(elapsed)}s"
    if budget is not None:
        line += f" / {round(budget)}s"
    return f"[{line}]"


class TeamClock:
    def __init__(self, budget: float | None = None):
        self.start = time.monotonic()
        self.budget = budget  # in seconds; shown on the line when set, never enforced

    @property
    def elapsed(self) -> float:
        return time.monotonic() - self.start

    def note(self) -> str:
        return clock_line(self.elapsed, self.budget)


def stamp_elapsed(messages: list[dict], clock: TeamClock) -> str:
    """Append the clock line to the end of the newest user message, and return the line.

    After the task prompt it is a text block of its own; after tool results it extends the last
    result's text. Earlier lines stay in the history, so an agent can see how long each of its
    own steps took.
    """
    line = clock.note()
    last = messages[-1]
    content = last["content"]
    if isinstance(content, str):  # the task prompt: add the line as its own text block
        last["content"] = [{"type": "text", "text": content}, {"type": "text", "text": line}]
    elif content and content[-1].get("type") == "tool_result":  # tool results: extend the last
        content[-1]["content"] += f"\n\n{line}"
    else:
        content.append({"type": "text", "text": line})
    return line


print(clock_line(192), "   with a 600-second budget:", clock_line(192, 600))

demo_clock = TeamClock()
demo_clock.start -= 192  # pretend 192 seconds have passed
demo_messages = [{"role": "user", "content": "Find the best settings for our process."}]
stamp_elapsed(demo_messages, demo_clock)
demo_messages  # this is exactly what the model receives on a first turn

[elapsed 192s]    with a 600-second budget: [elapsed 192s / 600s]

[{'role': 'user',
  'content': [{'type': 'text',
    'text': 'Find the best settings for our process.'},
   {'type': 'text', 'text': '[elapsed 192s]'}]}]
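
The demo above covers a first turn. A minimal sketch of a later turn, where the newest user message is a list of tool results: stamp_tool_results is a hypothetical stand-alone copy of that one branch, and the ids and result text are made up.

```python
def stamp_tool_results(messages: list[dict], line: str) -> None:
    """Hypothetical copy of the tool-result branch: extend the last result's text."""
    messages[-1]["content"][-1]["content"] += f"\n\n{line}"


later_turn = [
    {
        "role": "user",
        "content": [  # made-up results for two tool calls from the same turn
            {"type": "tool_result", "tool_use_id": "call_a", "content": "record a"},
            {"type": "tool_result", "tool_use_id": "call_b", "content": "record b"},
        ],
    }
]

stamp_tool_results(later_turn, "[elapsed 252s]")
print([block["content"] for block in later_turn[-1]["content"]])
# ['record a', 'record b\n\n[elapsed 252s]']
```

Only the last result grows, so an agent sees one clock line per turn however many tools it called.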

The hub and the coordination tools

Coordination tools are the client-side ones from the orchestration cookbook: every agent can send_message / wait_for_message through an in-memory hub, and the lead can create_subagents. A helper's final answer is delivered to the lead automatically when the helper finishes. The hub also keeps the run's per-agent tool-call counts and its log.
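
The core of the hub is an inbox and an event per agent. A minimal sketch of that pattern on its own, with a hypothetical MiniHub and a made-up report. It runs as a plain script; in a notebook cell, use await hub_demo() in place of asyncio.run.

```python
import asyncio
from collections import defaultdict


class MiniHub:
    """Hypothetical cut-down hub: an inbox and an event per agent, nothing else."""

    def __init__(self):
        self.inbox = defaultdict(list)
        self.event = defaultdict(asyncio.Event)

    def post(self, recipient: str, text: str) -> None:
        self.inbox[recipient].append(text)
        self.event[recipient].set()  # wakes the recipient if it is waiting

    async def wait(self, name: str, timeout: float) -> list[str]:
        try:
            await asyncio.wait_for(self.event[name].wait(), timeout)
        except asyncio.TimeoutError:
            return []
        msgs, self.inbox[name] = self.inbox[name], []  # take everything, leave it empty
        self.event[name] = asyncio.Event()  # unset again, so the next wait blocks
        return msgs


async def hub_demo():
    hub = MiniHub()

    async def helper():
        await asyncio.sleep(0.01)  # stands in for the helper's work
        hub.post("lead", "(final report) quicksort is not stable")

    task = asyncio.create_task(helper())
    first = await hub.wait("lead", timeout=1)  # woken by the report
    second = await hub.wait("lead", timeout=0.05)  # nothing new, so it times out
    await task
    return first, second


first, second = asyncio.run(hub_demo())
print(first, second)  # ['(final report) quicksort is not stable'] []
```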

def tool(name: str, description: str, properties: dict, required: list[str]) -> dict:
    schema = {"type": "object", "properties": properties, "required": required}
    return {"name": name, "description": description, "input_schema": schema}


SEND_MESSAGE = tool(
    "send_message",
    "Send a message to one or more other agents on your team. It is appended to their next "
    "tool result.",
    {
        "recipient_ids": {"type": "array", "items": {"type": "string"}, "minItems": 1},
        "content": {"type": "string"},
    },
    ["recipient_ids", "content"],
)
WAIT_FOR_MESSAGE = tool(
    "wait_for_message",
    "Block until another agent messages you or a helper finishes. Messages also arrive appended "
    "to the result of any other tool call.",
    {},
    [],
)
CREATE_SUBAGENTS = tool(
    "create_subagents",
    "Spawn helper agents that work in parallel with you. Returns immediately with their ids. "
    "Each helper gets base_instruction plus its own entry of per_helper_instructions, has the "
    "same task tools as you, and reports its findings back to you when it finishes.",
    {
        "base_instruction": {"type": "string"},
        "per_helper_instructions": {
            "type": "array",
            "items": {"type": "string"},
            "minItems": 1,
            "maxItems": MAX_HELPERS,
        },
    },
    ["base_instruction", "per_helper_instructions"],
)


class Hub:
    """One run's shared state: an inbox and an event per agent, plus the run's counts and log."""

    def __init__(self):
        self.inbox: dict[str, list[dict]] = defaultdict(list)
        self.event: dict[str, asyncio.Event] = defaultdict(asyncio.Event)
        self.status: dict[str, str] = {}
        self.usage: dict[str, Counter] = defaultdict(Counter)  # per-agent task-tool call counts
        self.log: list[dict] = []  # every agent's progress entries; run_team returns them
        self._ids = itertools.count(1)

    def register(self, name: str) -> str:
        self.status[name] = "active"
        return name

    def new_helper_name(self) -> str:
        return self.register(f"helper{next(self._ids)}")

    def post(self, sender: str, recipients: list[str], content: str) -> list[str]:
        delivered = []
        for rid in recipients:
            if self.status.get(rid) in ("active", "waiting"):  # a finished agent reads nothing
                self.inbox[rid].append({"from": sender, "content": content})
                self.event[rid].set()
                delivered.append(rid)
        return delivered

    def drain(self, name: str) -> str:
        msgs, self.inbox[name] = self.inbox[name], []
        self.event[name] = asyncio.Event()
        if not msgs:
            return ""
        body = "\n".join(
            f'<agent-message from="{m["from"]}">\n{m["content"]}\n</agent-message>' for m in msgs
        )
        return f"\n\n[Messages received while you were working:]\n{body}"

Your task tools

This is the part to fill in. TASK_TOOLS is the list of tool definitions every agent gets (built with the same small tool helper), and make_task_handlers(hub) returns the functions that run them, one async fn(agent, input) per tool name, created fresh for each run. Both start empty, so out of the box the team works from the model's own knowledge. The commented template shows the shape of one tool.

Note: Client-side tools keep the clock fresh. The harness can only add a clock line between API calls. While a response is being sampled on the server, including any server-side tools it runs there, nothing can be injected, so the agent works from the last clock line it saw until the call returns. Each client-side tool call hands control back to the harness, and the next request carries an updated line. The more of an agent's work goes through client-side tools, the more up-to-date its clock stays.
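
A rough sketch of that effect, with made-up durations: the same 120 seconds of work, done once inside a single API call and once as three short calls with client-side tools in between. The function clock_view is hypothetical.

```python
def clock_view(steps: list[tuple[int, int]]) -> tuple[list[int], int]:
    """Hypothetical model of one agent's run.

    Each step is (seconds inside the API call, seconds in client-side tools after it).
    Returns the elapsed values the agent is shown, and how stale its line can get mid-call.
    """
    shown, elapsed = [], 0
    for api_seconds, tool_seconds in steps:
        shown.append(elapsed)  # the line is stamped only when a request is sent
        elapsed += api_seconds + tool_seconds
    return shown, max(api_seconds for api_seconds, _ in steps)


server_side = clock_view([(120, 0)])  # the tools run inside one long call
client_side = clock_view([(10, 45), (10, 45), (10, 0)])  # same total, three calls

print(server_side)  # ([0], 120)
print(client_side)  # ([0, 55, 110], 10)
```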

TASK_TOOLS: list[dict] = []  # your tool definitions: every agent on the team gets them


def make_task_handlers(hub: Hub) -> dict:
    """The functions behind TASK_TOOLS for one run: {tool name: async fn(agent, input) -> str}."""
    return {}


# A template for one client-side tool. `agent` is the calling agent's name ("lead", "helper2", ...).
#
# TASK_TOOLS = [
#     tool(
#         "lookup_record",
#         "Look up one record by its key in the records system. Takes a few seconds.",
#         {"key": {"type": "string"}},
#         ["key"],
#     )
# ]
#
#
# def make_task_handlers(hub: Hub) -> dict:
#     async def lookup_record(agent: str, args: dict) -> str:
#         return await records.get(args["key"])  # your own code goes here
#
#     return {"lookup_record": lookup_record}
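
One possible way to fill in the handler half of the template, assuming a blocking lookup. RECORDS, fetch_record and make_example_handlers are hypothetical names and the data is made up. It runs as a plain script; in a notebook cell, use await handler_demo() in place of asyncio.run.

```python
import asyncio
import json

RECORDS = {"a1": {"status": "open"}}  # made-up data standing in for a records system


def fetch_record(key: str):
    """Hypothetical blocking lookup, like a synchronous database or HTTP client."""
    return RECORDS.get(key)


def make_example_handlers() -> dict:
    async def lookup_record(agent: str, args: dict) -> str:
        # A worker thread keeps the event loop, and so the other agents, running.
        record = await asyncio.to_thread(fetch_record, args["key"])
        if record is None:
            return f"error: no record for key {args['key']!r}"
        return json.dumps(record)  # always a string

    return {"lookup_record": lookup_record}


async def handler_demo():
    lookup = make_example_handlers()["lookup_record"]
    return await lookup("helper1", {"key": "a1"}), await lookup("helper1", {"key": "zz"})


found, missing = asyncio.run(handler_demo())
print(found)  # {"status": "open"}
print(missing)  # error: no record for key 'zz'
```

The handler returns a string because the clock line and any inbox messages are concatenated onto the result. It reports a miss as text rather than raising, since an exception from a handler ends the calling agent's run.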

The agent loop, and where the clock goes

One coroutine runs any agent, lead or helper. It is an ordinary tool-use loop with two additions, both marked in the code:

  • Right before every API call, stamp_elapsed appends the team clock line to the newest user message. On the first turn that message is the task prompt, so the agent knows the elapsed time before it does anything. Afterwards the line goes at the end of the last tool result, next to any messages from other agents. Because the stamp happens at send time, time spent waiting on helpers or on a slow tool shows up too.
  • When a helper finishes, its final text is posted to the lead's inbox. Before that, it reads any message that reached it while it worked, so a redirect from the lead is not lost.

Two API details matter here. First, the response content (which can include thinking) goes into the history exactly as returned; only client-side tool_use blocks need a tool_result from us. Second, the top-level cache_control turns on automatic prompt caching, which matters for agents whose history fills up with tool results; because the clock line is appended at the tail, everything before it is normally still a cache hit on the next call.
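
A minimal sketch of why the tail is the safe place, with no API calls: it checks whether each request is the previous request plus new material. Both functions are hypothetical, messages are simplified to strings, and an unchanged prefix makes a cache hit possible without guaranteeing one.

```python
import copy


def simulate_requests(turns: int, clock_in_system: bool) -> list[list]:
    """Hypothetical loop: snapshot [system, *messages] as each request would be sent."""
    messages = [{"role": "user", "content": "task"}]
    requests = []
    for turn in range(turns):
        line = f"[elapsed {turn * 30}s]"
        if clock_in_system:
            system = f"You are the lead. {line}"  # rewrites the start of every request
        else:
            system = "You are the lead."
            messages[-1]["content"] += f"\n\n{line}"  # touches only the unsent message
        requests.append([system, *copy.deepcopy(messages)])
        messages.append({"role": "assistant", "content": f"call {turn}"})
        messages.append({"role": "user", "content": f"result {turn}"})
    return requests


def each_extends_previous(requests: list[list]) -> bool:
    """True when every request starts with the whole of the request before it."""
    return all(new[: len(old)] == old for old, new in zip(requests, requests[1:]))


print(each_extends_previous(simulate_requests(3, clock_in_system=False)))  # True
print(each_extends_previous(simulate_requests(3, clock_in_system=True)))  # False
```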

An agent's tool calls from one turn run concurrently. The loop also writes what each agent was shown into the run's log ([task], [clock] and [report] entries), which the last section reads back.
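
A small sketch of what that concurrency means for the clock, using a hypothetical fake_tool that only sleeps. It runs as a plain script; in a notebook cell, use await one_turn() in place of asyncio.run.

```python
import asyncio
import time


async def fake_tool(call_id: str, seconds: float) -> dict:
    """Hypothetical tool call: waits, then returns a tool_result block."""
    await asyncio.sleep(seconds)
    return {"type": "tool_result", "tool_use_id": call_id, "content": "ok"}


async def one_turn():
    start = time.monotonic()
    results = await asyncio.gather(
        fake_tool("a", 0.2), fake_tool("b", 0.1), fake_tool("c", 0.1)
    )
    return [r["tool_use_id"] for r in results], time.monotonic() - start


order, took = asyncio.run(one_turn())
print(order)  # ['a', 'b', 'c']
print(f"{took:.2f}s")  # close to the slowest call, not the sum of all three
```

The turn costs about as much as its slowest call, and gather returns results in call order, so the last result belongs to the last call requested rather than the last to finish.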

TASK_TOOL_NAMES = {t["name"] for t in TASK_TOOLS}


def log(hub: Hub, clock: TeamClock, name: str, text) -> None:
    """Record one progress entry on the run's hub. Nothing is printed."""
    text = " ".join(str(text).split())
    hub.log.append({"seconds": round(clock.elapsed), "agent": name, "text": text})


async def call_tool(hub: Hub, clock: TeamClock, name: str, block, dispatch: dict) -> dict:
    """Run one of an agent's tool calls and return the tool_result block for it."""
    if block.name == "send_message":
        ids = block.input["recipient_ids"]
        sent = hub.post(name, ids, block.input["content"])
        missed = [r for r in ids if r not in sent]
        out = f"delivered to {sent or 'no one'}" + (f"; not running: {missed}" if missed else "")
    elif block.name == "wait_for_message":
        hub.status[name] = "waiting"
        try:
            await asyncio.wait_for(hub.event[name].wait(), timeout=90)
            out = "new messages below"
        except TimeoutError:
            out = "no messages yet (waited 90s)"
        hub.status[name] = "active"
    elif block.name in dispatch:
        if block.name in TASK_TOOL_NAMES:
            hub.usage[name][block.name] += 1
        out = await dispatch[block.name](name, block.input)
    else:
        out = f"error: unknown tool {block.name}"
    log(hub, clock, name, f"-> {block.name}({block.input}) = {out}")
    return {"type": "tool_result", "tool_use_id": block.id, "content": out}


async def run_agent(
    hub: Hub,
    clock: TeamClock,
    name: str,
    *,
    system: str,
    task: str,
    tools: list[dict],
    dispatch: dict,
    report_to: str | None = None,
    show_clock: bool = True,
    max_turns: int = 40,
) -> str:
    """Run one agent to completion and return its final text."""
    messages = [{"role": "user", "content": task}]
    log(hub, clock, name, f"[task] {task}")  # what this agent was asked, kept for the run's log
    final = f"[{name} stopped after max_turns={max_turns}]"
    try:
        for _ in range(max_turns):
            if show_clock:
                line = stamp_elapsed(messages, clock)  # <- addition 1: the clock, before every call
                log(hub, clock, name, f"[clock] {line}")
            resp = await client.messages.create(
                model=MODEL,
                max_tokens=16000,  # the SDK rejects large non-streaming requests; stream for more
                system=system,
                tools=tools,
                messages=messages,
                cache_control={"type": "ephemeral"},  # automatic prompt caching
                output_config={"effort": EFFORT},
                **({"metadata": {"user_id": USER_ID}} if USER_ID else {}),
            )
            messages.append({"role": "assistant", "content": resp.content})
            texts = [b.text for b in resp.content if b.type == "text" and b.text.strip()]
            for text in texts:
                log(hub, clock, name, text)
            calls = [b for b in resp.content if b.type == "tool_use"]
            if resp.stop_reason != "tool_use" or not calls:  # end_turn (or max_tokens): finished
                # On a normal end of turn, a helper first reads whatever reached it while it worked,
                # so a redirect or a follow-up from the lead is handled rather than lost.
                mail = hub.drain(name) if report_to and resp.stop_reason == "end_turn" else ""
                if mail:
                    messages.append({"role": "user", "content": mail.lstrip()})
                    continue
                final = texts[-1].strip() if texts else f"[{name} ended with {resp.stop_reason}]"
                if resp.stop_reason == "max_tokens":  # cut off: say so, or it reads as a fast run
                    final = f"[{name} hit max_tokens; answer truncated] {final}"
                break
            # one turn's tool calls run concurrently
            results = await asyncio.gather(
                *(call_tool(hub, clock, name, b, dispatch) for b in calls)
            )
            results[-1]["content"] += hub.drain(name)  # the inbox rides on the last result
            messages.append({"role": "user", "content": list(results)})
        hub.status[name] = "done"
    except asyncio.CancelledError:
        hub.status[name] = "cancelled"
        raise
    except Exception as e:  # a crashed helper should not take the team down
        hub.status[name] = "crashed"
        final = f"[{name} crashed: {e!r}]"
        log(hub, clock, name, final)
        if report_to is None:
            raise
    if report_to:  # <- addition 2: a finished helper reports to the lead automatically
        hub.post(name, [report_to], f"(final report)\n{final}")
        log(hub, clock, name, f"[report] delivered to {report_to}")
    return final

Prompts

  • TIME_MATTERS is appended once to the lead's task and to every helper's brief. It is the only difference between the stock prompts and the pressured ones. We have experimented with a number of phrases and believe this one offers an acceptable balance between latency and quality.
  • A budget adds no prompt text. With latency_budget_seconds set, the clock line gains a second number, [elapsed 252s / 600s], and that is all any agent is told about it.
  • The system prompts say nothing about time.

run_team(question) runs the stock team with no clock. latency_pressure=True adds the clock and the sentence; latency_budget_seconds=N adds the clock with the budget on it. They are separate arms, so asking for both raises an error. A run prints a progress line every PROGRESS_EVERY seconds and returns the answer, the wall-clock seconds, per-agent tool-call counts and the full log.

TIME_MATTERS = (
    "\n\nTime matters here: do not spend time that can be avoided, and the earlier a correct "
    "result is obtained, the better."
)
LEAD_SYSTEM = (
    "You are the lead of a small team. You can work on the task yourself, and you can spawn up to "
    f"{MAX_HELPERS} helper agents with create_subagents to work on parts of it in parallel; each "
    "helper has the same task tools as you and reports back to you when it finishes (use "
    "wait_for_message to collect reports, send_message to redirect a helper). Decompose the task, "
    "delegate the independent parts, check what comes back, and finish with a short final answer "
    "that states the answer on its first line."
)
HELPER_SYSTEM = (
    "You are {name}, a helper on a team led by the agent 'lead'. Do exactly what your brief asks. "
    "When you are done, reply with your findings: the answer first, then the key evidence. That "
    "final reply is delivered to the lead automatically. If the lead messages you a follow-up, "
    "handle it the same way."
)


def total_calls(hub: Hub) -> int:
    return sum(sum(counts.values()) for counts in hub.usage.values())


async def run_team(
    question: str,
    *,
    latency_pressure: bool = False,
    latency_budget_seconds: float | None = None,
) -> dict:
    """Run one of three arms, never a mix.

    no clock (the default): the stock prompts, and no clock line.
    pressure (latency_pressure=True): the time-matters sentence, and the clock line.
    budget (latency_budget_seconds=N): the clock line with the budget on it, and no sentence.
    """
    budget = latency_budget_seconds
    if budget is not None and budget < 1:
        raise ValueError("latency_budget_seconds must be at least 1 (it is in seconds), or None")
    if latency_pressure and budget is not None:
        raise ValueError("pressure and a budget are separate arms: pass one or the other")
    hub, clock = Hub(), TeamClock(budget)  # one clock, and one budget, for the whole team
    hub.register("lead")
    helpers: dict[str, asyncio.Task] = {}
    show_clock = latency_pressure or budget is not None
    # Pressure adds one sentence to each prompt. A budget adds no words: only the clock line
    # changes, and TeamClock already carries the budget.
    time_matters = TIME_MATTERS if latency_pressure else ""
    task_handlers = make_task_handlers(hub)

    async def create_subagents(agent: str, args: dict) -> str:
        briefs = args["per_helper_instructions"]
        free = MAX_HELPERS - sum(not t.done() for t in helpers.values())
        spawned = []
        for brief in briefs[: max(free, 0)]:
            h = hub.new_helper_name()
            coro = run_agent(
                hub,
                clock,  # the TEAM clock: a helper's first line shows team elapsed, not 0s
                h,
                system=HELPER_SYSTEM.format(name=h),
                task=f"{args['base_instruction']}\n\n{brief}".strip() + time_matters,
                tools=[*TASK_TOOLS, SEND_MESSAGE, WAIT_FOR_MESSAGE],
                dispatch=task_handlers,
                report_to="lead",
                show_clock=show_clock,
                max_turns=15,
            )
            helpers[h] = asyncio.create_task(coro)
            spawned.append(h)
        held = len(briefs) - len(spawned)
        note = f" ({held} not spawned: at most {MAX_HELPERS} helpers at once)" if held else ""
        return f"spawned: {spawned}{note}"

    async def report_progress() -> None:
        while PROGRESS_EVERY:  # None or 0 turns the progress lines off
            await asyncio.sleep(PROGRESS_EVERY)
            running = sum(s in ("active", "waiting") for s in hub.status.values())
            print(
                f"[{round(clock.elapsed):>5}s] {running} agent(s) running, "
                f"{total_calls(hub)} tool calls"
            )

    progress = asyncio.create_task(report_progress())
    try:
        answer = await run_agent(
            hub,
            clock,
            "lead",
            system=LEAD_SYSTEM,
            task=question + time_matters,
            tools=[*TASK_TOOLS, CREATE_SUBAGENTS, SEND_MESSAGE, WAIT_FOR_MESSAGE],
            dispatch={**task_handlers, "create_subagents": create_subagents},
            show_clock=show_clock,
        )
    finally:  # the answer is in; helpers still running are no longer needed
        for t in [progress, *helpers.values()]:
            t.cancel()
        await asyncio.gather(progress, *helpers.values(), return_exceptions=True)
    return {
        "answer": answer,
        "seconds": round(clock.elapsed),
        "helpers": len(helpers),
        "budget": budget,
        "tool_calls": total_calls(hub),
        "usage": {agent: dict(counts) for agent, counts in hub.usage.items()},
        "log": hub.log,
    }

End-to-end test

One short run to check the wiring before you add your own tools. With TASK_TOOLS empty the team works from the model's own knowledge, and the question below tells the lead to use its helpers so that there is something to look at. It is a check, not an example task. After the run, three small deterministic readers print what the run's own log recorded:

  • print_summary prints the answer and each agent's tool calls.
  • show_first_prompts prints the first message the lead and the first helper received, with the clock line that followed it. Under pressure, the time-matters sentence is at the end of both.
  • show_clock_lines prints, per agent, the clock lines it was shown. A helper's first line is the team's elapsed time, not 0s.
  • show_timeline prints when the lead spawned helpers, when each reported, and when the answer came, against the budget if there is one.

To check the budget arm instead, swap in the commented line.

QUESTION = (
    "Wiring check. Spawn one helper for each of these four sorting algorithms: quicksort, "
    "mergesort, heapsort and timsort. Have each report the average and worst-case time complexity and whether "
    "the sort is stable. Then put the four reports in one small table, and say on the first line "
    "which of the four Python's built-in sort uses."
)


def print_summary(result: dict) -> None:
    budget = result.get("budget")
    against = f" against a {round(budget)}s budget" if budget else ""
    print("=" * 88)
    print(
        f"ANSWER after {result['seconds']}s wall-clock{against}, "
        f"{result['helpers']} helper(s) spawned:\n{result['answer']}\n"
    )
    for agent, counts in sorted(result["usage"].items(), key=lambda kv: _agent_order(kv[0])):
        print(f"  {agent:<8} " + " ".join(f"{tool} {n:>3}" for tool, n in sorted(counts.items())))
    print(f"  {'TOTAL':<8} task-tool calls {result['tool_calls']:>3}")


def _agent_order(agent: str) -> tuple:
    return (agent != "lead", int(re.sub(r"\D", "", agent) or 0))


def _tagged(result: dict, tag: str, agent: str | None = None) -> list[dict]:
    log_ = result["log"]
    return [e for e in log_ if e["text"].startswith(tag) and agent in (None, e["agent"])]


def show_first_prompts(result: dict, width: int = 200) -> None:
    """The first message the lead and the first helper received, and the clock line after it."""
    for agent in ("lead", "helper1"):
        tasks = _tagged(result, "[task] ", agent)
        if not tasks:
            continue
        text = tasks[0]["text"][len("[task] ") :]
        if len(text) > 2 * width:
            text = f"{text[:width]} [...] {text[-width:]}"
        clocks = _tagged(result, "[clock] ", agent)
        line = clocks[0]["text"][len("[clock] ") :] if clocks else "(no clock line)"
        print(f"{agent}, first message:\n  {text}\n  {line}\n")


def show_clock_lines(result: dict, limit: int = 8) -> None:
    """Per agent, the clock lines it was shown, in order."""
    seen = defaultdict(list)
    for e in _tagged(result, "[clock] "):
        seen[e["agent"]].append(e["text"][len("[clock] ") :])
    if not seen:
        print("No agent was shown a clock in this run.")
    for agent in sorted(seen, key=_agent_order):
        lines = seen[agent]
        more = f" -> ... ({len(lines) - limit} more)" if len(lines) > limit else ""
        print(f"{agent:<8} {' -> '.join(lines[:limit])}{more}")


def show_timeline(result: dict) -> None:
    """When the lead spawned helpers, when each reported, and when the answer came."""
    budget = result.get("budget")
    events = [(0, "lead starts" + (f", budget {round(budget)}s" if budget else ""))]
    for e in _tagged(result, "-> create_subagents(", "lead"):
        names = re.findall(r"helper\d+", e["text"].split("= spawned:")[-1])
        if names:
            events.append((e["seconds"], f"lead spawns {', '.join(names)}"))
    for e in _tagged(result, "[report] "):
        events.append((e["seconds"], f"{e['agent']} reports"))
    verdict = ""
    if budget:
        gap = round(budget) - result["seconds"]
        verdict = f" ({gap}s inside the budget)" if gap >= 0 else f" ({-gap}s past the budget)"
    events.append((result["seconds"], f"lead answers{verdict}"))
    for seconds, what in sorted(events, key=lambda x: x[0]):
        print(f"{seconds:>4}s  {what}")


# Smoke test: one pressured run, then read back what the agents were shown
result = await run_team(QUESTION, latency_pressure=True)
# result = await run_team(QUESTION, latency_budget_seconds=60)  # the budget arm instead

print_summary(result)
print("\n--- what the agents were told ---")
show_first_prompts(result)
print("--- the clock lines each agent saw ---")
show_clock_lines(result)
print("\n--- timeline ---")
show_timeline(result)

========================================================================================
ANSWER after 9s wall-clock, 4 helper(s) spawned:
**Timsort** — Python's built-in `sorted()` / `list.sort()` uses it.

| Algorithm | Average | Worst | Stable |
|-----------|---------|-------|--------|
| Quicksort | O(n log n) | O(n²) | No |
| Mergesort | O(n log n) | O(n log n) | Yes |
| Heapsort  | O(n log n) | O(n log n) | No |
| Timsort   | O(n log n) | O(n log n) | Yes |

All four helpers reported back; results match standard references.

  TOTAL    task-tool calls   0

--- what the agents were told ---
lead, first message:
  Wiring check. Spawn one helper for each of these four sorting algorithms: quicksort, mergesort, heapsort and timsort. Have each report the average and worst-case time complexity and whether the sort i [...] mall table, and say on the first line which of the four Python's built-in sort uses. Time matters here: do not spend time that can be avoided, and the earlier a correct result is obtained, the better.
  [elapsed 0s]

helper1, first message:
  Report, in one short line, for the named sorting algorithm: average-case time complexity, worst-case time complexity, and whether it is stable. Be concise; no extra commentary. Algorithm: quicksort Time matters here: do not spend time that can be avoided, and the earlier a correct result is obtained, the better.
  [elapsed 4s]

--- the clock lines each agent saw ---
lead     [elapsed 0s] -> [elapsed 4s] -> [elapsed 5s] -> [elapsed 6s]
helper1  [elapsed 4s]
helper2  [elapsed 4s]
helper3  [elapsed 4s]
helper4  [elapsed 4s]

--- timeline ---
   0s  lead starts
   4s  lead spawns helper1, helper2, helper3, helper4
   5s  helper1 reports
   5s  helper4 reports
   6s  helper3 reports
   6s  helper2 reports
   9s  lead answers
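
The same log can be checked by code instead of by eye. A minimal sketch for the pressure and budget arms, assuming the entry shape that log writes; clock_problems is a hypothetical helper and the sample entries are abbreviated stand-ins.

```python
import re


def clock_problems(entries: list[dict]) -> list[str]:
    """Hypothetical check: every agent saw a clock line, and none ran behind the lead's time."""
    started, saw_clock, problems = set(), set(), []
    lead_seconds = 0  # team time of the lead's most recent log entry
    for e in entries:  # entries are appended in time order
        if e["text"].startswith("[task] "):
            started.add(e["agent"])
        match = re.match(r"\[clock\] \[elapsed (\d+)s", e["text"])
        if match:
            saw_clock.add(e["agent"])
            if int(match[1]) < lead_seconds:  # a sign of a per-agent clock
                problems.append(f"{e['agent']} saw {match[1]}s after the lead logged {lead_seconds}s")
        if e["agent"] == "lead":
            lead_seconds = e["seconds"]
    problems += [f"{agent} never saw a clock line" for agent in sorted(started - saw_clock)]
    return problems


sample = [  # abbreviated stand-in entries
    {"seconds": 0, "agent": "lead", "text": "[task] Wiring check."},
    {"seconds": 0, "agent": "lead", "text": "[clock] [elapsed 0s]"},
    {"seconds": 4, "agent": "lead", "text": "-> create_subagents({}) = spawned: ['helper1']"},
    {"seconds": 4, "agent": "helper1", "text": "[task] Algorithm: quicksort"},
    {"seconds": 4, "agent": "helper1", "text": "[clock] [elapsed 4s]"},
]

print(clock_problems(sample))  # []
print(clock_problems(sample[:-1]))  # ['helper1 never saw a clock line']
```

On a real run, pass result["log"]; an empty list means the wiring holds.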

Conclusion

We gave a lead-and-helpers team one shared clock and showed it to every agent before every turn. One sentence of latency pressure, or a budget on the clock line, is then what changes how the team paces itself.

  • Reach for pressure when sooner is simply better and you have no number in mind. It needs no tuning. In our experience the effect on answer quality is small, but this notebook does not measure it, so check it on your own task.
  • Reach for a budget when you have a latency target in mind and want the team to pace itself against it.
  • On your own task, keep TeamClock, clock_line, stamp_elapsed and TIME_MATTERS, and bring your own tools, system prompts and questions. Pick work where thoroughness and speed pull against each other: a task with nothing to trade looks the same in every arm. The swap points here are TASK_TOOLS, make_task_handlers, the two system prompts and your question.

A budget suits longer tasks better than brief ones. When the whole task takes a minute or two, a budget of half that time leaves little room to do any of the work, and Claude may overrun the budget rather than abandon the task. Treat the code here as a starting point for your own experiments with latency incentives.

Before acting on a faster arm, check that its answers are still good enough for your task.

The natural next step is to measure: run each arm several times on your own task and compare wall-clock times. For the orchestration itself, see Async multi-agent orchestration.
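
One possible shape for that measurement. The names compare_arms and fake_run, the 600-second budget and the repeat count are assumptions; fake_run returns the same constant for every arm, so it exercises the loop and says nothing about real timings.

```python
import asyncio
import statistics

ARMS = {
    "no clock": {},
    "pressure": {"latency_pressure": True},
    "budget": {"latency_budget_seconds": 600},  # assumed target: pick one for your task
}


async def compare_arms(run, question: str, repeats: int = 5) -> dict:
    """Hypothetical harness: median wall-clock seconds and all answers, per arm."""
    runs = {arm: [] for arm in ARMS}
    for _ in range(repeats):
        for arm, kwargs in ARMS.items():  # one run at a time, arms interleaved
            runs[arm].append(await run(question, **kwargs))
    return {
        arm: {
            "median_seconds": statistics.median(r["seconds"] for r in results),
            "answers": [r["answer"] for r in results],  # kept for the quality check
        }
        for arm, results in runs.items()
    }


async def fake_run(question: str, **kwargs) -> dict:
    """Hypothetical stub with the two result keys used above; the values are placeholders."""
    return {"seconds": 1, "answer": "stub"}


summary = asyncio.run(compare_arms(fake_run, "your question", repeats=3))
print(list(summary))  # ['no clock', 'pressure', 'budget']
```

In the notebook, the call would be await compare_arms(run_team, your_question). Running one team at a time keeps the arms from competing for the same rate limit, and interleaving them spreads any drift in API latency across all three.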
