Claude Cookbook

Orchestrator workers

A central LLM dynamically delegates tasks to worker LLMs and synthesizes their combined results.

Anthropic
@Anthropic
Published on December 19, 2024

Orchestrator-Workers Workflow

Introduction

Have you ever needed multiple perspectives on the same task, but couldn't predict in advance which perspectives would be most valuable? The orchestrator-workers pattern solves this by having a central LLM analyze each unique task and dynamically determine the best subtasks to delegate to specialized worker LLMs.

Traditional approaches either require you to prompt the model manually several times or rely on hardcoded parallelization that generates the same variations regardless of context.

In this pattern, an orchestrator LLM analyzes the task, determines which variations would be most valuable for this specific case, and then delegates each variation to a worker LLM.

What You'll Build

A system that takes a product description request and:

  1. Analyzes what types of marketing copy would be valuable
  2. Dynamically generates specialized task descriptions for workers
  3. Produces multiple content variations optimized for different audiences
  4. Returns coordinated results from all workers

Prerequisites

  • Python 3.9 or higher
  • Anthropic API key set as environment variable: export ANTHROPIC_API_KEY='your-key'
  • Basic understanding of prompt engineering
  • Familiarity with Python classes and type hints

When to use this workflow

This workflow suits complex tasks where you can't predict the required subtasks in advance. The key difference from simple parallelization is flexibility: subtasks aren't pre-defined, but are chosen by the orchestrator based on the specific input.
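
A toy sketch of that difference, with no API calls. Both function names and all subtask labels are hypothetical, and a keyword check stands in for the orchestrator LLM's judgment.

```python
def fixed_plan(task: str) -> list[str]:
    """Simple parallelization: the same subtasks for every input."""
    return ["formal", "conversational"]


def dynamic_plan(task: str) -> list[str]:
    """Orchestrator-style planning: the subtasks depend on the input."""
    # Assumption: this keyword check is a stand-in for an LLM call.
    if "bug" in task.lower():
        return ["reproduce", "root-cause", "fix"]
    return ["technical", "lifestyle", "practical"]


for example in ("Triage a login bug", "Describe a water bottle"):
    print(example, fixed_plan(example), dynamic_plan(example))
```

Only the dynamic planner changes which subtasks it returns between the two inputs.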

Use this pattern when:

  • Tasks require multiple distinct approaches or perspectives
  • The optimal subtasks depend on the specific input
  • You need to compare different strategies or styles

Don't use this pattern when:

  • You have simple, single-output tasks (unnecessary complexity)
  • Latency is critical (multiple LLM calls add overhead)
  • Subtasks are predictable and can be pre-defined (use simpler parallelization)

How It Works

The orchestrator-workers pattern operates in two phases:

  1. Analysis & Planning Phase: The orchestrator LLM receives the task and context, analyzes what approaches would be valuable, and generates structured subtask descriptions in XML format.

  2. Execution Phase: Each worker LLM receives:

    • The original task for context
    • Its specific subtask type and description
    • Any additional context provided

The orchestrator decides at runtime what subtasks to create, making this more adaptive than pre-defined parallel workflows.
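
The two phases can be sketched as a single planning call followed by one call per subtask. This is a minimal outline with the LLM calls injected as plain functions; Subtask, worker_input, and orchestrate are hypothetical names, and XML parsing is left out.

```python
from collections.abc import Callable
from dataclasses import dataclass


@dataclass(frozen=True)
class Subtask:  # Hypothetical container for one parsed <task> element
    type: str
    description: str


def worker_input(task: str, subtask: Subtask, context: dict) -> str:
    """Combine the three things a worker receives into one prompt."""
    lines = [
        f"Task: {task}",
        f"Style: {subtask.type}",
        f"Guidelines: {subtask.description}",
    ]
    lines += [f"{key}: {value}" for key, value in context.items()]
    return "\n".join(lines)


def orchestrate(
    task: str,
    context: dict,
    plan: Callable[[str, dict], list[Subtask]],
    work: Callable[[str], str],
) -> list[str]:
    # Phase 1: one planning call decides the subtasks at runtime.
    subtasks = plan(task, context)
    # Phase 2: one worker call per planned subtask.
    return [work(worker_input(task, subtask, context)) for subtask in subtasks]
```

The number of worker calls is not fixed in code; it follows from whatever the planner returns.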

Setup

Installation

pip install anthropic

Helper Functions

This example uses helper functions from util.py for making LLM calls and parsing XML responses:

  • llm_call(prompt, system_prompt="", model="claude-sonnet-5-5"): Sends a prompt to Claude and returns the text response
  • extract_xml(text, tag): Extracts content from XML tags using regex

These utilities handle API authentication (reading ANTHROPIC_API_KEY from environment) and provide a simple interface for the orchestrator-workers pattern. You can view the complete implementation in util.py.
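
If you don't have util.py at hand, the two helpers might look roughly like this. It is a sketch matching the descriptions above, not the file's actual contents; the max_tokens value and the empty-string fallback for a missing tag are assumptions.

```python
import re


def extract_xml(text: str, tag: str) -> str:
    """Return the content of the first <tag>...</tag> pair, or "" if absent."""
    name = re.escape(tag)
    # DOTALL lets the match span newlines; .*? stops at the first closing tag.
    match = re.search(rf"<{name}>(.*?)</{name}>", text, re.DOTALL)
    return match.group(1) if match else ""  # Assumption: "" when the tag is missing


def llm_call(prompt: str, system_prompt: str = "", model: str = "claude-sonnet-5-5") -> str:
    """Send one user message and return the concatenated text blocks."""
    import anthropic  # Imported here so extract_xml works without the SDK installed

    client = anthropic.Anthropic()  # Reads ANTHROPIC_API_KEY from the environment
    extra = {"system": system_prompt} if system_prompt else {}
    message = client.messages.create(
        model=model,
        max_tokens=4096,  # Assumption: adjust to the output length you expect
        messages=[{"role": "user", "content": prompt}],
        **extra,
    )
    return "".join(block.text for block in message.content if block.type == "text")
```

Returning an empty string for a missing tag lets a single emptiness check cover both a blank response and a response that ignored the format.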

Implementation

The FlexibleOrchestrator class coordinates the two-phase workflow.

Key design decisions:

  • Prompts are str.format templates filled at runtime from the task and the context keys
  • XML tags structure the model output (easy for the model to produce and simple to extract)
  • Workers receive both the original task AND their specific instructions for better context
  • Error handling validates that workers return non-empty responses
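
One subtlety of templated prompts: Python's str.format raises KeyError for a missing variable but silently ignores extra ones. A small check like the following can surface both cases before any API call. The helper names are hypothetical, and plain placeholders such as {task} (no attribute or index access) are assumed.

```python
from string import Formatter


def template_fields(template: str) -> set[str]:
    """Collect placeholder names; assumes plain names like {task}."""
    return {name for _, name, _, _ in Formatter().parse(template) if name}


def check_template(template: str, values: dict) -> tuple[set[str], set[str]]:
    """Return (missing, unused) variable names for this template."""
    fields = template_fields(template)
    missing = fields - set(values)  # These would make str.format raise KeyError
    unused = set(values) - fields  # These would be dropped without any error
    return missing, unused


missing, unused = check_template(
    "Task: {task}", {"task": "Write copy", "target_audience": "hikers"}
)
print(missing, unused)
```

Here target_audience is reported as unused, meaning the model would never see it.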

The implementation includes:

  • parse_tasks(): Parses the orchestrator's XML output into structured task dictionaries
  • FlexibleOrchestrator.process(): Main coordination logic that calls orchestrator, then workers
  • Response validation to catch and handle empty worker outputs
from util import extract_xml, llm_call
# Model configuration
MODEL = "claude-sonnet-5-5" # Fast, capable model for both orchestrator and workers
def parse_tasks(tasks_xml: str) -> list[dict]:
"""Parse XML tasks into a list of task dictionaries."""
tasks = []
current_task = {}
for line in tasks_xml.split("\n"):
line = line.strip()
if not line:
continue
if line.startswith("<task>"):
current_task = {}
elif line.startswith("<type>"):
current_task["type"] = line[6:-7].strip()
elif line.startswith("<description>"):
current_task["description"] = line[12:-13].strip()
elif line.startswith("</task>"):
if "description" in current_task:
if "type" not in current_task:
current_task["type"] = "default"
tasks.append(current_task)
return tasks
class FlexibleOrchestrator:
"""Break down tasks and run them in parallel using worker LLMs."""
def __init__(
self,
orchestrator_prompt: str,
worker_prompt: str,
model: str = MODEL,
):
"""Initialize with prompt templates and model selection."""
self.orchestrator_prompt = orchestrator_prompt
self.worker_prompt = worker_prompt
self.model = model
def _format_prompt(self, template: str, **kwargs) -> str:
"""Format a prompt template with variables."""
try:
return template.format(**kwargs)
except KeyError as e:
raise ValueError(f"Missing required prompt variable: {e}") from e
def process(self, task: str, context: dict | None = None) -> dict:
"""Process task by breaking it down and running subtasks in parallel."""
context = context or {}
# Step 1: Get orchestrator response
orchestrator_input = self._format_prompt(self.orchestrator_prompt, task=task, **context)
orchestrator_response = llm_call(orchestrator_input, model=self.model)
# Parse orchestrator response
analysis = extract_xml(orchestrator_response, "analysis")
tasks_xml = extract_xml(orchestrator_response, "tasks")
tasks = parse_tasks(tasks_xml)
print("\n" + "=" * 80)
print("ORCHESTRATOR ANALYSIS")
print("=" * 80)
print(f"\n{analysis}\n")
print("\n" + "=" * 80)
print(f"IDENTIFIED {len(tasks)} APPROACHES")
print("=" * 80)
for i, task_info in enumerate(tasks, 1):
print(f"\n{i}. {task_info['type'].upper()}")
print(f" {task_info['description']}")
print("\n" + "=" * 80)
print("GENERATING CONTENT")
print("=" * 80 + "\n")
# Step 2: Process each task
worker_results = []
for i, task_info in enumerate(tasks, 1):
print(f"[{i}/{len(tasks)}] Processing: {task_info['type']}...")
worker_input = self._format_prompt(
self.worker_prompt,
original_task=task,
task_type=task_info["type"],
task_description=task_info["description"],
**context,
)
worker_response = llm_call(worker_input, model=self.model)
worker_content = extract_xml(worker_response, "response")
# Validate worker response - handle empty outputs
if not worker_content or not worker_content.strip():
print(f"⚠️ Warning: Worker '{task_info['type']}' returned no content")
worker_content = f"[Error: Worker '{task_info['type']}' failed to generate content]"
worker_results.append(
{
"type": task_info["type"],
"description": task_info["description"],
"result": worker_content,
}
)
# Display results
print("\n" + "=" * 80)
print("RESULTS")
print("=" * 80)
for i, result in enumerate(worker_results, 1):
print(f"\n{'-' * 80}")
print(f"Approach {i}: {result['type'].upper()}")
print(f"{'-' * 80}")
print(f"\n{result['result']}\n")
return {
"analysis": analysis,
"worker_results": worker_results,
}
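
Because parse_tasks() reads line by line, it truncates a description that wraps across lines and skips a task written entirely on one line. One possible layout-tolerant alternative uses regular expressions instead; parse_tasks_tolerant and _tag are hypothetical names, and tags without attributes are assumed.

```python
import re

TASK_RE = re.compile(r"<task>(.*?)</task>", re.DOTALL)


def _tag(block: str, name: str) -> str:
    """Return a tag's text with whitespace collapsed, or "" if it is absent."""
    # Assumption: tags carry no attributes and are not nested within themselves.
    match = re.search(rf"<{name}>(.*?)</{name}>", block, re.DOTALL)
    return " ".join(match.group(1).split()) if match else ""


def parse_tasks_tolerant(tasks_xml: str) -> list[dict]:
    """Produce the same dictionaries as parse_tasks, regardless of line breaks."""
    tasks = []
    for block in TASK_RE.findall(tasks_xml):
        description = _tag(block, "description")
        if description:  # Skip tasks that give the worker nothing to do
            tasks.append({"type": _tag(block, "type") or "default", "description": description})
    return tasks
```

Regex matching is used here rather than a strict XML parser because model output may contain unescaped characters such as &, which a strict parser would reject.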

Example Use Case: Marketing Variation Generation

Now let's see the orchestrator-workers pattern in action with a practical example: generating multiple styles of marketing copy for a product.

Why this example demonstrates the pattern well:

  • Different products benefit from different marketing angles
  • The "best" variations depend on the specific product features and target audience
  • The orchestrator can adapt its strategy based on the input rather than using a fixed template

Prompt design notes:

  • The orchestrator prompt asks for 2-3 approaches and provides XML structure guidance
  • The worker prompt gives each worker the original task, its style, and its guidelines
  • Both prompts specify an explicit XML response format so the output can be parsed

ORCHESTRATOR_PROMPT = """
Analyze this task and break it down into 2-3 distinct approaches:

Task: {task}

Return your response in this format:

<analysis>
Explain your understanding of the task and which variations would be valuable.
Focus on how each approach serves different aspects of the task.
</analysis>

<tasks>
    <task>
    <type>formal</type>
    <description>Write a precise, technical version that emphasizes specifications</description>
    </task>
    <task>
    <type>conversational</type>
    <description>Write an engaging, friendly version that connects with readers</description>
    </task>
</tasks>
"""

WORKER_PROMPT = """
Generate content based on:
Task: {original_task}
Style: {task_type}
Guidelines: {task_description}

Return your response in this format:

<response>
Your content here, maintaining the specified style and fully addressing requirements.
</response>
"""

orchestrator = FlexibleOrchestrator(
    orchestrator_prompt=ORCHESTRATOR_PROMPT,
    worker_prompt=WORKER_PROMPT,
)

# Context values reach the model only through matching placeholders.
# Neither template has {target_audience} or {key_features}, so these are not sent.
results = orchestrator.process(
    task="Write a product description for a new eco-friendly water bottle",
    context={
        "target_audience": "environmentally conscious millennials",
        "key_features": ["plastic-free", "insulated", "lifetime warranty"],
    },
)

================================================================================
ORCHESTRATOR ANALYSIS
================================================================================


This task requires creating marketing copy for an eco-friendly water bottle. The core challenge is balancing product information with persuasive messaging while highlighting the environmental benefits. Different approaches would serve distinct marketing channels and audience segments:

1. A **feature-focused technical approach** would appeal to detail-oriented consumers who make purchasing decisions based on specifications, materials, and measurable environmental impact. This serves e-commerce listings and comparison shopping.

2. A **lifestyle-oriented emotional approach** would connect with values-driven consumers through storytelling and aspirational messaging, emphasizing how the product fits into an eco-conscious lifestyle. This serves social media and brand-building content.

3. A **benefit-driven practical approach** would focus on solving everyday problems while weaving in sustainability advantages, appealing to mainstream consumers who want both functionality and environmental responsibility. This serves broad retail contexts.

Each approach addresses the "eco-friendly" aspect differently—through data, values, or practical advantages—making them valuable for different marketing contexts.



================================================================================
IDENTIFIED 3 APPROACHES
================================================================================

1. TECHNICAL-SPECIFICATIONS
   >Write a detailed, feature-focused description emphasizing materials, construction, environmental certifications, and measurable sustainability metrics (recyclability percentages, carbon footprint reduction, etc.)<

2. LIFESTYLE-EMOTIONAL
   >Write an inspirational, story-driven description that connects the product to environmental values, personal identity, and the broader movement toward sustainable living<

3. BENEFIT-PRACTICAL
   >Write a problem-solution focused description highlighting everyday usability benefits (temperature retention, durability, convenience) while naturally integrating eco-friendly advantages<

================================================================================
GENERATING CONTENT
================================================================================

[1/3] Processing: technical-specifications...
[2/3] Processing: lifestyle-emotional...
[3/3] Processing: benefit-practical...

================================================================================
RESULTS
================================================================================

--------------------------------------------------------------------------------
Approach 1: TECHNICAL-SPECIFICATIONS
--------------------------------------------------------------------------------


# EcoFlow Pro™ Insulated Water Bottle - Technical Specifications

## Product Overview
Model: EF-750-INS | Capacity: 750ml (25.4 fl oz) | Weight: 285g ±5g

## Material Composition & Construction

### Primary Body
- **Material**: 18/8 (304) food-grade stainless steel
- **Wall Thickness**: 0.6mm inner wall, 0.5mm outer wall
- **Surface Treatment**: Powder-coated finish using water-based, VOC-free coating
- **BPA/BPS/Phthalate Status**: Certified free of all endocrine-disrupting compounds

### Insulation System
- **Technology**: Double-wall vacuum insulation with copper lining
- **Vacuum Pressure**: <0.001 Pa
- **Thermal Performance**: 
  - Cold retention: 24 hours (maintains <10°C)
  - Hot retention: 12 hours (maintains >65°C)
- **Condensation**: Zero external condensation at all temperatures

### Cap & Seal Assembly
- **Cap Material**: 100% post-consumer recycled polypropylene (rPP)
- **Seal Gasket**: Medical-grade silicone (FDA 21 CFR 177.2600 compliant)
- **Thread Design**: 3.5-turn precision threading for leak-proof seal (tested to 50 PSI)

## Environmental Certifications & Standards

- **ISO 14001**: Environmental Management System certified manufacturing facility
- **Cradle to Cradle Certified®**: Silver level
- **Carbon Neutral Certified**: Through verified offset programs (Climate Neutral Certified)
- **NSF/ANSI 61**: Drinking water system components certification
- **REACH Compliant**: European chemical safety regulation adherent

## Sustainability Metrics

### Carbon Footprint
- **Manufacturing Emissions**: 2.8 kg CO₂e per unit (68% reduction vs. industry average of 8.7 kg CO₂e)
- **Transportation Impact**: Optimized packaging reduces shipping emissions by 42%
- **Lifecycle Offset**: Replaces approximately 217 single-use plastic bottles annually (based on average daily consumption)
- **Net Carbon Savings**: 156 kg CO₂e per year of use vs. disposable bottle equivalent

### Recyclability & Circularity
- **End-of-Life Recyclability**: 95% by weight
- **Stainless Steel**: 100% infinitely recyclable without quality degradation
- **Plastic Components**: 89% recyclable (rPP cap and silicone gasket)
- **Disassembly Time**: <45 seconds for complete material separation
- **Take-Back Program**: Available for responsible recycling through manufacturer

### Resource Efficiency
- **Recycled Content**: 73% post-consumer recycled materials by weight
- **Water Usage in Production**: 4.2L per unit (industry average: 12.8L)
- **Energy Consumption**: 18.5 MJ per unit manufactured using 100% renewable energy
- **Packaging**: 100% recycled cardboard, soy-based inks, zero plastic components

## Durability & Longevity Specifications

- **Impact Resistance**: Survives 2-meter drop test onto concrete (maintains vacuum seal)
- **Corrosion Resistance**: 1,000+ hour salt spray test (ASTM B117)
- **Cycle Testing**: 10,000+ open/close cycles without seal degradation
- **Warranty Period**: Lifetime warranty against manufacturing defects
- **Expected Lifespan**: 15+ years under normal use conditions

## Physical Specifications

- **Dimensions**: Height: 265mm | Diameter: 73mm (body), 48mm (cap)
- **Mouth Opening**: 42mm wide-mouth design (ice cube compatible)
- **Base Diameter**: 68mm (fits standard cup holders)
- **Volume Markings**: Laser-etched ml/oz graduations (50ml increments)
- **Color Options**: 8 powder-coated finishes (all VOC-free)

## Compliance & Safety Testing

- **FDA Approved**: All food-contact materials
- **LFGB Certified**: German food safety standards
- **Proposition 65**: Compliant (no listed chemicals)
- **Lead Content**: <0.01 ppm (non-detectable)
- **Microplastic Shedding**: Zero detected in 90-day leaching study

## Performance Advantages

- **Single-Use Bottle Replacement Rate**: 1:217 annually
- **Cost Recovery Period**: 2.3 months (vs. purchasing disposable bottles)
- **Plastic Waste Prevention**: 1.89 kg per year per user
- **Water Quality Preservation**: No taste transfer, maintains pH neutrality (±0.1)

## Manufacturing & Supply Chain

- **Production Facility**: Solar-powered, zero-waste-to-landfill certified plant
- **Supply Chain Transparency**: Full material traceability via blockchain verification
- **Fair Trade Certified**: Ethical labor practices throughout supply chain
- **Local Sourcing**: 67% of materials sourced within 500km of manufacturing facility




--------------------------------------------------------------------------------
Approach 2: LIFESTYLE-EMOTIONAL
--------------------------------------------------------------------------------



**More Than Hydration. A Daily Ritual of Change.**

Every morning, you make a choice. Not just about what you drink, but about who you are and the world you're creating.

This isn't just a water bottle—it's your companion in a quiet revolution. Crafted from 100% recycled ocean-bound plastic, each bottle tells a story of transformation: waste that once threatened our seas, now reimagined as something beautiful, functional, and enduring in your hands.

Feel the smooth, cool surface against your palm. Notice its weight—substantial enough to remind you it's built to last decades, not days. This is the bottle that replaces hundreds of single-use plastics, the one that travels with you through morning commutes, mountain trails, and late-night creative sessions. It becomes part of your story, collecting scratches and memories like badges of honor.

But here's what really matters: You're not alone in this. You're joining millions who understand that sustainability isn't about perfection—it's about progress. Every refill is a small act of defiance against throwaway culture. Every sip connects you to a global community choosing differently, living intentionally, proving that our daily choices ripple outward in ways we can't always see but can always feel.

Your hydration. Your values. Your legacy.

Because the future isn't something that happens to us—it's something we carry with us, one conscious choice at a time.

**Welcome to the movement. Welcome home.**




--------------------------------------------------------------------------------
Approach 3: BENEFIT-PRACTICAL
--------------------------------------------------------------------------------


**Stay Hydrated All Day with the EcoFlow Bottle – Built for Your Active Life**

Tired of lukewarm coffee by mid-morning or water that tastes like plastic after a few months? The EcoFlow Bottle solves the everyday frustrations that come with typical water bottles while helping you make a positive environmental impact.

**Keeps Drinks at the Perfect Temperature**
Double-wall vacuum insulation maintains cold drinks icy for 24 hours and hot beverages steaming for 12 hours. Your morning coffee stays hot through your commute, and your water remains refreshingly cold during afternoon meetings or workouts.

**Built to Last Through Daily Wear and Tear**
Constructed from premium 18/8 stainless steel with a powder-coated finish, this bottle withstands drops, bumps, and the chaos of daily life. The leak-proof lid means you can toss it in your bag without worry—no more soggy papers or ruined electronics.

**Designed for Real Convenience**
The wide mouth opening fits ice cubes easily and makes cleaning simple (no hard-to-reach corners). It fits standard cup holders in your car, and the ergonomic design is comfortable to carry whether you're commuting, hiking, or running errands.

**Better for Your Wallet and the Planet**
By switching to a reusable bottle, you'll save hundreds of dollars annually on disposable bottles while eliminating plastic waste. The durable construction means you're buying one bottle that lasts for years, not replacing cheap alternatives every few months. Plus, you'll avoid the chemicals found in many plastic bottles, ensuring cleaner-tasting water every time.

**Your Reliable Hydration Companion**
The EcoFlow Bottle adapts to your lifestyle—whether you need hot tea for early mornings, cold water for the gym, or room-temperature drinks throughout the workday. It's the practical solution that makes staying hydrated effortless while naturally reducing your environmental footprint.
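
The lifestyle copy describes a bottle made of recycled plastic even though key_features lists "plastic-free". The example templates have no placeholders for the context keys, so those values never reach the workers. One way to pass them through is sketched here; WORKER_PROMPT_WITH_CONTEXT, flatten_context, and the wording of the two added prompt lines are assumptions.

```python
# Hypothetical variant of WORKER_PROMPT with placeholders for the context keys
WORKER_PROMPT_WITH_CONTEXT = """
Generate content based on:
Task: {original_task}
Style: {task_type}
Guidelines: {task_description}
Target audience: {target_audience}
Key features (do not contradict these): {key_features}

Return your response in this format:

<response>
Your content here, maintaining the specified style and fully addressing requirements.
</response>
"""


def flatten_context(context: dict) -> dict[str, str]:
    """Join lists so prompts read as prose rather than as a Python repr."""
    return {
        key: ", ".join(map(str, value)) if isinstance(value, list) else str(value)
        for key, value in context.items()
    }


context = flatten_context(
    {
        "target_audience": "environmentally conscious millennials",
        "key_features": ["plastic-free", "insulated", "lifetime warranty"],
    }
)
prompt = WORKER_PROMPT_WITH_CONTEXT.format(
    original_task="Write a product description for a new eco-friendly water bottle",
    task_type="lifestyle-emotional",
    task_description="Write an inspirational, story-driven description",
    **context,
)
print(prompt)
```

The same two placeholders could go into the orchestrator prompt so that planning also accounts for the audience. Once they are present, omitting either key causes _format_prompt() to raise a ValueError.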

Summary

You've now implemented an orchestrator-workers pattern that adapts its task breakdown to the specific input. It generated several marketing copy variations, each tailored to a different audience and channel, without requiring you to pre-define what those variations should be.

Key Takeaways

Pattern benefits:

  • Adaptability: The orchestrator chooses the subtasks for each input
  • Flexibility: Changing the prompts adapts the pattern to a different domain
  • Structured coordination: XML tags make responses straightforward to parse
  • Error resilience: Validation catches empty worker responses and substitutes an error message

When this pattern excels:

  • Content generation requiring multiple perspectives (marketing, documentation, creative writing)
  • Analysis tasks benefiting from different analytical lenses
  • Problem-solving where the decomposition strategy depends on the problem

Limitations & Considerations

Cost & Latency:

  • Requires N+1 LLM calls (1 orchestrator + N workers)
  • Sequential processing in this implementation (workers run one at a time)
  • For better performance, consider parallelizing worker calls with asyncio or thread pools
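
Since workers don't depend on each other, running them concurrently can cut the worker phase from the sum of all call times to roughly the slowest call, provided the pool is large enough and rate limits allow it. A minimal thread-pool sketch follows; run_workers, fake_call, and the max_workers default are assumptions.

```python
import time
from collections.abc import Callable
from concurrent.futures import ThreadPoolExecutor


def run_workers(prompts: list[str], call: Callable[[str], str], max_workers: int = 4) -> list[str]:
    """Run one call per prompt concurrently and return results in input order."""
    # Threads suit this job because each call mostly waits on network I/O.
    with ThreadPoolExecutor(max_workers=max_workers) as pool:
        return list(pool.map(call, prompts))


def fake_call(prompt: str) -> str:
    """Hypothetical stand-in for llm_call that simulates latency."""
    time.sleep(0.05)
    return f"<response>{prompt}</response>"


responses = run_workers(["technical", "lifestyle", "practical"], fake_call)
print(responses)
```

Because map() preserves input order, the responses can be zipped back onto the task list. The total call count stays at N+1, so this lowers latency but not cost.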

When NOT to use this pattern:

  • Simple tasks with single, clear outputs (the added complexity isn't justified)
  • Latency-critical applications (multiple API calls add overhead)
  • Tasks where subtasks are always the same (use pre-defined parallelization instead)

Failure modes to consider:

  • The orchestrator might not break down tasks optimally (prompt engineering is critical)
  • Workers may return empty or malformed responses (our validation catches missing or empty content, but not inaccurate content)
  • XML parsing can fail if the model doesn't follow the format exactly (consider JSON as an alternative)
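
As a rough illustration of the JSON alternative, assume the orchestrator prompt asks for a JSON array of objects with type and description keys. The parser below (parse_tasks_json is a hypothetical name) fails loudly on a malformed plan rather than returning an empty task list.

```python
import json


def parse_tasks_json(text: str) -> list[dict]:
    """Extract a JSON array of tasks, raising ValueError on malformed input."""
    # Assumption: any prose around the array contains no square brackets.
    start, end = text.find("["), text.rfind("]")
    if start == -1 or end < start:
        raise ValueError("No JSON array found in orchestrator response")

    # json.JSONDecodeError is a subclass of ValueError, so callers catch one type.
    items = json.loads(text[start : end + 1])

    tasks = []
    for item in items:
        if not isinstance(item, dict) or not item.get("description"):
            raise ValueError(f"Invalid task entry: {item!r}")
        tasks.append({"type": item.get("type") or "default", "description": item["description"]})
    return tasks
```

If you put a JSON example inside a str.format template, double its braces ({{ and }}) so they aren't read as placeholders.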

Next Steps

Enhance this implementation:

  1. Add parallel worker execution using asyncio for better performance
  2. Implement retry logic for failed workers
  3. Add a synthesis phase where an LLM combines worker outputs
  4. Experiment with different orchestrator strategies (e.g., asking for more/fewer subtasks)
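
The first three steps could be combined roughly as follows, assuming call is a blocking function that takes a prompt and returns text. The function names, retry count, exponential backoff, retried exception types, and synthesis prompt wording are all assumptions.

```python
import asyncio
from collections.abc import Callable


async def call_with_retry(
    call: Callable[[str], str],
    prompt: str,
    attempts: int = 3,  # Assumption: tune for your error rate
    base_delay: float = 1.0,
    retry_on: tuple[type[Exception], ...] = (ConnectionError, TimeoutError),
) -> str:
    """Retry on listed errors or blank output, doubling the delay each time."""
    last_error = None
    for attempt in range(attempts):
        if attempt:
            await asyncio.sleep(base_delay * 2 ** (attempt - 1))
        try:
            # Run the blocking call in a thread so other workers keep going.
            result = await asyncio.to_thread(call, prompt)
        except retry_on as exc:
            last_error = exc
            continue
        if result.strip():
            return result
    raise RuntimeError(f"No usable response after {attempts} attempts") from last_error


async def run_and_synthesize(
    call: Callable[[str], str], task: str, worker_prompts: list[str]
) -> str:
    """Run workers concurrently, then merge their drafts with one more call."""
    drafts = await asyncio.gather(*(call_with_retry(call, p) for p in worker_prompts))
    joined = "\n".join(f"<draft>{draft}</draft>" for draft in drafts)
    # Hypothetical synthesis prompt
    synthesis_prompt = f"Task: {task}\nCombine the strongest parts of these drafts:\n{joined}"
    return await call_with_retry(call, synthesis_prompt)
```

Use asyncio.run(run_and_synthesize(...)) in a script, or await it directly in a notebook. With a real client, set retry_on to that client's transient error types. Synthesis raises the minimum call count from N+1 to N+2.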

Adapt to your use case:

  • Modify the orchestrator prompt to guide task decomposition for your domain
  • Adjust worker prompts to provide domain-specific instructions
  • Add context parameters relevant to your application
  • Consider using Claude Opus for the orchestrator and Claude Haiku for workers to optimize cost vs. quality
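
FlexibleOrchestrator uses one model for both roles, so splitting them means tracking two model names. A simplified sketch of that routing is below; RoleModels and process_with_roles are hypothetical, the model strings are placeholders to replace with current model IDs, and a one-approach-per-line plan stands in for the XML format.

```python
from collections.abc import Callable
from dataclasses import dataclass


@dataclass(frozen=True)
class RoleModels:  # Hypothetical: one model name per role
    orchestrator: str
    worker: str


def process_with_roles(
    task: str, call: Callable[[str, str], str], models: RoleModels
) -> list[str]:
    """Plan with the orchestrator model, then generate with the worker model."""
    # One call to the stronger model, where planning quality matters most.
    plan = call(f"List 2-3 approaches, one per line, for: {task}", models.orchestrator)
    approaches = [line.strip() for line in plan.splitlines() if line.strip()]
    # N calls to the cheaper model, where most of the volume is.
    return [call(f"Task: {task}\nStyle: {name}", models.worker) for name in approaches]


# Placeholders, not real model IDs
models = RoleModels(orchestrator="YOUR_OPUS_MODEL_ID", worker="YOUR_HAIKU_MODEL_ID")
```

To connect it to the cookbook helper, pass call=lambda prompt, model: llm_call(prompt, model=model).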