Claude Cookbook

Introduction to Claude Skills

Create documents, analyze data, and automate workflows with Claude's Excel, PowerPoint, and PDF skills.

Alex Notov
@zealoushacker
Published on October 14, 2025

Learn how to use Claude's Skills feature to create professional documents, analyze data, and automate business workflows with Excel, PowerPoint, and PDF generation.

See it in action: The Skills you'll learn about power Claude's file creation capabilities! Check out Claude Creates Files to see how these Skills enable Claude to create and edit documents directly in Claude.ai.

Table of Contents

  1. Setup & Installation
  2. Understanding Skills
  3. Discovering Available Skills
  4. Quick Start: Excel
  5. Quick Start: PowerPoint
  6. Quick Start: PDF
  7. Troubleshooting

1. Setup & Installation

Prerequisites

Before starting, make sure you have Python, an Anthropic API key, and VSCode or Jupyter to run this notebook.

Environment Setup (First Time Only)

If you haven't set up your environment yet, follow these steps:

Step 1: Create Virtual Environment

# Navigate to the skills directory
cd /path/to/claude-cookbooks/skills
# Create virtual environment
python -m venv venv
# Activate it
source venv/bin/activate # On macOS/Linux
# OR
venv\Scripts\activate # On Windows

Step 2: Install Dependencies

# With venv activated, install requirements
pip install -r requirements.txt

Step 3: Select Kernel in VSCode/Jupyter

In VSCode:

  1. Open this notebook
  2. Click the kernel picker in the top-right (e.g., "Python 3.11.x")
  3. Select "Python Environments..."
  4. Choose the ./venv/bin/python interpreter (venv\Scripts\python.exe on Windows)

In Jupyter:

  1. Open the Kernel menu → Change Kernel
  2. Select the kernel matching your venv

Step 4: Configure API Key

# Copy the example file
cp .env.example .env
# Edit .env and add your API key:
# ANTHROPIC_API_KEY=sk-ant-api03-...

Quick Installation Check

Run the cell below to verify your environment is set up correctly:
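This is a minimal sketch of such a check. It assumes the two packages that matter are anthropic and python-dotenv (the distribution that provides the dotenv module); your requirements.txt may list more. The helper names are hypothetical.

```python
import importlib.metadata
import re
import sys

MIN_ANTHROPIC = (0, 71, 0)  # Minimum SDK version required by this notebook
PACKAGES = ("anthropic", "python-dotenv")  # Assumption: the packages worth checking


def parse_version(text):
    """Hypothetical helper: return the leading (major, minor, patch) numbers."""
    match = re.match(r"(\d+)\.(\d+)(?:\.(\d+))?", text)
    if not match:
        raise ValueError(f"Unrecognized version: {text}")
    return tuple(int(part or 0) for part in match.groups())


def check_environment():
    """Hypothetical helper: return one status line per check."""
    # Inside a venv, sys.prefix differs from the base interpreter's prefix
    in_venv = sys.prefix != sys.base_prefix
    lines = ["✓ Virtual environment active" if in_venv else "⚠️ No virtual environment detected"]
    for package in PACKAGES:
        try:
            version = importlib.metadata.version(package)
        except importlib.metadata.PackageNotFoundError:
            lines.append(f"❌ {package} is not installed")
            continue
        if package == "anthropic" and parse_version(version) < MIN_ANTHROPIC:
            lines.append(f"⚠️ anthropic {version} is too old")
        else:
            lines.append(f"✓ {package} {version}")
    return lines


for line in check_environment():
    print(line)
```

Versions are compared as integer tuples because a string comparison would rank "0.9.1" above "0.71.0".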

If you see any ❌ or ⚠️ warnings above, please complete the setup steps before continuing.

If your anthropic SDK is too old (0.71.0 or later is required), upgrade it. Keep the quotes so the shell does not treat > as a redirect:

pip install "anthropic>=0.71.0"

Then restart the Jupyter kernel to pick up the new version.


API Configuration

⚠️ Important: If you haven't already, create a .env file in the skills directory (one level above this notebook):

# Copy the example file
cp ../.env.example ../.env

Then edit ../.env to add your Anthropic API key.

Now let's load the API key and configure the client:

import os
import sys
from pathlib import Path

# Add parent directory to path for imports
sys.path.insert(0, str(Path.cwd().parent))

from anthropic import Anthropic
from dotenv import load_dotenv

# Import our file utilities
from file_utils import (
    download_all_files,
    extract_file_ids,
    get_file_info,
    print_download_summary,
)

# Load environment variables from parent directory
load_dotenv(Path.cwd().parent / ".env")

API_KEY = os.getenv("ANTHROPIC_API_KEY")
MODEL = os.getenv("ANTHROPIC_MODEL", "claude-sonnet-4-6")

if not API_KEY:
    raise ValueError(
        "ANTHROPIC_API_KEY not found. Copy ../.env.example to ../.env and add your API key."
    )

# Initialize client
# Note: We'll add beta headers per-request when using Skills
client = Anthropic(api_key=API_KEY)

# Create outputs directory if it doesn't exist
OUTPUT_DIR = Path.cwd().parent / "outputs"
OUTPUT_DIR.mkdir(exist_ok=True)

print("✓ API key loaded")
print(f"✓ Using model: {MODEL}")
print(f"✓ Output directory: {OUTPUT_DIR}")
print("\n📝 Note: Beta headers will be added per-request when using Skills")

Test Connection

Let's verify our API connection works:

# Simple test to verify API connection
test_response = client.messages.create(
    model=MODEL,
    max_tokens=100,
    messages=[
        {
            "role": "user",
            "content": "Say 'Connection successful!' if you can read this.",
        }
    ],
)

print("API Test Response:")
print(test_response.content[0].text)
print(
    f"\n✓ Token usage: {test_response.usage.input_tokens} in, {test_response.usage.output_tokens} out"
)

2. Understanding Skills

What are Skills?

Skills are organized packages of instructions, executable code, and resources that give Claude specialized capabilities for specific tasks. Think of them as "expertise packages" that Claude can discover and load dynamically.

📖 Read our engineering blog post on Equipping agents for the real world with Skills

Why Skills Matter

If you already know tools and the Model Context Protocol (MCP), you might wonder what Skills add:

  • Skills are higher-level than individual tools - they combine instructions, code, and resources
  • Skills are composable - multiple skills work together seamlessly
  • Skills are efficient - progressive disclosure means you only pay for what you use
  • Skills include proven code - helper scripts that work reliably, saving time and reducing errors

Key Benefits

  • Expert-level Performance: Deliver professional results without the learning curve
  • Proven Helper Scripts: Skills contain tested, working code that Claude can use immediately
  • Organizational Knowledge: Package company workflows and best practices
  • Cost Efficiency: Progressive disclosure minimizes token usage
  • Reliability: Pre-tested scripts mean fewer errors and consistent results
  • Time Savings: Claude uses existing solutions instead of generating code from scratch
  • Composable: Multiple skills work together for complex workflows

Progressive Disclosure Architecture

Skills use a three-tier loading model:

[Figure: Progressive Disclosure - How Skills Load]

  1. Metadata (name: up to 64 chars, description: up to 1024 chars): Claude sees the skill's name and description up front
  2. Full Instructions (<5k tokens): Loaded when the skill is relevant
  3. Linked Files: Additional resources loaded only if needed

[Figure: Progressive Disclosure Stages]

This keeps the context small while providing deep expertise on demand. Initially, Claude sees just the metadata from the YAML frontmatter of SKILL.md. Only when a skill is relevant does Claude load the full instructions, and it reads helper scripts and other linked resources only if the task needs them.
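The three tiers can be sketched as three separate reads of a skill directory. This is a toy model, not how Claude is implemented: the brand-guidelines skill, the loader functions, and the keyword test standing in for Claude's relevance judgment are all hypothetical, and the frontmatter parser only handles flat key: value lines.

```python
import tempfile
from pathlib import Path


def load_metadata(skill_dir):
    """Tier 1 (hypothetical): keep only the frontmatter of SKILL.md."""
    text = (skill_dir / "SKILL.md").read_text(encoding="utf-8")
    _, frontmatter, _ = text.split("---", 2)
    # Assumption: flat "key: value" lines rather than full YAML
    pairs = (line.split(":", 1) for line in frontmatter.strip().splitlines())
    return {key.strip(): value.strip() for key, value in pairs}


def load_instructions(skill_dir):
    """Tier 2 (hypothetical): keep the body that follows the frontmatter."""
    text = (skill_dir / "SKILL.md").read_text(encoding="utf-8")
    return text.split("---", 2)[2].strip()


def load_linked_file(skill_dir, name):
    """Tier 3 (hypothetical): read a supporting file on demand."""
    return (skill_dir / name).read_text(encoding="utf-8")


with tempfile.TemporaryDirectory() as tmp:
    skill_dir = Path(tmp)
    # Made-up skill used only for this illustration
    (skill_dir / "SKILL.md").write_text(
        "---\nname: brand-guidelines\ndescription: Apply company colors\n---\n"
        "Read palette.md before styling.\n",
        encoding="utf-8",
    )
    (skill_dir / "palette.md").write_text("primary: navy", encoding="utf-8")

    context = [load_metadata(skill_dir)]  # Tier 1 is always in context
    task = "Restyle this deck with our company colors"
    if "colors" in task:  # Toy stand-in for Claude deciding the skill is relevant
        instructions = load_instructions(skill_dir)
        context.append(instructions)
        if "palette.md" in instructions:  # The instructions point to a linked file
            context.append(load_linked_file(skill_dir, "palette.md"))

print(len(context))  # 3
```

An unrelated task would stop after the first read, leaving only the name and description in context.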

Skill Types

Type                Description                                  Example
Anthropic-Managed   Pre-built skills maintained by Anthropic     xlsx, pptx, pdf, docx
Custom              User-defined skills for specific workflows   Brand guidelines, financial models

Skills Conceptual Overview

[Figure: Skills Conceptual Diagram]

This diagram illustrates:

  • Skill Directory Structure: How Skills are organized with SKILL.md and supporting files
  • YAML Frontmatter: The metadata that Claude sees initially
  • Progressive Loading: How Skills are discovered and loaded on-demand
  • Composability: Multiple Skills working together in a single request
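In a request, composability comes down to listing several entries under the container's skills key. Here is a minimal sketch: make_container and the custom skill ID are hypothetical, and the "custom" type value is an assumption to confirm against the Skills API reference.

```python
def make_container(anthropic_ids, custom=None):
    """Hypothetical helper: build a container that lists several skills."""
    skills = [
        {"type": "anthropic", "skill_id": skill_id, "version": "latest"}
        for skill_id in anthropic_ids
    ]
    # Assumption: user-defined skills are referenced with type "custom"
    for skill_id, version in (custom or {}).items():
        skills.append({"type": "custom", "skill_id": skill_id, "version": version})
    return {"skills": skills}


# "my-custom-skill-id" is a placeholder, not a real skill ID
container = make_container(["xlsx", "pptx"], custom={"my-custom-skill-id": "latest"})
print([skill["skill_id"] for skill in container["skills"]])
# ['xlsx', 'pptx', 'my-custom-skill-id']
```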

How Skills Work with Code Execution

Skills require the code execution tool to be enabled. Here's the typical workflow:

# Use client.beta.messages.create() for Skills support
response = client.beta.messages.create(
    model="claude-sonnet-4-6",
    max_tokens=4096,
    container={
        "skills": [
            {"type": "anthropic", "skill_id": "xlsx", "version": "latest"}
        ]
    },
    tools=[{"type": "code_execution_20250825", "name": "code_execution"}],
    messages=[{"role": "user", "content": "Create an Excel file..."}],
    # Use betas parameter instead of extra_headers
    betas=["code-execution-2025-08-25", "files-api-2025-04-14", "skills-2025-10-02"],
)

What happens:

  1. Claude receives your request with the xlsx skill loaded
  2. Claude uses code execution to create the file
  3. The response includes a file_id for the created file
  4. You use the Files API to download the file
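Steps 3 and 4 are what the file_utils helpers handle in this notebook. The sketch below shows one way they could work; it is not the file_utils source. Both function names and the sample payload are hypothetical, and it uses client.files.retrieve_metadata() and client.files.download() from SDK 2.x.

```python
from pathlib import Path


def collect_file_ids(node):
    """Hypothetical helper: gather every file_id in a nested payload, in order."""
    found = []
    if isinstance(node, dict):
        if isinstance(node.get("file_id"), str):
            found.append(node["file_id"])
        for value in node.values():
            found.extend(collect_file_ids(value))
    elif isinstance(node, list):
        for item in node:
            found.extend(collect_file_ids(item))
    return list(dict.fromkeys(found))  # Drop duplicates, keep first-seen order


def download_files(client, response, output_dir):
    """Hypothetical helper: save each generated file under output_dir."""
    output_dir = Path(output_dir)
    output_dir.mkdir(parents=True, exist_ok=True)
    paths = []
    for file_id in collect_file_ids(response.model_dump()):
        metadata = client.files.retrieve_metadata(file_id)
        target = output_dir / Path(metadata.filename).name  # Strip directory parts
        client.files.download(file_id).write_to_file(target)
        paths.append(target)
    return paths


# Made-up payload: only the nesting matters here
sample = {"content": [{"type": "text"}, {"content": {"content": [{"file_id": "file_a"}]}}]}
print(collect_file_ids(sample))  # ['file_a']
```

Walking the whole payload avoids hard-coding the names of the tool result blocks.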

Important: Beta API

  • Use client.beta.messages.create() (not client.messages.create())
  • The container parameter is only available in the beta API
  • Use the betas parameter to enable beta features:
    • code-execution-2025-08-25 - Enables code execution
    • files-api-2025-04-14 - Required for downloading files
    • skills-2025-10-02 - Enables Skills feature

⚠️ Note: When using Skills, you MUST include the code_execution tool in your request.
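Since every Skills call needs the same tool and beta flags, one option is to build the arguments in a single place. This is a minimal sketch: skills_request is a hypothetical helper, while the tool and beta identifiers are the ones listed above.

```python
SKILLS_BETAS = [
    "code-execution-2025-08-25",
    "files-api-2025-04-14",
    "skills-2025-10-02",
]


def skills_request(model, skill_ids, prompt, max_tokens=4096):
    """Hypothetical helper: keyword arguments for client.beta.messages.create()."""
    return {
        "model": model,
        "max_tokens": max_tokens,
        "container": {
            "skills": [
                {"type": "anthropic", "skill_id": skill_id, "version": "latest"}
                for skill_id in skill_ids
            ]
        },
        # Always included, because Skills require the code execution tool
        "tools": [{"type": "code_execution_20250825", "name": "code_execution"}],
        "messages": [{"role": "user", "content": prompt}],
        "betas": list(SKILLS_BETAS),
    }


request = skills_request("claude-sonnet-4-6", ["xlsx"], "Create a small budget sheet")
# With a configured client:
# response = client.beta.messages.create(**request)
```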

Token Usage Optimization

Skills dramatically reduce token usage compared to providing instructions in prompts:

Approach                 Token Cost                          Performance
Manual instructions      5,000-10,000 tokens/request         Variable quality
Skills (metadata only)   Minimal (just name/description)     Expert-level
Skills (full load)       ~5,000 tokens when skill is used    Expert-level

The Big Win: You can attach multiple skills to a request without bloating the prompt. Each skill costs only its metadata (name + description) until Claude actually uses it.

Example: Creating an Excel file with formatting

  • Without Skills: ~8,000 tokens to explain all Excel features upfront
  • With Skills: Minimal metadata overhead initially, ~5,000 tokens only when Excel skill is invoked
  • Key Insight: The savings (roughly 98%) apply only to the initial context. Once Claude uses a skill, its full instructions are loaded.
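A rough back-of-the-envelope sketch shows how these numbers interact. The 8,000 and 5,000 figures come from the example above; the 160-token figure is what the 98% savings on 8,000 tokens works out to, and the sketch treats every skill as the same size.

```python
MANUAL_TOKENS = 8_000      # Explaining one skill's features upfront
FULL_SKILL_TOKENS = 5_000  # Full instructions, loaded only when invoked
METADATA_TOKENS = 160      # 2% of 8,000, from the 98% figure above


def savings(attached, invoked):
    """Hypothetical estimate: fraction of tokens saved versus manual instructions."""
    with_skills = attached * METADATA_TOKENS + invoked * FULL_SKILL_TOKENS
    without_skills = attached * MANUAL_TOKENS
    return 1 - with_skills / without_skills


print(f"{savings(attached=1, invoked=0):.1%}")  # 98.0% (initial context only)
print(f"{savings(attached=1, invoked=1):.1%}")  # 35.5% (skill is used)
print(f"{savings(attached=4, invoked=1):.1%}")  # 82.4% (four attached, one used)
```

With these numbers, the benefit grows with the number of skills you attach but do not invoke.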

Additional Benefits:

  • Skills contain helper scripts that are known to work, improving reliability
  • Claude saves time by using proven code patterns instead of generating from scratch
  • You get more consistent, professional results

⏱️ Expected Generation Times

⚠️ IMPORTANT: Document generation with Skills requires code execution and file creation, which takes time. Be patient and let cells complete.

Observed generation times:

  • Excel files: ~2 minutes (with charts and formatting)
  • PowerPoint presentations: ~1-2 minutes (simple 2-slide presentations with charts)
  • PDF documents: ~40-60 seconds (simple documents)

What to expect:

  • The cell will show [*] while running
  • You may see "Executing..." status for 1-2 minutes
  • Do not interrupt the cell - let it complete fully

💡 Recommendations:

  1. Start simple: Begin with minimal examples to verify your setup
  2. Gradually increase complexity: Add features incrementally
  3. Be patient: Operations typically take 40 seconds to 2 minutes
  4. Keep examples focused: Very complex documents may take longer

3. Discovering Available Skills

List All Built-in Skills

Let's discover what Anthropic-managed skills are available:

# List all available Anthropic skills
# Note: Skills API requires the skills beta header
client_with_skills_beta = Anthropic(
    api_key=API_KEY, default_headers={"anthropic-beta": "skills-2025-10-02"}
)

skills_response = client_with_skills_beta.beta.skills.list(source="anthropic")

print("Available Anthropic-Managed Skills:")
print("=" * 80)

for skill in skills_response.data:
    print(f"\n📦 Skill ID: {skill.id}")
    print(f"   Title: {skill.display_title}")
    print(f"   Latest Version: {skill.latest_version}")
    print(f"   Created: {skill.created_at}")

    # Get version details
    try:
        version_info = client_with_skills_beta.beta.skills.versions.retrieve(
            skill_id=skill.id, version=skill.latest_version
        )
        print(f"   Name: {version_info.name}")
        print(f"   Description: {version_info.description}")
    except Exception as e:
        print(f"   (Unable to fetch version details: {e})")

print(f"\n\n✓ Found {len(skills_response.data)} Anthropic-managed skills")

Understanding Skill Metadata

Each skill has:

  • skill_id: Unique identifier (e.g., "xlsx", "pptx")
  • version: Version number or "latest"
  • name: Human-readable name
  • description: What the skill does
  • directory: Skill's folder structure

Versioning Strategy

  • Use "latest" for Anthropic skills (recommended)
  • Anthropic updates skills automatically
  • Pin specific versions for production stability
  • Custom skills use epoch timestamps for versions
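One way to pin versions is to record each skill's latest_version once and reuse that record in production. In this minimal sketch, skill_refs is hypothetical, and the listed objects and version strings are placeholders standing in for skills_response.data.

```python
import json
from types import SimpleNamespace


def skill_refs(skills, pin):
    """Hypothetical helper: container entries, either pinned or tracking latest."""
    return [
        {
            "type": "anthropic",
            "skill_id": skill.id,
            "version": skill.latest_version if pin else "latest",
        }
        for skill in skills
    ]


# Placeholder data; real values come from the skills list call
listed = [
    SimpleNamespace(id="xlsx", latest_version="example-version-1"),
    SimpleNamespace(id="pdf", latest_version="example-version-2"),
]

development = {"skills": skill_refs(listed, pin=False)}
lock_file_text = json.dumps(skill_refs(listed, pin=True))  # Save this to your config
production = {"skills": json.loads(lock_file_text)}
```

Store the pinned list rather than recomputing it at startup; recomputing it would behave the same as "latest".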

4. Quick Start: Excel

We'll start with two examples: a simple one-liner and a detailed request.

Simple Example (1-2 lines)

First, let's see how Skills work with a minimal prompt:

# Simple prompt - Skills handle the complexity
prompt = "Create a quarterly sales report Excel file with revenue data and a chart"

Detailed Example: Monthly Budget Spreadsheet

For more control, provide specific requirements. We'll create a simple budget spreadsheet with:

  • Income and expense categories
  • Formulas for totals
  • Basic formatting

⏱️ Note: Excel generation typically takes 1-2 minutes (with charts and formatting). The cell will show [*] while running - be patient!

# Create an Excel budget spreadsheet
excel_response = client.beta.messages.create(  # Note: Using beta.messages for Skills support
    model=MODEL,
    max_tokens=4096,
    container={"skills": [{"type": "anthropic", "skill_id": "xlsx", "version": "latest"}]},
    tools=[{"type": "code_execution_20250825", "name": "code_execution"}],
    messages=[
        {
            "role": "user",
            "content": """Create a monthly budget Excel spreadsheet with the following:

Income:
- Salary: $5,000
- Freelance: $1,200
- Investments: $300

Expenses:
- Rent: $1,500
- Utilities: $200
- Groceries: $600
- Transportation: $300
- Entertainment: $400
- Savings: $1,000

Include:
1. Formulas to calculate total income and total expenses
2. A formula for net savings (income - expenses)
3. Format currency values properly
4. Add a simple column chart showing income vs expenses
5. Use professional formatting with headers
""",
        }
    ],
    # Use betas parameter for beta features
    betas=["code-execution-2025-08-25", "files-api-2025-04-14", "skills-2025-10-02"],
)

print("Excel Response:")
print("=" * 80)
for content in excel_response.content:
    if content.type == "text":
        print(content.text)
    # Code execution runs server-side, so its calls arrive as server_tool_use blocks
    elif content.type in ("tool_use", "server_tool_use"):
        print(f"\n🔧 Tool: {content.name}")
        if hasattr(content, "input"):
            print(f"   Input preview: {str(content.input)[:200]}...")

print("\n\n📊 Token Usage:")
print(f"   Input: {excel_response.usage.input_tokens}")
print(f"   Output: {excel_response.usage.output_tokens}")

Download the Excel File

Now let's extract the file_id and download the generated Excel file:

# Extract file IDs from the response
file_ids = extract_file_ids(excel_response)

if file_ids:
    print(f"✓ Found {len(file_ids)} file(s)\n")

    # Download all files
    results = download_all_files(
        client, excel_response, output_dir=str(OUTPUT_DIR), prefix="budget_"
    )

    # Print summary
    print_download_summary(results)

    # Show file details
    for file_id in file_ids:
        info = get_file_info(client, file_id)
        if info:
            print("\n📄 File Details:")
            print(f"   Filename: {info['filename']}")
            print(f"   Size: {info['size'] / 1024:.1f} KB")
            print(f"   Created: {info['created_at']}")
else:
    print("❌ No files found in response")
    print("\nDebug: Response content types:")
    for i, content in enumerate(excel_response.content):
        print(f"   {i}. {content.type}")

✨ What just happened?

  1. Claude used the xlsx skill to create a professional Excel file
  2. The skill handled all Excel-specific formatting and formulas
  3. The file was created in Claude's code execution environment
  4. We extracted the file_id from the response
  5. We downloaded the file using the Files API
  6. The file is now saved in outputs/budget_*.xlsx

Open the file in Excel to see the results!
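If you want a quick programmatic sanity check as well, an .xlsx file is a ZIP archive of XML parts, so the standard library can count sheets, formulas, and charts. This is a sketch assuming the conventional xl/worksheets/ and xl/charts/ part names; inspect_xlsx and the in-memory sample are hypothetical.

```python
import io
import xml.etree.ElementTree as ET
import zipfile

NS = "http://schemas.openxmlformats.org/spreadsheetml/2006/main"


def inspect_xlsx(source):
    """Hypothetical helper: count worksheets, formula cells, and chart parts."""
    with zipfile.ZipFile(source) as archive:
        names = [name for name in archive.namelist() if name.endswith(".xml")]
        # Assumption: conventional part names inside the archive
        sheets = [name for name in names if name.startswith("xl/worksheets/")]
        charts = [name for name in names if name.startswith("xl/charts/chart")]
        # Formulas are stored as <f> elements inside cells
        formulas = sum(
            len(ET.fromstring(archive.read(name)).findall(f".//{{{NS}}}f"))
            for name in sheets
        )
    return {"sheets": len(sheets), "formulas": formulas, "charts": len(charts)}


# Made-up archive with one sheet and one formula (not a complete workbook)
sample = io.BytesIO()
with zipfile.ZipFile(sample, "w") as archive:
    archive.writestr(
        "xl/worksheets/sheet1.xml",
        f'<worksheet xmlns="{NS}"><sheetData><row><c><f>SUM(B2:B4)</f></c></row>'
        "</sheetData></worksheet>",
    )
print(inspect_xlsx(sample))  # {'sheets': 1, 'formulas': 1, 'charts': 0}
```

To check the real output, call inspect_xlsx(path) for each path in OUTPUT_DIR.glob("budget_*.xlsx").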

5. Quick Start: PowerPoint

Now let's create a PowerPoint presentation using the pptx skill.

Example: Revenue Presentation

Simple Example (1 line)

# Minimal prompt - let Skills handle the details
prompt = "Create an executive summary presentation with 3 slides about Q3 results"

Detailed Example

Note: This is intentionally kept simple (2 slides, 1 chart) to minimize generation time and demonstrate the core functionality.

# Create a PowerPoint presentation
pptx_response = client.beta.messages.create(
    model=MODEL,
    max_tokens=4096,
    container={"skills": [{"type": "anthropic", "skill_id": "pptx", "version": "latest"}]},
    tools=[{"type": "code_execution_20250825", "name": "code_execution"}],
    messages=[
        {
            "role": "user",
            "content": """Create a simple 2-slide PowerPoint presentation:

Slide 1: Title slide
- Title: "Q3 2025 Results"
- Subtitle: "Acme Corporation"

Slide 2: Revenue Overview
- Title: "Quarterly Revenue"
- Add a simple column chart showing:
  - Q1: $12M
  - Q2: $13M
  - Q3: $14M

Use clean, professional formatting.
""",
        }
    ],
    betas=["code-execution-2025-08-25", "files-api-2025-04-14", "skills-2025-10-02"],
)

print("PowerPoint Response:")
print("=" * 80)
for content in pptx_response.content:
    if content.type == "text":
        print(content.text)

print("\n\n📊 Token Usage:")
print(f"   Input: {pptx_response.usage.input_tokens}")
print(f"   Output: {pptx_response.usage.output_tokens}")

Download the PowerPoint File

# Download the PowerPoint file
file_ids = extract_file_ids(pptx_response)

if file_ids:
    results = download_all_files(
        client, pptx_response, output_dir=str(OUTPUT_DIR), prefix="q3_review_"
    )
    print_download_summary(results)
    print("\n✅ Open the presentation in PowerPoint or Google Slides to view!")
else:
    print("❌ No files found in response")

⏱️ Note: PDF generation typically takes 1-2 minutes for simple documents. The cell will show [*] while running - be patient!

Example: PDF Documents

Simple Example (1 line)

# Quick PDF generation
prompt = "Create a professional invoice PDF for $500 consulting services"

Detailed Example: Receipt

Note: This is intentionally kept simple to ensure clean formatting.

# Create a PDF receipt
pdf_response = client.beta.messages.create(
    model=MODEL,
    max_tokens=4096,
    container={"skills": [{"type": "anthropic", "skill_id": "pdf", "version": "latest"}]},
    tools=[{"type": "code_execution_20250825", "name": "code_execution"}],
    messages=[
        {
            "role": "user",
            "content": """Create a simple receipt PDF:

RECEIPT
Acme Corporation
Date: January 15, 2025
Receipt #: RCT-2025-001
Customer: Jane Smith

Items:
- Product A: $50.00
- Product B: $75.00
- Product C: $25.00

Subtotal: $150.00
Tax (8%): $12.00
Total: $162.00

Thank you for your business!

Use simple, clean formatting with clear sections.
""",
        }
    ],
    betas=["code-execution-2025-08-25", "files-api-2025-04-14", "skills-2025-10-02"],
)

print("PDF Response:")
print("=" * 80)
for content in pdf_response.content:
    if content.type == "text":
        print(content.text)

print("\n\n📊 Token Usage:")
print(f"   Input: {pdf_response.usage.input_tokens}")
print(f"   Output: {pdf_response.usage.output_tokens}")

Download and Verify the PDF

# Download the PDF file
file_ids = extract_file_ids(pdf_response)

if file_ids:
    results = download_all_files(
        client, pdf_response, output_dir=str(OUTPUT_DIR), prefix="receipt_"
    )
    print_download_summary(results)

    # Verify PDF integrity
    for result in results:
        if result["success"]:
            file_path = result["output_path"]
            file_size = result["size"]

            # Basic PDF validation
            with open(file_path, "rb") as f:
                header = f.read(5)
            if header == b"%PDF-":
                print(f"\n✅ PDF file is valid: {file_path}")
                print(f"   File size: {file_size / 1024:.1f} KB")
            else:
                print(f"\n⚠️ File may not be a valid PDF: {file_path}")
else:
    print("❌ No files found in response")

7. Troubleshooting

Common Issues and Solutions

Issue 1: API Key Not Found

Error:

ValueError: ANTHROPIC_API_KEY not found

Solution:

  1. Ensure .env file exists in the parent directory
  2. Check that ANTHROPIC_API_KEY=sk-ant-api03-... is set
  3. Restart the Jupyter kernel after creating/editing .env
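These three checks can be sketched as a small diagnostic that never prints the key itself. The helper names are hypothetical, and it assumes plain NAME=value lines in .env.

```python
import os
from pathlib import Path

KEY = "ANTHROPIC_API_KEY"


def defines_key(env_text):
    """Hypothetical helper: True if a non-empty KEY=value line is present."""
    for line in env_text.splitlines():
        # Assumption: plain NAME=value lines; commented lines do not match
        name, _, value = line.strip().partition("=")
        if name.strip() == KEY and value.strip():
            return True
    return False


def diagnose_api_key(env_path, environ=os.environ):
    """Hypothetical helper: report which setup step is most likely missing."""
    if environ.get(KEY):
        return "ok: key is loaded"
    env_path = Path(env_path)
    if not env_path.is_file():
        return "step 1: .env file not found"
    if not defines_key(env_path.read_text(encoding="utf-8")):
        return "step 2: key is not set in .env"
    return "step 3: restart the kernel and rerun the setup cell"


print(diagnose_api_key(Path.cwd().parent / ".env"))
```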

Issue 2: Container Parameter Not Recognized

Error:

TypeError: Messages.create() got an unexpected keyword argument 'container'

Solution: Use client.beta.messages.create() instead of client.messages.create():

# ✅ Correct - use beta.messages
response = client.beta.messages.create(
    model=MODEL,
    max_tokens=4096,
    container={"skills": [...]},
    tools=[{"type": "code_execution_20250825", "name": "code_execution"}],
    messages=[...],
    betas=["code-execution-2025-08-25", "files-api-2025-04-14", "skills-2025-10-02"],
)

# ❌ Incorrect - regular messages doesn't support container
response = client.messages.create(
    model=MODEL,
    max_tokens=4096,
    container={"skills": [...]},  # Error!
    messages=[...],
)

Issue 3: Skills Beta Requires Code Execution Tool

Error:

BadRequestError: Skills beta requires the code_execution tool to be included in the request.

Solution: When using Skills, you MUST include the code_execution tool:

# ✅ Correct
response = client.beta.messages.create(
    model=MODEL,
    max_tokens=4096,
    container={"skills": [...]},
    tools=[{"type": "code_execution_20250825", "name": "code_execution"}],
    messages=[...],
    betas=["...", "skills-2025-10-02"],
)

# ❌ Incorrect - missing code_execution tool
response = client.beta.messages.create(
    model=MODEL,
    max_tokens=4096,
    container={"skills": [...]},
    messages=[...],
    betas=["...", "skills-2025-10-02"],
)

Issue 4: No Files Found in Response

Error:

❌ No files found in response

Solution:

  1. Check that the code execution tool is included in the request
  2. Verify the skill was loaded (check the response content)
  3. Ensure the task actually requires file creation
  4. Look for error messages in the response text
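For steps 2 and 4, it can help to dump a compact outline of the response. This is a minimal sketch: summarize and the sample payload are hypothetical, and it assumes execution results carry a nested stderr field, which you should confirm for your tool version.

```python
def summarize(payload):
    """Hypothetical helper: list the stop reason, block types, and any stderr."""
    notes = [f"stop_reason: {payload.get('stop_reason')}"]
    for index, block in enumerate(payload.get("content", [])):
        notes.append(f"{index}. {block.get('type')}")
        result = block.get("content")
        # Assumption: execution results are nested dicts with a stderr field
        if isinstance(result, dict) and result.get("stderr"):
            notes.append(f"   stderr: {result['stderr'][:200]}")
    return notes


# Made-up payload; with a real response, pass response.model_dump()
sample = {
    "stop_reason": "max_tokens",
    "content": [
        {"type": "text", "text": "Building the workbook"},
        {"type": "example_tool_result", "content": {"stderr": "NameError: x"}},
    ],
}
print("\n".join(summarize(sample)))
```

A stop_reason of max_tokens means the response was cut off, possibly before the file was written, so try a higher max_tokens value.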

Issue 5: File Download Failed

Error:

Error retrieving file: File not found

Solution:

  1. Files may have a limited lifetime on Anthropic's servers
  2. Download files immediately after creation
  3. Check file_id is correctly extracted from response
  4. Verify Files API beta is included in betas list

Token Optimization Tips

  1. Use the "latest" version for Anthropic skills - You pick up Anthropic's updates automatically
  2. Batch operations - Create multiple files in one conversation when possible
  3. Reuse containers - Use container.id from previous responses to avoid reloading skills
  4. Be specific - Clear instructions mean fewer iterations
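Tips 2 and 3 can be combined by sending a follow-up turn to the same container. In this sketch, follow_up and the stand-in response are hypothetical, and passing the previous container.id under the container's id key is an assumption to confirm against the API reference.

```python
from types import SimpleNamespace


def follow_up(previous_request, response, prompt):
    """Hypothetical helper: next-turn arguments that reuse the same container."""
    request = dict(previous_request)  # Shallow copy; the original is left unchanged
    # Assumption: the container is reused by passing its id alongside the skills
    request["container"] = {**previous_request["container"], "id": response.container.id}
    request["messages"] = previous_request["messages"] + [
        {"role": "assistant", "content": response.content},
        {"role": "user", "content": prompt},
    ]
    return request


# Trimmed request: model, max_tokens, tools, and betas carry over the same way
first_request = {
    "container": {"skills": [{"type": "anthropic", "skill_id": "xlsx", "version": "latest"}]},
    "messages": [{"role": "user", "content": "Create a budget spreadsheet"}],
}
# Stand-in for the object returned by client.beta.messages.create(**first_request)
first_response = SimpleNamespace(
    container=SimpleNamespace(id="container_example"), content="Done."
)
second_request = follow_up(first_request, first_response, "Now add a totals row")
```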

API Rate Limiting

If you encounter rate limits:

  • Implement exponential backoff for retries
  • Use batch processing for multiple files
  • Consider upgrading your API tier for higher limits
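The first tip can be sketched as exponential backoff with full jitter. The with_backoff helper, its default delays, and the FakeRateLimit exception are assumptions for illustration.

```python
import random
import time


def with_backoff(call, retry_on, attempts=5, base=1.0, cap=30.0, sleep=time.sleep):
    """Hypothetical helper: retry call() with jittered, exponentially growing delays."""
    for attempt in range(attempts):
        try:
            return call()
        except retry_on:
            if attempt == attempts - 1:
                raise  # Out of attempts: surface the last error
            # Full jitter: wait a random time up to base * 2**attempt, capped
            sleep(random.uniform(0, min(cap, base * 2**attempt)))


class FakeRateLimit(Exception):
    """Stand-in for a real rate limit error."""


calls = []
delays = []


def flaky():
    """Fail twice, then succeed."""
    calls.append(1)
    if len(calls) < 3:
        raise FakeRateLimit()
    return "ok"


# Record delays instead of sleeping so the demo finishes instantly
result = with_backoff(flaky, FakeRateLimit, sleep=delays.append)
print(result, len(delays))  # ok 2
```

In real use, pass anthropic.RateLimitError as retry_on and wrap the request in a lambda. The SDK also retries some errors on its own (see the client's max_retries option), so account for both layers.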

Next Steps

🎉 Congratulations! You've learned the basics of Claude Skills.

See Skills in Action

Check out the official announcement, Claude Creates Files, to see how these Skills power Claude's file creation capabilities.

Try These Experiments:

  1. Start with simple one-line prompts to see Skills in action
  2. Modify the budget example to include more categories
  3. Create a presentation with your own data
  4. Generate a PDF report combining text and tables
  5. Use multiple skills together in a single request