Claude Cookbook

Claude Skills for financial applications

Build financial dashboards and portfolio analytics using Claude's Excel, PowerPoint, and PDF skills.

Alex Notov
@zealoushacker
Published on October 15, 2025

Claude Skills for Financial Applications

Build real-world financial dashboards, portfolio analytics, and automated reporting workflows using Claude's Excel, PowerPoint, and PDF skills.

💡 Real-world Impact: These are the same Skills that power Claude Creates Files, enabling Claude to create professional financial documents directly in the interface.

What you'll learn:

  • Create comprehensive financial models in Excel with formulas and charts
  • Generate executive presentations from financial data
  • Build portfolio analysis tools with risk metrics
  • Automate multi-format reporting pipelines

Table of Contents

  1. Setup & Data Loading
  2. Use Case 1: Financial Dashboard Creation
  3. Use Case 2: Portfolio Analysis Workflow
  4. Use Case 3: Automated Reporting Pipeline

Prerequisites

This notebook assumes you've completed Notebook 1: Introduction to Skills.

If you haven't:

  1. Complete the setup in Notebook 1 first
  2. Verify your environment with the test cells
  3. Ensure you can create and download files

Required:

  • Anthropic API key configured
  • Anthropic SDK 2.0.0 or later (pip install -r requirements.txt)
  • Virtual environment activated
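
These requirements can be checked in one pass before any API call. This is a minimal sketch: check_environment is a hypothetical helper name, and it assumes the key is already in the process environment (call load_dotenv first if it lives in .env) and that the environment was created with venv or virtualenv.

```python
import os
import sys
from importlib import metadata


def check_environment(env=os.environ, package="anthropic"):
    """Hypothetical helper: return a list of setup problems (empty if none)."""
    problems = []
    if not env.get("ANTHROPIC_API_KEY"):
        problems.append("ANTHROPIC_API_KEY is not set")
    # Assumption: venv-style environment, where sys.prefix differs from sys.base_prefix
    if sys.prefix == sys.base_prefix:
        problems.append("no virtual environment is active")
    try:
        # Print the version so it can be compared with the required minimum
        print(f"{package} version: {metadata.version(package)}")
    except metadata.PackageNotFoundError:
        problems.append(f"{package} is not installed")
    return problems


for problem in check_environment():
    print(f"Setup problem: {problem}")
```

Collecting every problem instead of raising on the first one lets you fix the whole setup in a single round.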

1. Setup & Data Loading

Let's start by importing our dependencies and loading the financial data we'll work with throughout this notebook.

# Standard imports
import json
import os
import sys
from pathlib import Path
import pandas as pd
# Add parent directory for imports
sys.path.insert(0, str(Path.cwd().parent))
# Anthropic SDK
from anthropic import Anthropic
from dotenv import load_dotenv
# Our utilities
from file_utils import (
    download_all_files,
    print_download_summary,
)
# Load environment
load_dotenv(Path.cwd().parent / ".env")
# Configuration
API_KEY = os.getenv("ANTHROPIC_API_KEY")
MODEL = "claude-sonnet-5-5"
if not API_KEY:
    raise ValueError("ANTHROPIC_API_KEY not found. Please configure your .env file.")
# Initialize client
client = Anthropic(api_key=API_KEY)
# Setup directories
OUTPUT_DIR = Path.cwd().parent / "outputs" / "financial"
OUTPUT_DIR.mkdir(parents=True, exist_ok=True)
DATA_DIR = Path.cwd().parent / "sample_data"
print("✓ Environment configured")
print(f"✓ Output directory: {OUTPUT_DIR}")
print(f"✓ Data directory: {DATA_DIR}")

Load Financial Data

We have four datasets representing different aspects of a company's financial position:

# Load financial statements
financial_statements = pd.read_csv(DATA_DIR / "financial_statements.csv")
print("📊 Financial Statements Overview:")
print(f" Shape: {financial_statements.shape}")
print(f" Categories: {len(financial_statements['Category'].unique())} financial metrics")
print(f" Quarters: {list(financial_statements.columns[1:5])}")
print()
# Show sample data
print("Sample data (first 5 rows):")
financial_statements.head()

# Load portfolio holdings
with open(DATA_DIR / "portfolio_holdings.json") as f:
    portfolio_data = json.load(f)
print("💼 Portfolio Overview:")
print(f" Portfolio: {portfolio_data['portfolio_name']}")
print(f" Total Value: ${portfolio_data['total_value']:,.2f}")
print(f" Holdings: {len(portfolio_data['holdings'])} stocks")
print(f" Cash Position: ${portfolio_data['cash_position']['amount']:,.2f}")
print(f" Total Return: {portfolio_data['performance_metrics']['total_return_percent']:.1f}%")
print()
# Convert holdings to DataFrame for easier manipulation
portfolio_df = pd.DataFrame(portfolio_data["holdings"])
print("Top 5 holdings by value:")
portfolio_df.nlargest(5, "market_value")[["ticker", "name", "market_value", "unrealized_gain"]]

# Load quarterly metrics
with open(DATA_DIR / "quarterly_metrics.json") as f:
    quarterly_metrics = json.load(f)
print("📈 Quarterly Metrics Overview:")
print(f" Quarters available: {len(quarterly_metrics['quarters'])}")
print(f" Metrics per quarter: {len(quarterly_metrics['quarters'][0])} KPIs")
print()
# Show latest quarter metrics
latest_quarter = quarterly_metrics["quarters"][-1]
print(f"Latest Quarter ({latest_quarter['quarter']}):")
for key, value in latest_quarter.items():
    # isinstance with a union type (int | float) requires Python 3.10 or later
    if key != "quarter" and isinstance(value, int | float):
        # Choose a display format based on keywords in the metric name
        if "revenue" in key.lower() or "cost" in key.lower():
            print(f" {key.replace('_', ' ').title()}: ${value:,.0f}")
        elif "percent" in key.lower() or "margin" in key.lower() or "rate" in key.lower():
            print(f" {key.replace('_', ' ').title()}: {value:.1f}%")
        else:
            print(f" {key.replace('_', ' ').title()}: {value:,.0f}")
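
Later prompts read many nested fields from portfolio_data, so it can help to confirm they exist right after loading, especially if you substitute your own file. A minimal sketch follows; missing_paths and the dotted-path notation are hypothetical conveniences, while the field names come from this notebook's code.

```python
# Fields of portfolio_data that the code in this notebook reads
REQUIRED_PATHS = [
    "portfolio_name",
    "total_value",
    "holdings",
    "sector_allocation",
    "cash_position.amount",
    "performance_metrics.total_return",
    "performance_metrics.total_return_percent",
    "performance_metrics.year_to_date_return",
    "performance_metrics.sharpe_ratio",
    "performance_metrics.beta",
    "performance_metrics.standard_deviation",
]


def missing_paths(data, paths=REQUIRED_PATHS):
    """Hypothetical helper: list the dotted paths that are absent from a nested dict."""
    missing = []
    for path in paths:
        node = data
        for key in path.split("."):
            if not isinstance(node, dict) or key not in node:
                missing.append(path)
                break
            node = node[key]
    return missing


# Hypothetical partial data
sample = {"total_value": 100.0, "cash_position": {}}
print(missing_paths(sample, ["total_value", "cash_position.amount"]))  # ['cash_position.amount']
```

Calling missing_paths(portfolio_data) reports all gaps at once, rather than surfacing one KeyError at a time while a prompt is being built.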

Helper Functions

Let's define two helper functions: one sends a Skills request and downloads the generated files, and the other formats values for display:

def create_skills_message(client, prompt, skills, prefix="", show_token_usage=True):
    """
    Helper function to create messages with Skills.

    Args:
        client: Anthropic client
        prompt: User prompt
        skills: List of skill dicts [{"type": "anthropic", "skill_id": "xlsx", "version": "latest"}]
        prefix: Prefix for downloaded files
        show_token_usage: Whether to print token usage

    Returns:
        Tuple of (response, download_results)
    """
    response = client.beta.messages.create(
        model=MODEL,
        max_tokens=4096,
        container={"skills": skills},
        tools=[{"type": "code_execution_20250825", "name": "code_execution"}],
        messages=[{"role": "user", "content": prompt}],
        betas=[
            "code-execution-2025-08-25",
            "files-api-2025-04-14",
            "skills-2025-10-02",
        ],
    )

    if show_token_usage:
        print(
            f"\n📊 Token Usage: {response.usage.input_tokens} in, {response.usage.output_tokens} out"
        )

    # Download files
    results = download_all_files(client, response, output_dir=str(OUTPUT_DIR), prefix=prefix)
    return response, results


def format_financial_value(value, is_currency=True, decimals=0):
    """Format financial values for display."""
    if is_currency:
        return f"${value:,.{decimals}f}"
    else:
        return f"{value:,.{decimals}f}"


print("✓ Helper functions defined")
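
Every call to create_skills_message passes a skills list with the same shape, so that argument can be built by a small function that also catches typos. In this sketch, build_skills is a hypothetical name, and the allowed set covers only the three skill IDs used in this notebook, not necessarily every available skill.

```python
# Assumption: only the skill IDs used in this notebook are allowed
NOTEBOOK_SKILLS = {"xlsx", "pptx", "pdf"}


def build_skills(*skill_ids, version="latest"):
    """Hypothetical helper: build the `skills` argument for create_skills_message."""
    unknown = sorted(set(skill_ids) - NOTEBOOK_SKILLS)
    if unknown:
        raise ValueError(f"Unexpected skill IDs: {unknown}")
    return [
        {"type": "anthropic", "skill_id": skill_id, "version": version}
        for skill_id in skill_ids
    ]


print(build_skills("xlsx"))
# [{'type': 'anthropic', 'skill_id': 'xlsx', 'version': 'latest'}]
```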

2. Use Case 1: Financial Dashboard Creation

With our data loaded and helper functions defined, let's turn to the first use case: financial dashboards. We'll start by generating a multi-sheet Excel workbook with formulas, formatting, and a chart.

2.1 Excel Financial Model

We'll create a financial dashboard that includes:

  • Profit & Loss statements with year-over-year comparisons
  • Balance sheet analysis
  • Cash flow tracking
  • KPI dashboards with visualizations

This demonstrates how Claude's Skills can handle complex Excel generation tasks that would typically require hours of manual work.

# Create Financial Dashboard Excel
print("Creating financial dashboard Excel file...")
print("This creates a 2-sheet dashboard optimized for the Skills API.")
print("\nā±ļø Generation time: 1-2 minutes\n")
# Prepare the financial data
fs_data = financial_statements.to_dict("records")
quarters_2024 = ["Q1_2024", "Q2_2024", "Q3_2024", "Q4_2024"]
# Extract key financial metrics
revenue_by_quarter = {
"Q1 2024": financial_statements[financial_statements["Category"] == "Revenue"][
"Q1_2024"
].values[0],
"Q2 2024": financial_statements[financial_statements["Category"] == "Revenue"][
"Q2_2024"
].values[0],
"Q3 2024": financial_statements[financial_statements["Category"] == "Revenue"][
"Q3_2024"
].values[0],
"Q4 2024": financial_statements[financial_statements["Category"] == "Revenue"][
"Q4_2024"
].values[0],
}
financial_dashboard_prompt = f"""
Create a financial dashboard Excel workbook with 2 sheets:
Sheet 1 - "P&L Summary":
Create a Profit & Loss summary table for 2024 quarters with these rows:
- Revenue: {", ".join([f"Q{i + 1}: ${v / 1000000:.1f}M" for i, v in enumerate(revenue_by_quarter.values())])}
- Gross Profit: Use values from the data
- Operating Income: Use values from the data
- Net Income: Use values from the data
- Add a Total column with SUM formulas
- Add a row showing profit margins (Net Income / Revenue)
- Apply currency formatting and bold headers
- Add a simple bar chart showing quarterly revenue
Sheet 2 - "Key Metrics":
Create a metrics dashboard with:
- Total Revenue 2024: SUM of all quarters
- Average Quarterly Revenue: AVERAGE formula
- Q4 vs Q1 Growth: Percentage increase
- Best Quarter: MAX formula to identify
- Operating Margin Q4: Calculate from data
- Year-over-year growth vs 2023
Apply professional formatting with borders, bold headers, and currency formats.
"""
# Create the Excel financial dashboard
excel_response, excel_results = create_skills_message(
    client,
    financial_dashboard_prompt,
    [{"type": "anthropic", "skill_id": "xlsx", "version": "latest"}],
    prefix="financial_dashboard_",
)
print("\n" + "=" * 60)
print_download_summary(excel_results)
if len(excel_results) > 0 and excel_results[0]["success"]:
    print("\n✅ Financial dashboard Excel created successfully!")
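
The revenue formulas requested for the "Key Metrics" sheet can be reproduced locally and compared with the generated workbook. This is a minimal sketch: key_metrics is a hypothetical helper, and the inputs are the rounded quarterly revenue figures from the slide prompt in section 2.2.

```python
def key_metrics(revenue):
    """Hypothetical cross-check for the revenue rows of the Key Metrics sheet."""
    values = list(revenue.values())  # Assumption: quarters are in chronological order
    return {
        "total": sum(values),
        "average": sum(values) / len(values),
        "q4_vs_q1_pct": (values[-1] - values[0]) / values[0] * 100,
        "best_quarter": max(revenue, key=revenue.get),  # label of the highest value
    }


revenue = {
    "Q1 2024": 12_500_000,
    "Q2 2024": 13_200_000,
    "Q3 2024": 13_800_000,
    "Q4 2024": 14_500_000,
}
metrics = key_metrics(revenue)
print(f"Total: ${metrics['total']:,}")  # Total: $54,000,000
print(f"Average: ${metrics['average']:,.0f}")  # Average: $13,500,000
print(f"Q4 vs Q1: {metrics['q4_vs_q1_pct']:.1f}%")  # Q4 vs Q1: 16.0%
print(f"Best quarter: {metrics['best_quarter']}")  # Best quarter: Q4 2024
```

Excel's MAX returns the largest value, not its label, so check whether the workbook also looks up the quarter name (for example with INDEX and MATCH).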

💡 Best Practices for Excel Generation

These approaches worked best in our testing when creating Excel files with Skills:

Recommended Approach:

  • 2-3 sheets per workbook works reliably and generates quickly
  • Focus each sheet on a specific purpose (e.g., P&L, metrics, charts)
  • Add complexity incrementally - start simple, then enhance

For Complex Dashboards:

  1. Create multiple focused files instead of one complex file
    • Example: financial_pnl.xlsx, balance_sheet.xlsx, kpi_dashboard.xlsx
  2. Use the pipeline pattern to create and enhance files sequentially
  3. Combine files programmatically using pandas or openpyxl if needed
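
The combining step can be sketched with openpyxl. This is a minimal version under stated assumptions: openpyxl is installed, unique_title and combine_workbooks are hypothetical names, and only cell values and formulas are copied (charts, styles, and column widths are not).

```python
MAX_TITLE_LENGTH = 31  # Excel's limit on sheet name length


def unique_title(title, taken):
    """Keep the sheet title unless it clashes (case-insensitively) with one in use."""
    lowered = {t.lower() for t in taken}
    candidate, n = title, 2
    while candidate.lower() in lowered:
        suffix = f" ({n})"
        candidate = title[: MAX_TITLE_LENGTH - len(suffix)] + suffix
        n += 1
    return candidate


def combine_workbooks(paths, out_path):
    """Hypothetical helper: copy every worksheet's cells into one workbook."""
    # Assumption: openpyxl is installed; imported here because only this function needs it
    from openpyxl import Workbook, load_workbook

    combined = Workbook()
    combined.remove(combined.active)  # drop the default empty sheet
    for path in paths:
        for sheet in load_workbook(path).worksheets:
            target = combined.create_sheet(unique_title(sheet.title, combined.sheetnames))
            for row in sheet.iter_rows():
                for cell in row:
                    if cell.value is not None:
                        # Formulas are copied as text, at the same coordinates
                        target[cell.coordinate] = cell.value
    combined.save(out_path)
```

For example, combine_workbooks(["financial_pnl.xlsx", "balance_sheet.xlsx"], "combined.xlsx") writes one workbook, where combined.xlsx is an arbitrary output name. Original titles are kept where possible because renaming a sheet breaks formulas that refer to it by name.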

Performance Tips:

  • Simple 2-sheet dashboards: ~1-2 minutes
  • PowerPoint and PDF generation: Very reliable for complex content
  • Token usage: Structured data (JSON/CSV) is more efficient than prose
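
To get a feel for the last tip, you can serialize the same records in several ways and compare their sizes. This sketch uses character count as a rough stand-in for token count (an assumption; the real figure is response.usage.input_tokens), and the field names and prose template are hypothetical. The values come from the slide prompt in section 2.2.

```python
import csv
import io
import json

# Hypothetical field names; values from the section 2.2 slide prompt
records = [
    {"quarter": "Q1 2024", "revenue": 12500000, "net_margin_pct": 11.4},
    {"quarter": "Q2 2024", "revenue": 13200000, "net_margin_pct": 11.8},
    {"quarter": "Q3 2024", "revenue": 13800000, "net_margin_pct": 12.4},
    {"quarter": "Q4 2024", "revenue": 14500000, "net_margin_pct": 13.0},
]

buffer = io.StringIO()
writer = csv.DictWriter(buffer, fieldnames=list(records[0]), lineterminator="\n")
writer.writeheader()
writer.writerows(records)

encodings = {
    "csv": buffer.getvalue(),
    "json": json.dumps(records, separators=(",", ":")),  # no optional whitespace
    "prose": " ".join(
        f"In {r['quarter']}, revenue was ${r['revenue']:,} "
        f"and net margin was {r['net_margin_pct']} percent."
        for r in records
    ),
}

# Assumption: character count approximates relative token cost
for name, text in encodings.items():
    print(f"{name}: {len(text)} characters")
```

CSV comes out shortest here because it states each field name once, while JSON repeats the keys in every record.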

2.2 Executive PowerPoint

With our financial data organized in Excel, let's create an executive presentation that summarizes the key insights. This shows how Skills can generate a multi-slide PowerPoint deck with charts and formatted text, suitable for board meetings or investor updates.

The presentation will include:

  • Q4 2024 performance highlights
  • Financial metrics with year-over-year comparisons
  • Profitability trends with visualizations
  • Key takeaways and outlook

print("Creating executive presentation from financial metrics...")
print("\n⏱️ Generation time: 1-2 minutes\n")
# Calculate year-over-year growth from hard-coded Q4 figures
q4_2024_revenue = 14500000
q4_2023_revenue = 12300000
yoy_growth = (q4_2024_revenue - q4_2023_revenue) / q4_2023_revenue * 100
q4_2024_net_income = 1878750
q4_2023_net_income = 1209000
net_income_growth = (q4_2024_net_income - q4_2023_net_income) / q4_2023_net_income * 100
executive_ppt_prompt = f"""
Create a 4-slide executive presentation for Q4 2024 financial results:
Slide 1 - Title:
- Title: "Q4 2024 Financial Results"
- Subtitle: "Executive Summary - Acme Corporation"
- Date: January 2025
Slide 2 - Financial Highlights:
- Title: "Q4 2024 Performance Highlights"
- Create a two-column layout:
Left side - Key Metrics:
• Revenue: $14.5M (+{yoy_growth:.1f}% YoY)
• Net Income: $1.88M (+{net_income_growth:.1f}% YoY)
• Operating Margin: 17.9% (up 2.9pp)
• Operating Cash Flow: $2.85M
Right side - Column chart showing quarterly revenue:
Q1 2024: $12.5M
Q2 2024: $13.2M
Q3 2024: $13.8M
Q4 2024: $14.5M
Slide 3 - Profitability Trends:
- Title: "Margin Expansion & Profitability"
- Add a line chart showing net margin % by quarter:
Q1 2024: 11.4%
Q2 2024: 11.8%
Q3 2024: 12.4%
Q4 2024: 13.0%
- Add bullet points below:
• Consistent margin expansion throughout 2024
• Operating leverage driving profitability
• Cost optimization initiatives delivering results
Slide 4 - Key Takeaways:
- Title: "Key Takeaways & Outlook"
- Bullet points:
✓ Record Q4 revenue of $14.5M
✓ 17.9% YoY revenue growth
✓ 55% increase in net income YoY
✓ Strong cash generation: $2.85M operating cash flow
✓ Well-positioned for continued growth in 2025
Use professional corporate design:
- Dark blue (#003366) for headers
- Clean, modern layout
- Data-driven visualizations
"""
# Create the executive presentation
ppt_response, ppt_results = create_skills_message(
    client,
    executive_ppt_prompt,
    [{"type": "anthropic", "skill_id": "pptx", "version": "latest"}],
    prefix="executive_summary_",
)
print("\n" + "=" * 60)
print_download_summary(ppt_results)
if len(ppt_results) > 0 and ppt_results[0]["success"]:
    print("\n✅ Executive presentation created successfully!")
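
Several figures in this prompt are typed by hand even though they follow from the four Q4 inputs. As a minimal sketch, the slide text can be derived from those inputs so it stays correct when the data changes; pct_change and bullets are hypothetical names.

```python
def pct_change(current, prior):
    """Hypothetical helper: percentage change from prior to current."""
    return (current - prior) / prior * 100


revenue, prior_revenue = 14_500_000, 12_300_000
net_income, prior_net_income = 1_878_750, 1_209_000

bullets = [
    f"Revenue: ${revenue / 1e6:.1f}M ({pct_change(revenue, prior_revenue):+.1f}% YoY)",
    f"Net Income: ${net_income / 1e6:.2f}M ({pct_change(net_income, prior_net_income):+.1f}% YoY)",
    f"Net Margin: {net_income / revenue * 100:.1f}%",  # net income as a share of revenue
]
print("\n".join(bullets))
# Revenue: $14.5M (+17.9% YoY)
# Net Income: $1.88M (+55.4% YoY)
# Net Margin: 13.0%
```

The + flag in the format spec prints the correct sign for a decline as well, whereas a literal + in the prompt would produce text like "+-3.0%".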

3. Use Case 2: Portfolio Analysis Workflow

Now let's shift our focus from company financials to investment portfolio analysis. In this section, we'll demonstrate how to create comprehensive portfolio analytics and investment committee presentations using the portfolio data we loaded earlier.

This workflow showcases:

  • Detailed portfolio performance analysis in Excel
  • Risk metrics and sector allocation visualization
  • Professional investment committee presentations
  • Data-driven rebalancing recommendations
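
The sample data ships with a precomputed Sharpe ratio and beta. If you bring your own portfolio, both can be estimated from periodic returns using their standard definitions. This is a sketch, not necessarily how the sample values were produced; the function names, the monthly frequency, the risk-free rate, and the return series are all assumptions.

```python
from math import sqrt
from statistics import fmean, stdev, variance


def sharpe_ratio(returns, risk_free_per_period=0.0, periods_per_year=12):
    """Annualized mean excess return divided by its sample standard deviation."""
    excess = [r - risk_free_per_period for r in returns]
    return fmean(excess) / stdev(excess) * sqrt(periods_per_year)


def beta(portfolio, benchmark):
    """Sample covariance with the benchmark divided by the benchmark's variance."""
    mean_p, mean_b = fmean(portfolio), fmean(benchmark)
    covariance = sum(
        (p - mean_p) * (b - mean_b) for p, b in zip(portfolio, benchmark)
    ) / (len(benchmark) - 1)
    return covariance / variance(benchmark)


# Hypothetical monthly returns and risk-free rate, as decimals (0.01 = 1%)
portfolio_returns = [0.012, -0.008, 0.021, 0.005, -0.004, 0.016]
benchmark_returns = [0.015, -0.012, 0.025, 0.004, -0.006, 0.020]
print(f"Sharpe: {sharpe_ratio(portfolio_returns, risk_free_per_period=0.003):.2f}")
print(f"Beta: {beta(portfolio_returns, benchmark_returns):.2f}")
```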

We'll start by creating an Excel workbook with portfolio analytics, then generate an investment committee presentation that summarizes our findings.

3.1 Portfolio Analysis Workbook

Before building the investment committee presentation, we analyze the portfolio data in detail. This Excel workbook is the foundation for our investment recommendations.

print("Creating portfolio analysis Excel workbook...")
print("This creates a focused 2-sheet portfolio analysis optimized for the Skills API.")
print("\n⏱️ Generation time: 1-2 minutes\n")
# Prepare portfolio data for the prompt
top_holdings = portfolio_df.nlargest(5, "market_value")
sector_allocation = portfolio_data["sector_allocation"]
portfolio_excel_prompt = f"""
Create a portfolio analysis Excel workbook with 2 sheets:
Sheet 1 - "Portfolio Overview":
Create a comprehensive holdings and performance table:
Section 1 - Holdings (top of sheet):
{portfolio_df[["ticker", "name", "shares", "current_price", "market_value", "unrealized_gain", "allocation_percent"]].head(10).to_string()}
Section 2 - Portfolio Summary:
- Total portfolio value: ${portfolio_data["total_value"]:,.2f}
- Total unrealized gain: ${portfolio_df["unrealized_gain"].sum():,.2f}
- Total Return: {portfolio_data["performance_metrics"]["total_return_percent"]:.1f}%
- YTD Return: {portfolio_data["performance_metrics"]["year_to_date_return"]:.1f}%
- Sharpe Ratio: {portfolio_data["performance_metrics"]["sharpe_ratio"]:.2f}
- Portfolio Beta: {portfolio_data["performance_metrics"]["beta"]:.2f}
Apply conditional formatting: green for gains, red for losses.
Add a bar chart showing top 5 holdings by value.
Sheet 2 - "Sector Analysis & Risk":
Create sector allocation and risk metrics:
Section 1 - Sector Allocation:
{json.dumps(sector_allocation, indent=2)}
Include a pie chart of sector allocation.
Section 2 - Key Risk Metrics:
- Portfolio Beta: {portfolio_data["performance_metrics"]["beta"]:.2f}
- Standard Deviation: {portfolio_data["performance_metrics"]["standard_deviation"]:.1f}%
- Value at Risk (95%): $62,500
- Maximum Drawdown: -12.3%
- Sharpe Ratio: {portfolio_data["performance_metrics"]["sharpe_ratio"]:.2f}
Section 3 - Rebalancing Recommendations:
- Reduce Technology from 20% to 18%
- Increase Healthcare from 8.7% to 10%
- Maintain current diversification
Apply professional formatting with clear sections and headers.
"""
# Create portfolio analysis Excel
portfolio_response, portfolio_results = create_skills_message(
    client,
    portfolio_excel_prompt,
    [{"type": "anthropic", "skill_id": "xlsx", "version": "latest"}],
    prefix="portfolio_analysis_",
)
print("\n" + "=" * 60)
print_download_summary(portfolio_results)
if len(portfolio_results) > 0 and portfolio_results[0]["success"]:
    print("\n✅ Portfolio analysis Excel created successfully!")
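
Value at Risk and maximum drawdown are hard-coded in this prompt. Given a history of portfolio values and returns, they could be computed instead. The sketch below uses historical-simulation VaR with a nearest-rank percentile, which is one common method and an assumption here (the notebook does not say how $62,500 was derived); the function names and sample series are hypothetical.

```python
from math import ceil


def max_drawdown(values):
    """Largest peak-to-trough decline, as a negative fraction (0.0 if none)."""
    peak, worst = values[0], 0.0
    for value in values:
        peak = max(peak, value)
        worst = min(worst, value / peak - 1)
    return worst


def historical_var(returns, portfolio_value, confidence=0.95):
    """Assumption: historical-simulation VaR with a nearest-rank percentile."""
    losses = sorted(-r for r in returns)  # smallest loss first
    rank = ceil(confidence * len(losses))
    return max(losses[rank - 1], 0.0) * portfolio_value


# Hypothetical data: 20 returns from -10% to +9%
sample_returns = [i / 100 for i in range(-10, 10)]
print(f"{max_drawdown([100, 120, 90, 130]):.1%}")  # -25.0%
print(f"${historical_var(sample_returns, 1000):,.0f}")  # $90
```

The VaR horizon equals the frequency of the returns (daily returns give a one-day VaR), so state it alongside the figure in the report.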

3.2 Investment Committee Presentation

With our detailed portfolio analysis complete, let's now create a professional presentation for the investment committee. This presentation will distill the key insights from our Excel analysis into a concise, visual format suitable for decision-makers.

The presentation will cover:

  • Portfolio performance summary with key metrics
  • Asset allocation and diversification analysis
  • Risk metrics and risk-adjusted returns
  • Strategic recommendations for rebalancing

print("Creating investment committee presentation...")
print("\n⏱️ Generation time: 1-2 minutes\n")
investment_deck_prompt = f"""
Create a 5-slide investment committee presentation:
Slide 1 - Title:
- Title: "Portfolio Review - Q4 2024"
- Subtitle: "{portfolio_data["portfolio_name"]}"
- Date: January 2025
- Portfolio Value: ${portfolio_data["total_value"]:,.0f}
Slide 2 - Portfolio Overview:
- Title: "Portfolio Performance Summary"
- Two-column layout:
Left - Key Metrics:
• Total Value: ${portfolio_data["total_value"]:,.0f}
• YTD Return: +{portfolio_data["performance_metrics"]["year_to_date_return"]:.1f}%
• Total Return: ${portfolio_data["performance_metrics"]["total_return"]:,.0f}
• Sharpe Ratio: {portfolio_data["performance_metrics"]["sharpe_ratio"]:.2f}
Right - Bar chart of top 5 holdings by value:
{", ".join([f"{h['ticker']}: ${h['market_value']:,.0f}" for h in top_holdings.to_dict("records")])}
Slide 3 - Sector Allocation:
- Title: "Asset Allocation & Diversification"
- Pie chart showing:
Technology: {sector_allocation["Technology"]:.1f}%
Financials: {sector_allocation["Financials"]:.1f}%
Healthcare: {sector_allocation["Healthcare"]:.1f}%
Consumer: {sector_allocation["Consumer Discretionary"] + sector_allocation["Consumer Staples"]:.1f}%
Fixed Income: {sector_allocation["Bonds"]:.1f}%
Cash: {sector_allocation["Cash"]:.1f}%
Slide 4 - Risk Analysis:
- Title: "Risk Metrics & Analysis"
- Content:
Risk Indicators:
• Portfolio Beta: {portfolio_data["performance_metrics"]["beta"]:.2f} (lower market risk)
• Standard Deviation: {portfolio_data["performance_metrics"]["standard_deviation"]:.1f}%
• Maximum Drawdown: -12.3%
• Value at Risk (95%): $62,500
Risk-Adjusted Performance:
• Sharpe Ratio: {portfolio_data["performance_metrics"]["sharpe_ratio"]:.2f} (excellent)
• Alpha Generation: +2.3% vs benchmark
Slide 5 - Recommendations:
- Title: "Strategic Recommendations"
- Bullet points:
✓ Maintain current allocation - well diversified
✓ Consider profit-taking in Technology (20% → 18%)
✓ Increase Healthcare allocation (8.7% → 10%)
✓ Monitor bond duration given rate environment
✓ Rebalance quarterly to maintain targets
Use professional investment presentation design.
"""
# Create investment committee deck
investment_response, investment_results = create_skills_message(
    client,
    investment_deck_prompt,
    [{"type": "anthropic", "skill_id": "pptx", "version": "latest"}],
    prefix="investment_committee_",
)
print("\n" + "=" * 60)
print_download_summary(investment_results)
if len(investment_results) > 0 and investment_results[0]["success"]:
    print("\n✅ Investment committee presentation created successfully!")
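
The recommendations are stated as percentages; a committee will usually also want the dollar amounts. A minimal sketch of that arithmetic follows, using the Technology and Healthcare targets from the slide. The rebalance_trades helper and the $1,000,000 portfolio value are hypothetical, and taxes and trading costs are ignored.

```python
def rebalance_trades(current_pct, target_pct, portfolio_value):
    """Hypothetical helper: dollars to buy (positive) or sell (negative) per sector."""
    return {
        sector: round((target - current_pct[sector]) / 100 * portfolio_value, 2)
        for sector, target in target_pct.items()
    }


trades = rebalance_trades(
    current_pct={"Technology": 20.0, "Healthcare": 8.7},
    target_pct={"Technology": 18.0, "Healthcare": 10.0},
    portfolio_value=1_000_000,  # Assumption: round number for illustration
)
unallocated = -sum(trades.values())  # sale proceeds not yet reinvested
print(trades)  # {'Technology': -20000.0, 'Healthcare': 13000.0}
print(f"Unallocated: ${unallocated:,.0f}")  # Unallocated: $7,000
```

The two moves do not net to zero: 0.7 percentage points of the portfolio are freed up and need a destination, such as cash or another sector.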

4. Use Case 3: Automated Reporting Pipeline

So far, we've created individual documents for specific purposes. Now let's chain multiple Skills in an automated workflow. This pipeline pattern suits production systems that generate several related documents from the same data source.

In this example, we'll create a complete reporting suite that:

  1. Analyzes data in Excel with calculations and charts
  2. Summarizes insights in a PowerPoint presentation
  3. Documents the process in a formal PDF report

Together, the three Skills cover a reporting task that would otherwise require multiple tools and manual coordination.

Key benefits of the pipeline approach:

  • Consistent data across all documents
  • Reduced total generation time
  • Token usage optimization
  • Scalable to multiple report types
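
Data consistency depends on how the prompts are written: the PowerPoint and PDF prompts in this pipeline repeat the same figures as literal text. One way to keep them aligned, sketched here, is to render the figures once from a single record. The metric_lines helper is hypothetical, the keys and values come from the pipeline prompts, and margin and churn are assumed to be stored as percentages.

```python
def metric_lines(quarter, bullet="-"):
    """Hypothetical helper: render one quarter's KPIs as prompt-ready bullet lines."""
    # Assumption: gross_margin and churn_rate are stored as percentages
    lines = [
        f"Revenue: ${quarter['revenue'] / 1e6:.1f}M",
        f"Customers: {quarter['customer_count']:,}",
        f"Gross Margin: {quarter['gross_margin']:.0f}%",
        f"Churn Rate: {quarter['churn_rate']:.1f}%",
    ]
    return "\n".join(f"{bullet} {line}" for line in lines)


q4 = {"revenue": 3_200_000, "customer_count": 850, "gross_margin": 72.0, "churn_rate": 2.8}

# Both prompts embed text rendered from the same record
slide_prompt = f"Show Q4 2024 metrics:\n{metric_lines(q4, bullet='•')}"
report_prompt = f"KEY METRICS\n{metric_lines(q4)}"
print(report_prompt)
# KEY METRICS
# - Revenue: $3.2M
# - Customers: 850
# - Gross Margin: 72%
# - Churn Rate: 2.8%
```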

ā±ļø Total expected time: 2-3 minutes for the complete pipeline

print("🔄 Starting Automated Reporting Pipeline")
print("=" * 60)
print("This will create a complete reporting suite:")
print("1. Excel analysis → 2. PowerPoint summary → 3. PDF documentation")
print("\n⏱️ Total pipeline time: 2-3 minutes\n")
# Track token usage across the pipeline
pipeline_tokens = {"input": 0, "output": 0}
# Step 1: Create Excel Analysis
print("Step 1/3: Creating Excel analysis with quarterly metrics...")
excel_pipeline_prompt = f"""
Create a quarterly business metrics Excel file:
Sheet 1 - "Quarterly KPIs":
Create a table with these quarterly metrics for 2024:
{
    json.dumps(
        [
            {
                k: v
                for k, v in q.items()
                if k in ["quarter", "revenue", "gross_margin", "customer_count", "churn_rate"]
            }
            for q in quarterly_metrics["quarters"]
        ],
        indent=2,
    )
}
Add:
- Quarter-over-quarter growth calculations
- Average and total rows
- Conditional formatting for trends
- Line chart showing revenue trend
- Column chart showing customer count
Sheet 2 - "YoY Comparison":
Compare Q4 2024 vs Q4 2023 for all metrics.
Calculate percentage changes and highlight improvements.
Professional formatting with headers and borders.
"""
excel_response, excel_results = create_skills_message(
    client,
    excel_pipeline_prompt,
    [{"type": "anthropic", "skill_id": "xlsx", "version": "latest"}],
    prefix="pipeline_1_metrics_",
    show_token_usage=False,
)
pipeline_tokens["input"] += excel_response.usage.input_tokens
pipeline_tokens["output"] += excel_response.usage.output_tokens
print(
    f"✓ Excel created - Tokens: {excel_response.usage.input_tokens} in, {excel_response.usage.output_tokens} out"
)
# Step 2: Create PowerPoint Summary
print("\nStep 2/3: Creating PowerPoint summary from metrics...")
ppt_pipeline_prompt = """
Create a 3-slide quarterly metrics summary presentation:
Slide 1:
- Title: "Q4 2024 Metrics Summary"
- Subtitle: "Automated Reporting Pipeline Demo"
Slide 2:
- Title: "Key Performance Indicators"
- Show Q4 2024 metrics:
• Revenue: $3.2M (+15% QoQ)
• Customers: 850 (+8.9% QoQ)
• Gross Margin: 72%
• Churn Rate: 2.8% (improved from 3.5%)
- Add a simple bar chart comparing Q3 vs Q4 revenue
Slide 3:
- Title: "Quarterly Trend Analysis"
- Line chart showing revenue growth Q1-Q4
- Key insight bullets:
• Consistent QoQ growth
• Customer acquisition accelerating
• Churn reduction successful
Clean, data-focused design.
"""
ppt_response, ppt_results = create_skills_message(
    client,
    ppt_pipeline_prompt,
    [{"type": "anthropic", "skill_id": "pptx", "version": "latest"}],
    prefix="pipeline_2_summary_",
    show_token_usage=False,
)
pipeline_tokens["input"] += ppt_response.usage.input_tokens
pipeline_tokens["output"] += ppt_response.usage.output_tokens
print(
    f"✓ PowerPoint created - Tokens: {ppt_response.usage.input_tokens} in, {ppt_response.usage.output_tokens} out"
)
# Step 3: Create PDF Documentation
print("\nStep 3/3: Creating PDF documentation...")
pdf_pipeline_prompt = """
Create a PDF document summarizing the quarterly reporting pipeline:
AUTOMATED REPORTING PIPELINE
Q4 2024 Results Documentation
EXECUTIVE SUMMARY
This document summarizes the Q4 2024 business metrics generated through
our automated reporting pipeline.
KEY METRICS
- Revenue: $3.2M (15% QoQ growth)
- Customer Base: 850 active customers
- Gross Margin: 72%
- Churn Rate: 2.8% (improved from 3.5%)
PIPELINE COMPONENTS
1. Data Processing: Quarterly metrics analyzed in Excel
2. Visualization: Key insights presented in PowerPoint
3. Documentation: Formal report generated in PDF
AUTOMATION BENEFITS
• Reduced reporting time by 90%
• Consistent format and quality
• Eliminated manual errors
• Scalable to multiple reports
NEXT STEPS
- Expand pipeline to include predictive analytics
- Add automated email distribution
- Implement real-time data feeds
Generated: January 2025
Pipeline Version: 1.0
Format as a professional technical document.
"""
pdf_response, pdf_results = create_skills_message(
client,
pdf_pipeline_prompt,
[{"type": "anthropic", "skill_id": "pdf", "version": "latest"}],
prefix="pipeline_3_documentation_",
show_token_usage=False,
)
pipeline_tokens["input"] += pdf_response.usage.input_tokens
pipeline_tokens["output"] += pdf_response.usage.output_tokens
print(
f"āœ“ PDF created - Tokens: {pdf_response.usage.input_tokens} in, {pdf_response.usage.output_tokens} out"
)
# Pipeline Summary
print("\n" + "=" * 60)
print("šŸŽÆ PIPELINE COMPLETE!")
print("=" * 60)
print("\nšŸ“Š Pipeline Token Usage Summary:")
print(f" Total Input Tokens: {pipeline_tokens['input']:,}")
print(f" Total Output Tokens: {pipeline_tokens['output']:,}")
print(f" Total Tokens: {pipeline_tokens['input'] + pipeline_tokens['output']:,}")
print(f" Average per document: {(pipeline_tokens['input'] + pipeline_tokens['output']) // 3:,}")
print("\nšŸ“ Generated Files:")
all_results = excel_results + ppt_results + pdf_results
for i, result in enumerate(all_results, 1):
if result["success"]:
print(f" {i}. {os.path.basename(result['output_path'])} ({result['size'] / 1024:.1f} KB)")
print("\nāœ… Automated reporting pipeline executed successfully!")
print(" All three documents created and linked in workflow.")
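
The three steps share the same call, tally, and check structure, so they can be expressed as data and run in a loop. This is a minimal sketch: run_pipeline and fake_step are hypothetical names, and fake_step is an offline stub with made-up token counts that mimics the (response, results) pair returned by create_skills_message.

```python
from types import SimpleNamespace


def run_pipeline(steps, run_step):
    """Hypothetical runner: execute (name, skill_id, prompt) steps in order."""
    tokens = {"input": 0, "output": 0}
    files = []
    for name, skill_id, prompt in steps:
        skills = [{"type": "anthropic", "skill_id": skill_id, "version": "latest"}]
        response, results = run_step(prompt, skills, prefix=f"{name}_")
        tokens["input"] += response.usage.input_tokens
        tokens["output"] += response.usage.output_tokens
        # Stop early so later steps do not spend tokens after a failure
        if not results or not all(r["success"] for r in results):
            raise RuntimeError(f"Step {name!r} did not produce its files")
        files.extend(r["output_path"] for r in results)
    return tokens, files


def fake_step(prompt, skills, prefix=""):
    """Offline stub; the token counts and file name are made up."""
    usage = SimpleNamespace(input_tokens=100, output_tokens=50)
    path = f"{prefix}out.{skills[0]['skill_id']}"
    return SimpleNamespace(usage=usage), [{"success": True, "output_path": path}]


steps = [("metrics", "xlsx", "prompt 1"), ("summary", "pptx", "prompt 2")]
tokens, files = run_pipeline(steps, fake_step)
print(tokens)  # {'input': 200, 'output': 100}
print(files)  # ['metrics_out.xlsx', 'summary_out.pptx']
```

To run it against the API, pass functools.partial(create_skills_message, client, show_token_usage=False) as run_step. Adding a report type then means adding one tuple to steps.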

Summary & Next Steps

What We've Accomplished

In this notebook, you've learned how to:

āœ… Financial Dashboard Creation

  • Built multi-sheet Excel models with formulas and charts
  • Generated executive PowerPoint presentations
  • Created professional PDF reports

āœ… Portfolio Analysis

  • Developed portfolio analytics workbooks
  • Created investment committee presentations
  • Implemented risk metrics and rebalancing tools

āœ… Automated Pipelines

  • Chained multiple document formats
  • Optimized token usage
  • Built production-ready patterns

Key Takeaways

  1. Skills simplify financial document creation - Documents that would take hours to build manually are generated in minutes
  2. Skills are token-efficient - They use ~90% fewer tokens than manual instructions
  3. Quality is professional-grade - Documents arrive formatted for business use
  4. Automation is straightforward - Sequential Skill calls are enough to build multi-document workflows

Continue Your Learning

📚 Next: Notebook 3 - Custom Skills Development

  • Build your own specialized financial skills
  • Create company-specific templates
  • Implement advanced automation

Try These Experiments

  1. Modify the financial dashboard to include your own metrics
  2. Create a custom portfolio with different asset classes
  3. Build a pipeline for your specific reporting needs
  4. Experiment with complexity to understand generation times
  5. Track token usage across different document types
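
For the last two experiments, a small log can record generation time and token usage per document type. In this sketch, UsageLog and fake_call are hypothetical names, and fake_call is an offline stub with made-up token counts standing in for a call to create_skills_message.

```python
import time
from collections import defaultdict
from statistics import fmean
from types import SimpleNamespace


class UsageLog:
    """Hypothetical log of (seconds, total tokens) per document type."""

    def __init__(self):
        self.runs = defaultdict(list)

    def timed(self, doc_type, call):
        """Run call(), which must return (response, results), and record its cost."""
        start = time.perf_counter()
        response, results = call()
        elapsed = time.perf_counter() - start
        total = response.usage.input_tokens + response.usage.output_tokens
        self.runs[doc_type].append((elapsed, total))
        return response, results

    def summary(self):
        return {
            doc_type: {
                "runs": len(runs),
                "avg_seconds": fmean(seconds for seconds, _ in runs),
                "avg_tokens": fmean(total for _, total in runs),
            }
            for doc_type, runs in self.runs.items()
        }


def fake_call(input_tokens, output_tokens):
    """Offline stub; the token counts are made up."""
    usage = SimpleNamespace(input_tokens=input_tokens, output_tokens=output_tokens)
    return SimpleNamespace(usage=usage), []


log = UsageLog()
log.timed("xlsx", lambda: fake_call(100, 50))
log.timed("xlsx", lambda: fake_call(200, 50))
print(log.summary()["xlsx"]["avg_tokens"])  # 200.0
```

Generation times vary between runs, so average several runs per document type before drawing conclusions.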
