Claude Cookbook

Building custom Skills for Claude

Create, deploy, and manage custom skills extending Claude with specialized organizational workflows.

Alex Notov
@zealoushacker
Published on October 15, 2025

Learn how to create, deploy, and manage custom skills to extend Claude's capabilities with your organization's specialized knowledge and workflows.

Table of Contents

  1. Introduction & Setup
  2. Understanding Custom Skills Architecture
  3. Example 1: Financial Ratio Calculator
  4. Example 2: Company Brand Guidelines
  5. Example 3: Financial Modeling Suite
  6. Skill Management & Versioning
  7. Best Practices & Production Tips
  8. Next Steps

1. Introduction & Setup

What are Custom Skills?

Custom skills are specialized expertise packages you create to teach Claude your organization's unique workflows, domain knowledge, and best practices. Unlike Anthropic's pre-built skills (Excel, PowerPoint, PDF), custom skills allow you to:

  • Codify organizational knowledge - Capture your team's specific methodologies
  • Ensure consistency - Apply the same standards across all interactions
  • Automate complex workflows - Chain together multi-step processes
  • Maintain intellectual property - Keep proprietary methods secure

Key Benefits

Benefit              Description
------------------   --------------------------------------------------------
Expertise at Scale   Deploy specialized knowledge to every Claude interaction
Version Control      Track changes and roll back if needed
Composability        Combine multiple skills for complex tasks
Privacy              Your skills remain private to your organization

Prerequisites

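Before starting, ensure you have:

  • An Anthropic API key, stored as ANTHROPIC_API_KEY in ../.env (copy ../.env.example as a starting point)
  • The anthropic and python-dotenv packages installed
  • The file_utils module and the custom_skills/ directory in the notebook's parent directory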

Environment Setup

Let's set up our environment and import necessary libraries:

import os
import sys
from pathlib import Path
from typing import Any
# Add parent directory for imports
sys.path.insert(0, str(Path.cwd().parent))
from anthropic import Anthropic
from anthropic.lib import files_from_dir
from dotenv import load_dotenv
# Import our utilities
from file_utils import (
download_all_files,
extract_file_ids,
print_download_summary,
)
# We'll create skill_utils later in this notebook
# from skill_utils import (
# create_skill,
# list_skills,
# delete_skill,
# test_skill
# )
# Load environment variables
load_dotenv(Path.cwd().parent / ".env")
API_KEY = os.getenv("ANTHROPIC_API_KEY")
MODEL = os.getenv("ANTHROPIC_MODEL", "claude-sonnet-5-5")
if not API_KEY:
raise ValueError(
"ANTHROPIC_API_KEY not found. Copy ../.env.example to ../.env and add your API key."
)
# Initialize client (the Skills API is GA in SDK 2.x: client.skills needs no beta header)
client = Anthropic(api_key=API_KEY)
# Setup directories
SKILLS_DIR = Path.cwd().parent / "custom_skills"
OUTPUT_DIR = Path.cwd().parent / "outputs"
OUTPUT_DIR.mkdir(exist_ok=True)
print("✓ API key loaded")
print(f"✓ Using model: {MODEL}")
print(f"✓ Custom skills directory: {SKILLS_DIR}")
print(f"✓ Output directory: {OUTPUT_DIR}")
print("\n📝 Skills API ready for skill management")

2. Understanding Custom Skills Architecture

Skill Structure

Every custom skill follows this directory structure:

skill_name/
├── SKILL.md           # REQUIRED: Instructions with YAML frontmatter
├── *.md               # Optional: Any additional .md files (documentation, guides)
├── scripts/           # Optional: Executable code
│   ├── process.py
│   └── utils.js
└── resources/         # Optional: Templates, data files
    └── template.xlsx

Important:

  • SKILL.md is the ONLY required file - everything else is optional
  • Multiple .md files allowed - You can have any number of markdown files in the top-level folder
  • All .md files are loaded - Not just SKILL.md and REFERENCE.md, but any .md file you include
  • Organize as needed - Use multiple .md files to structure complex documentation
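
The layout is simple enough to generate. Here is a minimal sketch that creates the required SKILL.md plus the two optional folders. The scaffold_skill helper and the "meeting-notes" skill are hypothetical names used only for illustration.

```python
import tempfile
from pathlib import Path


def scaffold_skill(parent: Path, name: str, description: str) -> Path:
    """Create a skill directory skeleton (hypothetical helper, not part of the SDK)."""
    root = parent / name
    # Optional folders: drop them if the skill is markdown-only
    (root / "scripts").mkdir(parents=True, exist_ok=True)
    (root / "resources").mkdir(exist_ok=True)
    # SKILL.md is the only required file: YAML frontmatter followed by instructions
    skill_md = f"---\nname: {name}\ndescription: {description}\n---\n\n# Instructions\n"
    (root / "SKILL.md").write_text(skill_md, encoding="utf-8")
    return root


# Build a throwaway example in a temporary directory ("meeting-notes" is a made-up skill)
with tempfile.TemporaryDirectory() as tmp:
    skill_dir = scaffold_skill(Path(tmp), "meeting-notes", "Formats meeting notes.")
    layout = sorted(p.name for p in skill_dir.iterdir())
    print(layout)  # ['SKILL.md', 'resources', 'scripts']
```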

📖 Read our engineering blog post on Equipping agents for the real world with Skills

Skills Are Not Just Markdown

[Figure: Skills Can Include Scripts and Files]

Skills can bundle various file types:

  • Markdown files: Instructions and documentation (SKILL.md, REFERENCE.md, etc.)
  • Scripts: Python, JavaScript, or other executable code for complex operations
  • Templates: Pre-built files that can be customized (Excel templates, document templates)
  • Resources: Supporting data files, configuration, or assets

SKILL.md Requirements

The SKILL.md file must include:

  1. YAML Frontmatter (name: up to 64 characters, description: up to 1,024 characters)

    • name: Lowercase alphanumeric with hyphens (required)
    • description: Brief description of what the skill does (required)
  2. Instructions (markdown format)

    • Clear guidance for Claude
    • Examples of usage
    • Any constraints or rules
    • Recommended: Keep under 5,000 tokens
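
These requirements can be checked locally before uploading. The sketch below is a rough pre-upload check, not the API's own validation. It assumes flat "key: value" frontmatter (no nested YAML) and estimates tokens at about 2.5 characters each. The check_skill_md function and the sample skill are hypothetical.

```python
import re

NAME_PATTERN = re.compile(r"[a-z0-9-]{1,64}")  # lowercase alphanumeric with hyphens
MAX_DESCRIPTION_CHARS = 1024
MAX_BODY_TOKENS = 5000
CHARS_PER_TOKEN = 2.5  # rough average for the current tokenizer, not a real token count


def check_skill_md(text: str) -> list[str]:
    """Return a list of problems found in a SKILL.md file (hypothetical helper)."""
    match = re.match(r"---\n(.*?)\n---\n(.*)", text, re.DOTALL)
    if not match:
        return ["missing YAML frontmatter"]
    header, body = match.groups()

    # Assumption: frontmatter contains only flat "key: value" lines
    fields = {}
    for line in header.splitlines():
        key, sep, value = line.partition(":")
        if sep:
            fields[key.strip()] = value.strip()

    problems = []
    if not NAME_PATTERN.fullmatch(fields.get("name", "")):
        problems.append("invalid name")
    if not 0 < len(fields.get("description", "")) <= MAX_DESCRIPTION_CHARS:
        problems.append("invalid description")
    if len(body) / CHARS_PER_TOKEN > MAX_BODY_TOKENS:
        problems.append("instructions may exceed 5,000 tokens")
    return problems


# A made-up SKILL.md that satisfies every check
SAMPLE = """---
name: summarizing-reports
description: Summarizes quarterly reports in a fixed three-section format.
---
# Instructions
Always produce Summary, Risks, and Next Steps sections.
"""

print(check_skill_md(SAMPLE))  # []
print(check_skill_md(SAMPLE.replace("summarizing-reports", "My_Skill")))  # ['invalid name']
```

For frontmatter with lists or multi-line values, swap the hand-rolled parsing for a real YAML parser.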

Additional Documentation Files

You can include multiple markdown files for better organization:

skill_name/
├── SKILL.md             # Main instructions (required)
├── REFERENCE.md         # API reference (optional)
├── EXAMPLES.md          # Usage examples (optional)
├── TROUBLESHOOTING.md   # Common issues (optional)
└── CHANGELOG.md         # Version history (optional)

All .md files in the root directory will be available to Claude when the skill is loaded.

Bundled Files Example

[Figure: Bundled Files in Skills]

This example shows how Skills can bundle multiple files:

  • SKILL.md: Contains the main instructions with colors, typography, and sections
  • slide-decks.md: Additional documentation for specific use cases
  • Scripts and resources: Can be referenced and used during skill execution

Progressive Disclosure

Skills load in three stages to optimize token usage:

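Stage             Content              Size Budget                                      When Loaded
---------------   ------------------   ----------------------------------------------   ----------------
1. Metadata       Name & description   name: max 64 chars, description: max 1,024 chars   Always visible
2. Instructions   All .md files        Under 5,000 tokens recommended                   When relevant
3. Resources      Scripts & files      As needed                                        During execution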
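
A toy model makes the three stages concrete. This is only an illustration of the idea, not how Claude works internally: simple keyword overlap stands in for Claude's judgment of relevance, and the Skill class, build_context function, and file contents are all hypothetical.

```python
from dataclasses import dataclass, field


@dataclass
class Skill:
    """Hypothetical in-memory model of a skill."""

    name: str
    description: str
    instructions: str
    resources: dict[str, str] = field(default_factory=dict)


def build_context(skills: list[Skill], request: str, needed_files: list[str]) -> list[str]:
    """Collect what would enter the context window for one request."""
    # Stage 1: metadata for every skill is always visible
    context = [f"{s.name}: {s.description}" for s in skills]
    words = set(request.lower().split())
    for skill in skills:
        # Assumption: keyword overlap stands in for Claude's relevance decision
        if words & set(skill.description.lower().split()):
            # Stage 2: instructions load only for relevant skills
            context.append(skill.instructions)
            # Stage 3: resources load only when execution asks for them
            context.extend(skill.resources[f] for f in needed_files if f in skill.resources)
    return context


skills = [
    Skill("ratios", "calculates financial ratios", "RATIO STEPS", {"calc.py": "CALC CODE"}),
    Skill("brand", "applies brand colors", "BRAND RULES", {"logo.md": "LOGO RULES"}),
]
context = build_context(skills, "compute financial ratios", ["calc.py"])
print(context[2:])  # ['RATIO STEPS', 'CALC CODE']
```

The unused brand skill costs only its one-line metadata entry, which is why many skills can be installed without inflating every request.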

API Workflow

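# 1. Create the skill from a local directory
skill = client.skills.create(
    display_name="My Skill",
    files=files_from_dir("path/to/skill"),
)

# 2. Attach it to a message request; skills run through the code execution tool
response = client.beta.messages.create(
    model=MODEL,
    max_tokens=4096,
    container={
        "skills": [{
            "type": "custom",
            "skill_id": skill.id,
            "version": "latest",
        }]
    },
    tools=[{"type": "code_execution_20250825", "name": "code_execution"}],
    messages=[{"role": "user", "content": "Your prompt here"}],  # placeholder prompt
    betas=[
        "code-execution-2025-08-25",
        "files-api-2025-04-14",
        "skills-2025-10-02",
    ],
)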

Best Practices

For guidance on skill design and production use, see Section 7, Best Practices & Production Tips.

Create Skill Utility Functions

Let's create helper functions for skill management:

def create_skill(client: Anthropic, skill_path: str, display_name: str) -> dict[str, Any]:
"""
Create a new custom skill from a directory.
Args:
client: Anthropic client instance
skill_path: Path to skill directory
display_name: Human-readable skill name
Returns:
Dictionary with skill_id, version, and metadata
"""
try:
# Create skill using files_from_dir
skill = client.skills.create(display_name=display_name, files=files_from_dir(skill_path))
return {
"success": True,
"skill_id": skill.id,
"display_name": skill.display_name,
"latest_version_id": skill.latest_version_id,
"created_at": skill.created_at,
"source": skill.source,
}
except Exception as e:
return {"success": False, "error": str(e)}
def list_custom_skills(client: Anthropic) -> list[dict[str, Any]]:
"""
List all custom skills in the workspace.
Returns:
List of skill dictionaries
"""
try:
skills_response = client.skills.list(source="custom")
skills = []
for skill in skills_response.data:
skills.append(
{
"skill_id": skill.id,
"display_name": skill.display_name,
"latest_version_id": skill.latest_version_id,
"created_at": skill.created_at,
"updated_at": skill.updated_at,
}
)
return skills
except Exception as e:
print(f"Error listing skills: {e}")
return []
def delete_skill(client: Anthropic, skill_id: str) -> bool:
"""
Delete a custom skill and all its versions.
Args:
client: Anthropic client
skill_id: ID of skill to delete
Returns:
True if successful, False otherwise
"""
try:
# Deleting a skill also deletes all of its versions
client.skills.delete(skill_id)
return True
except Exception as e:
print(f"Error deleting skill: {e}")
return False
def test_skill(
client: Anthropic,
skill_id: str,
test_prompt: str,
model: str = "claude-sonnet-5-5",
) -> Any:
"""
Test a custom skill with a prompt.
Args:
client: Anthropic client
skill_id: ID of skill to test
test_prompt: Prompt to test the skill
model: Model to use for testing
Returns:
Response from Claude
"""
response = client.beta.messages.create(
model=model,
max_tokens=4096,
container={"skills": [{"type": "custom", "skill_id": skill_id, "version": "latest"}]},
tools=[{"type": "code_execution_20250825", "name": "code_execution"}],
messages=[{"role": "user", "content": test_prompt}],
betas=[
"code-execution-2025-08-25",
"files-api-2025-04-14",
"skills-2025-10-02",
],
)
return response
print("✓ Skill utility functions defined")
print(" - create_skill()")
print(" - list_custom_skills()")
print(" - delete_skill()")
print(" - test_skill()")

Check Existing Custom Skills

Before uploading anything, let's see whether custom skills already exist in your workspace.

⚠️ Important: Clean Up Existing Skills Before Starting

If you're re-running this notebook, skills from a previous session may still exist. Two skills cannot share the same display name, so you have three options:

  1. Delete existing skills (recommended for testing) - Start from a clean slate
  2. Use different display names - Add timestamps or version numbers to names
  3. Update existing skills with new versions - See Skill Management & Versioning section
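
Option 2 can be sketched as a small helper that appends a UTC timestamp only when the name is already taken. The unique_display_name function and the timestamp format are assumptions for illustration.

```python
from datetime import datetime, timezone
from typing import Optional


def unique_display_name(base: str, existing: set[str], now: Optional[datetime] = None) -> str:
    """Return base unchanged if it is free, otherwise add a timestamp (hypothetical helper)."""
    if base not in existing:
        return base
    now = now or datetime.now(timezone.utc)
    # Assumed format: YYYYMMDD-HHMMSS, which sorts chronologically
    return f"{base} {now:%Y%m%d-%H%M%S}"


taken = {"Financial Ratio Analyzer"}
fixed_time = datetime(2025, 10, 15, 9, 30, 0, tzinfo=timezone.utc)  # fixed for a repeatable demo
name = unique_display_name("Financial Ratio Analyzer", taken, fixed_time)
print(name)  # Financial Ratio Analyzer 20251015-093000
```

Keep in mind that this notebook's conflict check and cleanup function match display names exactly, so timestamped skills have to be deleted by ID.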

Let's check for and optionally clean up existing skills:

# Check for existing skills that might conflict
existing_skills = list_custom_skills(client)
skill_titles_to_create = [
    "Financial Ratio Analyzer",
    "Corporate Brand Guidelines",
    "Financial Modeling Suite",
]
conflicting_skills = []

if existing_skills:
    print(f"Found {len(existing_skills)} existing custom skill(s):")
    for skill in existing_skills:
        print(f"  - {skill['display_name']} (ID: {skill['skill_id']})")
        if skill["display_name"] in skill_titles_to_create:
            conflicting_skills.append(skill)

    if conflicting_skills:
        print(
            f"\n⚠️ Found {len(conflicting_skills)} skill(s) that will conflict with this notebook:"
        )
        for skill in conflicting_skills:
            print(f"  - {skill['display_name']} (ID: {skill['skill_id']})")

        print("\n" + "=" * 70)
        print("To clean up these skills and start fresh, uncomment and run:")
        print("=" * 70)
        print("\n# UNCOMMENT THE LINES BELOW TO DELETE CONFLICTING SKILLS:")
        print("# for skill in conflicting_skills:")
        print("#     if delete_skill(client, skill['skill_id']):")
        print("#         print(f\"✅ Deleted: {skill['display_name']}\")")
        print("#     else:")
        print("#         print(f\"❌ Failed to delete: {skill['display_name']}\")")

        # for skill in conflicting_skills:
        #     if delete_skill(client, skill['skill_id']):
        #         print(f"✅ Deleted: {skill['display_name']}")
        #     else:
        #         print(f"❌ Failed to delete: {skill['display_name']}")
    else:
        print("\n✅ No conflicting skills found. Ready to proceed!")
else:
    print("✅ No existing custom skills found. Ready to create new ones!")

3. Example 1: Financial Ratio Calculator

Let's create our first custom skill: a financial ratio calculator that analyzes a company's financial health.

Skill Overview

The Financial Ratio Calculator skill will:

  • Calculate key financial ratios (ROE, P/E, Current Ratio, etc.)
  • Interpret ratios with industry context
  • Generate formatted reports
  • Work with various data formats (CSV, JSON, text)

Upload the Financial Analyzer Skill

Now let's upload our financial analyzer skill to Claude:

# Upload the Financial Analyzer skill
financial_skill_path = SKILLS_DIR / "analyzing-financial-statements"

if financial_skill_path.exists():
    print("Uploading Financial Analyzer skill...")
    result = create_skill(client, str(financial_skill_path), "Financial Ratio Analyzer")

    if result["success"]:
        financial_skill_id = result["skill_id"]
        print("✅ Skill uploaded successfully!")
        print(f"   Skill ID: {financial_skill_id}")
        print(f"   Version: {result['latest_version_id']}")
        print(f"   Created: {result['created_at']}")
    else:
        print(f"❌ Upload failed: {result['error']}")
        if "already exists" in str(result["error"]) or "cannot reuse" in str(result["error"]):
            print("\n💡 Solution: A skill with this name already exists.")
            print("   Run the 'Clean Up Existing Skills' cell above to delete it first,")
            print("   or change the display_name to something unique.")
else:
    print(f"⚠️ Skill directory not found: {financial_skill_path}")
    print(
        "Please ensure the custom_skills directory contains the analyzing-financial-statements folder."
    )

Test the Financial Analyzer Skill

Let's test the skill with sample financial data:

# Test the Financial Analyzer skill
if "financial_skill_id" in locals():
    test_prompt = """
    Calculate financial ratios for this company:

    Income Statement:
    - Revenue: $1,000M
    - EBITDA: $200M
    - Net Income: $120M

    Balance Sheet:
    - Total Assets: $2,000M
    - Current Assets: $500M
    - Current Liabilities: $300M
    - Total Debt: $400M
    - Shareholders Equity: $1,200M

    Market Data:
    - Share Price: $50
    - Shares Outstanding: 100M

    Please calculate key ratios and provide analysis.
    """

    print("Testing Financial Analyzer skill...")
    response = test_skill(client, financial_skill_id, test_prompt)

    # Print response
    for content in response.content:
        if content.type == "text":
            print(content.text)
else:
    print("⚠️ Please upload the Financial Analyzer skill first (run the previous cell)")
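
To sanity-check Claude's answer, you can compute the main ratios from the same sample figures. This sketch uses the standard textbook definitions with period-end balances; the skill's own scripts may define some ratios differently, and the key_ratios function and its field names are hypothetical.

```python
def key_ratios(d: dict[str, float]) -> dict[str, float]:
    """Compute common ratios from period-end figures (hypothetical helper)."""
    eps = d["net_income"] / d["shares"]  # earnings per share
    ratios = {
        "current_ratio": d["current_assets"] / d["current_liabilities"],
        "debt_to_equity": d["debt"] / d["equity"],
        "roe": d["net_income"] / d["equity"],
        "roa": d["net_income"] / d["assets"],
        "net_margin": d["net_income"] / d["revenue"],
        "ebitda_margin": d["ebitda"] / d["revenue"],
        "eps": eps,
        "pe_ratio": d["price"] / eps,
    }
    return {name: round(value, 2) for name, value in ratios.items()}


# Figures from the test prompt, in $M (price in $, shares in millions)
sample = {
    "revenue": 1000, "ebitda": 200, "net_income": 120,
    "assets": 2000, "current_assets": 500, "current_liabilities": 300,
    "debt": 400, "equity": 1200, "price": 50, "shares": 100,
}
ratios = key_ratios(sample)
print(ratios["current_ratio"], ratios["roe"], ratios["pe_ratio"])  # 1.67 0.1 41.67
```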

4. Example 2: Company Brand Guidelines

Now let's create a skill that ensures all documents follow corporate brand standards.

Skill Overview

The Brand Guidelines skill will:

  • Apply consistent colors, fonts, and layouts
  • Ensure logo placement and usage
  • Maintain professional tone and messaging
  • Work across all document types (Excel, PowerPoint, PDF)

# Upload the Brand Guidelines skill
brand_skill_path = SKILLS_DIR / "applying-brand-guidelines"

if brand_skill_path.exists():
    print("Uploading Brand Guidelines skill...")
    result = create_skill(client, str(brand_skill_path), "Corporate Brand Guidelines")

    if result["success"]:
        brand_skill_id = result["skill_id"]
        print("✅ Skill uploaded successfully!")
        print(f"   Skill ID: {brand_skill_id}")
        print(f"   Version: {result['latest_version_id']}")
    else:
        print(f"❌ Upload failed: {result['error']}")
        if "already exists" in str(result["error"]) or "cannot reuse" in str(result["error"]):
            print("\n💡 Solution: A skill with this name already exists.")
            print("   Run the 'Clean Up Existing Skills' cell above to delete it first,")
            print("   or change the display_name to something unique.")
else:
    print(f"⚠️ Skill directory not found: {brand_skill_path}")

Test Brand Guidelines with Document Creation

Let's test the brand skill by creating a branded PowerPoint presentation:

# Test Brand Guidelines skill with PowerPoint creation
if "brand_skill_id" in locals():
    # Combine brand skill with Anthropic's pptx skill
    response = client.beta.messages.create(
        model=MODEL,
        max_tokens=4096,
        container={
            "skills": [
                {"type": "custom", "skill_id": brand_skill_id, "version": "latest"},
                {"type": "anthropic", "skill_id": "pptx", "version": "latest"},
            ]
        },
        tools=[{"type": "code_execution_20250825", "name": "code_execution"}],
        messages=[
            {
                "role": "user",
                "content": """Create a 3-slide PowerPoint presentation following Acme Corporation brand guidelines:

                Slide 1: Title slide for "Q4 2025 Results"
                Slide 2: Revenue Overview with a chart showing Q1-Q4 growth
                Slide 3: Key Achievements (3 bullet points)

                Apply all brand colors, fonts, and formatting standards.
                """,
            }
        ],
        betas=[
            "code-execution-2025-08-25",
            "files-api-2025-04-14",
            "skills-2025-10-02",
        ],
    )

    print("Response from Claude:")
    for content in response.content:
        if content.type == "text":
            print((content.text[:500] + "...") if len(content.text) > 500 else content.text)

    # Download generated file
    file_ids = extract_file_ids(response)
    if file_ids:
        results = download_all_files(
            client, response, output_dir=str(OUTPUT_DIR), prefix="branded_"
        )
        print_download_summary(results)
else:
    print("⚠️ Please upload the Brand Guidelines skill first")
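
The composition in this cell happens entirely in the container parameter: each entry names a skill's type, ID, and version. If you combine skills often, a small builder avoids repeating that structure. The build_container function and the skill ID below are hypothetical; the dictionary shape mirrors the one used in this notebook.

```python
def build_container(custom_ids: list[str], anthropic_ids: list[str]) -> dict:
    """Build the container argument for a multi-skill request (hypothetical helper)."""
    # Custom skills first, then Anthropic's pre-built skills, all at their latest version
    entries = [("custom", sid) for sid in custom_ids]
    entries += [("anthropic", sid) for sid in anthropic_ids]
    return {
        "skills": [
            {"type": kind, "skill_id": sid, "version": "latest"} for kind, sid in entries
        ]
    }


# "skill_example_brand" is a placeholder for the ID returned by create_skill()
container = build_container(["skill_example_brand"], ["pptx"])
print([s["type"] for s in container["skills"]])  # ['custom', 'anthropic']
```

The result can be passed as container=build_container([brand_skill_id], ["pptx"]) in client.beta.messages.create().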

5. Example 3: Financial Modeling Suite

Let's create our most advanced skill: a financial modeling suite for valuation and risk analysis.

Skill Overview

The Financial Modeling Suite skill provides:

  • DCF Valuation: Complete discounted cash flow models
  • Sensitivity Analysis: Test impact of variables on valuation
  • Monte Carlo Simulation: Risk modeling with probability distributions
  • Scenario Planning: Best/base/worst case analysis

This demonstrates a multi-file skill with complex calculations and professional-grade financial modeling.
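
To show how DCF valuation and Monte Carlo simulation fit together, here is a minimal sketch, not the skill's actual dcf_model.py. It discounts projected cash flows, adds a Gordon growth terminal value, and then resamples WACC and terminal growth many times. The cash flows, the uniform distributions, and their ranges are made-up assumptions.

```python
import random
import statistics


def enterprise_value(cash_flows: list[float], wacc: float, growth: float) -> float:
    """Present value of the cash flows plus a Gordon growth terminal value."""
    if wacc <= growth:
        raise ValueError("WACC must exceed terminal growth")
    # Discount each year-end cash flow back to today
    pv_flows = sum(cf / (1 + wacc) ** t for t, cf in enumerate(cash_flows, start=1))
    # Terminal value at the final year, assuming perpetual growth afterwards
    terminal = cash_flows[-1] * (1 + growth) / (wacc - growth)
    return pv_flows + terminal / (1 + wacc) ** len(cash_flows)


def simulate(cash_flows: list[float], trials: int = 10_000, seed: int = 0) -> list[float]:
    """Monte Carlo: revalue the company under randomly drawn inputs."""
    rng = random.Random(seed)  # fixed seed for repeatable runs
    # Assumed ranges: WACC in 8-12%, terminal growth in 2-4%
    return [
        enterprise_value(cash_flows, rng.uniform(0.08, 0.12), rng.uniform(0.02, 0.04))
        for _ in range(trials)
    ]


flows = [100.0, 110.0, 120.0, 130.0, 140.0]  # hypothetical free cash flows in $M
cuts = statistics.quantiles(simulate(flows), n=20)  # cut points in 5% steps
p5, p50, p95 = cuts[0], cuts[9], cuts[18]
print(f"EV 5th / 50th / 95th percentile: {p5:,.0f} / {p50:,.0f} / {p95:,.0f}")
```

The 5th, 50th, and 95th percentiles give one possible reading of worst, base, and best cases.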

Upload the Financial Modeling Suite

First, upload the financial modeling skill:

# Upload the Financial Modeling Suite skill
modeling_skill_path = SKILLS_DIR / "creating-financial-models"

if modeling_skill_path.exists():
    print("Uploading Financial Modeling Suite skill...")
    result = create_skill(client, str(modeling_skill_path), "Financial Modeling Suite")

    if result["success"]:
        modeling_skill_id = result["skill_id"]
        print("✅ Skill uploaded successfully!")
        print(f"   Skill ID: {modeling_skill_id}")
        print(f"   Version: {result['latest_version_id']}")
        print("\nThis skill includes:")
        print("  - DCF valuation model (dcf_model.py)")
        print("  - Sensitivity analysis framework (sensitivity_analysis.py)")
        print("  - Monte Carlo simulation capabilities")
        print("  - Scenario planning tools")
    else:
        print(f"❌ Upload failed: {result['error']}")
else:
    print(f"⚠️ Skill directory not found: {modeling_skill_path}")
    print(
        "Please ensure the custom_skills directory contains the creating-financial-models folder."
    )

Test the Financial Modeling Suite

Let's test the advanced modeling capabilities with a DCF valuation request:

# Test the Financial Modeling Suite with a DCF valuation
if "modeling_skill_id" in locals():
    dcf_test_prompt = """
    Perform a DCF valuation for TechCorp with the following data:

    Historical Financials (Last 3 Years):
    - Revenue: $500M, $600M, $750M
    - EBITDA Margin: 25%, 27%, 30%
    - CapEx: $50M, $55M, $60M
    - Working Capital: 15% of revenue

    Projections:
    - Revenue growth: 20% for years 1-3, then declining to 5% by year 5
    - EBITDA margin expanding to 35% by year 5
    - Terminal growth rate: 3%

    Market Assumptions:
    - WACC: 10%
    - Tax rate: 25%
    - Current net debt: $200M
    - Shares outstanding: 100M

    Please create a complete DCF model with sensitivity analysis on WACC and terminal growth.
    Generate an Excel file with the full model including:
    1. Revenue projections
    2. Free cash flow calculations
    3. Terminal value
    4. Enterprise value to equity value bridge
    5. Sensitivity table
    """

    print("Testing Financial Modeling Suite with DCF valuation...")
    print("=" * 70)
    print("\n⏱️ Note: Complex financial model generation may take 1-2 minutes.\n")

    response = client.beta.messages.create(
        model=MODEL,
        max_tokens=4096,
        container={
            "skills": [
                {"type": "custom", "skill_id": modeling_skill_id, "version": "latest"},
                {"type": "anthropic", "skill_id": "xlsx", "version": "latest"},
            ]
        },
        tools=[{"type": "code_execution_20250825", "name": "code_execution"}],
        messages=[{"role": "user", "content": dcf_test_prompt}],
        betas=[
            "code-execution-2025-08-25",
            "files-api-2025-04-14",
            "skills-2025-10-02",
        ],
    )

    # Print Claude's response
    for content in response.content:
        if content.type == "text":
            # Print first 800 characters to keep output manageable
            text = content.text
            if len(text) > 800:
                print(text[:800] + "\n\n[... Output truncated for brevity ...]")
            else:
                print(text)

    # Download the DCF model if generated
    file_ids = extract_file_ids(response)
    if file_ids:
        print("\n" + "=" * 70)
        print("Downloading generated DCF model...")
        results = download_all_files(
            client, response, output_dir=str(OUTPUT_DIR), prefix="dcf_model_"
        )
        print_download_summary(results)
        print("\n💡 Open the Excel file to explore the complete DCF valuation model!")
else:
    print("⚠️ Please upload the Financial Modeling Suite skill first (run the previous cell)")
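
A rough independent model helps when reviewing the generated spreadsheet. This sketch walks through the five requested steps using the prompt's inputs. The prompt leaves several values open, so the following are assumptions: year-4 growth of 12.5%, a margin that rises one point per year, CapEx held at 8% of revenue (the latest year's $60M / $750M), and depreciation equal to CapEx. Claude may choose differently, so expect the same ballpark rather than identical numbers.

```python
GROWTH = [0.20, 0.20, 0.20, 0.125, 0.05]  # year 4 is an assumed midpoint
MARGIN = [0.31, 0.32, 0.33, 0.34, 0.35]  # assumed linear path from 30% to 35%
CAPEX_PCT = 0.08  # assumed: latest CapEx / latest revenue
NWC_PCT, TAX, NET_DEBT, SHARES = 0.15, 0.25, 200.0, 100.0  # from the prompt ($M, millions)


def project(revenue: float = 750.0) -> tuple[list[float], list[float]]:
    """Steps 1-2: revenue projections and unlevered free cash flow."""
    revenues, fcfs = [], []
    for growth, margin in zip(GROWTH, MARGIN):
        previous, revenue = revenue, revenue * (1 + growth)
        capex = depreciation = revenue * CAPEX_PCT  # assumption: D&A equals CapEx
        nopat = (revenue * margin - depreciation) * (1 - TAX)
        delta_nwc = (revenue - previous) * NWC_PCT
        revenues.append(revenue)
        fcfs.append(nopat + depreciation - capex - delta_nwc)
    return revenues, fcfs


def price_per_share(fcfs: list[float], wacc: float, g: float) -> float:
    """Steps 3-4: Gordon growth terminal value and the EV-to-equity bridge."""
    pv = sum(cf / (1 + wacc) ** t for t, cf in enumerate(fcfs, start=1))
    terminal = fcfs[-1] * (1 + g) / (wacc - g)
    enterprise_value = pv + terminal / (1 + wacc) ** len(fcfs)
    return (enterprise_value - NET_DEBT) / SHARES


revenues, fcfs = project()
# Step 5: sensitivity table around the base case (WACC 10%, terminal growth 3%)
growth_rates = (0.02, 0.03, 0.04)
table = {w: [price_per_share(fcfs, w, g) for g in growth_rates] for w in (0.09, 0.10, 0.11)}
for wacc, row in table.items():
    print(f"WACC {wacc:.0%}: " + "  ".join(f"${p:6.2f}" for p in row))
```

Whatever the exact inputs, prices in a correct sensitivity table should fall as WACC rises and climb as terminal growth rises.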

6. Skill Management & Versioning

Managing skills over time requires understanding versioning, updates, and lifecycle management.

Listing Your Skills

Get an overview of all custom skills in your workspace:

# List all your custom skills
my_skills = list_custom_skills(client)

if my_skills:
    print(f"You have {len(my_skills)} custom skill(s):\n")
    print("=" * 70)
    for i, skill in enumerate(my_skills, 1):
        print(f"\n{i}. {skill['display_name']}")
        print(f"   Skill ID: {skill['skill_id']}")
        print(f"   Current Version: {skill['latest_version_id']}")
        print(f"   Created: {skill['created_at']}")
        if skill.get("updated_at"):
            print(f"   Last Updated: {skill['updated_at']}")
    print("\n" + "=" * 70)
else:
    print("No custom skills found in your workspace.")

Creating New Versions

Skills support versioning to maintain history and enable rollback. Let's make an enhancement to our Financial Analyzer skill and create a new version.

Step 1: Enhance the Financial Analyzer

We'll add healthcare industry benchmarks to make our skill more versatile. This is a real-world scenario where you'd expand a skill's capabilities based on user needs.

# Add healthcare industry benchmarks to the Financial Analyzer
# This demonstrates a realistic skill enhancement scenario
if "financial_skill_id" in locals():
# Read the current interpret_ratios.py file
interpret_file_path = SKILLS_DIR / "analyzing-financial-statements" / "interpret_ratios.py"
with open(interpret_file_path) as f:
content = f.read()
# Add healthcare benchmarks after the 'manufacturing' section
healthcare_benchmarks = """ },
'healthcare': {
'current_ratio': {'excellent': 2.3, 'good': 1.8, 'acceptable': 1.4, 'poor': 1.0},
'debt_to_equity': {'excellent': 0.3, 'good': 0.6, 'acceptable': 1.0, 'poor': 1.8},
'roe': {'excellent': 0.22, 'good': 0.16, 'acceptable': 0.11, 'poor': 0.07},
'gross_margin': {'excellent': 0.65, 'good': 0.45, 'acceptable': 0.30, 'poor': 0.20},
'pe_ratio': {'undervalued': 18, 'fair': 28, 'growth': 40, 'expensive': 55}
"""
# Find the position after manufacturing section and before the closing brace
insert_pos = content.find(" }\n }") # Find the end of the BENCHMARKS dict
if insert_pos != -1:
# Insert the healthcare benchmarks
new_content = content[:insert_pos] + healthcare_benchmarks + content[insert_pos:]
# Save the enhanced file
with open(interpret_file_path, "w") as f:
f.write(new_content)
print("✅ Enhanced Financial Analyzer with healthcare industry benchmarks")
print("\nChanges made:")
print(" - Added healthcare industry to BENCHMARKS")
print(" - Includes specific thresholds for:")
print(" • Current ratio (liquidity)")
print(" • Debt-to-equity (leverage)")
print(" • ROE (profitability)")
print(" • Gross margin")
print(" • P/E ratio (valuation)")
print("\n📝 Now we can create a new version of the skill with this enhancement!")
else:
print("⚠️ Could not find the correct position to insert healthcare benchmarks")
print("The file structure may have changed.")
else:
print("⚠️ Please upload the Financial Analyzer skill first (run cells in Section 3)")

Step 2: Create a New Version

Now that we've enhanced our skill, let's create a new version to track this change:

# Create a new version of the enhanced Financial Analyzer skill
def create_skill_version(client: Anthropic, skill_id: str, skill_path: str):
    """Create a new version of an existing skill."""
    try:
        version = client.skills.versions.create(skill_id=skill_id, files=files_from_dir(skill_path))
        return {
            "success": True,
            "version_id": version.id,
            "created_at": version.created_at,
        }
    except Exception as e:
        return {"success": False, "error": str(e)}


# Create the new version with our healthcare enhancement
if "financial_skill_id" in locals():
    print("Creating new version of Financial Analyzer with healthcare benchmarks...")
    result = create_skill_version(
        client, financial_skill_id, str(SKILLS_DIR / "analyzing-financial-statements")
    )

    if result["success"]:
        print("✅ New version created successfully!")
        print(f"   Version ID: {result['version_id']}")
        print(f"   Created: {result['created_at']}")
        print("\n📊 Version History:")
        print("   Initial version: Original skill with tech, retail, financial, manufacturing")
        print(f"   {result['version_id']}: Enhanced with healthcare industry benchmarks")
    else:
        print(f"❌ Version creation failed: {result['error']}")
else:
    print("⚠️ Please run the previous cells to upload the skill and make enhancements first")
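
One way to get rollback is to pin requests to a recorded version instead of "latest". The sketch below tracks version IDs on the client side. It assumes the container's "version" field accepts a specific version identifier, so confirm the exact format in the Skills API reference. The VersionPin class and all IDs are hypothetical.

```python
from dataclasses import dataclass, field


@dataclass
class VersionPin:
    """Client-side record of deployed versions, oldest first (hypothetical helper)."""

    skill_id: str
    history: list[str] = field(default_factory=list)

    def deploy(self, version_id: str) -> None:
        """Record a version, e.g. the version_id returned by create_skill_version()."""
        self.history.append(version_id)

    def rollback(self) -> None:
        """Stop using the newest version; nothing is deleted on the server."""
        if len(self.history) < 2:
            raise ValueError("no earlier version to roll back to")
        self.history.pop()

    def reference(self) -> dict[str, str]:
        """Entry for container["skills"]; assumes "version" accepts a specific ID."""
        version = self.history[-1] if self.history else "latest"
        return {"type": "custom", "skill_id": self.skill_id, "version": version}


pin = VersionPin("skill_example_ratios")  # placeholder IDs throughout
pin.deploy("version_initial")
pin.deploy("version_healthcare")
pin.rollback()
print(pin.reference()["version"])  # version_initial
```

Pinning keeps production traffic on a tested version while a new upload is still being evaluated.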

Step 3: Test the New Version

Let's verify our enhancement works by analyzing a healthcare company:

# Test the enhanced skill with healthcare industry data
if "financial_skill_id" in locals():
healthcare_test_prompt = """
Analyze this healthcare company using the healthcare industry benchmarks:
Company: MedTech Solutions (Healthcare Industry)
Income Statement:
- Revenue: $800M
- EBITDA: $320M
- Net Income: $160M
Balance Sheet:
- Total Assets: $1,200M
- Current Assets: $400M
- Current Liabilities: $200M
- Total Debt: $300M
- Shareholders Equity: $700M
Market Data:
- Share Price: $75
- Shares Outstanding: 50M
Please calculate key ratios and provide healthcare-specific analysis.
"""
print("Testing enhanced Financial Analyzer with healthcare company...")
print("=" * 70)
response = test_skill(client, financial_skill_id, healthcare_test_prompt, MODEL)
# Print Claude's analysis
for content in response.content:
if content.type == "text":
# Print first 1000 characters to keep output manageable
text = content.text
if len(text) > 1000:
print(text[:1000] + "\n\n[... Output truncated for brevity ...]")
else:
print(text)
print(
"\n✅ The skill now recognizes 'healthcare' as an industry and applies specific benchmarks!"
)
else:
print("⚠️ Please run the previous cells to create the enhanced version first")
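
To know what to look for in the output, you can apply the Step 1 thresholds to MedTech's figures yourself. This is a sketch, not the logic in interpret_ratios.py: it assumes current ratio and ROE thresholds are floors, while debt-to-equity and P/E thresholds are ceilings. The rate function is hypothetical, and gross margin is omitted because the prompt gives no gross profit.

```python
# Thresholds copied from Step 1, in the order they appear there
HEALTHCARE = {
    "current_ratio": {"excellent": 2.3, "good": 1.8, "acceptable": 1.4, "poor": 1.0},
    "debt_to_equity": {"excellent": 0.3, "good": 0.6, "acceptable": 1.0, "poor": 1.8},
    "roe": {"excellent": 0.22, "good": 0.16, "acceptable": 0.11, "poor": 0.07},
    "pe_ratio": {"undervalued": 18, "fair": 28, "growth": 40, "expensive": 55},
}
CEILING_METRICS = {"debt_to_equity", "pe_ratio"}  # assumption: upper bounds per band


def rate(metric: str, value: float) -> str:
    """Return the first band the value satisfies, or the last band (hypothetical helper)."""
    bands = HEALTHCARE[metric]
    for label, limit in bands.items():
        satisfied = value <= limit if metric in CEILING_METRICS else value >= limit
        if satisfied:
            return label
    return list(bands)[-1]


# MedTech Solutions figures from the test prompt
medtech = {
    "current_ratio": 400 / 200,
    "debt_to_equity": 300 / 700,
    "roe": 160 / 700,
    "pe_ratio": 75 / (160 / 50),
}
ratings = {metric: rate(metric, value) for metric, value in medtech.items()}
print(list(ratings.values()))  # ['good', 'good', 'excellent', 'fair']
```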

Cleanup: Managing Your Skills

When you're done testing or need to clean up your workspace, you can selectively remove skills. Let's review what we've created and provide options for cleanup:

# Comprehensive skill cleanup with detailed reporting
def review_and_cleanup_skills(client, dry_run=True):
    """
    Review all skills and optionally clean up the ones created in this notebook.

    Args:
        client: Anthropic client
        dry_run: If True, only show what would be deleted without actually deleting
    """
    # Get all current skills
    all_skills = list_custom_skills(client)

    # Skills we created in this notebook
    notebook_skill_names = [
        "Financial Ratio Analyzer",
        "Corporate Brand Guidelines",
        "Financial Modeling Suite",
    ]

    # Track skills created by this notebook
    notebook_skills = []
    other_skills = []
    for skill in all_skills:
        if skill["display_name"] in notebook_skill_names:
            notebook_skills.append(skill)
        else:
            other_skills.append(skill)

    print("=" * 70)
    print("SKILL INVENTORY REPORT")
    print("=" * 70)
    print(f"\nTotal custom skills in workspace: {len(all_skills)}")

    if notebook_skills:
        print(f"\n📚 Skills created by this notebook ({len(notebook_skills)}):")
        for skill in notebook_skills:
            print(f"   • {skill['display_name']}")
            print(f"     ID: {skill['skill_id']}")
            print(f"     Version: {skill['latest_version_id']}")
            print(f"     Created: {skill['created_at']}")
    else:
        print("\n✅ No skills from this notebook found")

    if other_skills:
        print(f"\n🔧 Other skills in workspace ({len(other_skills)}):")
        for skill in other_skills:
            print(f"   • {skill['display_name']} ({skill['latest_version_id']})")

    # Cleanup options
    if notebook_skills:
        print("\n" + "=" * 70)
        print("CLEANUP OPTIONS")
        print("=" * 70)

        if dry_run:
            print("\n🔍 DRY RUN MODE - No skills will be deleted")
            print("\nTo delete the notebook skills, uncomment and run:")
            print("-" * 40)
            print("# review_and_cleanup_skills(client, dry_run=False)")
            print("-" * 40)
            print("\nThis would delete:")
            for skill in notebook_skills:
                print(f"   • {skill['display_name']}")
        else:
            print("\n⚠️ DELETION MODE - Skills will be permanently removed")
            print("\nDeleting notebook skills...")
            success_count = 0
            for skill in notebook_skills:
                if delete_skill(client, skill["skill_id"]):
                    print(f"   ✅ Deleted: {skill['display_name']}")
                    success_count += 1
                else:
                    print(f"   ❌ Failed to delete: {skill['display_name']}")
            print(f"\n📊 Cleanup complete: {success_count}/{len(notebook_skills)} skills deleted")

    return {
        "total_skills": len(all_skills),
        "notebook_skills": len(notebook_skills),
        "other_skills": len(other_skills),
        "notebook_skill_ids": [s["skill_id"] for s in notebook_skills],
    }


# Run the review (in dry-run mode by default)
print("Reviewing your custom skills workspace...")
cleanup_summary = review_and_cleanup_skills(client, dry_run=True)

# Store skill IDs for potential cleanup
if cleanup_summary["notebook_skill_ids"]:
    skills_to_cleanup = cleanup_summary["notebook_skill_ids"]
    print(f"\n💡 Tip: {len(skills_to_cleanup)} skill(s) can be cleaned up when you're done testing")

# UNCOMMENT THE LINE BELOW TO ACTUALLY DELETE THE NOTEBOOK SKILLS:
# review_and_cleanup_skills(client, dry_run=False)

7. Best Practices & Production Tips

Skill Design Principles

  1. Single Responsibility: Each skill should focus on one area of expertise
  2. Clear Documentation: SKILL.md should be comprehensive yet concise
  3. Error Handling: Scripts should handle edge cases gracefully
  4. Version Control: Use Git to track skill changes
  5. Testing: Always test skills before production deployment

Directory Structure Best Practices

custom_skills/
├── financial_analyzer/    # Single purpose, clear naming
│   ├── SKILL.md           # Under 5,000 tokens
│   ├── scripts/           # Modular Python/JS files
│   └── tests/             # Unit tests for scripts
└── brand_guidelines/      # Organizational standards
    ├── SKILL.md
    ├── REFERENCE.md       # Additional documentation
    └── assets/            # Logos, templates

Performance Optimization

Strategy              Impact                   Implementation
-------------------   ----------------------   --------------------------------------------------
Minimal Frontmatter   Faster skill discovery   name: max 64 chars, description: max 1,024 chars
Lazy Loading          Reduced token usage      Reference files only when needed
Skill Composition     Less duplication         Combine focused skills instead of one mega-skill
Caching               Faster responses         Reuse skill containers
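
Container reuse can be sketched as building the follow-up request from the first one. This assumes the response exposes its container ID (for example as response.container.id) and that the container parameter accepts an "id" key alongside "skills"; check the current API reference before relying on either. The follow_up_request function and all IDs are hypothetical.

```python
from copy import deepcopy
from typing import Any


def follow_up_request(
    request: dict[str, Any], container_id: str, assistant_content: Any, prompt: str
) -> dict[str, Any]:
    """Return kwargs for the next turn in the same container (hypothetical helper)."""
    nxt = deepcopy(request)  # leave the original request untouched
    # Assumption: an "id" key selects the existing container instead of a new one
    nxt["container"]["id"] = container_id
    # Carry the conversation forward so Claude knows what it already produced
    nxt["messages"] += [
        {"role": "assistant", "content": assistant_content},
        {"role": "user", "content": prompt},
    ]
    return nxt


# Only the fields relevant to reuse are shown; model, tools, and betas stay the same
first = {
    "container": {"skills": [{"type": "anthropic", "skill_id": "xlsx", "version": "latest"}]},
    "messages": [{"role": "user", "content": "Build the DCF model."}],
}
second = follow_up_request(first, "container_example", "Model built.", "Add a chart.")
print([m["role"] for m in second["messages"]])  # ['user', 'assistant', 'user']
```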

Security Considerations

  • API Keys: Never hardcode credentials in skills
  • Data Privacy: Don't include sensitive data in skill files
  • Access Control: Skills are workspace-specific
  • Validation: Sanitize inputs in scripts
  • Audit Trail: Log skill usage for compliance
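
Because the whole skill directory is uploaded, a quick scan before create_skill() can catch hardcoded credentials. This is a minimal sketch with two assumed regex patterns; it will miss many secret formats and is no substitute for a dedicated scanner. The find_secrets function and the sample files are hypothetical.

```python
import re
import tempfile
from pathlib import Path

# Assumed patterns: extend them for the credentials your organization uses
SECRET_PATTERNS = [
    re.compile(r"sk-ant-[A-Za-z0-9_-]{10,}"),
    re.compile(r"(api[_-]?key|password|secret)\s*[:=]\s*['\"][^'\"]+['\"]", re.IGNORECASE),
]


def find_secrets(skill_dir: Path) -> list[tuple[str, int]]:
    """Return (relative path, line number) for suspicious lines (hypothetical helper)."""
    hits = []
    for path in sorted(p for p in skill_dir.rglob("*") if p.is_file()):
        # errors="ignore" lets binary files such as templates pass through without crashing
        text = path.read_text(encoding="utf-8", errors="ignore")
        for number, line in enumerate(text.splitlines(), start=1):
            if any(pattern.search(line) for pattern in SECRET_PATTERNS):
                hits.append((path.relative_to(skill_dir).as_posix(), number))
    return hits


with tempfile.TemporaryDirectory() as tmp:
    root = Path(tmp)
    (root / "bad.py").write_text('import os\nAPI_KEY = "abc123"\n', encoding="utf-8")
    (root / "good.py").write_text('API_KEY = os.environ["SERVICE_TOKEN"]\n', encoding="utf-8")
    findings = find_secrets(root)
    print(findings)  # [('bad.py', 2)]
```

Reporting only the file and line number keeps the secret itself out of logs.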

Next Steps

🎉 Congratulations! You've learned how to create, deploy, and manage custom skills for Claude.

What You've Learned

  • ✅ Custom skill architecture and requirements
  • ✅ Creating skills with SKILL.md and Python scripts
  • ✅ Uploading skills via the API
  • ✅ Combining custom and Anthropic skills
  • ✅ Best practices for production deployment
  • ✅ Troubleshooting common issues

Continue Your Journey

  1. Experiment: Modify the example skills for your use cases
  2. Build: Create skills for your organization's workflows
  3. Optimize: Monitor token usage and performance
  4. Share: Document your skills for team collaboration

Skill Ideas to Try

  • 📊 Data Pipeline: ETL workflows with validation
  • 📝 Document Templates: Contracts, proposals, reports
  • 🔍 Code Review: Style guides and best practices
  • 📈 Analytics Dashboard: KPI tracking and visualization
  • 🤖 Automation Suite: Repetitive task workflows

Happy skill building! 🚀
