Claude Cookbook

Transcribe an audio file with Deepgram & use Anthropic to prepare interview questions!

Transcribe audio with Deepgram and generate interview questions using Claude for preparation.

john-vajda
@jpvajda
Published on April 10, 2024

Make a copy of this notebook into your own drive, and follow the instructions below! 🥳🥳🥳


Get started:

Running the following three cells will allow you to transcribe any audio you wish. The comments below point out the variables you can manipulate to modify your output as you wish.

Before running this notebook, you'll need to have a couple audio URLs to transcribe. You can use any audio files you wish.

And by the way, if you haven't yet signed up for Deepgram, check out this link here: https://dpgr.am/prerecorded-notebook-signup

Step 1: Dependencies

Run this cell to install all necessary dependencies.

Note: You can run a cell by clicking the play button on its left, or by clicking on the cell and pressing Shift + Enter (Shift + Return on Mac).

%pip install requests ffmpeg-python
%pip install deepgram-sdk --upgrade
%pip install requests
%pip install anthropic
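
If you want to confirm what actually got installed, here's a minimal sketch using the standard library. The package names come from the install commands; the helper name `installed_version` is hypothetical.

```python
from importlib.metadata import PackageNotFoundError, version


# Hypothetical helper, not part of any SDK
def installed_version(package):
    """Return the installed version of `package`, or None if it is missing."""
    try:
        return version(package)
    except PackageNotFoundError:
        return None


# Print one line per dependency
for name in ("requests", "ffmpeg-python", "deepgram-sdk", "anthropic"):
    print(f"{name}: {installed_version(name) or 'not installed'}")
```

Knowing your deepgram-sdk version makes import errors much easier to track down later.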

Step 2: Audio URL files

Find an audio file hosted on a server and copy its URL, or use the example file from Deepgram that's already filled in for you in the Step 3 code.

# Have you completed Step 2 above? 👀
# Do you see your audio file in the folder on the left? 📂
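
The URL needs to point directly at the audio file rather than at a web page that plays it. Here's a rough offline sanity check, assuming direct links end in an audio file extension. The helper name `looks_like_audio_url` is hypothetical, and the extension set is an illustrative assumption, not Deepgram's list of supported formats.

```python
from pathlib import PurePosixPath
from urllib.parse import urlparse

# Assumption: an illustrative set of extensions, adjust as needed
AUDIO_EXTENSIONS = {".wav", ".mp3", ".m4a", ".flac", ".ogg"}


# Hypothetical helper
def looks_like_audio_url(url):
    """Return True for an http(s) URL whose path ends in a known audio extension."""
    parts = urlparse(url)
    has_host = parts.scheme in ("http", "https") and bool(parts.netloc)
    # parts.path excludes the query string, so "?token=..." suffixes are ignored
    return has_host and PurePosixPath(parts.path).suffix.lower() in AUDIO_EXTENSIONS


example_url = "https://static.deepgram.com/examples/nasa-spacewalk-interview.wav"
print(looks_like_audio_url(example_url))  # → True
```

This only inspects the text of the URL, so it can't tell you whether the server is reachable, and a valid link without an extension will come back False.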

Step 3: Transcription

Fill in the following variables:

  • DG_KEY = your personal Deepgram API key
  • AUDIO_FILE_URL = the URL of the audio file you wish to transcribe
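
If you plan to share your copy of this notebook, you may prefer not to paste your key into it. A minimal sketch, assuming you keep the key in an environment variable or type it in at run time; the helper name `get_secret` is hypothetical.

```python
import os
from getpass import getpass


# Hypothetical helper, not part of either SDK
def get_secret(name, prompt=getpass):
    """Read `name` from the environment, or ask for it without echoing the input."""
    value = os.environ.get(name)
    if not value:
        value = prompt(f"{name}: ")
    # Strip stray whitespace left over from copy and paste
    return value.strip()
```

You could then write `DG_KEY = get_secret("DEEPGRAM_API_KEY")` in place of the hardcoded string (the variable name DEEPGRAM_API_KEY is just an assumption here).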

Now run the transcription cell below! (Shift + Enter)


And by the way, if you're already a Deepgram user, and you're getting an error in this cell the most common fixes are:

  1. You may need to update your installation of the deepgram-sdk.
  2. You may need to check how many credits you have left in your Deepgram account.
import requests
from deepgram import DeepgramClient, FileSource, PrerecordedOptions
# Deepgram API key
DG_KEY = "🔑🔑🔑 Your API Key here! 🔑🔑🔑"
# URL of the audio file
AUDIO_FILE_URL = "https://static.deepgram.com/examples/nasa-spacewalk-interview.wav"
# Path to save the transcript JSON file
TRANSCRIPT_FILE = "transcript.json"
def main():
try:
# STEP 1: Create a Deepgram client using the API key
deepgram = DeepgramClient(DG_KEY)
# Download the audio file from the URL
response = requests.get(AUDIO_FILE_URL, timeout=60)
if response.status_code == 200:
buffer_data = response.content
else:
print("Failed to download audio file")
return
payload: FileSource = {
"buffer": buffer_data,
}
# STEP 2: Configure Deepgram options for audio analysis
options = PrerecordedOptions(
model="nova-2",
smart_format=True,
)
# STEP 3: Call the transcribe_file method with the text payload and options
response = deepgram.listen.prerecorded.v("1").transcribe_file(payload, options)
# STEP 4: Write the response JSON to a file
with open(TRANSCRIPT_FILE, "w") as transcript_file:
transcript_file.write(response.to_json(indent=4))
print("Transcript JSON file generated successfully.")
except Exception as e:
print(f"Exception: {e}")
if __name__ == "__main__":
main()

If the cell above succeeds, you should see transcript.json in the content directory. Note: There may be a small delay between when the cell finishes running and when the JSON file actually appears. This is normal. Just wait a few moments for it to show up.
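
Because `main()` prints exceptions instead of raising them, the cell can finish without writing a transcript. Rather than watching the file browser, you can check from Python. A minimal sketch, assuming the saved response has the top-level "results" key that Step 4 reads; the helper name `transcript_is_ready` is hypothetical.

```python
import json
from pathlib import Path


# Hypothetical helper
def transcript_is_ready(path):
    """Return True if `path` exists, holds valid JSON, and has a "results" key."""
    try:
        data = json.loads(Path(path).read_text(encoding="utf-8"))
    except (FileNotFoundError, json.JSONDecodeError):
        # Missing, empty, or partially written file
        return False
    return isinstance(data, dict) and "results" in data


print(transcript_is_ready("transcript.json"))
```

If this prints False, look at the transcription cell's output for an "Exception:" or "Failed to download" message.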

Step 4: Check out your transcription

The function below parses the output JSON and prints the transcription of the audio you just transcribed! (Make sure the JSON file you want to examine is already in the content directory.)

Set the OUTPUT variable to the name of the JSON file whose transcription you wish to see.

Then run this cell (Shift + Enter) to see a sentence-by-sentence transcription of your audio!

import json

# Set this variable to the path of the output file you wish to read
OUTPUT = "transcript.json"


# The JSON is loaded with information, but if you just want to read the
# transcript, run the code below!
def print_transcript(transcription_file):
    with open(transcription_file) as file:
        data = json.load(file)
    # Take the first alternative of the first audio channel
    result = data["results"]["channels"][0]["alternatives"][0]["transcript"]
    for sentence in result.split("."):
        sentence = sentence.strip()
        # Skip the empty piece left after the final period
        if sentence:
            print(sentence + ".")


print_transcript(OUTPUT)

If the cell above succeeds, you should see a plain-text version of your audio transcription.
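
Splitting on "." alone ignores question marks and exclamation points, and it cuts decimal numbers in half. As an alternative, here's a minimal sketch that swaps in a regular expression splitting on whitespace after ".", "?", or "!". The `sample` dictionary is made-up data that mirrors only the keys this notebook reads, and `split_sentences` is a hypothetical helper.

```python
import re

# Hypothetical data: only the keys this notebook reads, with invented text
sample = {
    "results": {
        "channels": [
            {"alternatives": [{"transcript": "Is the hatch open? Yes. Pressure is 14.7 psi!"}]}
        ]
    }
}


# Hypothetical helper
def split_sentences(text):
    """Split on whitespace that follows ., ?, or !, keeping the punctuation."""
    return [s for s in re.split(r"(?<=[.?!])\s+", text.strip()) if s]


transcript = sample["results"]["channels"][0]["alternatives"][0]["transcript"]
for sentence in split_sentences(transcript):
    print(sentence)
# Is the hatch open?
# Yes.
# Pressure is 14.7 psi!
```

It's still a heuristic: an abbreviation like "Dr. Smith" will be split after "Dr."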

Step 5: Prepare Interview Questions using Anthropic

Now we can send our transcript to Claude to help us prepare some interview questions. Fill in your Anthropic API key, then run the cell below (Shift + Enter) to get a suggested set of interview questions based on your audio transcript.

import json

import anthropic

transcription_file = "transcript.json"


# Function to get the transcript from the JSON file
def get_transcript(transcription_file):
    with open(transcription_file) as file:
        data = json.load(file)
    result = data["results"]["channels"][0]["alternatives"][0]["transcript"]
    return result


# Load the transcript from the JSON file
message_text = get_transcript(transcription_file)

# Initialize the Claude API client
client = anthropic.Anthropic(
    # Defaults to os.environ.get("ANTHROPIC_API_KEY")
    # Claude API key
    api_key="🔑🔑🔑 Your API Key here! 🔑🔑🔑"
)

# Prepare the text for the API request
formatted_messages = [{"role": "user", "content": message_text}]

# Generate thoughtful, open-ended interview questions
response = client.messages.create(
    model="claude-opus-5-5",
    max_tokens=1000,
    system="Your task is to generate a series of thoughtful, open-ended questions for an interview based on the given context. The questions should be designed to elicit insightful and detailed responses from the interviewee, allowing them to showcase their knowledge, experience, and critical thinking skills. Avoid yes/no questions or those with obvious answers. Instead, focus on questions that encourage reflection, self-assessment, and the sharing of specific examples or anecdotes.",
    messages=formatted_messages,
)

# Print the generated questions
# Join the text of each TextBlock into a single string
content = "".join(block.text for block in response.content if block.type == "text")

# Split the content by '\n\n'
parts = content.split("\n\n")

# Print each part with an additional line break
for part in parts:
    print(part)
    print("\n")

If this cell succeeds, you should see a list of interview questions based on your original audio file. Now you can transcribe audio with Deepgram and use Claude to turn the transcript into a set of interview questions.
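
If you'd like the questions as a Python list instead of printed text, here's a minimal sketch. It assumes Claude replies with a numbered list, one question per line, which the system prompt doesn't guarantee. The `sample_reply` text is invented, and `extract_questions` is a hypothetical helper.

```python
import re

# Assumption: each question is on its own line, prefixed like "1." or "2)"
NUMBERED_LINE = re.compile(r"^\s*\d+[.)]\s+(.+)$", re.MULTILINE)


# Hypothetical helper
def extract_questions(text):
    """Return the text of each numbered line, without its number."""
    return [question.strip() for question in NUMBERED_LINE.findall(text)]


# Hypothetical stand-in for the `content` string built from Claude's reply
sample_reply = (
    "Here are some questions:\n\n"
    "1. What drew you to this work?\n\n"
    "2) How do you prepare for the unexpected?"
)

print(extract_questions(sample_reply))
# → ['What drew you to this work?', 'How do you prepare for the unexpected?']
```

Call `extract_questions(content)` on the real reply. If it comes back empty, try asking for a numbered list explicitly in the system prompt.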
