Claude Cookbook

Low latency voice assistant with ElevenLabs

Build a low-latency voice assistant using ElevenLabs for speech-to-text and text-to-speech combined with Claude.

Adriaan Engelbrecht
@Adriaan-ANT
Published on November 24, 2025

Low Latency Voice Assistant with ElevenLabs and Claude

This notebook demonstrates how to build a low-latency voice assistant using ElevenLabs for speech-to-text and text-to-speech, combined with Claude for intelligent responses. We'll measure the performance gains from streaming responses to minimize latency.

Specifically, we will:

  1. Convert text to speech using ElevenLabs TTS
  2. Transcribe audio using ElevenLabs speech-to-text
  3. Generate responses with Claude
  4. Optimize latency using Claude's streaming API

Installation

First, install the required dependencies:

%pip install --upgrade pip
%pip install -r requirements.txt

Imports

Import the necessary libraries for ElevenLabs integration, Claude API access, and audio playback:

import io
import os
import time
import anthropic
import elevenlabs
from dotenv import load_dotenv
from IPython.display import Audio

API Keys

Set up your API keys for both ElevenLabs and Anthropic.

Setup Instructions:

  1. Copy .env.example to .env in this directory
  2. Edit .env and set ELEVENLABS_API_KEY and ANTHROPIC_API_KEY to your actual API keys

The keys will be automatically loaded from the .env file.
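
For reference, the edited .env might look like the sketch below. The two variable names come from the code in this notebook; the values are placeholders, and your .env.example may contain other entries.

```text
# Placeholder values: replace with your own keys
ELEVENLABS_API_KEY=your-elevenlabs-key
ANTHROPIC_API_KEY=your-anthropic-key
```

Keep .env out of version control so the keys are not committed.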

# Load environment variables from .env file
load_dotenv()
ELEVENLABS_API_KEY = os.getenv("ELEVENLABS_API_KEY")
ANTHROPIC_API_KEY = os.getenv("ANTHROPIC_API_KEY")

Initialize Clients

Create client instances for both ElevenLabs and Anthropic services:

assert ELEVENLABS_API_KEY is not None, (
    "ERROR: ELEVENLABS_API_KEY not found. Please copy .env.example to .env and add your API keys."
)
assert ANTHROPIC_API_KEY is not None, (
    "ERROR: ANTHROPIC_API_KEY not found. Please copy .env.example to .env and add your API keys."
)

elevenlabs_client = elevenlabs.ElevenLabs(
    api_key=ELEVENLABS_API_KEY, base_url="https://api.elevenlabs.io"
)
anthropic_client = anthropic.Anthropic(api_key=ANTHROPIC_API_KEY)
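
The assert checks are fine in a notebook, but Python skips assert statements when run with -O, and they accept a key that is set to an empty string. Outside a notebook, a minimal alternative could look like this; require_env is a hypothetical helper, not part of either SDK.

```python
import os
from collections.abc import Mapping


def require_env(name: str, env: Mapping[str, str] = os.environ) -> str:
    """Hypothetical helper: return a non-empty variable or raise an error."""
    value = env.get(name, "").strip()
    if not value:
        # Covers both a missing variable and an empty "NAME=" line in .env
        raise RuntimeError(f"{name} not found. Copy .env.example to .env and add your API keys.")
    return value
```

For example, require_env("ANTHROPIC_API_KEY") could replace both the os.getenv call and the assert for that key.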

List Available Models and Voices

Explore the available ElevenLabs models and voices. We'll automatically select the first available voice for the assistant's responses:

print("Available Models and Voices:\n")
for model in elevenlabs_client.models.list():
    print(f"{model.name}: {model.model_id}")

print()

voices = elevenlabs_client.voices.search().voices
for voice in voices:
    print(f"{voice.name}: {voice.voice_id}")

# Select the first voice for assistant responses
selected_voice = voices[0]
VOICE_ID = selected_voice.voice_id
print(f"\nSelected voice: {selected_voice.name} with ID: {VOICE_ID}")

Available Models and Voices:

Eleven v3 (alpha): eleven_v3
Eleven Multilingual v2: eleven_multilingual_v2
Eleven Flash v2.5: eleven_flash_v2_5
Eleven Turbo v2.5: eleven_turbo_v2_5
Eleven Turbo v2: eleven_turbo_v2
Eleven Flash v2: eleven_flash_v2
Eleven Multilingual v1: eleven_multilingual_v1
Eleven English v1: eleven_monolingual_v1
Eleven English v2: eleven_english_sts_v2
Eleven Multilingual v2: eleven_multilingual_sts_v2

Rachel: 21m00Tcm4TlvDq8ikWAM
Drew: 29vD33N1CtxCmqQRPOHJ
Clyde: 2EiwWnXFnvU5JabPnv8n
Paul: 5Q0t7uMcjvnagumLfvZi
Aria: 9BWtsMINqrJLrRacOk9x
Domi: AZnzlk1XvdvUeBnXmlld
Dave: CYw3kZ02Hs0563khs1Fj
Roger: CwhRBWXzGAHq8TQ4Fs17
Fin: D38z5RcWu1voky8WS1ja
Sarah: EXAVITQu4vr4xnSDxMaL

Selected voice: Rachel with ID: 21m00Tcm4TlvDq8ikWAM
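
Taking voices[0] means the assistant's voice depends on the order of the search results. A small sketch of selecting a voice by name, with the first voice as a fallback, is shown here. Voice is a hypothetical stand-in for the SDK's voice objects (only the name and voice_id attributes used above), and pick_voice is a hypothetical helper.

```python
from dataclasses import dataclass


@dataclass(frozen=True)
class Voice:
    """Hypothetical stand-in exposing the two attributes this notebook reads."""
    name: str
    voice_id: str


def pick_voice(candidates, preferred_name):
    """Hypothetical helper: match by name, otherwise fall back to the first voice."""
    if not candidates:
        raise ValueError("No voices available")
    return next((v for v in candidates if v.name == preferred_name), candidates[0])


# Names and IDs taken from the listing above
sample_voices = [
    Voice("Rachel", "21m00Tcm4TlvDq8ikWAM"),
    Voice("Drew", "29vD33N1CtxCmqQRPOHJ"),
]
print(pick_voice(sample_voices, "Drew").voice_id)  # 29vD33N1CtxCmqQRPOHJ
```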

Generate Input Audio

Create a sample audio file using ElevenLabs text-to-speech. This will simulate user input for our voice assistant:

audio = elevenlabs_client.text_to_speech.convert(
    voice_id=VOICE_ID,  # Use the dynamically selected voice
    output_format="mp3_44100_128",
    model_id="eleven_v3",
    text="Hello, Claude. ",
)

audio_data = io.BytesIO()
for chunk in audio:
    audio_data.write(chunk)

Audio(audio_data.getvalue())

Speech Transcription

Transcribe the audio input using ElevenLabs' speech-to-text model. We'll measure the transcription latency:

audio_data.seek(0)

start_time = time.time()
transcription = elevenlabs_client.speech_to_text.convert(file=audio_data, model_id="scribe_v1")
end_time = time.time()
transcription_time = end_time - start_time

print(f"Transcribed text: {transcription.text}")
print(f"Transcription time: {transcription_time:.2f} seconds")

Transcribed text: Hello, Claude.
Transcription time: 0.54 seconds
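
The audio_data.seek(0) call matters because writing to a BytesIO leaves its position at the end of the data, so a subsequent read returns nothing. This standalone sketch shows the effect, using placeholder bytes in place of real MP3 data.

```python
import io

demo_buffer = io.BytesIO()
for part in (b"fake ", b"audio"):  # Placeholder bytes, not real audio
    demo_buffer.write(part)

before_seek = demo_buffer.read()  # Position is at the end, so this is empty
demo_buffer.seek(0)               # Rewind to the start of the data
after_seek = demo_buffer.read()   # Now the full contents are returned

print(before_seek, after_seek)  # b'' b'fake audio'
```

getvalue() ignores the position, which is why the earlier Audio(audio_data.getvalue()) call needed no rewind.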

Get a Response from Claude

Send the transcribed text to Claude and measure how long the complete response takes to arrive. We use claude-haiku-5-5 with effort set to "low" to keep responses fast:

start_time = time.time()
message = anthropic_client.messages.create(
    model="claude-haiku-5-5",
    max_tokens=1000,
    output_config={"effort": "low"},
    messages=[{"role": "user", "content": transcription.text}],
)
end_time = time.time()
non_streaming_response_time = end_time - start_time

print("".join(b.text for b in message.content if b.type == "text"))
print(f"\nResponse time: {non_streaming_response_time:.2f} seconds")

Hello! It's nice to meet you. How can I help you today?

Response time: 1.03 seconds
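
The timings in this notebook are single runs, and network latency varies between requests. One way to get a steadier number is to repeat the call and take the median. In this sketch, median_latency and its parameters are hypothetical, and time.perf_counter is swapped in for time.time because it is not affected by system clock adjustments.

```python
import statistics
import time
from typing import Callable


def median_latency(
    call: Callable[[], object],
    runs: int = 5,
    clock: Callable[[], float] = time.perf_counter,
) -> float:
    """Hypothetical helper: median wall-clock seconds over several runs of call."""
    samples = []
    for _ in range(runs):
        start = clock()
        call()
        samples.append(clock() - start)
    # The median is less sensitive than the mean to one unusually slow request
    return statistics.median(samples)


# A short sleep stands in for an API request
print(f"{median_latency(lambda: time.sleep(0.01), runs=3):.3f} seconds")
```

To measure Claude, wrap the messages.create call in a lambda; note that each run is a separate billed request.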

Optimize with Streaming

Reduce perceived latency by using Claude's streaming API. Streaming does not shorten total generation time, but the first tokens arrive while the rest of the response is still being generated, so we can start using them right away:

start_time = time.time()
first_token_time = None
claude_full_response = ""

with anthropic_client.messages.stream(
    model="claude-haiku-5-5",
    max_tokens=1000,
    output_config={"effort": "low"},
    messages=[{"role": "user", "content": transcription.text}],
) as stream:
    for text in stream.text_stream:
        # Record the arrival of the first chunk before doing any other work
        if first_token_time is None:
            first_token_time = time.time()
        claude_full_response += text
        print(text, end="", flush=True)

streaming_time_to_first_token = first_token_time - start_time
latency_reduction_pct = (
    (non_streaming_response_time - streaming_time_to_first_token) * 100 / non_streaming_response_time
)
print(
    f"\n\nStreaming time to first token: {streaming_time_to_first_token:.2f} seconds"
    f" - reducing perceived latency by {latency_reduction_pct:.2f}%"
)

Hello! It's nice to meet you. How can I help you today?

Streaming time to first token: 0.71 seconds - reducing perceived latency by 30.71%
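
The reported percentage compares the wait for the first token with the wait for the whole non-streamed response. Writing T_full for non_streaming_response_time and T_first for streaming_time_to_first_token (symbols introduced here for brevity), a rough check with the printed values gives:

```latex
\text{reduction} = \frac{T_{\text{full}} - T_{\text{first}}}{T_{\text{full}}} \times 100\%
\approx \frac{1.03 - 0.71}{1.03} \times 100\% \approx 31\%
```

The printed 30.71% differs slightly because the code uses unrounded timings. Longer responses should show a larger reduction, since T_full grows with response length while T_first largely does not.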

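Stream Text to Speech

As with Claude's response, we can stream the synthesized audio. Playback can then begin at the first audio chunk, which shortens the silence before the assistant speaks: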

start_time = time.time()
first_audio_chunk_time = None
audio_buffer = io.BytesIO()

audio_generator = elevenlabs_client.text_to_speech.stream(
    voice_id=VOICE_ID,
    output_format="mp3_44100_128",
    text=claude_full_response,
    model_id="eleven_turbo_v2_5",
)

for chunk in audio_generator:
    if first_audio_chunk_time is None:
        first_audio_chunk_time = time.time()
    audio_buffer.write(chunk)

streaming_tts_time_to_first_chunk = first_audio_chunk_time - start_time
print(f"Streaming TTS time to first audio chunk: {streaming_tts_time_to_first_chunk:.2f} seconds")

Audio(audio_buffer.getvalue())

Streaming TTS time to first audio chunk: 0.39 seconds
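
The first-chunk timing pattern can be pulled into a reusable function that also reports total time, making the gap between "audio starts" and "audio finishes" visible. This is a sketch: measure_stream is a hypothetical helper, and fake_tts_stream stands in for the ElevenLabs call.

```python
import time
from typing import Callable, Iterable, Iterator, Optional


def measure_stream(
    open_stream: Callable[[], Iterable[bytes]],
    clock: Callable[[], float] = time.perf_counter,
) -> tuple[bytes, Optional[float], float]:
    """Hypothetical helper: return (data, seconds to first chunk, total seconds)."""
    start = clock()  # Start before opening the stream so request setup is counted
    first = None     # Stays None if the stream yields no chunks
    parts = []
    for part in open_stream():
        if first is None:
            first = clock() - start
        parts.append(part)
    return b"".join(parts), first, clock() - start


def fake_tts_stream() -> Iterator[bytes]:
    """Hypothetical stand-in for a TTS stream: two chunks with a short delay each."""
    for part in (b"ab", b"cd"):
        time.sleep(0.01)
        yield part


data, first_s, total_s = measure_stream(fake_tts_stream)
print(f"first chunk: {first_s:.3f}s, complete: {total_s:.3f}s")
```

Passing a callable rather than an already opened stream keeps the measurement fair whether the request is sent when the stream is created or when it is first iterated.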

Streaming Claude Directly to TTS (Sentence-by-Sentence)

We've optimized Claude's streaming and TTS separately, but can we combine them? Let's stream Claude's response and synthesize audio as soon as we have complete sentences.

This approach detects sentence boundaries (the punctuation marks ., !, and ?) and sends each sentence to TTS as soon as it is complete, so synthesis can start before Claude finishes the full response.
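
The buffering logic is easier to follow without the API calls around it. In this sketch, iter_sentences is a hypothetical helper, the chunk boundaries are made up, and a boundary is assumed to be ., !, or ? followed by whitespace.

```python
import re
from typing import Iterable, Iterator

# Assumption: a sentence ends at ., ! or ? followed by whitespace.
# The lookbehind keeps the punctuation attached to the sentence.
SENTENCE_END = re.compile(r"(?<=[.!?])\s+")


def iter_sentences(chunks: Iterable[str]) -> Iterator[str]:
    """Hypothetical helper: yield complete sentences from streamed text chunks."""
    buffer = ""
    for chunk in chunks:
        buffer += chunk
        # Every piece except the last is complete; the last may still grow
        *complete, buffer = SENTENCE_END.split(buffer)
        for sentence in complete:
            yield sentence.strip()
    if buffer.strip():
        yield buffer.strip()  # Flush whatever remains when the stream ends


demo_chunks = ["Hello", "! It's nice to", " meet you. How can", " I help you today?"]
print(list(iter_sentences(demo_chunks)))
# ['Hello!', "It's nice to meet you.", 'How can I help you today?']
```

Requiring whitespace keeps numbers such as 3.14 intact, though abbreviations such as "Dr. Smith" would still be split.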

import re
sentence_pattern = re.compile(r"[.!?]+")
sentence_buffer = ""
audio_chunks = []
start_time = time.time()
first_audio_time = None
with anthropic_client.messages.stream(
model="claude-haiku-5-5",
max_tokens=1000,
output_config={"effort": "low"},
messages=[{"role": "user", "content": transcription.text}],
) as stream:
for text in stream.text_stream:
print(text, end="", flush=True)
sentence_buffer += text
if sentence_pattern.search(sentence_buffer):
sentences = sentence_pattern.split(sentence_buffer)
# Process all complete sentences (all but the last element)
for i in range(len(sentences) - 1):
complete_sentence = sentences[i].strip()
if complete_sentence:
audio_gen = elevenlabs_client.text_to_speech.stream(
voice_id=VOICE_ID,
output_format="mp3_44100_128", # Free tier format
text=complete_sentence,
model_id="eleven_turbo_v2_5",
)
sentence_audio = io.BytesIO()
for chunk in audio_gen:
if first_audio_time is None:
first_audio_time = time.time()
sentence_audio.write(chunk)
audio_chunks.append(sentence_audio.getvalue())
sentence_buffer = sentences[-1]
if sentence_buffer.strip():
audio_gen = elevenlabs_client.text_to_speech.stream(
voice_id=VOICE_ID,
output_format="mp3_44100_128",
text=sentence_buffer.strip(),
model_id="eleven_turbo_v2_5",
)
sentence_audio = io.BytesIO()
for chunk in audio_gen:
sentence_audio.write(chunk)
audio_chunks.append(sentence_audio.getvalue())
sentence_streaming_time_to_first_audio = first_audio_time - start_time
print(f"\n\nTime to first audio: {sentence_streaming_time_to_first_audio:.2f} seconds")
combined_pcm = b"".join(audio_chunks)
Audio(combined_pcm)
Hello! It's nice to meet you. How can I help you today?

Time to first audio: 1.48 seconds
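
To put this number in context, here is a rough latency model that ignores transcription and playback overhead. The symbols are introduced for illustration: T_full is the time for Claude's full response, T_s1 the time until its first complete sentence, and T_tts the TTS time to first audio chunk.

```latex
\begin{aligned}
T_{\text{sequential}} &\approx T_{\text{full}} + T_{\text{tts}} \approx 1.03 + 0.39 = 1.42\ \text{s} \\
T_{\text{sentence}} &\approx T_{s1} + T_{\text{tts}} \\
T_{\text{sequential}} - T_{\text{sentence}} &\approx T_{\text{full}} - T_{s1}
\end{aligned}
```

For a three-sentence greeting, T_full - T_s1 is small, so variation between requests can outweigh it; the measured 1.48 seconds is close to the 1.42 second sequential estimate. The saving should grow with response length.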

The Problem: Disconnected Audio

This approach lets the assistant start speaking after the first sentence instead of after the whole response, but it has a quality issue. Each sentence is synthesized independently, so the audio sounds disconnected and unnatural: the prosody (rhythm, stress, intonation) doesn't flow smoothly between sentences.

This happens because the TTS model doesn't have context about what comes next, so each sentence is treated as a standalone utterance.
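
One partial mitigation, not used in this notebook, is to tell the TTS request what was already spoken. The sketch below assumes the ElevenLabs TTS call accepts a previous_text parameter for this purpose (check the API reference and model support); with_previous_text and max_chars are hypothetical.

```python
from typing import Iterable, Iterator


def with_previous_text(sentences: Iterable[str], max_chars: int = 500) -> Iterator[dict]:
    """Hypothetical helper: pair each sentence with the text spoken before it."""
    spoken = ""
    for sentence in sentences:
        request = {"text": sentence}
        if spoken:
            # Assumption: the TTS call accepts a "previous_text" argument.
            # Only the most recent max_chars characters are kept.
            request["previous_text"] = spoken[-max_chars:]
        yield request
        spoken = f"{spoken} {sentence}".strip()


for request in with_previous_text(["Hello!", "It's nice to meet you."]):
    print(request)
```

This supplies context about what came before, but not about what comes next: that text is unknown until Claude generates it, and waiting for it adds latency.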

WebSocket Streaming: The Best of Both Worlds

ElevenLabs offers a WebSocket API that addresses this problem. Instead of making a separate request for each complete sentence, we can stream text chunks over a single connection to the TTS engine as they arrive from Claude.

The WebSocket API:

  • Accepts streaming text input (no sentence buffering needed)
  • Maintains context across chunks for natural prosody
  • Returns audio chunks as soon as they're ready
  • Combines low time to first audio with natural-sounding speech

The WebSocket approach is implemented in the standalone script stream_voice_assistant_websocket.py, described at the end of this notebook.

Building a Production Voice Assistant

The techniques demonstrated in this notebook provide the foundation for building a real-time voice assistant. The WebSocket streaming approach minimizes latency while maintaining natural audio quality.

Key Implementation Challenges

When building a production system, you'll need to solve several additional challenges beyond the basic streaming:

  1. Continuous Audio Playback: Audio chunks must play seamlessly without gaps or crackling. This requires careful buffer management and pre-buffering strategies.

  2. Microphone Input: Real-time recording from the microphone with proper handling of audio formats and sample rates.

  3. Conversation State: Maintaining conversation history across turns so Claude can reference previous context.

  4. Audio Quality: Converting between different audio formats (PCM, WAV) and avoiding artifacts from encoding.
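
The playback and format challenges above can be sketched with the standard library alone. This is not the code from the script: PlaybackBuffer and pcm_to_wav are hypothetical, and both assume signed 16-bit PCM audio.

```python
import io
import threading
import wave

SAMPLE_WIDTH = 2  # Assumption: 16-bit samples, 2 bytes each


class PlaybackBuffer:
    """Hypothetical thread-safe mono PCM buffer with pre-buffering."""

    def __init__(self, prebuffer_bytes: int) -> None:
        self._data = bytearray()
        self._lock = threading.Lock()
        self._prebuffer_bytes = prebuffer_bytes
        self._started = False
        self._finished = False

    def write(self, pcm: bytes) -> None:
        """Called by the network thread as audio chunks arrive."""
        with self._lock:
            self._data.extend(pcm)

    def finish(self) -> None:
        """Mark the stream as complete so short clips still play."""
        with self._lock:
            self._finished = True

    def read(self, size: int) -> bytes:
        """Called by the audio callback; always returns exactly size bytes."""
        with self._lock:
            if not self._started:
                self._started = self._finished or len(self._data) >= self._prebuffer_bytes
            if not self._started:
                return bytes(size)  # Silence while pre-buffering
            # Take whole samples only: a split sample would misalign later audio
            whole = len(self._data) - len(self._data) % SAMPLE_WIDTH
            take = min(size, whole)
            out = bytes(self._data[:take])
            del self._data[:take]
        return out.ljust(size, b"\x00")  # Pad with silence on underrun


def pcm_to_wav(pcm: bytes, sample_rate: int, channels: int = 1) -> bytes:
    """Hypothetical helper: wrap raw PCM (e.g. from a microphone) in a WAV header."""
    out = io.BytesIO()
    with wave.open(out, "wb") as wav:
        wav.setnchannels(channels)
        wav.setsampwidth(SAMPLE_WIDTH)
        wav.setframerate(sample_rate)
        wav.writeframes(pcm)
    return out.getvalue()
```

The pre-buffer size is a trade-off: a larger value protects against gaps when chunks arrive late, but delays the start of playback by the same amount of audio.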

Complete Implementation

We've built a complete voice assistant script that demonstrates all these techniques:

stream_voice_assistant_websocket.py - A production-ready conversational voice assistant featuring:

  • Microphone recording with Enter-to-stop control
  • ElevenLabs speech-to-text transcription
  • Claude streaming with conversation history
  • WebSocket-based TTS with minimal latency
  • Custom audio queue for gapless playback
  • Continuous conversation loop
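
One turn of such a conversation loop might be structured as follows. This is a sketch rather than the script's code: run_turn is hypothetical, and transcribe, reply, and speak are stand-ins for the speech-to-text call, Claude's text stream, and the WebSocket TTS. The history entries use the same role/content shape as the messages argument above.

```python
from typing import Callable, Iterable, Iterator


def run_turn(
    history: list[dict],
    audio: bytes,
    transcribe: Callable[[bytes], str],             # Stand-in for speech-to-text
    reply: Callable[[list[dict]], Iterable[str]],   # Stand-in for Claude streaming
    speak: Callable[[Iterator[str]], None],         # Stand-in for TTS; must consume its input
) -> None:
    """Hypothetical helper: run one turn and record both sides in history."""
    history.append({"role": "user", "content": transcribe(audio)})
    parts = []

    def forward_and_record() -> Iterator[str]:
        # Pass each chunk to TTS immediately while keeping a copy
        for text in reply(history):
            parts.append(text)
            yield text

    speak(forward_and_record())
    history.append({"role": "assistant", "content": "".join(parts)})


conversation = []
run_turn(
    conversation,
    b"placeholder audio",
    transcribe=lambda audio: "Hello, Claude.",
    reply=lambda messages: ["Hello! ", "How can I help?"],
    speak=lambda chunks: print("".join(chunks)),
)
```

Because the full history is sent on every turn, Claude can refer back to earlier messages; long sessions would eventually need trimming or summarizing.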

Run the script to experience a fully functional voice assistant:

python stream_voice_assistant_websocket.py

This demonstrates how the streaming optimizations from this notebook translate into a real-world application with production-quality audio handling.
