Claude Cookbook

RAG pipeline with LlamaIndex

Build a basic RAG pipeline with LlamaIndex for document retrieval and question answering.

Ravi Theja
@ravi03071991
Published on March 1, 2024

RAG Pipeline with LlamaIndex

In this notebook we will build a basic retrieval-augmented generation (RAG) pipeline with LlamaIndex. The pipeline has the following steps.

  1. Set up the LLM and embedding model.
  2. Download the data.
  3. Load the data.
  4. Index the data.
  5. Create the query engine.
  6. Run a query.
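
The steps above can be sketched end to end in plain Python. This is a toy model under loud assumptions, not how LlamaIndex is implemented: the three-sentence corpus is made up, word overlap is swapped in for a real embedding model, and the sketch stops at building the prompt instead of calling an LLM. The names corpus, words, toy_entries and toy_query_engine are all hypothetical.

```python
import re

# Steps 2 and 3 (assumption): a made-up corpus replaces the downloaded essay.
corpus = [
    "Llamas live in the Andes.",
    "Fortran programs were once typed on punch cards.",
    "Short stories need a plot.",
]


def words(text):
    """Step 1 (assumption): a set of lowercase words replaces an embedding."""
    return set(re.findall(r"[a-z0-9]+", text.lower()))


# Step 4: store each passage next to its representation.
toy_entries = [(words(passage), passage) for passage in corpus]


def toy_query_engine(question):
    """Step 5 (hypothetical): retrieve the best passage and build a prompt."""
    question_words = words(question)
    _, best = max(toy_entries, key=lambda entry: len(question_words & entry[0]))
    return f"Context: {best}\nQuestion: {question}"


# Step 6: a real pipeline would send this prompt to the LLM.
toy_prompt = toy_query_engine("What were Fortran programs typed on?")
print(toy_prompt)
```

Retrieval runs before generation, so the LLM only sees the passages that the index judged relevant to the question.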

Installation

%pip install llama-index
%pip install llama-index-llms-anthropic
%pip install llama-index-embeddings-huggingface

Set Up API Key

import os

# Replace the placeholder with your own Claude API key.
os.environ["ANTHROPIC_API_KEY"] = "YOUR Claude API KEY"
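
A key typed into a cell gets saved with the notebook. One possible alternative is sketched here: reuse the environment variable if it is already set, and otherwise prompt for it without echoing. The helper ensure_api_key, its ask parameter and the DEMO_API_KEY variable are hypothetical names introduced for illustration.

```python
import getpass
import os


def ensure_api_key(name="ANTHROPIC_API_KEY", ask=getpass.getpass):
    """Hypothetical helper: prompt for the key only when it is unset or empty."""
    if not os.environ.get(name):
        os.environ[name] = ask(f"{name}: ")
    return os.environ[name]


# Demo with a hypothetical variable and a canned reply, so nothing is prompted.
os.environ.pop("DEMO_API_KEY", None)
demo_key = ensure_api_key("DEMO_API_KEY", ask=lambda prompt: "not-a-real-key")
print(demo_key)  # not-a-real-key
```

In the notebook, calling ensure_api_key() with no arguments would take the place of the hard-coded assignment.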

Set Up LLM and Embedding Model

We will use Anthropic's Claude Opus 5.5 model as the LLM and BAAI/bge-base-en-v1.5 from Hugging Face as the embedding model.

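from llama_index.embeddings.huggingface import HuggingFaceEmbedding
from llama_index.llms.anthropic import Anthropic

# The LLM writes the final answer from the retrieved text.
llm = Anthropic(model="claude-opus-5-5")
# The embedding model turns chunks and queries into vectors for retrieval.
embed_model = HuggingFaceEmbedding(model_name="BAAI/bge-base-en-v1.5")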

from llama_index.core import Settings

# Global defaults picked up by the index and the query engine.
Settings.llm = llm
Settings.embed_model = embed_model
Settings.chunk_size = 512  # maximum chunk length, in tokens
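
To see what a chunk size controls, here is a minimal sketch of fixed-size chunking. It assumes whitespace-separated words stand in for tokens and adds an overlap parameter for illustration; split_into_chunks is a hypothetical helper and is simpler than the splitter LlamaIndex uses.

```python
def split_into_chunks(text, chunk_size, overlap):
    """Hypothetical splitter: windows of chunk_size words sharing overlap words."""
    if not 0 <= overlap < chunk_size:
        raise ValueError("overlap must be in [0, chunk_size)")
    tokens = text.split()  # assumption: one word counts as one token
    step = chunk_size - overlap
    chunks = []
    for start in range(0, len(tokens), step):
        chunks.append(" ".join(tokens[start:start + chunk_size]))
        # Stop once a window reaches the end of the text.
        if start + chunk_size >= len(tokens):
            break
    return chunks


demo_chunks = split_into_chunks("a b c d e f g h i j", chunk_size=4, overlap=1)
print(demo_chunks)  # ['a b c d', 'd e f g', 'g h i j']
```

Smaller chunks tend to give more focused matches but less surrounding context, while overlap reduces the chance that a relevant sentence is cut at a boundary.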

Download Data

!mkdir -p 'data/paul_graham/'
!wget 'https://raw.githubusercontent.com/run-llama/llama_index/main/docs/examples/data/paul_graham/paul_graham_essay.txt' -O 'data/paul_graham/paul_graham_essay.txt'
--2024-03-08 06:51:30--  https://raw.githubusercontent.com/run-llama/llama_index/main/docs/examples/data/paul_graham/paul_graham_essay.txt
Resolving raw.githubusercontent.com (raw.githubusercontent.com)... 185.199.109.133, 185.199.108.133, 185.199.110.133, ...
Connecting to raw.githubusercontent.com (raw.githubusercontent.com)|185.199.109.133|:443... connected.
HTTP request sent, awaiting response... 200 OK
Length: 75042 (73K) [text/plain]
Saving to: ‘data/paul_graham/paul_graham_essay.txt’

data/paul_graham/pa 100%[===================>]  73.28K  --.-KB/s    in 0.002s  

2024-03-08 06:51:30 (34.6 MB/s) - ‘data/paul_graham/paul_graham_essay.txt’ saved [75042/75042]

from llama_index.core import (
    SimpleDirectoryReader,
    VectorStoreIndex,
)
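
The mkdir and wget commands above assume a Unix-like shell with wget installed. A rough standard-library equivalent is sketched here; download is a hypothetical helper, and the demo copies a made-up local file through a file:// URL so that it runs without network access.

```python
import tempfile
import urllib.request
from pathlib import Path


def download(url, destination):
    """Hypothetical helper: create parent folders, then save the URL's bytes."""
    destination = Path(destination)
    destination.parent.mkdir(parents=True, exist_ok=True)  # like mkdir -p
    with urllib.request.urlopen(url) as reply:
        destination.write_bytes(reply.read())  # like wget -O
    return destination


# Assumption: a temporary local file stands in for the remote essay.
workdir = Path(tempfile.mkdtemp())
source = workdir / "source.txt"
source.write_text("sample essay", encoding="utf-8")

saved = download(source.as_uri(), workdir / "data" / "paul_graham" / "essay.txt")
print(saved.stat().st_size)  # 12
```

Passing the essay URL and 'data/paul_graham/paul_graham_essay.txt' to download should produce the same layout as the shell commands.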

Load Data

# Read the files in the folder into a list of Document objects.
documents = SimpleDirectoryReader("./data/paul_graham").load_data()
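
Conceptually, loading pairs the text of each file with some metadata about where it came from. The sketch here shows that idea for .txt files only, assuming UTF-8 input; load_text_files, the dictionary layout and the sample files are hypothetical and do not reflect the internals of SimpleDirectoryReader.

```python
import tempfile
from pathlib import Path


def load_text_files(directory):
    """Hypothetical loader: one record per .txt file, sorted by path."""
    return [
        {
            "text": path.read_text(encoding="utf-8"),  # assumption: UTF-8 files
            "metadata": {"file_name": path.name},
        }
        for path in sorted(Path(directory).glob("*.txt"))
    ]


# Made-up files in a temporary folder.
folder = Path(tempfile.mkdtemp())
(folder / "b.txt").write_text("second file", encoding="utf-8")
(folder / "a.txt").write_text("first file", encoding="utf-8")

records = load_text_files(folder)
print([record["metadata"]["file_name"] for record in records])  # ['a.txt', 'b.txt']
```

Keeping the file name with the text makes it possible to trace a retrieved chunk back to its source.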

Index Data

# Split the documents into chunks, embed each chunk, and store the vectors.
index = VectorStoreIndex.from_documents(
    documents,
)
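
Indexing can be pictured as chunk, embed, store. The following is a minimal sketch of that loop, with a normalized bag-of-words count swapped in for the BAAI/bge-base-en-v1.5 embeddings and a plain list in place of a vector store. The functions embed and build_index and the two sample texts are hypothetical.

```python
import math
import re
from collections import Counter


def embed(text):
    """Assumption: unit-length word counts stand in for a neural embedding."""
    counts = Counter(re.findall(r"[a-z0-9]+", text.lower()))
    norm = math.sqrt(sum(count * count for count in counts.values())) or 1.0
    return {word: count / norm for word, count in counts.items()}


def build_index(texts, chunk_size):
    """Hypothetical indexer: one entry per chunk of at most chunk_size words."""
    entries = []
    for doc_id, text in enumerate(texts):
        tokens = text.split()
        for start in range(0, len(tokens), chunk_size):
            chunk = " ".join(tokens[start:start + chunk_size])
            entries.append({"doc_id": doc_id, "text": chunk, "vector": embed(chunk)})
    return entries


toy_index = build_index(
    ["he wrote short stories", "he programmed in fortran on cards"],
    chunk_size=4,
)
print(len(toy_index))  # 3
```

The chunks are embedded once at indexing time, so each later query only needs to embed the question itself.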

Create Query Engine

# Retrieve the 3 chunks most similar to each query.
query_engine = index.as_query_engine(similarity_top_k=3)
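
The effect of similarity_top_k=3 can be illustrated with a small sketch of top-k retrieval. It assumes cosine similarity as the score and uses hand-written two-dimensional vectors in place of real embeddings; cosine, top_k and the chunk labels are hypothetical.

```python
import heapq
import math


def cosine(a, b):
    """Cosine similarity of two non-zero vectors of equal length."""
    dot = sum(x * y for x, y in zip(a, b))
    return dot / (math.hypot(*a) * math.hypot(*b))


def top_k(query_vector, chunk_vectors, k):
    """Hypothetical retriever: labels of the k highest-scoring chunks, best first."""
    return heapq.nlargest(
        k, chunk_vectors, key=lambda label: cosine(query_vector, chunk_vectors[label])
    )


# Assumption: made-up 2D vectors stand in for real embeddings.
vectors = {
    "writing": (1.0, 0.0),
    "programming": (0.8, 0.6),
    "painting": (0.0, 1.0),
    "travel": (-1.0, 0.0),
}

hits = top_k((1.0, 0.2), vectors, k=3)
print(hits)  # ['writing', 'programming', 'painting']
```

A larger k gives the LLM more evidence at the cost of a longer prompt and more weakly related text.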

Test Query

# Retrieve the relevant chunks and have the LLM answer from them.
response = query_engine.query("What did the author do growing up?")
print(response)

Based on the information provided, the author worked on two main things outside of school before college: writing and programming.

For writing, he wrote short stories as a beginning writer, though he felt they were awful, with hardly any plot and just characters with strong feelings.

In terms of programming, in 9th grade he tried writing his first programs on an IBM 1401 computer that his school district used. He and his friend got permission to use it, programming in an early version of Fortran using punch cards. However, he had difficulty figuring out what to actually do with the computer at that stage given the limited inputs available.
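
The retrieved chunks are placed in the prompt alongside the question. A minimal sketch of that assembly step follows; the template wording, build_prompt and the two passages are assumptions for illustration, not the prompt or the chunks LlamaIndex actually used.

```python
def build_prompt(question, passages):
    """Hypothetical template: numbered context passages, then the question."""
    context = "\n".join(
        f"[{number}] {passage}" for number, passage in enumerate(passages, start=1)
    )
    return (
        "Answer using only the context below.\n"  # assumed wording
        f"Context:\n{context}\n"
        f"Question: {question}\n"
        "Answer:"
    )


# Made-up passages standing in for the retrieved chunks.
sample_passages = [
    "He wrote short stories.",
    "He programmed an IBM 1401 in Fortran.",
]

rag_prompt = build_prompt("What did the author do growing up?", sample_passages)
print(rag_prompt)
```

To check which chunks the real query engine retrieved, inspect response.source_nodes.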