Claude Cookbook

Multi-document agents

Build RAG over large document collections using DocumentAgents with the ReAct agent pattern.

Ravi Theja
@ravi03071991
Published on March 2, 2024

Multi-Document Agents

In this notebook we build a RAG pipeline for a large number of documents using the DocumentAgents concept: each document gets its own ReAct agent, and a top-level retriever chooses which agent handles a query.
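
A ReAct agent alternates between reasoning and tool calls until it can answer. Here is a minimal sketch of that loop, assuming the Thought / Action / Action Input / Observation / Answer format seen in the Test Queries output. The names react_loop, scripted_llm, demo_tools, and max_steps are hypothetical, a scripted function stands in for the LLM, and this is not LlamaIndex's implementation.

```python
import ast
import re


def react_loop(model, tools, question, max_steps=5):
    """Hypothetical helper: alternate model turns and tool calls until an Answer appears."""
    transcript = f"Question: {question}\n"
    for _ in range(max_steps):
        turn = model(transcript)
        transcript += turn + "\n"

        # Stop as soon as the model emits a final answer.
        answer = re.search(r"^Answer: (.*)", turn, re.MULTILINE | re.DOTALL)
        if answer:
            return answer.group(1).strip()

        # Otherwise the turn must name a tool and its input.
        action = re.search(r"^Action: (\w+)", turn, re.MULTILINE)
        args = re.search(r"^Action Input: (.*)", turn, re.MULTILINE)
        if not (action and args):
            raise ValueError(f"unparseable turn: {turn!r}")

        # Run the tool and feed its result back as an Observation.
        tool_input = ast.literal_eval(args.group(1))["input"]
        observation = tools[action.group(1)](tool_input)
        transcript += f"Observation: {observation}\n"
    raise RuntimeError("no answer within max_steps")


def scripted_llm(transcript):
    """Assumption: a fixed two-turn script standing in for a real LLM."""
    if "Observation:" not in transcript:
        return (
            "Thought: I need to use a tool.\n"
            "Action: vector_tool\n"
            "Action Input: {'input': 'population of Toronto'}"
        )
    observation = transcript.split("Observation: ")[-1].strip()
    return f"Thought: I can answer without using any more tools.\nAnswer: {observation}"


# Hypothetical tool that returns a canned result instead of querying an index.
demo_tools = {"vector_tool": lambda query: "2,794,356 in 2021"}
print(react_loop(scripted_llm, demo_tools, "What is the population of Toronto?"))
# 2,794,356 in 2021
```

The step limit keeps a model that never emits an Answer from calling tools indefinitely.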

Installation

%pip install llama-index
%pip install llama-index-llms-anthropic
%pip install llama-index-embeddings-huggingface

Set Up Logging

# NOTE: This is ONLY necessary in jupyter notebook.
# Details: Jupyter runs an event-loop behind the scenes.
# This results in nested event-loops when we start an event-loop to make async queries.
# This is normally not allowed, we use nest_asyncio to allow it for convenience.
import nest_asyncio
nest_asyncio.apply()
import logging
import sys
# Set up the root logger
logger = logging.getLogger()
logger.setLevel(logging.INFO) # Set logger level to INFO
# Clear out any existing handlers
logger.handlers = []
# Set up the StreamHandler to output to sys.stdout (Colab's output)
handler = logging.StreamHandler(sys.stdout)
handler.setLevel(logging.INFO) # Set handler level to INFO
# Add the handler to the logger
logger.addHandler(handler)
from IPython.display import HTML, display
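
To see the problem nest_asyncio works around, this minimal sketch starts a second event loop from inside a running one. It assumes a plain Python script where nest_asyncio has not been applied; fake_query and notebook_cell are hypothetical names.

```python
import asyncio


async def fake_query():
    """Hypothetical stand-in for an async query."""
    return "done"


async def notebook_cell():
    """Hypothetical stand-in for code running inside Jupyter's event loop."""
    coro = fake_query()
    try:
        # A loop is already running here, so asyncio.run raises RuntimeError.
        return asyncio.run(coro)
    except RuntimeError:
        coro.close()  # discard the coroutine that never ran
        return "nested loop rejected"


print(asyncio.run(notebook_cell()))
# nested loop rejected
```

After nest_asyncio.apply(), the inner call should run to completion instead of being rejected.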

Set Claude API Key

import os
os.environ["ANTHROPIC_API_KEY"] = "YOUR Claude API KEY"
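
Pasting the key into a cell saves it with the notebook. One possible alternative, sketched here with a hypothetical helper named ensure_api_key, reuses an existing environment variable and only prompts when it is missing.

```python
import getpass
import os


def ensure_api_key(env=os.environ, ask=getpass.getpass):
    """Hypothetical helper: prompt for the key only if it is not already set."""
    name = "ANTHROPIC_API_KEY"
    if not env.get(name):
        # getpass hides the typed value, so it is not echoed into the cell output.
        env[name] = ask(f"{name}: ")
```

Call ensure_api_key() in place of the assignment. It returns nothing, so Jupyter does not print the key when the call is the last line of a cell.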

Set LLM and Embedding Model

We will use Anthropic's Claude Opus 5.5 as the LLM and BAAI/bge-base-en-v1.5, loaded through Hugging Face, as the embedding model.

from llama_index.core import Settings
from llama_index.embeddings.huggingface import HuggingFaceEmbedding
from llama_index.llms.anthropic import Anthropic

llm = Anthropic(model="claude-opus-5-5")
embed_model = HuggingFaceEmbedding(model_name="BAAI/bge-base-en-v1.5")

# Register global defaults used by every index and query engine in this notebook
Settings.llm = llm
Settings.embed_model = embed_model
Settings.chunk_size = 512
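
The chunk size limits how many tokens go into each indexed piece of a document. As a rough sketch of the arithmetic, the example uses a plain sliding window over placeholder tokens. The split_tokens helper and the overlap of 64 are assumptions for illustration, not LlamaIndex's splitter or its defaults.

```python
def split_tokens(tokens, chunk_size, overlap):
    """Hypothetical helper: fixed-size windows that share `overlap` tokens."""
    if not 0 <= overlap < chunk_size:
        raise ValueError("overlap must be in [0, chunk_size)")
    step = chunk_size - overlap
    chunks = []
    for start in range(0, len(tokens), step):
        chunks.append(tokens[start:start + chunk_size])
        # Stop once a window reaches the end of the document.
        if start + chunk_size >= len(tokens):
            break
    return chunks


# Assumption: 1200 placeholder tokens and an overlap of 64.
demo_tokens = [f"t{i}" for i in range(1200)]
demo_chunks = split_tokens(demo_tokens, chunk_size=512, overlap=64)
print([len(chunk) for chunk in demo_chunks])
# [512, 512, 304]
```

Smaller chunks tend to make retrieval more precise, while larger chunks give the LLM more surrounding context per match.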

Download Documents

We will build the RAG pipeline over the Wikipedia pages for five cities: Toronto, Seattle, Chicago, Boston, and Houston.

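from pathlib import Path

import requests

wiki_titles = ["Toronto", "Seattle", "Chicago", "Boston", "Houston"]

data_path = Path("data")
data_path.mkdir(exist_ok=True)

for title in wiki_titles:
    # Request the plain-text extract of the full article
    response = requests.get(
        "https://en.wikipedia.org/w/api.php",
        params={
            "action": "query",
            "format": "json",
            "titles": title,
            "prop": "extracts",
            # 'exintro': True,
            "explaintext": True,
        },
        # Wikimedia asks clients to identify themselves; this value is a hypothetical placeholder
        headers={"User-Agent": "multi-document-agents-demo/0.1"},
        timeout=30,
    ).json()

    # One title was requested, so take the single page in the result
    page = next(iter(response["query"]["pages"].values()))
    wiki_text = page["extract"]

    # Write as UTF-8 because the articles contain non-ASCII characters
    with open(data_path / f"{title}.txt", "w", encoding="utf-8") as fp:
        fp.write(wiki_text)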
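
The next(iter(...)) call is needed because the pages object is keyed by page ID, which is not known in advance. This minimal sketch shows that lookup on a hand-written payload and adds a clearer error for titles with no extract. The extract_text helper, the page ID, and the sample text are hypothetical.

```python
def extract_text(payload):
    """Hypothetical helper: return the extract of the single page in a response."""
    page = next(iter(payload["query"]["pages"].values()))
    if "extract" not in page:
        # Report the title instead of failing with a bare KeyError.
        raise ValueError(f"no extract for {page.get('title')!r}")
    return page["extract"]


# Assumption: made-up page ID and text, shaped like the fields the loop reads.
sample_payload = {
    "query": {"pages": {"12345": {"title": "Toronto", "extract": "Sample article text."}}}
}
print(extract_text(sample_payload))
# Sample article text.
```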

Load Documents

# Load all wiki documents
from llama_index.core import SimpleDirectoryReader

city_docs = {}
for wiki_title in wiki_titles:
    city_docs[wiki_title] = SimpleDirectoryReader(
        input_files=[f"data/{wiki_title}.txt"]
    ).load_data()

Build a ReAct Agent for Each City

from llama_index.core import SummaryIndex, VectorStoreIndex
from llama_index.core.agent import ReActAgent
from llama_index.core.tools import QueryEngineTool, ToolMetadata

# Build agents dictionary: city name -> agent
agents = {}

for wiki_title in wiki_titles:
    # build vector index (for specific factual questions)
    vector_index = VectorStoreIndex.from_documents(
        city_docs[wiki_title],
    )
    # build summary index (for questions about the document as a whole)
    summary_index = SummaryIndex.from_documents(
        city_docs[wiki_title],
    )

    # define query engines
    vector_query_engine = vector_index.as_query_engine()
    summary_query_engine = summary_index.as_query_engine()

    # define tools; the agent picks between them based on these descriptions
    query_engine_tools = [
        QueryEngineTool(
            query_engine=vector_query_engine,
            metadata=ToolMetadata(
                name="vector_tool",
                description=(f"Useful for retrieving specific context from {wiki_title}"),
            ),
        ),
        QueryEngineTool(
            query_engine=summary_query_engine,
            metadata=ToolMetadata(
                name="summary_tool",
                description=(f"Useful for summarization questions related to {wiki_title}"),
            ),
        ),
    ]

    # build agent (assumes a llama-index release that provides ReActAgent.from_tools)
    agent = ReActAgent.from_tools(
        query_engine_tools,
        llm=llm,
        verbose=True,
    )

    agents[wiki_title] = agent
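
The two tools differ mainly in how much of the document they hand to the LLM: the vector tool selects the chunks most similar to the query, while the summary tool by default works over all of them. A minimal sketch of that contrast follows, with word overlap swapped in for embedding similarity. The function names and the three short chunks are hypothetical.

```python
import re


def word_set(text):
    """Lowercased set of words, used as a crude stand-in for an embedding."""
    return set(re.findall(r"\w+", text.lower()))


def vector_style(chunks, query, top_k=1):
    """Hypothetical: keep only the top_k chunks sharing the most words with the query."""
    query_words = word_set(query)
    ranked = sorted(chunks, key=lambda c: len(word_set(c) & query_words), reverse=True)
    return ranked[:top_k]


def summary_style(chunks, query):
    """Hypothetical: ignore the query when selecting context and keep every chunk."""
    return list(chunks)


boston_chunks = [
    "The Red Sox play at Fenway Park.",
    "The Celtics play at TD Garden.",
    "The Patriots play in Foxborough.",
]
print(vector_style(boston_chunks, "Where do the Celtics play?"))
# ['The Celtics play at TD Garden.']
print(len(summary_style(boston_chunks, "Summarize the sports teams")))
# 3
```

This is why a narrow factual question suits vector_tool, while a summary request needs summary_tool and usually costs more tokens.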

Define an IndexNode for Each Agent

from llama_index.core.schema import IndexNode

# define top-level nodes
objects = []
for wiki_title in wiki_titles:
    # description that the top-level retriever matches against the query
    wiki_summary = (
        f"This content contains Wikipedia articles about {wiki_title}. Use"
        " this index if you need to look up specific facts about"
        f" {wiki_title}.\nDo not use this index if you want to analyze"
        " multiple cities."
    )
    # define index node that links the description to this city's agent
    node = IndexNode(text=wiki_summary, index_id=wiki_title, obj=agents[wiki_title])
    objects.append(node)

Define a Top-Level Retriever to Choose an Agent

vector_index = VectorStoreIndex(
    objects=objects,
)
# similarity_top_k=1 routes each query to the single best-matching agent
query_engine = vector_index.as_query_engine(similarity_top_k=1, verbose=True)
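
Routing happens in two steps: the query is compared with each node's description, then passed to the object linked to the best match. The sketch illustrates this with bag-of-words cosine similarity swapped in for the embedding model. RouteNode, bag_of_words, cosine, route, and the lambda agents are hypothetical stand-ins rather than LlamaIndex internals.

```python
import math
import re
from collections import Counter
from dataclasses import dataclass
from typing import Callable


@dataclass
class RouteNode:
    """Hypothetical analogue of IndexNode: a description plus a linked agent."""
    text: str
    index_id: str
    obj: Callable[[str], str]


def bag_of_words(text):
    """Assumption: word counts stand in for a real embedding vector."""
    return Counter(re.findall(r"[a-z]+", text.lower()))


def cosine(a, b):
    """Cosine similarity between two sparse count vectors."""
    dot = sum(a[word] * b[word] for word in a)
    norm_a = math.sqrt(sum(v * v for v in a.values()))
    norm_b = math.sqrt(sum(v * v for v in b.values()))
    return dot / (norm_a * norm_b) if norm_a and norm_b else 0.0


def route(nodes, query):
    """Pick the single closest node (top_k = 1) and delegate the query to its agent."""
    query_vec = bag_of_words(query)
    best = max(nodes, key=lambda n: cosine(query_vec, bag_of_words(n.text)))
    return best.obj(query)


demo_nodes = [
    RouteNode(
        text=f"Wikipedia articles about {city}. Use this index for facts about {city}.",
        index_id=city,
        # city=city binds the current loop value into each fake agent
        obj=lambda query, city=city: f"{city} agent received: {query}",
    )
    for city in ["Toronto", "Seattle", "Chicago", "Boston", "Houston"]
]
print(route(demo_nodes, "What is the population of Toronto?"))
# Toronto agent received: What is the population of Toronto?
```

With only one node retrieved, a query comparing two cities still reaches just one agent, which is consistent with the node descriptions warning against multi-city analysis.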

Test Queries

For each query, the top-level retriever should pick the right city's agent, and that agent should then choose either the vector tool or the summary tool.
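
To check those choices without reading every trace by hand, a small parser could pull out the selected agent and tools. This is a sketch that assumes the verbose output keeps the line format shown in this section, which may change between releases; parse_trace is a hypothetical helper.

```python
import re


def parse_trace(trace):
    """Hypothetical helper: return (agent name, list of tools called) from a trace."""
    # Drop ANSI color codes in case the captured output contains them.
    plain = re.sub(r"\x1b\[[0-9;]*m", "", trace)
    agent_match = re.search(r"^Retrieval entering (.+): ReActAgent", plain, re.MULTILINE)
    tools_called = re.findall(r"^Action: (\w+)", plain, re.MULTILINE)
    return (agent_match.group(1) if agent_match else None, tools_called)


# Lines taken from the Toronto query's output.
sample_trace = (
    "Retrieval entering Toronto: ReActAgent\n"
    "Thought: I need to use a tool to help me answer the question.\n"
    "Action: vector_tool\n"
    "Action Input: {'input': 'What is the population of Toronto?'}\n"
)
print(parse_trace(sample_trace))
# ('Toronto', ['vector_tool'])
```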

# should use Toronto agent -> vector tool
response = query_engine.query("What is the population of Toronto?")

Retrieval entering Toronto: ReActAgent
Retrieving from object ReActAgent with query What is the population of Toronto?
HTTP Request: POST https://api.anthropic.com/v1/messages "HTTP/1.1 200 OK"
Thought: I need to use a tool to help me answer the question.
Action: vector_tool
Action Input: {'input': 'What is the population of Toronto?'}
HTTP Request: POST https://api.anthropic.com/v1/messages "HTTP/1.1 200 OK"
Observation: According to the context information, the population of Toronto in 2021 was 2,794,356, making it the fourth-most populous city in North America.
HTTP Request: POST https://api.anthropic.com/v1/messages "HTTP/1.1 200 OK"
Thought: I can answer without using any more tools.
Answer: According to the information provided, the population of Toronto in 2021 was 2,794,356, making it the fourth-most populous city in North America.
HTTP Request: POST https://api.anthropic.com/v1/messages "HTTP/1.1 200 OK"

display(HTML(f'<p style="font-size:20px">{response.response}</p>'))
# should use Houston agent -> vector tool
response = query_engine.query("Who and when was Houston founded?")

Retrieval entering Houston: ReActAgent
Retrieving from object ReActAgent with query Who and when was Houston founded?
HTTP Request: POST https://api.anthropic.com/v1/messages "HTTP/1.1 200 OK"
Thought: I need to use a tool to help me answer the question about who founded Houston and when it was founded.
Action: vector_tool
Action Input: {'input': 'Who founded Houston and when was it founded?'}
HTTP Request: POST https://api.anthropic.com/v1/messages "HTTP/1.1 200 OK"
Observation: Houston was founded by land investors on August 30, 1836, at the confluence of Buffalo Bayou and White Oak Bayou, a point now known as Allen's Landing. The city was incorporated on June 5, 1837 and named after former General Sam Houston, who was president of the Republic of Texas at the time.
HTTP Request: POST https://api.anthropic.com/v1/messages "HTTP/1.1 200 OK"
Thought: The vector_tool provided the key information needed to answer the question of who founded Houston and when it was founded. I can now provide a complete answer without using any more tools.
Answer: Houston was founded by land investors on August 30, 1836. The city was incorporated on June 5, 1837 and named after Sam Houston, who was the president of the Republic of Texas at the time. The location where Houston was founded is at the confluence of Buffalo Bayou and White Oak Bayou, which is now known as Allen's Landing.
HTTP Request: POST https://api.anthropic.com/v1/messages "HTTP/1.1 200 OK"

display(HTML(f'<p style="font-size:20px">{response.response}</p>'))
# should use Boston agent -> summary tool
response = query_engine.query("Summarize about the sports teams in Boston")

Retrieval entering Boston: ReActAgent
Retrieving from object ReActAgent with query Summarize about the sports teams in Boston
HTTP Request: POST https://api.anthropic.com/v1/messages "HTTP/1.1 200 OK"
Thought: I need to use a tool to help me answer the question.
Action: summary_tool
Action Input: {'input': 'Summarize the sports teams in Boston'}
HTTP Request: POST https://api.anthropic.com/v1/messages "HTTP/1.1 200 OK"
Observation: Boston has teams in the four major North American men's professional sports leagues plus Major League Soccer, and has won 39 championships in these leagues:

- The Boston Red Sox (MLB) play at Fenway Park. They are one of the most storied franchises in baseball.

- The Boston Celtics (NBA) play at TD Garden. Along with the Los Angeles Lakers, they have won the most NBA championships with 17. 

- The Boston Bruins (NHL) also play at TD Garden. They were the first American NHL team and are an Original Six franchise.

- The New England Patriots (NFL) play in nearby Foxborough. They have won 6 Super Bowls in the 2000s and 2010s.

- The New England Revolution (MLS) also play in Foxborough.

Boston also has several other professional sports teams like the Boston Breakers (women's soccer) and Boston Cannons (lacrosse). The area's many colleges field competitive NCAA Division I teams, especially in ice hockey. The annual Boston Marathon is one of the world's most famous running events.
HTTP Request: POST https://api.anthropic.com/v1/messages "HTTP/1.1 200 OK"
Thought: The summary tool provided a good overview of the major sports teams in Boston. I think I can provide a concise summary answer to the original question based on this information.
Answer: Boston is home to successful professional sports teams in baseball (Red Sox), basketball (Celtics), hockey (Bruins), football (Patriots), and soccer (Revolution). The Red Sox, Celtics, and Bruins are some of the most historic franchises in their respective leagues. In total, Boston teams have won 39 championships in the four major North American sports leagues and MLS. The area also hosts the famous Boston Marathon each year and has many competitive college sports programs, especially in ice hockey.
HTTP Request: POST https://api.anthropic.com/v1/messages "HTTP/1.1 200 OK"

display(HTML(f'<p style="font-size:20px">{response.response}</p>'))
# should use Seattle agent -> summary tool
response = query_engine.query("Give me a summary on all the positive aspects of Chicago")
Retrieval entering Chicago: ReActAgent
Retrieving from object ReActAgent with query Give me a summary on all the positive aspects of Chicago
HTTP Request: POST https://api.anthropic.com/v1/messages "HTTP/1.1 200 OK"
Thought: I need to use a tool to help me summarize the positive aspects of Chicago.
Action: summary_tool
Action Input: {'input': 'Provide a summary of the positive aspects and attributes of the city of Chicago'}
HTTP Request: POST https://api.anthropic.com/v1/messages "HTTP/1.1 200 OK"
Observation: Based on the provided information, some of the positive aspects and attributes of Chicago include:

- Chicago is the third most populous city in the U.S. and a major transportation hub. It is an important component in global distribution.

- The city has a diverse economy, with major industries including finance, commerce, industry, technology, telecommunications, and transportation. Chicago has the second largest central business district in the U.S. 

- Chicago is an international hub for finance, culture, commerce, and industry. It has the largest derivatives market in the world and is a major financial center.

- The city is a popular tourist destination known for its architecture, skyscrapers, parks, museums, and unique cuisine. Major attractions include Millennium Park, Navy Pier, the Magnificent Mile, and numerous cultural institutions.

- Chicago has a rich history in the visual and performing arts, literature, film, theater, and music. It has influential art museums, a strong tradition of jazz and blues music, and acclaimed theater, dance, and comedy scenes.

- The city has an extensive public transportation system including rail lines and buses. It also has a large network of parks and open spaces.

- Chicago is home to several top universities, numerous major company headquarters, and a variety of unique neighborhoods and communities reflecting its diverse population and history.

In summary, Chicago stands out for its economic strength, cultural vibrancy, tourist appeal, transportation infrastructure, higher education, and cosmopolitan character. The context portrays Chicago in an overall positive light as a thriving, world-class American city.
HTTP Request: POST https://api.anthropic.com/v1/messages "HTTP/1.1 200 OK"
Thought: The summary tool provided a good overview of the positive aspects of Chicago. I think I can provide a satisfactory answer to the original question based on the information given.
Answer: Chicago has many positive attributes that make it a vibrant and appealing city:

Economy and Business: Chicago has a diverse and thriving economy, serving as a major hub for industries like finance, commerce, telecommunications, and transportation. It is home to the second largest central business district in the U.S. and the world's largest derivatives market.

Tourism and Culture: Chicago is a popular tourist destination known for its iconic architecture, world-class museums, unique cuisine, and beautiful parks like Millennium Park. The city has a rich artistic heritage in visual arts, music (especially jazz and blues), theater, dance and comedy.

Transportation: Chicago is a critical transportation center for the U.S. with an extensive public transit network of trains and buses. Its airports and rail lines make it an important link in the nation's distribution network.

Education: Numerous prestigious universities call Chicago home, adding to its intellectual capital. 

Diversity: Chicago's many neighborhoods reflect the diverse backgrounds and cultures of its residents, resulting in a cosmopolitan, international character.

Overall, Chicago stands out as a world-class city known for its robust economy, vibrant cultural scene, strong transportation infrastructure, acclaimed educational institutions, and global status. The city has many strengths and positive qualities that make it an attractive place to live, work, and visit.
HTTP Request: POST https://api.anthropic.com/v1/messages "HTTP/1.1 200 OK"

display(HTML(f'<p style="font-size:20px">{response.response}</p>'))