Claude Cookbook

Multi-modal

Use LlamaIndex's Anthropic MultiModal LLM abstraction for image understanding and reasoning.

Ravi Theja
@ravi03071991
Published on March 8, 2024

Multi-Modal

In this notebook, we show how to use LlamaIndex's AnthropicMultiModal class to describe images, reason about them, and extract structured data from them.

Installation

%pip install llama-index
%pip install llama-index-multi-modal-llms-anthropic
%pip install llama-index-embeddings-huggingface
%pip install llama-index-vector-stores-qdrant
%pip install matplotlib

Set Up the API Key

import os

# Replace the placeholder with your own key
os.environ["ANTHROPIC_API_KEY"] = "YOUR Claude API KEY"
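
A key hard-coded in a notebook is easy to share by accident. One alternative, as a minimal sketch, is to reuse the environment variable when it is already set and prompt for it otherwise. The helper name ensure_api_key and its parameters are hypothetical, not part of LlamaIndex or the Anthropic SDK.

```python
import os
from getpass import getpass


def ensure_api_key(env=os.environ, prompt=getpass):
    """Hypothetical helper: return the API key, prompting only if it is unset."""
    key = env.get("ANTHROPIC_API_KEY", "").strip()
    if not key:
        # getpass hides the typed value, so it does not appear in the cell output
        key = prompt("Anthropic API key: ").strip()
        if not key:
            raise ValueError("ANTHROPIC_API_KEY must not be empty")
        env["ANTHROPIC_API_KEY"] = key
    return key
```

Calling ensure_api_key() in place of the direct assignment sets the same environment variable.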

Download Sample Images

!wget 'https://raw.githubusercontent.com/run-llama/llama_index/main/docs/examples/data/images/prometheus_paper_card.png' -O 'prometheus_paper_card.png'
!wget 'https://raw.githubusercontent.com/run-llama/llama_index/main/docs/examples/data/images/ark_email_sample.PNG' -O 'ark_email_sample.png'

--2024-03-08 11:53:40--  https://raw.githubusercontent.com/run-llama/llama_index/main/docs/examples/data/images/prometheus_paper_card.png
Resolving raw.githubusercontent.com (raw.githubusercontent.com)... 185.199.110.133, 185.199.111.133, 185.199.109.133, ...
Connecting to raw.githubusercontent.com (raw.githubusercontent.com)|185.199.110.133|:443... connected.
HTTP request sent, awaiting response... 200 OK
Length: 1002436 (979K) [image/png]
Saving to: ‘prometheus_paper_card.png’

prometheus_paper_ca 100%[===================>] 978.94K  --.-KB/s    in 0.005s  

2024-03-08 11:53:40 (175 MB/s) - ‘prometheus_paper_card.png’ saved [1002436/1002436]

--2024-03-08 11:53:40--  https://raw.githubusercontent.com/run-llama/llama_index/main/docs/examples/data/images/ark_email_sample.PNG
Resolving raw.githubusercontent.com (raw.githubusercontent.com)... 185.199.110.133, 185.199.111.133, 185.199.109.133, ...
Connecting to raw.githubusercontent.com (raw.githubusercontent.com)|185.199.110.133|:443... connected.
HTTP request sent, awaiting response... 200 OK
Length: 56608 (55K) [image/png]
Saving to: ‘ark_email_sample.png’

ark_email_sample.pn 100%[===================>]  55.28K  --.-KB/s    in 0.001s  

2024-03-08 11:53:40 (72.9 MB/s) - ‘ark_email_sample.png’ saved [56608/56608]
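
If wget is not available on your machine, the standard library can do the same download. This is a minimal sketch; download_png is a hypothetical helper, and it assumes the files you fetch are PNGs, as both sample images are.

```python
from pathlib import Path
from urllib.request import urlopen

# Every PNG file starts with these eight bytes
PNG_SIGNATURE = b"\x89PNG\r\n\x1a\n"


def download_png(url, dest):
    """Hypothetical helper: save the PNG at url to dest and return its path."""
    with urlopen(url, timeout=30) as resp:
        data = resp.read()
    # Reject non-PNG content (such as an HTML page) before writing anything
    if not data.startswith(PNG_SIGNATURE):
        raise ValueError(f"{url} did not return a PNG image")
    dest = Path(dest)
    dest.write_bytes(data)
    return dest
```

Pass it the same URL and output filename used in each wget command.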

Use AnthropicMultiModal to Understand Images from a Local Directory

import matplotlib.pyplot as plt
from PIL import Image

img = Image.open("./prometheus_paper_card.png")
plt.imshow(img)

<matplotlib.image.AxesImage at 0x7f69551b93c0>

[Output image: prometheus_paper_card.png]

from llama_index.core import SimpleDirectoryReader
from llama_index.multi_modal_llms.anthropic import AnthropicMultiModal

# Load the local image as LlamaIndex image documents
image_documents = SimpleDirectoryReader(input_files=["prometheus_paper_card.png"]).load_data()

# Initialize the Anthropic multi-modal LLM; max_tokens caps the response length
anthropic_mm_llm = AnthropicMultiModal(max_tokens=300)

response = anthropic_mm_llm.complete(
    prompt="Describe the images as an alternative text",
    image_documents=image_documents,
)
print(response)

The image is a diagram titled "Prometheus: Inducing Fine-Grained Evaluation Capability In Language Models". It outlines the key components and workflow of the Prometheus system.

The main sections are:
1. Contributions: Describes Prometheus as an open-source LLM evaluator that uses custom rubrics for fine-grained evaluations.
2. Feedback Collection: A dataset for fine-tuning evaluator LLMs with custom, fine-grained score rubrics. This section visually shows the process of seeding score rubrics, generating scores, generating instructions, and outputting training instances to create the Feedback Collection.
3. Results: Lists 3 key results - Prometheus matches or outperforms GPT-4 on 3 evaluation datasets, can function as a reward model to help LLMs achieve high agreement with human evaluators on ranking, and enables reference answers for LM evaluations via an ablation study and feedback distillation.
4. Insights: Notes that strong LLMs like GPT-4 show high agreement with human evaluations, but their closed-source nature and uncontrolled variations render them a less than ideal choice for many LLM application developers compared to an equally-good open-source option.
5. Technical Bits: Provides a citation to the full paper with more technical details.

The diagram uses
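
The description stops mid-sentence, most likely because it reached max_tokens=300. Anthropic's Messages API reports this case with a stop_reason of "max_tokens". The following minimal sketch checks a Messages API message for it; hit_token_limit is a hypothetical helper.

```python
def hit_token_limit(message):
    """Hypothetical helper: True if the API message stopped at max_tokens."""
    # Accepts a dict or an object with a stop_reason attribute
    if isinstance(message, dict):
        stop_reason = message.get("stop_reason")
    else:
        stop_reason = getattr(message, "stop_reason", None)
    return stop_reason == "max_tokens"


# Illustrative stand-ins for a Messages API message
print(hit_token_limit({"stop_reason": "max_tokens"}))  # True
print(hit_token_limit({"stop_reason": "end_turn"}))  # False
```

If the output is cut off at the token limit, recreate AnthropicMultiModal with a larger max_tokens and rerun the prompt.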

Use AnthropicMultiModal to Reason About Images from URLs

from io import BytesIO

import matplotlib.pyplot as plt
import requests
from PIL import Image

image_urls = [
    "https://venturebeat.com/wp-content/uploads/2024/03/Screenshot-2024-03-04-at-12.49.41%E2%80%AFAM.png",
]

# Fetch the first image and preview it
img_response = requests.get(image_urls[0], timeout=30)
img_response.raise_for_status()  # Fail early on an HTTP error
img = Image.open(BytesIO(img_response.content))
plt.imshow(img)

Load Images from URLs

from llama_index.core.multi_modal_llms.generic_utils import load_image_urls

# Wrap each URL in an image document
image_url_documents = load_image_urls(image_urls)

response = anthropic_mm_llm.complete(
    prompt="Describe the images as an alternative text",
    image_documents=image_url_documents,
)
print(response)

The image shows a table comparing the benchmark scores of various Claude 3 AI models (Opus, Sonnet, Haiku) against GPT-4, GPT-3.5, and two versions of Gemini (1.0 Ultra and 1.0 Pro) across different academic subjects and tests.

The subjects covered include undergraduate and graduate level knowledge, grade school math, math problem-solving, multilingual math, code, reasoning over text, mixed evaluations, knowledge Q&A, and common knowledge.

The scores are presented as percentages, except for the "Reasoning over text" row which shows raw scores out of a certain number of shots.

Overall, the Claude 3 models show competitive performance compared to the GPT and Gemini models across most of the benchmarks. The Gemini models have a slight edge in some categories like undergraduate knowledge and math problem-solving.
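
Whether an image comes from disk or from a URL, one way Anthropic's Messages API accepts it is as base64 data in an image content block next to the text prompt. The sketch below builds such a message by hand to illustrate what the abstraction handles for you. It is not LlamaIndex's implementation; build_image_message is a hypothetical helper, and the default media type assumes a PNG.

```python
import base64


def build_image_message(image_bytes, prompt, media_type="image/png"):
    """Hypothetical helper: pair one image with a text prompt in a user message."""
    # JSON cannot carry raw bytes, so the image is base64-encoded into a string
    encoded = base64.b64encode(image_bytes).decode("ascii")
    return {
        "role": "user",
        "content": [
            {
                "type": "image",
                "source": {"type": "base64", "media_type": media_type, "data": encoded},
            },
            {"type": "text", "text": prompt},
        ],
    }


# Placeholder bytes stand in for real image data such as img_response.content
message = build_image_message(b"placeholder", "Describe the images as an alternative text")
print([block["type"] for block in message["content"]])  # ['image', 'text']
```

The media_type must match the actual file format, for example image/jpeg for a JPEG.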

Structured Output Parsing from an Image

Here, we use LlamaIndex's multi-modal Pydantic program, MultiModalLLMCompletionProgram, to extract structured output from an image.

from llama_index.core import SimpleDirectoryReader

image_documents = SimpleDirectoryReader(input_files=["ark_email_sample.png"]).load_data()

import matplotlib.pyplot as plt
from PIL import Image

img = Image.open("ark_email_sample.png")
plt.imshow(img)

<matplotlib.image.AxesImage at 0x7f68972716c0>

[Output image: ark_email_sample.png]

from pydantic import BaseModel
class TickerInfo(BaseModel):
"""List of ticker info."""
direction: str
ticker: str
company: str
shares_traded: int
percent_of_total_etf: float
class TickerList(BaseModel):
"""List of stock tickers."""
fund: str
tickers: list[TickerInfo]
from llama_index.core.program import MultiModalLLMCompletionProgram
from llama_index.multi_modal_llms.anthropic import AnthropicMultiModal
prompt_template_str = """\
Can you get the stock information in the image \
and return the answer? Pick just one fund.
Make sure the answer is a JSON format corresponding to a Pydantic schema. The Pydantic schema is given below.
"""
# Initiated Anthropic MultiModal class
anthropic_mm_llm = AnthropicMultiModal(max_tokens=300)
llm_program = MultiModalLLMCompletionProgram.from_defaults(
output_cls=TickerList,
image_documents=image_documents,
prompt_template_str=prompt_template_str,
multi_modal_llm=anthropic_mm_llm,
verbose=True,
)
response = llm_program()
> Raw output: {
  "fund": "ARKK",
  "tickers": [
    {
      "direction": "Buy",
      "ticker": "TSLA",
      "company": "TESLA INC",
      "shares_traded": 93664,
      "percent_of_total_etf": 0.2453
    }
  ]
}

print(response)

fund='ARKK' tickers=[TickerInfo(direction='Buy', ticker='TSLA', company='TESLA INC', shares_traded=93664, percent_of_total_etf=0.2453)]
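
To see what happens between the raw output and the final object, the parsing step can be sketched with the standard library alone: isolate the JSON in the reply, decode it, and check each field against the schema. This uses plain isinstance checks as a stand-in for Pydantic validation and is not LlamaIndex's parser; parse_ticker_list and TICKER_FIELDS are hypothetical names.

```python
import json

# Hypothetical mirror of the TickerInfo fields and their expected types
TICKER_FIELDS = {
    "direction": str,
    "ticker": str,
    "company": str,
    "shares_traded": int,
    "percent_of_total_etf": (int, float),
}


def parse_ticker_list(raw_text):
    """Hypothetical helper: extract and type-check a TickerList-shaped object."""
    # Assumption: the reply holds one JSON object, possibly surrounded by prose
    start, end = raw_text.find("{"), raw_text.rfind("}")
    if start == -1 or end < start:
        raise ValueError("no JSON object found in the model output")
    data = json.loads(raw_text[start : end + 1])

    if not isinstance(data.get("fund"), str) or not isinstance(data.get("tickers"), list):
        raise ValueError("expected a string 'fund' and a list 'tickers'")
    for entry in data["tickers"]:
        for field, expected in TICKER_FIELDS.items():
            if not isinstance(entry.get(field), expected):
                raise ValueError(f"missing or mistyped field: {field}")
    return data


raw_output = """{"fund": "ARKK", "tickers": [{"direction": "Buy", "ticker": "TSLA",
"company": "TESLA INC", "shares_traded": 93664, "percent_of_total_etf": 0.2453}]}"""
parsed = parse_ticker_list(raw_output)
print(parsed["fund"], parsed["tickers"][0]["ticker"])  # ARKK TSLA
```

Unlike this sketch, Pydantic's default mode also coerces compatible values, such as the string "93664" to an int. A reply cut off by max_tokens is incomplete JSON and fails to parse either way, so raise the limit when extracting many tickers.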