Claude Cookbook

ReAct agent

Create ReAct agents with LlamaIndex for tool-based reasoning and action workflows.

Ravi Theja
@ravi03071991
Published on March 2, 2024

ReAct Agent

In this notebook we build ReAct agents, which alternate between reasoning steps and tool calls, over two kinds of tools:

  1. Simple calculator tools.
  2. QueryEngine (RAG) tools.

Installation

%pip install llama-index
%pip install llama-index-llms-anthropic
%pip install llama-index-embeddings-huggingface

Setup API Keys

# llama-parse is async-first, running the async code in a notebook requires the use of nest_asyncio
import nest_asyncio
nest_asyncio.apply()
import os
# Using Anthropic LLM API for LLM
os.environ["ANTHROPIC_API_KEY"] = "YOUR Claude API KEY"
from IPython.display import HTML, display

Set LLM and Embedding Model

We will use Anthropic's Claude Opus 5.5 as the LLM and BAAI/bge-base-en-v1.5 from Hugging Face as the embedding model.

from llama_index.core import Settings
from llama_index.embeddings.huggingface import HuggingFaceEmbedding
from llama_index.llms.anthropic import Anthropic

llm = Anthropic(model="claude-opus-5-5")
embed_model = HuggingFaceEmbedding(model_name="BAAI/bge-base-en-v1.5")

# Global defaults picked up by the indexes and query engines
Settings.llm = llm
Settings.embed_model = embed_model
Settings.chunk_size = 512
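The chunk_size setting caps how much text goes into each piece that gets embedded. Here is a minimal sketch of fixed-size chunking to show the effect. It counts whitespace-separated words, whereas LlamaIndex counts tokens and tries to respect sentence boundaries. The chunk_words helper, the overlap of 20, and the sample text are illustrative assumptions.

```python
def chunk_words(text: str, chunk_size: int, overlap: int = 0) -> list:
    """Hypothetical helper: split text into windows of at most chunk_size words."""
    if not 0 <= overlap < chunk_size:
        raise ValueError("overlap must be in [0, chunk_size)")
    words = text.split()
    step = chunk_size - overlap  # each window starts this many words after the previous one
    pieces = []
    for start in range(0, len(words), step):
        pieces.append(" ".join(words[start : start + chunk_size]))
        if start + chunk_size >= len(words):
            break  # this window already reached the end of the text
    return pieces


# Assumption: a synthetic 1200-word document and an overlap of 20 words
sample_text = " ".join(f"w{i}" for i in range(1200))
sample_chunks = chunk_words(sample_text, chunk_size=512, overlap=20)
print([len(piece.split()) for piece in sample_chunks])  # [512, 512, 216]
```

Smaller chunks tend to match narrow questions more precisely, while larger ones carry more surrounding context into the answer.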

ReAct Agent over Tools

Define Tools

from llama_index.core.agent import ReActAgent
from llama_index.core.tools import FunctionTool


def multiply(a: int, b: int) -> int:
    """Multiply two integers and return the resulting integer."""
    return a * b


def add(a: int, b: int) -> int:
    """Add two integers and return the resulting integer."""
    return a + b


# Wrap each function as a tool the agent can call
add_tool = FunctionTool.from_defaults(fn=add)
multiply_tool = FunctionTool.from_defaults(fn=multiply)
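The model never sees the function bodies, only text describing each tool, so the name, type hints, and docstring matter. Here is a minimal sketch of how such a description could be derived with the standard inspect module. The describe_tool helper and the layout of its result are assumptions, not LlamaIndex's internal format.

```python
import inspect


def multiply(a: int, b: int) -> int:
    """Multiply two integers and return the resulting integer."""
    return a * b


def describe_tool(fn) -> dict:
    """Hypothetical helper: collect what a model needs in order to call fn."""
    signature = inspect.signature(fn)
    return {
        "name": fn.__name__,
        # Signature plus docstring tells the model what the tool does
        "description": f"{fn.__name__}{signature}\n{inspect.getdoc(fn)}",
        # Assumption: every parameter is annotated with a plain class such as int
        "args": {name: p.annotation.__name__ for name, p in signature.parameters.items()},
    }


tool_info = describe_tool(multiply)
print(tool_info["args"])  # {'a': 'int', 'b': 'int'}
```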

Create ReAct Agent

Create an agent over the two tools and test it with a query. With verbose=True, the agent prints each Thought, Action, and Observation.

agent = ReActAgent.from_tools([multiply_tool, add_tool], llm=llm, verbose=True)
response = agent.chat("What is 20+(2*4)? Calculate step by step ")
Thought: I need to use the multiply tool to calculate 2*4 first, then use the add tool to add that result to 20.
Action: multiply
Action Input: {'a': 2, 'b': 4}
Observation: 8
Thought: Now that I have the result of 2*4, which is 8, I can add that to 20 to get the final answer.
Action: add
Action Input: {'a': 20, 'b': 8}
Observation: 28
Thought: I can answer without using any more tools.
Answer: 20+(2*4) equals 28. 

To calculate it step-by-step:
1. First, calculate 2*4 which equals 8. 
2. Then, add 20 to that result of 8.
3. 20 + 8 = 28

Therefore, 20+(2*4) = 28.
display(HTML(f'<p style="font-size:20px">{response.response}</p>'))
20+(2*4) equals 28. 

To calculate it step-by-step:
1. First, calculate 2*4 which equals 8. 
2. Then, add 20 to that result of 8.
3. 20 + 8 = 28

Therefore, 20+(2*4) = 28.
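The trace follows a simple loop: think, call a tool, read the observation, and repeat until an answer is ready. Here is a minimal sketch of that loop, assuming a scripted policy in place of Claude. The names scripted_policy, react_loop, and max_steps, and the dict format for a step, are hypothetical and are not LlamaIndex's implementation.

```python
def multiply(a: int, b: int) -> int:
    return a * b


def add(a: int, b: int) -> int:
    return a + b


def scripted_policy(observations: list) -> dict:
    """Assumption: hard-coded steps standing in for the LLM on 20+(2*4)."""
    if len(observations) == 0:
        return {"thought": "Multiply first.", "action": "multiply", "input": {"a": 2, "b": 4}}
    if len(observations) == 1:
        # The previous observation feeds the next tool call
        return {"thought": "Add 20.", "action": "add", "input": {"a": 20, "b": observations[0]}}
    return {"thought": "No more tools needed.", "answer": f"20+(2*4) equals {observations[-1]}."}


def react_loop(policy, tools: dict, max_steps: int = 5) -> str:
    """Hypothetical ReAct loop: act on each step until the policy returns an answer."""
    observations = []
    for _ in range(max_steps):
        step = policy(observations)
        print("Thought:", step["thought"])
        if "answer" in step:
            return step["answer"]
        result = tools[step["action"]](**step["input"])  # the loop runs the tool, not the model
        print("Observation:", result)
        observations.append(result)
    raise RuntimeError("no answer within max_steps")


final_answer = react_loop(scripted_policy, {"multiply": multiply, "add": add})
print(final_answer)  # 20+(2*4) equals 28.
```

The step limit guards against a model that keeps calling tools without ever answering.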

Inspect Prompts

You can print the prompts the agent uses to select tools.

prompt_dict = agent.get_prompts()
for k, v in prompt_dict.items():
    print(f"Prompt: {k}\n\nValue: {v.template}")
Prompt: agent_worker:system_prompt

Value: 
You are designed to help with a variety of tasks, from answering questions     to providing summaries to other types of analyses.

## Tools
You have access to a wide variety of tools. You are responsible for using
the tools in any sequence you deem appropriate to complete the task at hand.
This may require breaking the task into subtasks and using different tools
to complete each subtask.

You have access to the following tools:
{tool_desc}

## Output Format
To answer the question, please use the following format.

```
Thought: I need to use a tool to help me answer the question.
Action: tool name (one of {tool_names}) if using a tool.
Action Input: the input to the tool, in a JSON format representing the kwargs (e.g. {{"input": "hello world", "num_beams": 5}})
```

Please ALWAYS start with a Thought.

Please use a valid JSON format for the Action Input. Do NOT do this {{'input': 'hello world', 'num_beams': 5}}.

If this format is used, the user will respond in the following format:

```
Observation: tool response
```

You should keep repeating the above format until you have enough information
to answer the question without using any more tools. At that point, you MUST respond
in the one of the following two formats:

```
Thought: I can answer without using any more tools.
Answer: [your answer here]
```

```
Thought: I cannot answer the question with the provided tools.
Answer: Sorry, I cannot answer your query.
```

## Current Conversation
Below is the current conversation consisting of interleaving human and assistant messages.
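The prompt fixes an output format so that each model reply can be parsed as either a tool call or a final answer. Here is a minimal sketch of such a parser, which also shows why the prompt asks for valid JSON. The parse_step helper and its return shape are assumptions, and LlamaIndex's own parser may be more lenient.

```python
import json
import re


def parse_step(text: str) -> dict:
    """Hypothetical parser for one reply in the Thought/Action/Answer format."""
    action = re.search(r"^Action:[ \t]*(\S+)\s*^Action Input:\s*", text, re.MULTILINE)
    if action:
        # raw_decode reads one JSON value and ignores any text after it
        kwargs, _ = json.JSONDecoder().raw_decode(text[action.end() :])
        return {"action": action.group(1), "input": kwargs}
    answer = re.search(r"^Answer:\s*(.*)", text, re.MULTILINE | re.DOTALL)
    if answer:
        return {"answer": answer.group(1).strip()}
    raise ValueError("reply contains neither an Action nor an Answer")


tool_reply = 'Thought: I need a tool.\nAction: multiply\nAction Input: {"a": 2, "b": 4}'
final_reply = "Thought: I can answer without using any more tools.\nAnswer: 28"
print(parse_step(tool_reply))  # {'action': 'multiply', 'input': {'a': 2, 'b': 4}}
print(parse_step(final_reply))  # {'answer': '28'}
```

A single-quoted input such as {'a': 2} makes this parser raise json.JSONDecodeError. Checking for an Action before an Answer also means that any Observation the model writes on its own is discarded and the real tool runs instead.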

ReAct Agent over QueryEngine Tools

from llama_index.core.tools import QueryEngineTool, ToolMetadata

Download data

We will define ReAct agent over tools created on QueryEngines with Uber and Lyft 10K SEC Filings.

!mkdir -p 'data/10k/'
!wget 'https://raw.githubusercontent.com/run-llama/llama_index/main/docs/examples/data/10k/uber_2021.pdf' -O 'data/10k/uber_2021.pdf'
!wget 'https://raw.githubusercontent.com/run-llama/llama_index/main/docs/examples/data/10k/lyft_2021.pdf' -O 'data/10k/lyft_2021.pdf'
--2024-03-08 06:58:18--  https://raw.githubusercontent.com/run-llama/llama_index/main/docs/examples/data/10k/uber_2021.pdf
Resolving raw.githubusercontent.com (raw.githubusercontent.com)... 185.199.110.133, 185.199.109.133, 185.199.111.133, ...
Connecting to raw.githubusercontent.com (raw.githubusercontent.com)|185.199.110.133|:443... connected.
HTTP request sent, awaiting response... 200 OK
Length: 1880483 (1.8M) [application/octet-stream]
Saving to: ‘data/10k/uber_2021.pdf’

data/10k/uber_2021. 100%[===================>]   1.79M  --.-KB/s    in 0.02s   

2024-03-08 06:58:18 (90.6 MB/s) - ‘data/10k/uber_2021.pdf’ saved [1880483/1880483]

--2024-03-08 06:58:19--  https://raw.githubusercontent.com/run-llama/llama_index/main/docs/examples/data/10k/lyft_2021.pdf
Resolving raw.githubusercontent.com (raw.githubusercontent.com)... 185.199.110.133, 185.199.109.133, 185.199.108.133, ...
Connecting to raw.githubusercontent.com (raw.githubusercontent.com)|185.199.110.133|:443... connected.
HTTP request sent, awaiting response... 200 OK
Length: 1440303 (1.4M) [application/octet-stream]
Saving to: ‘data/10k/lyft_2021.pdf’

data/10k/lyft_2021. 100%[===================>]   1.37M  --.-KB/s    in 0.02s   

2024-03-08 06:58:19 (60.1 MB/s) - ‘data/10k/lyft_2021.pdf’ saved [1440303/1440303]

Load Data

from llama_index.core import SimpleDirectoryReader, VectorStoreIndex
lyft_docs = SimpleDirectoryReader(input_files=["./data/10k/lyft_2021.pdf"]).load_data()
uber_docs = SimpleDirectoryReader(input_files=["./data/10k/uber_2021.pdf"]).load_data()

Build Index

# Split each filing into chunks, embed them, and keep one vector index per company
lyft_index = VectorStoreIndex.from_documents(lyft_docs)
uber_index = VectorStoreIndex.from_documents(uber_docs)

Create QueryEngines

# Each query retrieves the 3 most similar chunks and passes them to the LLM
lyft_engine = lyft_index.as_query_engine(similarity_top_k=3)
uber_engine = uber_index.as_query_engine(similarity_top_k=3)
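Setting similarity_top_k=3 limits the context for each answer to the three chunks closest to the question in embedding space. Here is a minimal sketch of that ranking, assuming cosine similarity. The three-dimensional vectors, the chunk labels, and the top_k helper are made up for illustration; real embeddings have far more dimensions.

```python
import math


def cosine(u: list, v: list) -> float:
    """Cosine similarity of two non-zero vectors of equal length."""
    dot = sum(a * b for a, b in zip(u, v))
    return dot / (math.hypot(*u) * math.hypot(*v))


def top_k(query: list, embedded: dict, k: int) -> list:
    """Hypothetical helper: labels of the k chunks most similar to the query."""
    ranked = sorted(embedded, key=lambda label: cosine(query, embedded[label]), reverse=True)
    return ranked[:k]


# Assumption: toy vectors standing in for chunk and query embeddings
toy_embeddings = {
    "revenue": [0.9, 0.1, 0.0],
    "riders": [0.6, 0.6, 0.1],
    "incentives": [0.7, 0.0, 0.5],
    "leases": [0.0, 0.1, 0.9],
}
toy_query = [1.0, 0.2, 0.0]
print(top_k(toy_query, toy_embeddings, k=3))  # ['revenue', 'riders', 'incentives']
```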

Create QueryEngine Tools

query_engine_tools = [
    QueryEngineTool(
        query_engine=lyft_engine,
        metadata=ToolMetadata(
            name="lyft_10k",
            description=(
                "Provides information about Lyft financials for year 2021. "
                "Use a detailed plain text question as input to the tool."
            ),
        ),
    ),
    QueryEngineTool(
        query_engine=uber_engine,
        metadata=ToolMetadata(
            name="uber_10k",
            description=(
                "Provides information about Uber financials for year 2021. "
                "Use a detailed plain text question as input to the tool."
            ),
        ),
    ),
]
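The name and description are what the model uses to choose between the two tools: they presumably fill the {tool_names} and {tool_desc} placeholders in the system prompt. Here is a minimal sketch of that substitution and of dispatching an {"input": ...} call. The SimpleTool class, the stub engines, the shortened template, and the one-line-per-tool layout are assumptions.

```python
from dataclasses import dataclass
from typing import Callable


@dataclass
class SimpleTool:
    """Hypothetical stand-in for a query engine tool."""

    name: str
    description: str
    engine: Callable[[str], str]

    def __call__(self, input: str) -> str:
        # The parameter name matches the "input" key in the agent's Action Input
        return self.engine(input)


# Assumption: stub engines that echo the question instead of running retrieval
simple_tools = [
    SimpleTool("lyft_10k", "Lyft financials for year 2021.", lambda q: f"[lyft] {q}"),
    SimpleTool("uber_10k", "Uber financials for year 2021.", lambda q: f"[uber] {q}"),
]

# Doubled braces come out of str.format as literal braces
template = (
    "You have access to the following tools:\n{tool_desc}\n"
    "Action: tool name (one of {tool_names})\n"
    'Action Input: e.g. {{"input": "hello world"}}'
)
system_prompt = template.format(
    tool_desc="\n".join(f"- {t.name}: {t.description}" for t in simple_tools),
    tool_names=", ".join(t.name for t in simple_tools),
)

tools_by_name = {t.name: t for t in simple_tools}
print(tools_by_name["lyft_10k"](**{"input": "Revenue growth?"}))  # [lyft] Revenue growth?
```

Descriptions that name the company and year leave the model little room to route a question to the wrong filing.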

ReAct Agent

agent = ReActAgent.from_tools(
    query_engine_tools,
    llm=llm,
    verbose=True,
)

Querying with ReAct Agent

response = agent.chat("What was Lyft's revenue growth in 2021?")
Thought: I need to use a tool to help me answer the question.
Action: lyft_10k
Action Input: {'input': "What was Lyft's revenue growth in 2021?"}
Observation: According to the context provided, Lyft's revenue increased by $843.6 million, or 36%, in 2021 compared to 2020. This growth was primarily driven by a significant increase in the number of Active Riders in 2021 as vaccines became more widely distributed and more communities reopened. The revenue growth in 2021 was partially offset by increased driver incentives recorded as a reduction to revenue.
Thought: The provided observation directly answers the question about Lyft's revenue growth in 2021. I have enough information to provide a final answer without using additional tools.
Answer: Lyft's revenue grew by $843.6 million, or 36%, in 2021 compared to 2020. The growth was mainly driven by a significant increase in Active Riders as COVID-19 vaccines became more widely available and communities reopened. However, the revenue growth was partially offset by higher driver incentives which were recorded as a reduction to revenue.
display(HTML(f'<p style="font-size:20px">{response.response}</p>'))
Lyft's revenue grew by $843.6 million, or 36%, in 2021 compared to 2020. The growth was mainly driven by a significant increase in Active Riders as COVID-19 vaccines became more widely available and communities reopened. However, the revenue growth was partially offset by higher driver incentives which were recorded as a reduction to revenue.
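The final answer restates the tool's observation, so its figures should all trace back to that observation. Here is a minimal sketch of such a check, using excerpts from the trace above. The regular expression and the unsupported_figures helper are assumptions, and they only cover dollar amounts in millions or billions and percentages.

```python
import re

# Assumption: figures look like "$843.6 million" or "36%"
FIGURE = re.compile(r"\$\d+(?:\.\d+)? (?:million|billion)|\d+(?:\.\d+)?%")


def unsupported_figures(answer: str, observations: list) -> list:
    """Hypothetical check: figures in the answer that appear in no observation."""
    observed = set(FIGURE.findall(" ".join(observations)))
    return sorted(set(FIGURE.findall(answer)) - observed)


lyft_observation = "Lyft's revenue increased by $843.6 million, or 36%, in 2021 compared to 2020."
lyft_answer = "Lyft's revenue grew by $843.6 million, or 36%, in 2021 compared to 2020."
print(unsupported_figures(lyft_answer, [lyft_observation]))  # []
```

An empty list only shows that the answer copied its figures faithfully; it does not show that the observation itself is correct.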
response = agent.chat(
    "Compare and contrast the revenue growth of Uber and Lyft in 2021, then give an analysis"
)
Thought: I need to use the lyft_10k and uber_10k tools to find information about Lyft and Uber's revenue growth in 2021 to compare and contrast them.

Action: lyft_10k
Action Input: {"input": "What was Lyft's revenue growth in dollars and percentage in 2021 compared to 2020?"}

Observation: Lyft's revenue grew by $843.6 million, or 36%, from $2.4 billion in 2020 to $3.2 billion in 2021.

Thought: Now I need to find Uber's revenue growth in 2021 to compare to Lyft's.

Action: uber_10k
Action Input: {"input": "What was Uber's revenue growth in dollars and percentage in 2021 compared to 2020?"}

Observation: Uber's revenue grew by $8.5 billion, or 57%, from $14.1 billion in 2020 to $22.6 billion in 2021.

Thought: I can now compare the revenue growth figures and provide an analysis.
Answer: In comparing Lyft and Uber's revenue growth in 2021:

Lyft's revenue grew by $843.6 million, or 36%, from $2.4 billion in 2020 to $3.2 billion in 2021. 

Uber's revenue grew by a much larger $8.5 billion, or 57%, from $14.1 billion in 2020 to $22.6 billion in 2021.

So while both companies saw strong revenue growth as they recovered from the impacts of the pandemic in 2020, Uber's growth was significantly higher than Lyft's in both dollar and percentage terms. 

A few key factors likely contributed to Uber's higher growth rate:

1) Uber has a more diversified business with significant food delivery and freight segments in addition to ridesharing. These segments grew rapidly in 2021.

2) Uber operates in many more international markets than Lyft. As global travel recovered in 2021, this provided a boost to Uber.

3) Uber's overall scale is much larger than Lyft's, so similar percentage growth translates
display(HTML(f'<p style="font-size:20px">{response.response}</p>'))
In comparing Lyft and Uber's revenue growth in 2021:

Lyft's revenue grew by $843.6 million, or 36%, from $2.4 billion in 2020 to $3.2 billion in 2021. 

Uber's revenue grew by a much larger $8.5 billion, or 57%, from $14.1 billion in 2020 to $22.6 billion in 2021.

So while both companies saw strong revenue growth as they recovered from the impacts of the pandemic in 2020, Uber's growth was significantly higher than Lyft's in both dollar and percentage terms. 

A few key factors likely contributed to Uber's higher growth rate:

1) Uber has a more diversified business with significant food delivery and freight segments in addition to ridesharing. These segments grew rapidly in 2021.

2) Uber operates in many more international markets than Lyft. As global travel recovered in 2021, this provided a boost to Uber.

3) Uber's overall scale is much larger than Lyft's, so similar percentage growth translates
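The figures in this answer can be tested against each other, since growth in percent should equal the dollar increase divided by the 2020 revenue. Here is a minimal sketch of that check, using the numbers the agent reported. The helper names and the tolerances (half a unit of the last reported digit) are assumptions.

```python
def growth_bounds(delta: float, delta_tol: float, base: float, base_tol: float) -> tuple:
    """Hypothetical helper: lowest and highest percent growth the rounded inputs allow."""
    low = 100 * (delta - delta_tol) / (base + base_tol)
    high = 100 * (delta + delta_tol) / (base - base_tol)
    return low, high


def is_consistent(bounds: tuple, reported_pct: float) -> bool:
    """True if the bounds overlap the range that rounds to the reported whole percent."""
    low, high = bounds
    return low <= reported_pct + 0.5 and high >= reported_pct - 0.5


# Billions of dollars, as stated by the agent; tolerances are assumed rounding error
lyft_bounds = growth_bounds(0.8436, 0.00005, 2.4, 0.05)  # about 34.4% to 35.9%
uber_bounds = growth_bounds(8.5, 0.05, 14.1, 0.05)  # about 59.7% to 60.9%

print(is_consistent(lyft_bounds, 36))  # True
print(is_consistent(uber_bounds, 57))  # False
```

The Lyft figures agree, but the Uber figures do not: $8.5 billion on $14.1 billion is roughly 60%, not 57%. Uber's 10-K reports revenue of about $17.5 billion in 2021 and about $11.1 billion in 2020, which does match 57%. Compare agent output with the source filing before relying on it. The answer also stops mid-sentence.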