Claude Cookbook

RouterQuery Engine

Route queries to different indices using LlamaIndex RouterQueryEngine for multi-document search.

Ravi Theja
@ravi03071991
Published on March 1, 2024

RouterQuery Engine

In this notebook, we use RouterQueryEngine to route each user query to one of several query engine tools. The tools can wrap different indices or query engines, built over either the same documents or different ones.
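
The routing idea can be sketched without any library: each tool pairs a description with an engine, a selector picks one tool, and only that engine answers. In this minimal sketch, Tool, keyword_selector, route, and the two descriptions are hypothetical, and word overlap is swapped in for the LLM-based selector this notebook actually uses.

```python
from dataclasses import dataclass
from typing import Callable


@dataclass
class Tool:
    """Hypothetical stand-in for a query engine tool."""

    description: str
    engine: Callable[[str], str]


def keyword_selector(query: str, tools: list[Tool]) -> int:
    """Return the index of the tool sharing the most words with the query."""
    # Assumption: word overlap replaces the LLM's judgment for illustration.
    query_words = set(query.lower().rstrip("?").split())
    scores = [len(query_words & set(t.description.lower().split())) for t in tools]
    return scores.index(max(scores))


def route(query: str, tools: list[Tool]) -> str:
    """Send the query to the selected tool only."""
    return tools[keyword_selector(query, tools)].engine(query)


# Hypothetical tools whose engines just report their own name.
demo_tools = [
    Tool("summary overview of the whole document", lambda q: "summary engine"),
    Tool("specific facts details dates names", lambda q: "vector engine"),
]

print(route("Give me a summary of the essay", demo_tools))  # summary engine
print(route("Which specific dates are mentioned?", demo_tools))  # vector engine
```

Because selection and answering are separate steps, the selector can be swapped without changing the engines.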

Installation

%pip install llama-index
%pip install llama-index-llms-anthropic
%pip install llama-index-embeddings-huggingface

Set Up Logging

# NOTE: This is ONLY necessary in a Jupyter notebook.
# Jupyter already runs an event loop behind the scenes, so starting another
# loop for async queries results in nested event loops.
# asyncio does not normally allow this; nest_asyncio patches it to do so.
import nest_asyncio

nest_asyncio.apply()

import logging
import sys

# Set up the root logger
logger = logging.getLogger()
logger.setLevel(logging.INFO)  # Set logger level to INFO

# Clear out any existing handlers so messages are not printed twice
logger.handlers = []

# Set up the StreamHandler to write to sys.stdout (the notebook's cell output)
handler = logging.StreamHandler(sys.stdout)
handler.setLevel(logging.INFO)  # Set handler level to INFO

# Add the handler to the logger
logger.addHandler(handler)

# Used later to render responses as HTML
from IPython.display import HTML, display
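
To see the problem nest_asyncio works around, here is a small sketch that starts a second event loop while one is already running. The names fetch_answer and nested_run are hypothetical, and it assumes a plain Python script where asyncio has not been patched.

```python
import asyncio


async def fetch_answer() -> str:
    # Hypothetical stand-in for an async query.
    return "answer"


async def nested_run() -> str:
    coro = fetch_answer()
    try:
        # A loop is already running here, much like inside Jupyter.
        return asyncio.run(coro)
    except RuntimeError as exc:
        coro.close()  # Avoid a "never awaited" warning
        return type(exc).__name__


# Assumption: run as a plain script, without nest_asyncio applied.
outcome = asyncio.run(nested_run())
print(outcome)  # RuntimeError
```

After nest_asyncio.apply() has been called, the inner call should succeed and return "answer" instead.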

Set the Claude API Key

import os

# Replace the placeholder with your own Claude API key
os.environ["ANTHROPIC_API_KEY"] = "YOUR_CLAUDE_API_KEY"
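
If you would rather not save the key in the notebook file, one option is to reuse an existing environment variable and prompt only when it is missing. This is a sketch; ensure_api_key and its prompt parameter are hypothetical helpers, not part of LlamaIndex or the Anthropic SDK.

```python
import os
from getpass import getpass
from typing import Callable


def ensure_api_key(
    name: str = "ANTHROPIC_API_KEY",
    prompt: Callable[[str], str] = getpass,
) -> str:
    """Hypothetical helper: return the key, asking for it only if unset or empty."""
    if not os.environ.get(name):
        # getpass hides the typed value, keeping it out of the cell output.
        os.environ[name] = prompt(f"Enter {name}: ")
    return os.environ[name]
```

Calling ensure_api_key() in place of the hard-coded assignment sets the same environment variable.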

Set the LLM and Embedding Model

We will use Anthropic's Claude Opus 5.5 as the LLM and BAAI/bge-base-en-v1.5 from Hugging Face as the embedding model.

from llama_index.embeddings.huggingface import HuggingFaceEmbedding
from llama_index.llms.anthropic import Anthropic

llm = Anthropic(model="claude-opus-5-5")
embed_model = HuggingFaceEmbedding(model_name="BAAI/bge-base-en-v1.5")

from llama_index.core import Settings

# Global defaults picked up by the indices, query engines, and selector below
Settings.llm = llm
Settings.embed_model = embed_model
Settings.chunk_size = 512
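
The chunk_size setting limits how much text goes into each piece of the document that gets indexed. As a rough illustration only, the sketch below splits text into fixed-size overlapping windows. chunk_words and its overlap parameter are hypothetical, and it counts words for simplicity rather than the tokens LlamaIndex counts.

```python
def chunk_words(text: str, chunk_size: int, overlap: int) -> list[str]:
    """Hypothetical sliding-window chunker that counts words, not tokens."""
    if not 0 <= overlap < chunk_size:
        raise ValueError("overlap must be in [0, chunk_size)")
    words = text.split()
    step = chunk_size - overlap  # How far each window advances
    chunks = []
    for start in range(0, len(words), step):
        chunks.append(" ".join(words[start:start + chunk_size]))
        if start + chunk_size >= len(words):
            break  # This window already reached the end of the text
    return chunks


print(chunk_words("a b c d e f g", chunk_size=4, overlap=1))
# ['a b c d', 'd e f g']
```

Smaller chunks tend to give more focused retrieval hits, while larger chunks keep more surrounding context in each hit.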

Download Document

!mkdir -p 'data/paul_graham/'
!wget 'https://raw.githubusercontent.com/jerryjliu/llama_index/main/docs/examples/data/paul_graham/paul_graham_essay.txt' -O 'data/paul_graham/paul_graham_essay.txt'
--2024-03-08 07:04:27--  https://raw.githubusercontent.com/jerryjliu/llama_index/main/docs/examples/data/paul_graham/paul_graham_essay.txt
Resolving raw.githubusercontent.com (raw.githubusercontent.com)... 185.199.109.133, 185.199.110.133, 185.199.108.133, ...
Connecting to raw.githubusercontent.com (raw.githubusercontent.com)|185.199.109.133|:443... connected.
HTTP request sent, awaiting response... 200 OK
Length: 75042 (73K) [text/plain]
Saving to: ‘data/paul_graham/paul_graham_essay.txt’

data/paul_graham/pa 100%[===================>]  73.28K  --.-KB/s    in 0.002s  

2024-03-08 07:04:27 (28.6 MB/s) - ‘data/paul_graham/paul_graham_essay.txt’ saved [75042/75042]
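
If wget is not available, the same download can be sketched with the standard library. The download helper and its expected_bytes check are hypothetical additions, meant to catch a truncated or changed file before it is indexed.

```python
from pathlib import Path
from typing import Optional
from urllib.request import urlopen


def download(url: str, dest: str, expected_bytes: Optional[int] = None) -> Path:
    """Hypothetical helper: fetch url into dest, optionally checking its size."""
    with urlopen(url) as resp:
        data = resp.read()
    if expected_bytes is not None and len(data) != expected_bytes:
        raise ValueError(f"expected {expected_bytes} bytes, got {len(data)}")
    path = Path(dest)
    path.parent.mkdir(parents=True, exist_ok=True)  # Same effect as mkdir -p
    path.write_bytes(data)
    return path
```

Pass the URL and output path from the wget command. The log reports 75042 bytes, which can serve as expected_bytes as long as the file has not changed since that run.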

Load Document

from llama_index.core import SimpleDirectoryReader

# Load the files in the directory as documents
documents = SimpleDirectoryReader("data/paul_graham").load_data()

Create Indices and Query Engines

from llama_index.core import SummaryIndex, VectorStoreIndex

# Summary Index for summarization questions
summary_index = SummaryIndex.from_documents(documents)

# Vector Index for answering specific context questions
vector_index = VectorStoreIndex.from_documents(documents)

# Summary Index Query Engine
summary_query_engine = summary_index.as_query_engine(
    response_mode="tree_summarize",
    use_async=True,
)

# Vector Index Query Engine
vector_query_engine = vector_index.as_query_engine()
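
The two engines differ mainly in how much of the document they read. This simplified sketch contrasts bottom-up tree summarization, which touches every chunk, with top-k cosine-similarity retrieval, which keeps only the closest few. The function names, the fan_in parameter, the bracketing stand-in for the LLM, and the toy vectors are all assumptions for illustration, not LlamaIndex internals.

```python
import math
from typing import Callable


def tree_summarize(
    chunks: list[str], summarize: Callable[[list[str]], str], fan_in: int = 2
) -> str:
    """Summarize groups of chunks, then groups of summaries, until one remains."""
    if not chunks or fan_in < 2:
        raise ValueError("need at least one chunk and fan_in >= 2")
    level = list(chunks)
    while True:
        level = [summarize(level[i:i + fan_in]) for i in range(0, len(level), fan_in)]
        if len(level) == 1:
            return level[0]


def cosine(u: list[float], v: list[float]) -> float:
    """Cosine similarity of two non-zero vectors."""
    return sum(a * b for a, b in zip(u, v)) / (math.hypot(*u) * math.hypot(*v))


def top_k(query: list[float], embedded: dict[str, list[float]], k: int) -> list[str]:
    """Return the k chunks whose vectors are most similar to the query vector."""
    ranked = sorted(embedded, key=lambda c: cosine(query, embedded[c]), reverse=True)
    return ranked[:k]


def bracket(group: list[str]) -> str:
    # Hypothetical stand-in for an LLM call; brackets make the tree visible.
    return "(" + "+".join(group) + ")"


# Hypothetical 2-D embeddings for three chunks.
toy_vectors = {"a": [1.0, 0.0], "b": [0.0, 1.0], "c": [1.0, 1.0]}

print(tree_summarize(["a", "b", "c"], bracket))  # ((a+b)+(c))
print(top_k([1.0, 0.1], toy_vectors, k=2))  # ['a', 'c']
```

This trade-off is the reason to route: summary questions need the whole document, while narrow questions can usually be answered from a few chunks.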

Create tools for summary and vector query engines.

from llama_index.core.tools.query_engine import QueryEngineTool
# Summary Index tool
summary_tool = QueryEngineTool.from_defaults(
query_engine=summary_query_engine,
description="Useful for summarization questions related to Paul Graham eassy on What I Worked On.",
)
# Vector Index tool
vector_tool = QueryEngineTool.from_defaults(
query_engine=vector_query_engine,
description="Useful for retrieving specific context from Paul Graham essay on What I Worked On.",
)
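
The descriptions matter because an LLM selector compares the query against them. One plausible way to present them is as a numbered list inside a prompt, sketched here. build_selector_prompt and the prompt wording are assumptions, not the LlamaIndex template; the 1-based numbering follows the test log later in this notebook, where "Choice 1" corresponds to query engine 0.

```python
def build_selector_prompt(descriptions: list[str], query: str) -> str:
    """Hypothetical prompt builder; the wording is illustrative only."""
    # Number the choices from 1 so they read naturally to the model.
    choices = "\n".join(
        f"({number}) {text}" for number, text in enumerate(descriptions, start=1)
    )
    return (
        f"Choices:\n{choices}\n\n"
        f"Pick the single choice most relevant to the question: {query}"
    )


demo_prompt = build_selector_prompt(
    ["Useful for summarization questions.", "Useful for retrieving specific context."],
    "What is the summary of the document?",
)
print(demo_prompt)
```

If two descriptions read almost the same, the model has little to tell them apart, so it helps to state clearly which kind of question each tool handles.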

Create Router Query Engine

from llama_index.core.query_engine.router_query_engine import RouterQueryEngine
from llama_index.core.selectors.llm_selectors import LLMSingleSelector

# Create Router Query Engine
# LLMSingleSelector asks the LLM to pick exactly one tool per query
query_engine = RouterQueryEngine(
    selector=LLMSingleSelector.from_defaults(),
    query_engine_tools=[
        summary_tool,  # query engine 0
        vector_tool,  # query engine 1
    ],
)
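
A single selector has to turn the model's reply into a position in the tool list. The sketch below assumes the reply contains a JSON list with choice and reason fields; that format, parse_selection, and the sample reply are illustrative assumptions rather than the library's own parser.

```python
import json


def parse_selection(reply: str, num_choices: int) -> tuple[int, str]:
    """Hypothetical parser: return a 0-based tool index and the stated reason."""
    # Assumption: the reply embeds a JSON list, possibly with surrounding text.
    start, end = reply.find("["), reply.rfind("]")
    if start == -1 or end < start:
        raise ValueError("no JSON list found in reply")
    answer = json.loads(reply[start:end + 1])[0]
    index = int(answer["choice"]) - 1  # Convert 1-based choice to 0-based index
    if not 0 <= index < num_choices:
        raise ValueError(f"choice {answer['choice']} is out of range")
    return index, answer["reason"]


# Hypothetical model reply.
sample_reply = 'Answer: [{"choice": 1, "reason": "Asks for a summary."}]'
print(parse_selection(sample_reply, num_choices=2))  # (0, 'Asks for a summary.')
```

The range check guards against a model naming a choice that does not exist.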

Test Queries

# A summarization question, expected to route to the summary tool
response = query_engine.query("What is the summary of the document?")
HTTP Request: POST https://api.anthropic.com/v1/messages "HTTP/1.1 200 OK"
Selecting query engine 0: The question is asking for a summary of the document. Choice 1 specifically mentions that it is useful for summarization questions related to Paul Graham's essay on What I Worked On, making it the most relevant choice for answering the given question..
HTTP Request: POST https://api.anthropic.com/v1/messages "HTTP/1.1 200 OK"
display(HTML(f'<p style="font-size:20px">{response.response}</p>'))
<IPython.core.display.HTML object>
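
The display call places the model's text directly into HTML, so characters such as < or & could be read as markup and line breaks are collapsed. A small sketch of a safer wrapper follows; to_paragraph and font_px are hypothetical names.

```python
import html


def to_paragraph(text: str, font_px: int = 20) -> str:
    """Hypothetical helper: escape text and wrap it in a styled paragraph."""
    # Escape first so that only our own <br> tags remain as markup.
    body = html.escape(text).replace("\n", "<br>")
    return f'<p style="font-size:{font_px}px">{body}</p>'


print(to_paragraph("a < b"))  # <p style="font-size:20px">a &lt; b</p>
```

In the notebook, this would be used as display(HTML(to_paragraph(response.response))).
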
# A specific-detail question, expected to route to the vector tool
response = query_engine.query("What did Paul Graham do growing up?")
HTTP Request: POST https://api.anthropic.com/v1/messages "HTTP/1.1 200 OK"
Selecting query engine 1: The question asks about specific details from Paul Graham's life, which would likely be found in the original essay. A summary of the essay may not include all the relevant details about what he did growing up..
HTTP Request: POST https://api.anthropic.com/v1/messages "HTTP/1.1 200 OK"
display(HTML(f'<p style="font-size:20px">{response.response}</p>'))
<IPython.core.display.HTML object>
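
To check routing decisions in code instead of reading the logs by eye, one option is a logging handler that records the selected engine index. RouteRecorder is hypothetical, and it assumes the "Selecting query engine N:" message format seen in the output above stays the same; the two messages in the sketch are simulated.

```python
import logging
import re


class RouteRecorder(logging.Handler):
    """Hypothetical handler that collects selected engine indices from logs."""

    # Assumption: log messages keep the format shown in this notebook's output.
    PATTERN = re.compile(r"Selecting query engine (\d+):")

    def __init__(self) -> None:
        super().__init__(level=logging.INFO)
        self.selected: list[int] = []

    def emit(self, record: logging.LogRecord) -> None:
        match = self.PATTERN.search(record.getMessage())
        if match:
            self.selected.append(int(match.group(1)))


# A separate logger with simulated messages, so no API calls are needed.
demo_logger = logging.getLogger("routing_demo")
demo_logger.setLevel(logging.INFO)
demo_logger.propagate = False  # Keep the demo out of the root logger's output
recorder = RouteRecorder()
demo_logger.addHandler(recorder)

demo_logger.info("Selecting query engine 0: simulated reason.")
demo_logger.info("Selecting query engine 1: simulated reason.")
print(recorder.selected)  # [0, 1]
```

Attaching a RouteRecorder to the root logger with logger.addHandler before running real queries should record their routes the same way.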