Claude Cookbook

SubQuestionQueryEngine

Decompose complex queries into sub-questions across multiple documents using LlamaIndex's SubQuestionQueryEngine.

Ravi Theja
@ravi03071991
Published on March 1, 2024

Many queries span multiple documents, so no single document contains the full answer.

In this notebook, we answer such queries with the SubQuestionQueryEngine, which breaks a complex query into simpler sub-questions, answers each one against the relevant document, and combines the results into a final response.
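
The overall flow can be sketched without any LLM or index. This is a toy illustration of the decompose, route, and synthesize pattern, not LlamaIndex's implementation: TOOLS, decompose, and synthesize are hypothetical names, and simple string rules stand in for the LLM calls.

```python
# Hypothetical stand-ins: each "tool" answers questions about one document.
TOOLS = {
    "uber": lambda q: f"[Uber filing answer to: {q}]",
    "lyft": lambda q: f"[Lyft filing answer to: {q}]",
}


def decompose(query, topic):
    """Create one (tool name, sub-question) pair per company named in the query."""
    # Assumption: keyword matching replaces the LLM that would plan sub-questions.
    return [
        (name, f"What was {name.title()}'s {topic}?")
        for name in TOOLS
        if name in query.lower()
    ]


def synthesize(answers):
    """Combine the partial answers (an LLM would write a real comparison here)."""
    return "\n".join(answers)


sub_questions = decompose("Compare the revenue of Uber and Lyft", topic="revenue")
# Route each sub-question to the tool it was assigned to.
answers = [TOOLS[name](question) for name, question in sub_questions]
final_answer = synthesize(answers)
print(final_answer)
```

Each sub-question targets a single document, so retrieval for one company never competes with text from the other.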

Installation

%pip install llama-index
%pip install llama-index-llms-anthropic
%pip install llama-index-embeddings-huggingface

Set Up API Key

import os

# Replace the placeholder with your own Claude API key.
os.environ["ANTHROPIC_API_KEY"] = "YOUR Claude API KEY"
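
A key typed into a cell is saved with the notebook. One possible alternative is sketched here: reuse the environment variable if it is already set, and otherwise prompt for the key without echoing it. The helper ensure_api_key and its prompt parameter are hypothetical names introduced for this example.

```python
import getpass
import os


def ensure_api_key(var="ANTHROPIC_API_KEY", prompt=getpass.getpass):
    """Hypothetical helper: return the key in `var`, prompting for it if unset."""
    if not os.environ.get(var):
        # getpass.getpass hides the typed characters.
        os.environ[var] = prompt(f"Enter {var}: ")
    return os.environ[var]
```

Calling ensure_api_key() in place of the assignment keeps the key out of the notebook file.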

Set Up LLM and Embedding Model

We will use Anthropic's Claude Opus 5.5 as the LLM and BAAI/bge-base-en-v1.5 from Hugging Face as the embedding model.

from llama_index.core import Settings
from llama_index.embeddings.huggingface import HuggingFaceEmbedding
from llama_index.llms.anthropic import Anthropic

llm = Anthropic(model="claude-opus-5-5")
embed_model = HuggingFaceEmbedding(model_name="BAAI/bge-base-en-v1.5")

# Register global defaults so indexes and query engines pick them up automatically.
Settings.llm = llm
Settings.embed_model = embed_model
# Size of the chunks that documents are split into before embedding.
Settings.chunk_size = 512
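
To show what a chunk size controls, here is a minimal sketch of fixed-size chunking with overlap. It counts whitespace-separated words for simplicity, whereas LlamaIndex measures chunks in tokens and uses its own splitter. The function chunk_words and the sizes used are hypothetical.

```python
def chunk_words(text, chunk_size, overlap):
    """Hypothetical splitter: windows of `chunk_size` words sharing `overlap` words."""
    if not 0 <= overlap < chunk_size:
        raise ValueError("overlap must be in [0, chunk_size)")
    words = text.split()  # Assumption: words approximate tokens.
    step = chunk_size - overlap
    chunks = []
    for start in range(0, len(words), step):
        chunks.append(" ".join(words[start:start + chunk_size]))
        # Stop once a window reaches the end of the text.
        if start + chunk_size >= len(words):
            break
    return chunks


chunks = chunk_words("a b c d e f g h i j", chunk_size=4, overlap=1)
print(chunks)  # ['a b c d', 'd e f g', 'g h i j']
```

Smaller chunks tend to match a question more precisely but carry less surrounding context; overlap reduces the chance of cutting a fact in half at a boundary.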

Set Up Logging

import logging
import sys

import nest_asyncio
from IPython.display import HTML, display

# NOTE: This is ONLY necessary in a Jupyter notebook.
# Jupyter already runs an event loop behind the scenes, so starting another
# loop to make async queries results in nested event loops.
# asyncio does not normally allow this; nest_asyncio patches it for convenience.
nest_asyncio.apply()

# Set up the root logger at INFO level
logger = logging.getLogger()
logger.setLevel(logging.INFO)

# Clear out any existing handlers to avoid duplicate log lines
logger.handlers = []

# Send INFO-level logs to sys.stdout (the notebook's or Colab's cell output)
handler = logging.StreamHandler(sys.stdout)
handler.setLevel(logging.INFO)
logger.addHandler(handler)
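
The nested event loop problem can be reproduced with the standard library alone. This sketch assumes it runs as a plain Python script, without nest_asyncio applied; fake_query and outer are hypothetical names.

```python
import asyncio


async def fake_query():
    """Hypothetical stand-in for an async query."""
    await asyncio.sleep(0)
    return "answer"


async def outer():
    """Runs inside an event loop, much like a Jupyter cell does."""
    coro = fake_query()
    try:
        # Starting a second loop from inside a running one raises RuntimeError.
        nested = asyncio.run(coro)
    except RuntimeError:
        coro.close()  # Avoid a "never awaited" warning.
        nested = "rejected"
    # Awaiting reuses the loop that is already running, so it works.
    awaited = await fake_query()
    return nested, awaited


outcome = asyncio.run(outer())
print(outcome)  # ('rejected', 'answer')
```

Plain await calls work on the running loop; the patch matters for code that tries to start a loop of its own.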

Download Data

We will use Uber and Lyft 2021 10K SEC Filings

!wget 'https://raw.githubusercontent.com/run-llama/llama_index/main/docs/examples/data/10k/uber_2021.pdf' -O './uber_2021.pdf'
!wget 'https://raw.githubusercontent.com/run-llama/llama_index/main/docs/examples/data/10k/lyft_2021.pdf' -O './lyft_2021.pdf'

--2024-03-08 07:07:32--  https://raw.githubusercontent.com/run-llama/llama_index/main/docs/examples/data/10k/uber_2021.pdf
Resolving raw.githubusercontent.com (raw.githubusercontent.com)... 185.199.109.133, 185.199.108.133, 185.199.110.133, ...
Connecting to raw.githubusercontent.com (raw.githubusercontent.com)|185.199.109.133|:443... connected.
HTTP request sent, awaiting response... 200 OK
Length: 1880483 (1.8M) [application/octet-stream]
Saving to: ‘./uber_2021.pdf’

./uber_2021.pdf     100%[===================>]   1.79M  --.-KB/s    in 0.02s   

2024-03-08 07:07:32 (87.4 MB/s) - ‘./uber_2021.pdf’ saved [1880483/1880483]

--2024-03-08 07:07:33--  https://raw.githubusercontent.com/run-llama/llama_index/main/docs/examples/data/10k/lyft_2021.pdf
Resolving raw.githubusercontent.com (raw.githubusercontent.com)... 185.199.110.133, 185.199.111.133, 185.199.109.133, ...
Connecting to raw.githubusercontent.com (raw.githubusercontent.com)|185.199.110.133|:443... connected.
HTTP request sent, awaiting response... 200 OK
Length: 1440303 (1.4M) [application/octet-stream]
Saving to: ‘./lyft_2021.pdf’

./lyft_2021.pdf     100%[===================>]   1.37M  --.-KB/s    in 0.02s   

2024-03-08 07:07:33 (74.9 MB/s) - ‘./lyft_2021.pdf’ saved [1440303/1440303]
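
If wget is not available, the same files can be fetched with the standard library. This is a sketch with hypothetical helpers (download, download_all). The expected byte sizes are taken from the wget log and are assumed to still match; they will differ if the files change upstream.

```python
import urllib.request
from pathlib import Path

BASE_URL = "https://raw.githubusercontent.com/run-llama/llama_index/main/docs/examples/data/10k"
# Assumption: sizes from the wget log still match the upstream files.
FILES = {"uber_2021.pdf": 1880483, "lyft_2021.pdf": 1440303}


def download(url, dest, expected_size=None):
    """Hypothetical helper: fetch `url` unless `dest` exists, then check its size."""
    path = Path(dest)
    if not path.exists():
        with urllib.request.urlopen(url) as resp:
            path.write_bytes(resp.read())
    size = path.stat().st_size
    if expected_size is not None and size != expected_size:
        raise ValueError(f"{dest}: expected {expected_size} bytes, got {size}")
    return path


def download_all():
    """Download both filings into the current directory."""
    return [download(f"{BASE_URL}/{name}", name, size) for name, size in FILES.items()]
```

Calling download_all() skips files that are already present, and the size check catches truncated or unexpected downloads before they reach the PDF loader.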

Load Data

from llama_index.core import SimpleDirectoryReader

# Each PDF page is loaded as a separate document.
lyft_docs = SimpleDirectoryReader(input_files=["lyft_2021.pdf"]).load_data()
uber_docs = SimpleDirectoryReader(input_files=["uber_2021.pdf"]).load_data()

print(f"Loaded Lyft 10-K with {len(lyft_docs)} pages")
print(f"Loaded Uber 10-K with {len(uber_docs)} pages")

Loaded Lyft 10-K with 238 pages
Loaded Uber 10-K with 307 pages

Index Data

from llama_index.core import VectorStoreIndex

# Index only the first 100 pages of each filing; later pages cannot be retrieved.
lyft_index = VectorStoreIndex.from_documents(lyft_docs[:100])
uber_index = VectorStoreIndex.from_documents(uber_docs[:100])
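
Because only the first 100 pages of each filing are indexed, it can help to check whether the sections you care about fall inside that range. The sketch assumes one text string per page; split_hits and the sample pages are hypothetical.

```python
def split_hits(page_texts, phrase, cutoff=100):
    """Hypothetical helper: 1-based pages containing `phrase`, split at `cutoff`."""
    needle = phrase.lower()
    hits = [i + 1 for i, text in enumerate(page_texts) if needle in text.lower()]
    indexed = [page for page in hits if page <= cutoff]
    skipped = [page for page in hits if page > cutoff]
    return indexed, skipped


# Made-up pages, with a cutoff of 2 standing in for the 100-page limit.
pages = ["Cover page", "Total Revenue table", "Notes", "Revenue by segment"]
indexed, skipped = split_hits(pages, "revenue", cutoff=2)
print(indexed, skipped)  # [2] [4]
```

On the real data, something like split_hits([doc.text for doc in uber_docs], "statements of operations") shows which matching pages the index leaves out.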

Create Query Engines

# Each engine retrieves the 5 chunks most similar to the query as context for the LLM.
lyft_engine = lyft_index.as_query_engine(similarity_top_k=5)
uber_engine = uber_index.as_query_engine(similarity_top_k=5)
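
The similarity_top_k parameter sets how many chunks are retrieved per query. A minimal sketch of top-k retrieval follows, assuming cosine similarity and made-up two-dimensional embeddings; cosine and top_k are hypothetical helpers rather than LlamaIndex functions.

```python
import heapq
import math


def cosine(a, b):
    """Cosine similarity of two non-zero vectors of equal length."""
    dot = sum(x * y for x, y in zip(a, b))
    norm_a = math.sqrt(sum(x * x for x in a))
    norm_b = math.sqrt(sum(y * y for y in b))
    return dot / (norm_a * norm_b)


def top_k(query_vec, chunk_vecs, k):
    """Return the ids of the k chunks most similar to the query, best first."""
    return heapq.nlargest(k, chunk_vecs, key=lambda cid: cosine(query_vec, chunk_vecs[cid]))


# Hypothetical embeddings; real ones have hundreds of dimensions.
chunk_vecs = {"revenue": [0.9, 0.1], "risk": [0.1, 0.9], "income": [0.7, 0.3]}
best = top_k([1.0, 0.0], chunk_vecs, k=2)
print(best)  # ['revenue', 'income']
```

A larger k makes it more likely that the relevant passage is included, at the cost of a longer prompt.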

Query Each Engine Separately

response = await lyft_engine.aquery(
    "What is the revenue of Lyft in 2021? Answer in millions with page reference"
)
display(HTML(f'<p style="font-size:20px">{response.response}</p>'))

HTTP Request: POST https://api.anthropic.com/v1/messages "HTTP/1.1 200 OK"

response = await uber_engine.aquery(
    "What is the revenue of Uber in 2021? Answer in millions, with page reference"
)
display(HTML(f'<p style="font-size:20px">{response.response}</p>'))

HTTP Request: POST https://api.anthropic.com/v1/messages "HTTP/1.1 200 OK"
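
The display calls place the model's text directly inside HTML, so characters such as < or & may be misread as markup and line breaks collapse. One way to handle this is sketched here with a hypothetical to_html helper.

```python
import html


def to_html(text, font_size=20):
    """Hypothetical helper: escape `text` and keep its line breaks."""
    body = html.escape(text).replace("\n", "<br>")
    return f'<p style="font-size:{font_size}px">{body}</p>'


rendered = to_html("R&D < revenue\nsecond line")
print(rendered)
# <p style="font-size:20px">R&amp;D &lt; revenue<br>second line</p>
```

In the notebook this would be used as display(HTML(to_html(response.response))).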

Create Tools

from llama_index.core.query_engine import SubQuestionQueryEngine
from llama_index.core.tools import QueryEngineTool, ToolMetadata

# Wrap each engine as a tool. The name and description tell the LLM
# which tool should answer which sub-question.
query_engine_tools = [
    QueryEngineTool(
        query_engine=lyft_engine,
        metadata=ToolMetadata(
            name="lyft_10k",
            description="Provides information about Lyft financials for year 2021",
        ),
    ),
    QueryEngineTool(
        query_engine=uber_engine,
        metadata=ToolMetadata(
            name="uber_10k",
            description="Provides information about Uber financials for year 2021",
        ),
    ),
]

Create SubQuestionQueryEngine

sub_question_query_engine = SubQuestionQueryEngine.from_defaults(
    query_engine_tools=query_engine_tools
)
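
Sub-questions are independent of one another, so they can be answered concurrently. That would explain why the logged answers in the next section arrive in a different order than the questions. A minimal sketch with asyncio.gather, using a hypothetical answer function and made-up delays in place of LLM calls:

```python
import asyncio

finished = []  # Records the order in which answers complete.


async def answer(tool, delay):
    """Hypothetical sub-query whose latency is simulated with a sleep."""
    await asyncio.sleep(delay)
    finished.append(tool)
    return tool


async def run_all():
    # gather runs both coroutines concurrently and returns results in input order.
    return await asyncio.gather(answer("uber_10k", 0.2), answer("lyft_10k", 0.01))


results = asyncio.run(run_all())
print(finished)  # ['lyft_10k', 'uber_10k']
print(results)   # ['uber_10k', 'lyft_10k']
```

Completion order depends on latency, while the gathered results stay aligned with the original sub-questions. In a notebook cell, await run_all() can replace the asyncio.run call.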

Query the SubQuestionQueryEngine

response = await sub_question_query_engine.aquery(
    "Compare revenue growth of Uber and Lyft from 2020 to 2021"
)

HTTP Request: POST https://api.anthropic.com/v1/messages "HTTP/1.1 200 OK"
Generated 4 sub questions.
[uber_10k] Q: What was Uber's revenue in 2020?
[uber_10k] Q: What was Uber's revenue in 2021?
[lyft_10k] Q: What was Lyft's revenue in 2020?
[lyft_10k] Q: What was Lyft's revenue in 2021?
HTTP Request: POST https://api.anthropic.com/v1/messages "HTTP/1.1 200 OK"
[lyft_10k] A: According to Lyft's consolidated statements of operations data, Lyft's total revenue in 2020 was $2,364,681,000.
HTTP Request: POST https://api.anthropic.com/v1/messages "HTTP/1.1 200 OK"
[uber_10k] A: According to Uber's consolidated statements of operations, Uber's revenue in 2021 was $17,455 million.
HTTP Request: POST https://api.anthropic.com/v1/messages "HTTP/1.1 200 OK"
[uber_10k] A: According to Uber's consolidated statements of operations, Uber's revenue in 2020 was $11,139 million.
HTTP Request: POST https://api.anthropic.com/v1/messages "HTTP/1.1 200 OK"
[lyft_10k] A: According to Lyft's consolidated statements of operations, Lyft's total revenue in 2021 was $3,208,323,000. This consisted of:

- Revenue from contracts with customers (under ASC 606) of $2,957,979,000
- Rental revenue (under ASC 842) of $250,344,000

So in total, Lyft generated revenue of $3,208,323,000 in the year ended December 31, 2021.
HTTP Request: POST https://api.anthropic.com/v1/messages "HTTP/1.1 200 OK"

display(HTML(f'<p style="font-size:20px">{response.response}</p>'))
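
The four sub-answers report figures in different units (Uber in millions of dollars, Lyft in whole dollars), so it is worth checking the growth comparison by hand. This short sketch uses only the numbers from the log; growth_pct is a hypothetical helper.

```python
# Revenue in millions of USD, taken from the sub-answers in the log.
revenue = {
    "Uber": {2020: 11_139, 2021: 17_455},
    "Lyft": {2020: 2_364_681_000 / 1e6, 2021: 3_208_323_000 / 1e6},
}


def growth_pct(old, new):
    """Hypothetical helper: percentage change from `old` to `new`."""
    return (new - old) / old * 100


growth = {name: round(growth_pct(r[2020], r[2021]), 1) for name, r in revenue.items()}
print(growth)  # {'Uber': 56.7, 'Lyft': 35.7}

# Lyft's two revenue components should add up to its 2021 total.
components_match = 2_957_979_000 + 250_344_000 == 3_208_323_000
print(components_match)  # True
```

On these figures, Uber's revenue grew by about 56.7% and Lyft's by about 35.7%, which gives a baseline for judging the synthesized answer.
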
response = await sub_question_query_engine.aquery(
    "Compare the investments made by Uber and Lyft"
)

HTTP Request: POST https://api.anthropic.com/v1/messages "HTTP/1.1 200 OK"
Generated 4 sub questions.
[uber_10k] Q: What investments did Uber make in 2021
[uber_10k] Q: What was the total amount invested by Uber in 2021
[lyft_10k] Q: What investments did Lyft make in 2021
[lyft_10k] Q: What was the total amount invested by Lyft in 2021
HTTP Request: POST https://api.anthropic.com/v1/messages "HTTP/1.1 200 OK"
[uber_10k] A: Based on the context provided, in 2021 Uber invested:

- $2.3 billion in acquisition of businesses, net of cash acquired
- $1.1 billion in purchases of marketable securities  
- $982 million in purchases of non-marketable equity securities
- $297 million in purchases of notes receivable
- $298 million in purchases of property and equipment

So in total, Uber invested approximately $5.0 billion in 2021 across business acquisitions, marketable and non-marketable securities, notes receivable, and property and equipment purchases.
HTTP Request: POST https://api.anthropic.com/v1/messages "HTTP/1.1 200 OK"
[lyft_10k] A: Based on the context provided, in 2021 Lyft invested in marketable securities and term deposits:

- Lyft purchased marketable securities of $3.8 billion in 2021. The marketable securities consisted of investment grade available-for-sale debt securities. 

- Lyft also invested in term deposits of $0.5 billion in 2021. The term deposits were at cost, which approximated fair value.

As of December 31, 2021, Lyft's investment portfolio had a weighted-average remaining maturity of less than one year. Lyft's investment policy is designed to minimize exposure to credit losses.
HTTP Request: POST https://api.anthropic.com/v1/messages "HTTP/1.1 200 OK"
[uber_10k] A: Based on the provided context, in 2021 Uber made investments to:

- Increase the number of Drivers, consumers, merchants, shippers, and carriers using their platform through incentives, discounts, and promotions
- Expand within existing markets and into new markets  
- Increase research and development expenses
- Expand marketing channels and operations
- Hire additional employees
- Add new products and offerings to their platform

The context indicates Uber expected to incur losses in the near term as a result of substantial increases in operating expenses from continuing to make these types of investments.
HTTP Request: POST https://api.anthropic.com/v1/messages "HTTP/1.1 200 OK"
[lyft_10k] A: Based on the financial information provided in the context, the cash flow statement shows that Lyft had net cash provided by investing activities of $267.0 million for the year ended December 31, 2021. This primarily consisted of:

- Proceeds from sales and maturities of marketable securities of $3.8 billion  
- Maturities of term deposits of $675.5 million
- Partially offset by purchases of marketable securities of $3.8 billion and term deposits of $0.5 billion

So while the total proceeds from sales/maturities was around $4.5 billion, Lyft reinvested most of that, with net new investments of approximately $267 million in 2021.
HTTP Request: POST https://api.anthropic.com/v1/messages "HTTP/1.1 200 OK"

display(HTML(f'<p style="font-size:20px">{response.response}</p>'))
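
Sub-answers feed directly into the final response, so their arithmetic is worth checking. This sketch uses only the rounded figures quoted in the log, and it assumes gross purchases are a reasonable reading of "amount invested"; the variable names are hypothetical.

```python
# All amounts in millions of USD, copied from the sub-answers in the log.
uber_outflows = [2_300, 1_100, 982, 297, 298]
uber_total = sum(uber_outflows)
print(uber_total)  # 4977, consistent with "approximately $5.0 billion"

lyft_inflows = 3_800 + 675.5   # securities sales/maturities + term deposit maturities
lyft_purchases = 3_800 + 500   # securities purchases + term deposit purchases
lyft_net_listed = lyft_inflows - lyft_purchases
print(lyft_purchases, lyft_net_listed)  # 4300 175.5

# Gap to the reported net cash provided by investing activities
# (assumed to come from rounding and items the answer did not list).
unexplained = 267.0 - lyft_net_listed
print(unexplained)  # 91.5
```

The check surfaces a wording problem in the last Lyft answer: net cash provided by investing activities is a net inflow, so the $267 million is not "net new investments". Lyft's listed purchases of roughly $4.3 billion are closer in kind to Uber's $5.0 billion total.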