Claude Cookbook

How to build a RAG system using Claude and MongoDB

Build a chatbot RAG system with Claude and MongoDB, using tech news as the knowledge base.

Richmond Alake
@RichmondAlake
Published on March 6, 2024

How to Build a RAG System Using Claude and MongoDB

This tutorial implements a chatbot prompted to take on the role of a venture capital tech analyst. The chatbot is a naive retrieval-augmented generation (RAG) system: it retrieves relevant documents once and passes them to the model, with a collection of tech news articles acting as its knowledge source. This notebook covers the following:

  1. Setting up your development environment, from installing the necessary libraries to configuring a MongoDB database.
  2. Handling the data, including creating a vector search index and preparing data for ingestion and query processing.
  3. Using Claude models within the RAG system to generate responses grounded in the context retrieved from the database.

You will need the following:

  • Claude API Key
  • VoyageAI API Key
  • Hugging Face Access Token
  • MongoDB Atlas account (set up in Step 2)
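
The notebook reads these credentials from Google Colab secrets under the names ANTHROPIC_API_KEY, VOYAGE_API_KEY and HF_TOKEN. If you run it outside Colab, a minimal sketch like the one below could stand in. It assumes the same names are exported as environment variables, and get_secret is a hypothetical helper, not part of any of the libraries used here.

```python
import os


def get_secret(name: str) -> str:
    """Hypothetical helper: read a secret from the environment, then from Colab."""
    value = os.environ.get(name)
    if not value:
        try:
            # This module is only importable inside Google Colab
            from google.colab import userdata
        except ImportError:
            value = None
        else:
            value = userdata.get(name)
    if not value:
        raise KeyError(f"Secret {name} is not set")
    return value
```

With this helper, a call such as userdata.get("HF_TOKEN") becomes get_secret("HF_TOKEN"), and a missing key fails immediately instead of surfacing later as an authorization error.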

Step 1: Library installation, data loading and preparation

Below are brief explanations of the tools and libraries used in the implementation code:

  • anthropic: The official Anthropic Python library. It provides access to the Claude family of models, which can understand text and images.
  • datasets: Part of the Hugging Face ecosystem. It gives access to pre-processed, ready-to-use datasets for training, fine-tuning, or benchmarking machine learning models.
  • pandas: A data science library that provides data structures and methods for data manipulation, processing, and analysis.
  • voyageai: The official Python client library for VoyageAI's suite of embedding models.
  • pymongo: The Python driver for MongoDB, used here to connect to and query the database.

%pip install pymongo datasets pandas anthropic voyageai

The code snippet below executes the following steps:

  1. Import Necessary Libraries:
  • os for interacting with the operating system,
  • requests for making HTTP requests,
  • BytesIO from the io module to handle bytes objects like files in memory,
  • pandas (as pd) for data manipulation and analysis, and
  • userdata from google.colab enables access to environment variables stored in Google Colab secrets.
  1. Function Definition: The download_and_combine_parquet_files function is defined with two parameters:
  • parquet_file_urls: a list of URLs as strings, each pointing to a Parquet file that contains a sub-collection of the tech-news-embedding dataset.
  • hf_token is a string representing a Hugging Face authorization token. Access tokens can be created or copied from the Hugging Face platform
  1. Download and Read Parquet Files: The function iterates over each URL in parquet_file_urls. For each URL, it:
  • Makes a GET request using the requests.get method, passing the URL and the headers for authorization.
  • Checks if the response status code is 200 (OK), indicating the request was successful.
  • If successful, it reads the content of the response into a BytesIO object (to handle it as a file in memory), then uses pandas.read_parquet to read the Parquet file from this object into a Pandas DataFrame.
  • Appends the DataFrame to the list all_dataframes.
  1. Combine DataFrames: After downloading and reading all Parquet files into DataFrames, there’s a check to ensure that all_dataframes is not empty. If there are DataFrames to work with, then all DataFrames are concatenated into a single DataFrame using pd.concat, with ignore_index=True to reindex the new combined DataFrame. This combined DataFrame is the overall process output in the download_and_combine_parquet_files function.

from io import BytesIO

import pandas as pd
import requests
from google.colab import userdata


def download_and_combine_parquet_files(parquet_file_urls, hf_token):
    """
    Downloads Parquet files from the provided URLs using the given Hugging Face token,
    and returns a combined DataFrame.

    Parameters:
    - parquet_file_urls: List of strings, URLs to the Parquet files.
    - hf_token: String, Hugging Face authorization token.

    Returns:
    - combined_df: A pandas DataFrame containing the combined data from all Parquet files.
    """
    headers = {"Authorization": f"Bearer {hf_token}"}
    all_dataframes = []

    for parquet_file_url in parquet_file_urls:
        response = requests.get(parquet_file_url, headers=headers, timeout=60)
        if response.status_code == 200:
            parquet_bytes = BytesIO(response.content)
            df = pd.read_parquet(parquet_bytes)
            all_dataframes.append(df)
        else:
            print(
                f"Failed to download Parquet file from {parquet_file_url}: {response.status_code}"
            )

    if all_dataframes:
        combined_df = pd.concat(all_dataframes, ignore_index=True)
        return combined_df
    else:
        print("No dataframes to concatenate.")
        return None

Below is a list of the Parquet files used in this tutorial. The complete list of files is available at the Hugging Face URL given in the snippet's opening comments. Each Parquet file holds approximately 45,000 data points.

In the code snippet below, a subset of the tech-news-embeddings dataset is combined into a single DataFrame, which is assigned to the variable combined_df.

# Uncomment the links below to load more data
# For the full list of data visit: https://huggingface.co/datasets/MongoDB/tech-news-embeddings/tree/refs%2Fconvert%2Fparquet/default/train
parquet_files = [
    "https://huggingface.co/api/datasets/AIatMongoDB/tech-news-embeddings/parquet/default/train/0000.parquet",
    # "https://huggingface.co/api/datasets/AIatMongoDB/tech-news-embeddings/parquet/default/train/0001.parquet",
    # "https://huggingface.co/api/datasets/AIatMongoDB/tech-news-embeddings/parquet/default/train/0002.parquet",
    # "https://huggingface.co/api/datasets/AIatMongoDB/tech-news-embeddings/parquet/default/train/0003.parquet",
    # "https://huggingface.co/api/datasets/AIatMongoDB/tech-news-embeddings/parquet/default/train/0004.parquet",
    # "https://huggingface.co/api/datasets/AIatMongoDB/tech-news-embeddings/parquet/default/train/0005.parquet",
]

hf_token = userdata.get("HF_TOKEN")
combined_df = download_and_combine_parquet_files(parquet_files, hf_token)

# The function returns None when every download fails; later steps need a DataFrame
if combined_df is None:
    raise RuntimeError("No Parquet files were downloaded; check HF_TOKEN and the URLs.")
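
Because the listed URLs differ only in a zero-padded file number, you could generate them instead of uncommenting lines. This sketch assumes the naming pattern shown above (0000.parquet to 0005.parquet); shard_urls and LISTED_FILES are hypothetical names.

```python
BASE_URL = (
    "https://huggingface.co/api/datasets/AIatMongoDB/"
    "tech-news-embeddings/parquet/default/train"
)
LISTED_FILES = 6  # Assumption: only the six files listed above are used


def shard_urls(count: int) -> list[str]:
    """Hypothetical helper: return the URLs of the first `count` Parquet files."""
    if not 1 <= count <= LISTED_FILES:
        raise ValueError(f"count must be between 1 and {LISTED_FILES}")
    # :04d pads the index to four digits, so 1 becomes 0001
    return [f"{BASE_URL}/{index:04d}.parquet" for index in range(count)]


parquet_files = shard_urls(2)
```

At roughly 45,000 data points per file, two files give about 90,000 rows.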

As the final phase of data preparation, the code snippet below removes the _id column, which subsequent steps do not need, and the existing embedding column, which is replaced with new embeddings from a VoyageAI model. It then limits the dataset to 500 documents and embeds each description. The new embeddings are plain Python lists rather than NumPy arrays, which prevents incompatible data type errors during ingestion.

# Remove the _id coloum from the intital dataset
combined_df = combined_df.drop(columns=["_id"])
# Remove the initial embedding coloumn as we are going to create new embeddings with VoyageAI embedding model
combined_df = combined_df.drop(columns=["embedding"])
combined_df.head()
# Limiting the amount of document used to 500 for this demo due to the rate limit on VoyageAI API
# Read more on VoyageAI rate limits: https://docs.voyageai.com/docs/rate-limits
max_documents = 500
if len(combined_df) > max_documents:
combined_df = combined_df[:max_documents]
import voyageai
vo = voyageai.Client(api_key=userdata.get("VOYAGE_API_KEY"))
def get_embedding(text: str) -> list[float]:
if not text.strip():
print("Attempted to get embedding for empty text.")
return []
embedding = vo.embed(text, model="voyage-large-2", input_type="document")
return embedding.embeddings[0]
combined_df["embedding"] = combined_df["description"].apply(get_embedding)
combined_df.head()
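
Applying get_embedding row by row sends one request per document, which is what runs into the request rate limit. A possible alternative, sketched below, sends several texts per request and pauses between requests. The function embed_in_batches, its embed_batch callback, and the batch size and pause values are assumptions for illustration; check the VoyageAI rate limit page for values that suit your account.

```python
import time
from typing import Callable


def embed_in_batches(
    texts: list,
    embed_batch: Callable[[list[str]], list[list[float]]],
    batch_size: int = 64,  # Assumed value
    pause_seconds: float = 1.0,  # Assumed value
) -> list[list[float]]:
    """Hypothetical helper: embed texts in batches, preserving input order."""
    # Empty or missing texts keep an empty list, as in get_embedding
    vectors: list[list[float]] = [[] for _ in texts]
    positions = [
        index
        for index, text in enumerate(texts)
        if isinstance(text, str) and text.strip()
    ]

    for start in range(0, len(positions), batch_size):
        if start > 0:
            time.sleep(pause_seconds)  # Space out consecutive requests
        batch = positions[start : start + batch_size]
        batch_vectors = embed_batch([texts[position] for position in batch])
        # Write each vector back to the position of its source text
        for position, vector in zip(batch, batch_vectors):
            vectors[position] = vector
    return vectors
```

To use it here, pass combined_df["description"].tolist() as texts and lambda batch: vo.embed(batch, model="voyage-large-2", input_type="document").embeddings as embed_batch. With a batch size of 64, 500 documents need 8 requests instead of 500.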

Step 2: Database and collection creation

To create a new MongoDB database, set up a database cluster:

  1. Register for a free MongoDB Atlas account or, if you already have one, sign in to MongoDB Atlas.
  2. Select the “Database” option in the left-hand pane to open the Database Deployment page, which lists the specification of any existing cluster. Create a new database cluster by clicking the “+Create” button.
  3. For help with setting up the cluster and obtaining the URI, refer to our guide for setting up a MongoDB cluster and getting your connection string. Note: Don’t forget to add the IP address of the Python host to the access list. For a proof of concept only, 0.0.0.0/0 allows access from any IP address.
  4. Once the cluster has been created and deployed, it appears on the “Database Deployment” page.
  5. Click the cluster’s “Connect” button to view the options for connecting to the cluster via various language drivers.
  6. This tutorial only requires the cluster’s URI (uniform resource identifier). Copy the URI into the Google Colab Secrets environment in a variable named MONGO_URI, or place it in a .env file or equivalent.
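
The URI embeds your database username and password, and reserved characters in them (such as @, : or /) must be percent-encoded. The sketch below shows one way to assemble the value for MONGO_URI, assuming an Atlas mongodb+srv connection string. The function name, credentials and host are hypothetical placeholders; take the real host from the Connect dialog.

```python
from urllib.parse import quote_plus


def build_mongo_uri(username: str, password: str, host: str) -> str:
    """Hypothetical helper: build an SRV connection string with escaped credentials."""
    # quote_plus stops characters such as @ from being parsed as URI delimiters
    return f"mongodb+srv://{quote_plus(username)}:{quote_plus(password)}@{host}/"


# Placeholder values, not real credentials or a real cluster host
uri = build_mongo_uri("demo_user", "p@ss:w/rd", "cluster0.example.mongodb.net")
print(uri)  # mongodb+srv://demo_user:p%40ss%3Aw%2Frd@cluster0.example.mongodb.net/
```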

Once you have created a cluster, navigate to the cluster page and create a database and collection within the MongoDB Atlas cluster by clicking + Create Database. The database will be named tech_news, and the collection will be named hacker_noon_tech_news.

Step 3: Vector search index creation

By this point, you have created a cluster, database and collection.

The objective of this step is to create a vector search index. The index is what allows queries entered into the chatbot to be matched against the records in the hacker_noon_tech_news collection. To create it, refer to the official vector search index creation guide.

When creating the index with the JSON editor on MongoDB Atlas, name it vector_index and use the following definition:

{
  "fields": [
    {
      "numDimensions": 1536,
      "path": "embedding",
      "similarity": "cosine",
      "type": "vector"
    }
  ]
}
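
The same definition can also be submitted from code rather than the JSON editor. This is a minimal sketch, assuming a recent PyMongo release (4.7 or later) whose create_search_index accepts the vectorSearch index type, and a collection object such as the one created in Step 4. The function name and the timeout and polling values are hypothetical.

```python
import time

INDEX_MODEL = {
    "name": "vector_index",
    "type": "vectorSearch",  # Assumption: requires PyMongo 4.7 or later
    "definition": {
        "fields": [
            {
                "numDimensions": 1536,
                "path": "embedding",
                "similarity": "cosine",
                "type": "vector",
            }
        ]
    },
}


def create_vector_index(collection, timeout_seconds=300.0, poll_seconds=5.0):
    """Hypothetical helper: create the index and wait until it accepts queries."""
    name = collection.create_search_index(INDEX_MODEL)
    deadline = time.monotonic() + timeout_seconds
    while time.monotonic() < deadline:
        # Atlas builds the index asynchronously and reports readiness via "queryable"
        if any(index.get("queryable") for index in collection.list_search_indexes(name)):
            return name
        time.sleep(poll_seconds)
    raise TimeoutError(f"Index {name} was not queryable after {timeout_seconds} seconds")
```

Waiting matters because the call returns before the build finishes, so a search issued immediately afterwards may not find anything yet.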

Step 4: Data ingestion

To ingest data into the MongoDB database created in the previous steps, carry out the following operations:

  • Connect to the database and collection
  • Clear out the collection of any existing records
  • Convert the Pandas DataFrame of the dataset into dictionaries before ingestion
  • Ingest dictionaries into MongoDB using a batch operation

This step requires the cluster's URI (uniform resource identifier). Make sure it is stored in the Google Colab Secrets environment in a variable named MONGO_URI, or in a .env file or equivalent.

import pymongo
from google.colab import userdata
def get_mongo_client(mongo_uri):
"""Establish connection to the MongoDB."""
try:
client = pymongo.MongoClient(mongo_uri)
print("Connection to MongoDB successful")
return client
except pymongo.errors.ConnectionFailure as e:
print(f"Connection failed: {e}")
return None
mongo_uri = userdata.get("MONGO_URI")
if not mongo_uri:
print("MONGO_URI not set in environment variables")
mongo_client = get_mongo_client(mongo_uri)
DB_NAME = "tech_news"
COLLECTION_NAME = "hacker_noon_tech_news"
db = mongo_client[DB_NAME]
collection = db[COLLECTION_NAME]
Connection to MongoDB successful
# To ensure we are working with a fresh collection
# delete any existing records in the collection
collection.delete_many({})
DeleteResult({'n': 228012, 'electionId': ObjectId('7fffffff000000000000000e'), 'opTime': {'ts': Timestamp(1709660559, 7341), 't': 14}, 'ok': 1.0, '$clusterTime': {'clusterTime': Timestamp(1709660559, 7341), 'signature': {'hash': b'jT\xf1\xb4\xa9\xd3\xe3suu\x03`\x15(}\x8f\x00\x9f\xe9\x8a', 'keyId': 7320226449804230661}}, 'operationTime': Timestamp(1709660559, 7341)}, acknowledged=True)

# Data ingestion: convert each row to a dictionary, then insert all rows in one batch call
combined_df_json = combined_df.to_dict(orient="records")
collection.insert_many(combined_df_json)
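
get_embedding returns an empty list for an empty description, and such a record can never be matched by a vector search. If you prefer to keep those records out of the collection, a sketch like the following could replace the insert_many call. It assumes each embedding is a Python list; ingest_records is a hypothetical name.

```python
def ingest_records(collection, records: list[dict], dimensions: int = 1536):
    """Hypothetical helper: insert only records whose embedding fits the index."""
    # Assumption: embeddings are lists; 1536 matches numDimensions in the index
    valid = [r for r in records if len(r.get("embedding") or []) == dimensions]
    if valid:  # insert_many rejects an empty list
        collection.insert_many(valid)
    # Report how many records were inserted and how many were skipped
    return len(valid), len(records) - len(valid)
```

Calling ingest_records(collection, combined_df_json) returns the inserted and skipped counts, which is a quick way to spot embedding problems before querying.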

Step 5: Vector search

This section creates a custom vector search function. Its first parameter is the user query, which corresponds to the text entered into the chatbot. Its second parameter, collection, points to the database collection containing the records to search.

The vector_search function produces its result from a MongoDB aggregation pipeline with two stages. The $vectorSearch stage matches records against the vector embedding of the user query, and the $project stage formats the results, omitting record attributes that subsequent steps do not need.

The code snippet below conducts the following operations to allow semantic search over the tech news articles:

  1. Define the vector_search function, which takes a user's query string and a MongoDB collection as inputs and returns a list of documents that match the query by vector similarity.
  2. Generate an embedding for the user's query by calling the previously defined get_embedding function, which converts the query string into a vector representation.
  3. Construct a pipeline for MongoDB's aggregate function with two stages: $vectorSearch and $project.
  4. The $vectorSearch stage performs the vector search. The index field names the vector index to use and must match the name given to the index in Step 3. The queryVector field takes the embedding of the user query. The path field names the document field containing the embeddings. The numCandidates field sets the number of candidate documents to consider, and limit sets the number of results to return.
  5. The $project stage excludes the _id and embedding fields from the results and adds the search score.
  6. The aggregate call executes the pipeline, and the final operation converts the cursor returned by the database into a list.
def vector_search(user_query, collection):
"""
Perform a vector search in the MongoDB collection based on the user query.
Args:
user_query (str): The user's query string.
collection (MongoCollection): The MongoDB collection to search.
Returns:
list: A list of matching documents.
"""
# Generate embedding for the user query
query_embedding = get_embedding(user_query)
if query_embedding is None:
return "Invalid query or embedding generation failed."
# Define the vector search pipeline
pipeline = [
{
"$vectorSearch": {
"index": "vector_index",
"queryVector": query_embedding,
"path": "embedding",
"numCandidates": 150, # Number of candidate matches to consider
"limit": 5, # Return top 5 matches
}
},
{
"$project": {
"_id": 0, # Exclude the _id field
"embedding": 0, # Exclude the embedding field
"score": {
"$meta": "vectorSearchScore" # Include the search score
},
}
},
]
# Execute the search
results = collection.aggregate(pipeline)
return list(results)
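
To see what the pipeline computes, here is a brute-force stand-in in plain Python. It scores every document exactly, whereas Atlas with numCandidates runs an approximate nearest neighbor search, so this is an illustration rather than the Atlas implementation. It assumes the cosine score is rescaled to the range 0 to 1 as (1 + cosine) / 2; the function names and the two-dimensional toy documents are hypothetical.

```python
import heapq
import math


def cosine_similarity(a: list[float], b: list[float]) -> float:
    """Cosine of the angle between two non-zero vectors of equal length."""
    dot = sum(x * y for x, y in zip(a, b))
    return dot / (math.hypot(*a) * math.hypot(*b))


def exact_vector_search(query_vector, documents, limit=5):
    """Hypothetical exact equivalent of $vectorSearch followed by $project."""
    scored = []
    for document in documents:
        # Mirror $project: drop _id and embedding, then attach the score
        result = {k: v for k, v in document.items() if k not in ("_id", "embedding")}
        similarity = cosine_similarity(query_vector, document["embedding"])
        result["score"] = (1 + similarity) / 2  # Assumed rescaling to [0, 1]
        scored.append(result)
    # Mirror limit: keep the highest-scoring results, best first
    return heapq.nlargest(limit, scored, key=lambda result: result["score"])


# Toy documents with made-up two-dimensional embeddings
toy_documents = [
    {"_id": 1, "title": "A", "embedding": [1.0, 0.0]},
    {"_id": 2, "title": "B", "embedding": [0.0, 1.0]},
    {"_id": 3, "title": "C", "embedding": [1.0, 1.0]},
]
top = exact_vector_search([1.0, 0.0], toy_documents, limit=2)
print([result["title"] for result in top])  # ['A', 'C']
```

Raising numCandidates brings the approximate result closer to this exact ranking, at the cost of more work per query.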

Step 6: Handling user queries with Claude

The final section of the tutorial performs the following sequence of operations:

  • Accept a user query in the form of a string.
  • Utilize the VoyageAI embedding model to generate embeddings for the user query.
  • Load Anthropic's Claude, specifically the claude-opus-5-5 model, to serve as the base model for the RAG system.
  • Execute a vector search using the embeddings of the user query to fetch relevant information from the knowledge base, which provides additional context for the base model.
  • Submit both the user query and the gathered additional information to the base model to generate a response.
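
Stripped of service details, these steps form a short embed, search and generate chain. The sketch below shows that data flow with each service passed in as a function; answer_with_rag and the embed, search and generate callbacks are hypothetical stand-ins for VoyageAI, MongoDB and Claude.

```python
from typing import Callable


def answer_with_rag(
    query: str,
    embed: Callable[[str], list[float]],  # Hypothetical stand-in for VoyageAI
    search: Callable[[list[float]], list[dict]],  # Hypothetical stand-in for MongoDB
    generate: Callable[[str], str],  # Hypothetical stand-in for Claude
) -> tuple[str, list[dict]]:
    """Run a single retrieve-then-generate pass and return the answer with its sources."""
    query_vector = embed(query)
    documents = search(query_vector)
    # One line of context per retrieved article
    context = "\n".join(f"{d['title']}: {d['description']}" for d in documents)
    prompt = f"Answer this user query: {query} with the following context: {context}"
    return generate(prompt), documents
```

Passing the services in as arguments makes it possible to check the prompt assembly with stub functions, without spending API calls.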

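Note that the number of dimensions in the user query embedding must match the numDimensions value (1536) set in the vector search index definition on MongoDB Atlas. Using the same embedding model for documents and queries satisfies this requirement.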
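
A small check can catch a mismatch before the query reaches the database. This sketch assumes client is the voyageai.Client created in Step 1, and embed_query is a hypothetical name. It also differs from get_embedding in one respect: it passes input_type="query", the VoyageAI setting intended for search queries, instead of "document".

```python
INDEX_DIMENSIONS = 1536  # Must equal numDimensions in the index definition


def embed_query(client, query: str) -> list[float]:
    """Hypothetical helper: embed a search query and verify its size."""
    result = client.embed([query], model="voyage-large-2", input_type="query")
    vector = result.embeddings[0]
    if len(vector) != INDEX_DIMENSIONS:
        raise ValueError(
            f"Expected {INDEX_DIMENSIONS} dimensions, got {len(vector)}"
        )
    return vector
```

Inside vector_search, embed_query(vo, user_query) could take the place of get_embedding(user_query).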

The next step is to import the anthropic library and create a client, which provides the methods for sending messages to Claude models. Make sure you have obtained a Claude API key from the settings page on the official Anthropic website.

import anthropic
client = anthropic.Client(api_key=userdata.get("ANTHROPIC_API_KEY"))

The code snippet below performs the following operations:

  1. Vector Search Execution: The function begins by calling vector_search with the user's query and the collection as arguments. This uses vector embeddings to find records relevant to the query.
  2. Compile Search Results: search_result is initialized as an empty string. The function iterates over the results returned by vector_search, formats each item's details (title, company name, company URL, publication date, article URL, and description) into a human-readable string, and appends it to search_result with a newline character \n at the end of each entry.
  3. Generate Response Using Anthropic Client: The function then sends a request to the Claude API through the client object created earlier. The request specifies:
     • The model to use (claude-opus-5-5), a Claude Opus model.
     • The maximum token limit for the generated response (max_tokens=1024).
     • A system prompt that guides the model to behave as a "Venture Capital Tech Analyst" with access to tech company articles and information, and to base its advice on that context.
     • The user message, which combines the query with the aggregated search results as context.
  4. Return the Generated Response and Search Results: The function joins the text blocks in the response's content and returns that text alongside the compiled search results.

def handle_user_query(query, collection):
    """Answer the query with Claude, using retrieved articles as context."""
    get_knowledge = vector_search(query, collection)

    # Flatten each retrieved article into one line of context
    search_result = ""
    for result in get_knowledge:
        search_result += (
            f"Title: {result.get('title', 'N/A')}, "
            f"Company Name: {result.get('companyName', 'N/A')}, "
            f"Company URL: {result.get('companyUrl', 'N/A')}, "
            f"Date Published: {result.get('published_at', 'N/A')}, "
            f"Article URL: {result.get('url', 'N/A')}, "
            f"Description: {result.get('description', 'N/A')}, \n"
        )

    response = client.messages.create(
        model="claude-opus-5-5",
        max_tokens=1024,
        system="You are a Venture Capital Tech Analyst with access to some tech company articles and information. You use the information you are given to provide advice.",
        messages=[
            {
                "role": "user",
                "content": "Answer this user query: "
                + query
                + " with the following context: "
                + search_result,
            }
        ],
    )

    # Keep only the text blocks of the response
    response_text = "".join(block.text for block in response.content if block.type == "text")
    return response_text, search_result
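
The message above joins the query and the context into one run of text, so commas inside a description look the same as field separators. One alternative, sketched below, wraps each article in XML-style tags and places the question last. This is a different prompt format from the one the tutorial uses; build_user_message and the tag layout are hypothetical, while the field names come from the dataset.

```python
from xml.sax.saxutils import escape

FIELDS = ("title", "companyName", "companyUrl", "published_at", "url", "description")


def build_user_message(query: str, results: list[dict]) -> dict:
    """Hypothetical helper: format retrieved articles as tagged context."""
    articles = []
    for result in results:
        # escape() keeps &, < and > in article text from breaking the tags
        fields = "\n".join(
            f"<{name}>{escape(str(result.get(name, 'N/A')))}</{name}>"
            for name in FIELDS
        )
        articles.append(f"<article>\n{fields}\n</article>")
    context = "\n".join(articles)
    content = (
        f"<articles>\n{context}\n</articles>\n\n"
        f"Using the articles above, answer this user query: {query}"
    )
    return {"role": "user", "content": content}
```

The returned dictionary has the role and content keys that client.messages.create expects, so it can be passed as messages=[build_user_message(query, get_knowledge)].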

The final step in this tutorial is to initialize the query, pass it into the handle_user_query function and print the response returned.

# Conduct query with retrieval of sources
query = "Give me the best tech stock to invest in and tell me why"
response, source_information = handle_user_query(query, collection)
print(f"Response: {response}")
print(f"\\nSource Information: \\n{source_information}")
Response: Based on the information provided in the article titles and descriptions, Alibaba Group Holding Limited appears to be a top technology stock pick for 2023 according to renowned investor Ray Dalio. The article "Top 10 Technology Stocks to Buy in 2023 According to Ray Dalio" suggests that Alibaba is one of Dalio's favored tech investments for the year.

As a venture capital tech analyst, I would recommend considering an investment in Alibaba for the following reasons:

1. Endorsement from a respected investor: Ray Dalio, known for his successful investment strategies, has included Alibaba in his top 10 technology stock picks for 2023. His backing lends credibility to the investment potential of the company.

2. Strong market position: Alibaba is a leading e-commerce company in China with a significant market share. It has a diversified business model spanning e-commerce, cloud computing, digital media, and entertainment.

3. Growth potential: With China's large and growing middle class, Alibaba is well-positioned to benefit from increasing consumer spending and the shift towards online shopping.

However, it's essential to consider the following points as well:

1. Regulatory risks: Chinese tech companies, including Alibaba, have faced increased regulatory scrutiny in recent times. Changes in government policies could impact the company's growth and profitability.

2. Competition: While Alibaba is a dominant player, it faces competition from other tech giants like Tencent and JD.com in various business segments.

3. Geopolitical tensions: Ongoing tensions between the U.S. and China could lead to market volatility and impact investor sentiment towards Chinese stocks.

As with any investment, it's crucial to conduct thorough research, consider your risk tolerance, and diversify your portfolio. Keep in mind that the information provided here is based on limited data points, and stock prices can be influenced by various factors beyond the scope of this context.
Source Information: \nTitle: Top 10 Technology Stocks to Buy in 2023 According to Ray Dalio, Company Name: ALIBABA GROUP HOLDING LIMITED, Company URL: https://hackernoon.com/company/alibabagroupholdinglimited, Date Published: 2023-04-21 11:58:00, Article URL: https://uk.finance.yahoo.com/news/top-10-technology-stocks-buy-155830366.html, Description: In this article we discuss the top 10 technology stocks to buy in 2023 according to Ray Dalio. If you want to skip our detailed analysis of Dalio’s investment philosophy and portfolio construction, 
Title: 3 Tech Stocks I Love Right Now, Company Name: 10Clouds, Company URL: https://hackernoon.com/company/10clouds, Date Published: 2023-04-02 11:30:00, Article URL: https://www.msn.com/en-xl/money/other/3-tech-stocks-i-love-right-now/ar-AA19n9Ht, Description: These are tech giants but they''re also great investments., 
Title: 3 Millionaire-Maker Hydrogen Stocks to Buy Before the Window Closes, Company Name: Air Products & Chemicals, Company URL: https://hackernoon.com/company/airproductschemicals, Date Published: 2023-07-28 12:18:00, Article URL: https://www.msn.com/en-us/money/topstocks/3-millionaire-maker-hydrogen-stocks-to-buy-before-the-window-closes/ar-AA1etN8O, Description: These are the best hydrogen stocks to buy with multibagger returns potential.More From InvestorPlace Buy This $5 Stock BEFORE This Apple Project Goes Live Wall Street Titan: Here’s My #1 Stock for 2023 The $1 Investment You MUST Take Advantage of Right Now It doesn’t matter if you have $500 or $5 million., 
Title: Why it may be time to sell the pop in tech stocks: BlackRock, Company Name: BlackRock, Company URL: https://hackernoon.com/company/blackrock, Date Published: 2023-02-13 19:06:00, Article URL: https://news.yahoo.com/why-it-may-be-time-to-sell-the-pop-in-tech-stocks-blackrock-190606866.html, Description: Household tech names like Apple Meta and Netflix have soared so far in 2023 but one strategist says the gains aren''t likely to last. It''s time to take profits on tech stocks — the early sector winner of 2023 — as the Federal Reserve may soon dash hopes for a pivot on interest rates, 
Title: The harsh reality for investors eyeing tech stocks in 2023: Morning Brief, Company Name: 10Clouds, Company URL: https://hackernoon.com/company/10clouds, Date Published: 2023-01-02 11:18:00, Article URL: https://news.yahoo.com/the-harsh-reality-for-investors-eyeing-tech-stocks-in-2023-morning-brief-111854804.html, Description: Curious on how to buy battered tech stocks? Here''s a quick tip. More on that and what else to watch in business on Monday.,