Claude Cookbook

Claude RAG agents with LangChain v1

Build RAG agents with Claude using LangChain v1's updated agent framework patterns.

james-briggs
@james-briggs
Published on March 14, 2024
!python --version
Python 3.10.12

Claude RAG Agents with LangChain v1

LangChain v1 (here meaning the 0.1.x releases) changed the preferred way of doing many things compared with the 0.0.3xx releases. That is very much the case for agents.

The way we initialize and use agents is generally clearer than it was in the past. There are still many abstractions, but we can (and are encouraged to) get closer to the agent logic itself. This can be confusing at first, but once understood, the new logic is easier to follow than in previous versions.

In this example, we'll be building a RAG agent with LangChain v1. We will use Claude for our LLM, Voyage AI for knowledge embeddings, and Pinecone to power our knowledge retrieval.

To begin, let's install the prerequisites:

%pip install -qU \
    langchain==0.1.11 \
    langchain-core==0.1.30 \
    langchain-community==0.0.27 \
    langchain-anthropic==0.1.4 \
    langchainhub==0.1.15 \
    anthropic==0.19.1 \
    voyageai==0.2.1 \
    pinecone-client==3.1.0 \
    datasets==2.16.1

Next, grab the required API keys for Claude, Voyage AI, and Pinecone.

# Insert your API keys here
ANTHROPIC_API_KEY = "<YOUR_ANTHROPIC_API_KEY>"
PINECONE_API_KEY = "<YOUR_PINECONE_API_KEY>"
VOYAGE_API_KEY = "<YOUR_VOYAGE_API_KEY>"
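
If you would rather not paste keys into the notebook, here is a minimal sketch that reads them from environment variables instead. It assumes the variables use the same names as above; load_keys and demo_env are hypothetical names introduced for illustration.

```python
import os

# Assumption: the environment variables share the names used in the notebook
KEY_NAMES = ["ANTHROPIC_API_KEY", "PINECONE_API_KEY", "VOYAGE_API_KEY"]


def load_keys(names, env=os.environ):
    """Hypothetical helper: return {name: value}, failing if any key is unset."""
    missing = [name for name in names if not env.get(name)]
    if missing:
        raise RuntimeError("Missing environment variables: " + ", ".join(missing))
    return {name: env[name] for name in names}


# a dummy environment so the example runs without real credentials
demo_env = {name: "dummy-value" for name in KEY_NAMES}
keys = load_keys(KEY_NAMES, demo_env)
```

Calling load_keys(KEY_NAMES) with no second argument reads the real environment and reports any missing key up front rather than at the first API call.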

Finding Knowledge

The first thing a RAG agent needs is a source of knowledge to pull from. We will use v2 of the AI ArXiv dataset, available on Hugging Face Datasets at jamescalam/ai-arxiv2-chunks.

Note: we're using the pre-chunked dataset. For the raw version, see jamescalam/ai-arxiv2.

from datasets import load_dataset
dataset = load_dataset("jamescalam/ai-arxiv2-chunks", split="train[:20000]")
dataset
Dataset({
    features: ['doi', 'chunk-id', 'chunk', 'id', 'title', 'summary', 'source', 'authors', 'categories', 'comment', 'journal_ref', 'primary_category', 'published', 'updated', 'references'],
    num_rows: 20000
})
dataset[1]
{'doi': '2401.09350',
 'chunk-id': 1,
 'chunk': 'These neural networks and their training algorithms may be complex, and the scope of their impact broad and wide, but nonetheless they are simply functions in a high-dimensional space. A trained neural network takes a vector as input, crunches and transforms it in various ways, and produces another vector, often in some other space. An image may thereby be turned into a vector, a song into a sequence of vectors, and a social network as a structured collection of vectors. It seems as though much of human knowledge, or at least what is expressed as text, audio, image, and video, has a vector representation in one form or another.\nIt should be noted that representing data as vectors is not unique to neural networks and deep learning. In fact, long before learnt vector representations of pieces of dataâ\x80\x94what is commonly known as â\x80\x9cembeddingsâ\x80\x9dâ\x80\x94came along, data was often encoded as hand-crafted feature vectors. Each feature quanti- fied into continuous or discrete values some facet of the data that was deemed relevant to a particular task (such as classification or regression). Vectors of that form, too, reflect our understanding of a real-world object or concept.',
 'id': '2401.09350#1',
 'title': 'Foundations of Vector Retrieval',
 'summary': 'Vectors are universal mathematical objects that can represent text, images,\nspeech, or a mix of these data modalities. That happens regardless of whether\ndata is represented by hand-crafted features or learnt embeddings. Collect a\nlarge enough quantity of such vectors and the question of retrieval becomes\nurgently relevant: Finding vectors that are more similar to a query vector.\nThis monograph is concerned with the question above and covers fundamental\nconcepts along with advanced data structures and algorithms for vector\nretrieval. In doing so, it recaps this fascinating topic and lowers barriers of\nentry into this rich area of research.',
 'source': 'http://arxiv.org/pdf/2401.09350',
 'authors': 'Sebastian Bruch',
 'categories': 'cs.DS, cs.IR',
 'comment': None,
 'journal_ref': None,
 'primary_category': 'cs.DS',
 'published': '20240117',
 'updated': '20240117',
 'references': []}
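
Each record holds one chunk of a paper, with an id of the form doi#chunk-id. To show what chunking involves, here is a minimal sketch assuming fixed-size word windows with overlap. This is not necessarily how the dataset was chunked; chunk_paper, size, overlap, and the sample text are hypothetical.

```python
def chunk_paper(doi, text, size, overlap):
    """Hypothetical chunker: split text into overlapping windows of words."""
    words = text.split()
    step = size - overlap  # assumes overlap < size
    # stop before a window that would contain only already-covered overlap words
    starts = range(0, max(len(words) - overlap, 1), step)
    return [
        {
            "doi": doi,
            "chunk-id": chunk_id,
            "id": f"{doi}#{chunk_id}",  # same id pattern as the record above
            "chunk": " ".join(words[start:start + size]),
        }
        for chunk_id, start in enumerate(starts)
    ]


# placeholder text: ten one-letter "words"
records = chunk_paper("2401.09350", "a b c d e f g h i j", size=4, overlap=1)
print([r["chunk"] for r in records])  # ['a b c d', 'd e f g', 'g h i j']
```

The overlap repeats a little text across neighboring chunks so that a passage cut at a boundary keeps some of its context.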

Building the Knowledge Base

To build our knowledge base we need two things:

  1. Embeddings. We will use VoyageEmbeddings with Voyage AI's embedding models, which require an API key.
  2. A vector database, where we store and query our embeddings. We use Pinecone, which also requires an API key (available for free).

First we initialize our connection to Voyage AI and define an embed object for embeddings:

from langchain_community.embeddings import VoyageEmbeddings
embed = VoyageEmbeddings(voyage_api_key=VOYAGE_API_KEY, model="voyage-2")

Then we initialize our connection to Pinecone:

from pinecone import Pinecone
# configure client
pc = Pinecone(api_key=PINECONE_API_KEY)

Now we set up our index specification, which defines the cloud provider and region where we want to deploy our index. The Pinecone documentation lists all available providers and regions.

from pinecone import ServerlessSpec
spec = ServerlessSpec(cloud="aws", region="us-west-2")

Before creating an index, we need the dimensionality of our Voyage AI embedding model, which we can find easily by creating an embedding and checking the length:

vec = embed.embed_documents(["ello"])
len(vec[0])
1024

Now we create the index using our embedding dimensionality and a metric compatible with the model (either cosine or dotproduct). We also pass our spec when creating the index.

import time

index_name = "claude-3-rag"

# check if index already exists (it shouldn't if this is the first time)
if index_name not in pc.list_indexes().names():
    # if it does not exist, create index
    pc.create_index(
        index_name,
        dimension=len(vec[0]),  # dimensionality of voyage model
        metric="dotproduct",
        spec=spec,
    )
    # wait for index to be initialized
    while not pc.describe_index(index_name).status["ready"]:
        time.sleep(1)

# connect to index
index = pc.Index(index_name)
time.sleep(1)
# view index stats
index.describe_index_stats()
{'dimension': 1024,
 'index_fullness': 0.0,
 'namespaces': {'': {'vector_count': 20000}},
 'total_vector_count': 20000}
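
Why can either metric work? Cosine and dot product give the same score when vectors have unit length. The sketch below illustrates this with made-up 2D vectors; that the embedding model returns unit-length vectors is an assumption worth checking for your model, and all names here are hypothetical.

```python
import math


def dot(a, b):
    return sum(x * y for x, y in zip(a, b))


def norm(v):
    return math.sqrt(dot(v, v))


def cosine(a, b):
    return dot(a, b) / (norm(a) * norm(b))


def normalize(v):
    length = norm(v)
    return [x / length for x in v]


# hypothetical vectors: one points along the query, one is longer but off-axis
query = [1.0, 0.0]
aligned = [1.0, 0.0]
long_off_axis = [3.0, 4.0]

# on raw vectors the dot product rewards length, while cosine does not
print(dot(query, aligned), dot(query, long_off_axis))        # 1.0 3.0
print(cosine(query, aligned), cosine(query, long_off_axis))  # 1.0 0.6

# assumption: embeddings are unit length, in which case the two scores match
print(dot(normalize(query), normalize(long_off_axis)))       # 0.6
```

Computing the norm of vec[0] is a quick way to check the assumption: a value close to 1 means the two metrics will rank results the same way.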

Populating our Index

Now our knowledge base is ready to be populated with our data. We will use the embed helper function to embed our documents and then add them to our index.

We will also include metadata from each record.

from tqdm.auto import tqdm

# easier to work with dataset as pandas dataframe
data = dataset.to_pandas()

batch_size = 100

for i in tqdm(range(0, len(data), batch_size)):
    i_end = min(len(data), i + batch_size)
    # get batch of data
    batch = data.iloc[i:i_end]
    # generate unique ids for each chunk
    ids = [f"{x['doi']}-{x['chunk-id']}" for _, x in batch.iterrows()]
    # get text to embed
    texts = [x["chunk"] for _, x in batch.iterrows()]
    # embed text
    embeds = embed.embed_documents(texts)
    # get metadata to store in Pinecone
    metadata = [
        {"text": x["chunk"], "source": x["source"], "title": x["title"]}
        for _, x in batch.iterrows()
    ]
    # add to Pinecone
    index.upsert(vectors=zip(ids, embeds, metadata, strict=False))
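
To see what each upsert receives without calling any API, here is a minimal offline sketch of the same batching logic. fake_embed, build_batches, and the sample rows are hypothetical stand-ins for the Voyage model and the dataset.

```python
def fake_embed(texts):
    """Hypothetical stand-in for embed.embed_documents: one 2D vector per text."""
    return [[float(len(text)), 1.0] for text in texts]


def build_batches(rows, batch_size, embed_documents):
    """Yield lists of (id, vector, metadata) tuples, one list per batch."""
    for start in range(0, len(rows), batch_size):
        batch = rows[start:start + batch_size]  # the last batch may be shorter
        ids = [f"{row['doi']}-{row['chunk-id']}" for row in batch]
        embeds = embed_documents([row["chunk"] for row in batch])
        metadata = [
            {"text": row["chunk"], "source": row["source"], "title": row["title"]}
            for row in batch
        ]
        yield list(zip(ids, embeds, metadata))


# five placeholder rows with the same fields the loop above reads
rows = [
    {"doi": "0000.00000", "chunk-id": n, "chunk": f"chunk {n}",
     "source": "placeholder-url", "title": "placeholder title"}
    for n in range(5)
]
batches = list(build_batches(rows, batch_size=2, embed_documents=fake_embed))
print([len(batch) for batch in batches])  # [2, 2, 1]
```

Because each id is derived from the DOI and chunk number, rerunning the upload overwrites existing records instead of duplicating them. Storing the chunk text as metadata is what lets a search return readable text rather than only ids.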

Next, we create a tool our agent can use to search arXiv papers:

from langchain.agents import tool


@tool
def arxiv_search(query: str) -> str:
    """Use this tool when answering questions about AI, machine learning, data
    science, or other technical questions that may be answered using arXiv
    papers.
    """
    # create query vector
    xq = embed.embed_query(query)
    # perform search
    out = index.query(vector=xq, top_k=5, include_metadata=True)
    # reformat results into string
    results_str = "\n\n".join([x["metadata"]["text"] for x in out["matches"]])
    return results_str


tools = [arxiv_search]

We can run the tool directly to see the kind of text it will return to our agent:

print(arxiv_search.run(tool_input={"query": "can you tell me about llama 2?"}))
Model Llama 2 Code Llama Code Llama - Python Size FIM LCFT Python CPP Java PHP TypeScript C# Bash Average 7B ✗ 13B ✗ 34B ✗ 70B ✗ 7B ✗ 7B ✓ 7B ✗ 7B ✓ 13B ✗ 13B ✓ 13B ✗ 13B ✓ 34B ✗ 34B ✗ 7B ✗ 7B ✗ 13B ✗ 13B ✗ 34B ✗ 34B ✗ ✗ ✗ ✗ ✗ 14.3% 6.8% 10.8% 9.9% 19.9% 13.7% 15.8% 13.0% 24.2% 23.6% 22.2% 19.9% 27.3% 30.4% 31.6% 34.2% 12.6% 13.2% 21.4% 15.1% 6.3% 3.2% 8.3% 9.5% 3.2% 12.6% 17.1% 3.8% 18.9% 25.9% 8.9% 24.8% ✗ ✗ ✓ ✓ ✗ ✗ ✓ ✓ ✗ ✓ 37.3% 31.1% 36.1% 30.4% 29.2% 29.8% 38.0%

Ethical Considerations and Limitations (Section 5.2) Llama 2 is a new technology that carries risks with use. Testing conducted to date has been in English, and has not covered, nor could it cover all scenarios. For these reasons, as with all LLMs, Llama 2’s potential outputs cannot be predicted in advance, and the model may in some instances produce inaccurate or objectionable responses to user prompts. Therefore, before deploying any applications of Llama 2, developers should perform safety testing and tuning tailored to their specific applications of the model. Please see the Responsible Use Guide available available at https://ai.meta.com/llama/responsible-user-guide
Table 52: Model card for Llama 2.
77

2
Cove Liama Long context (7B =, 13B =, 34B) + fine-tuning ; Lrama 2 Code training 20B oes Cope Liama - Instruct Foundation models —> nfilling code training = eee.” (7B =, 13B =, 34B) — 5B (7B, 13B, 348) 5008 Python code Long context Cove Liama - PyrHon (7B, 13B, 34B) > training » Fine-tuning > 1008 208
Figure 2: The Code Llama specialization pipeline. The different stages of fine-tuning annotated with the number of tokens seen during training. Infilling-capable models are marked with the ⇄ symbol.
# 2 Code Llama: Specializing Llama 2 for code
# 2.1 The Code Llama models family

# 2 Code Llama: Specializing Llama 2 for code
# 2.1 The Code Llama models family
Code Llama. The Code Llama models constitute foundation models for code generation. They come in four model sizes: 7B, 13B, 34B and 70B parameters. The 7B, 13B and 70B models are trained using an infilling objective (Section 2.3), and are appropriate to be used in an IDE to complete code in the middle of a file, for example. The 34B model was trained without the infilling objective. All Code Llama models are initialized with Llama 2 model weights and trained on 500B tokens from a code-heavy dataset (see Section 2.2 for more details), except Code Llama 70B which was trained on 1T tokens. They are all fine-tuned to handle long contexts as detailed in Section 2.4.

0.52 0.57 0.19 0.30 Llama 1 7B 13B 33B 65B 0.27 0.24 0.23 0.25 0.26 0.24 0.26 0.26 0.34 0.31 0.34 0.34 0.54 0.52 0.50 0.46 0.36 0.37 0.36 0.36 0.39 0.37 0.35 0.40 0.26 0.23 0.24 0.25 0.28 0.28 0.33 0.32 0.33 0.31 0.34 0.32 0.45 0.50 0.49 0.48 0.33 0.27 0.31 0.31 0.17 0.10 0.12 0.11 0.24 0.24 0.23 0.25 0.31 0.27 0.30 0.30 0.44 0.41 0.41 0.43 0.57 0.55 0.60 0.60 0.39 0.34 0.28 0.39 Llama 2 7B 13B 34B 70B 0.28 0.24 0.27 0.31 0.25 0.25 0.24 0.29 0.29 0.35 0.33 0.35 0.50 0.50 0.56 0.51 0.36 0.41 0.41
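
The tool boils down to three steps: embed the query, rank stored vectors by similarity, and join the text of the top matches. Here is a minimal in-memory sketch of those steps, swapping in word counts for the Voyage embeddings and a brute-force dot-product scan for Pinecone. The vocabulary, chunks, and function names are hypothetical.

```python
# hypothetical vocabulary and chunks, chosen only for illustration
VOCAB = ["llama", "code", "vector", "retrieval"]
CHUNKS = [
    "Llama is a language model",
    "Code Llama targets code",
    "Vector retrieval finds similar vectors",
]


def toy_embed(text):
    """Stand-in embedding: count how often each vocabulary word appears."""
    words = text.lower().split()
    return [float(words.count(term)) for term in VOCAB]


# each entry pairs a vector with its metadata, like an upserted record
INDEX = [(toy_embed(chunk), {"text": chunk}) for chunk in CHUNKS]


def toy_search(query, top_k=2):
    xq = toy_embed(query)
    # brute-force ranking by dot product, highest score first
    ranked = sorted(
        INDEX,
        key=lambda entry: sum(q * v for q, v in zip(xq, entry[0])),
        reverse=True,
    )
    return "\n\n".join(meta["text"] for _, meta in ranked[:top_k])


print(toy_search("llama code"))
# Code Llama targets code
#
# Llama is a language model
```

A larger top_k gives the LLM more context per tool call, at the cost of a longer prompt and more loosely related chunks.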

Defining the XML Agent

The XML agent is built primarily to support Anthropic models. Anthropic models have been trained to work with XML tags like <input>{some input}</input>. When calling a tool, they use:

<tool>{tool name}</tool>
<tool_input>{tool input}</tool_input>

This is very different from the format produced by typical ReAct agents, which Anthropic models do not support as well.
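
For comparison, the sketch below renders the same tool call both ways. It assumes the common ReAct layout of Action and Action Input lines; as_xml and as_react are hypothetical helpers.

```python
import re


def as_xml(tool, tool_input):
    """Hypothetical helper: the XML layout shown above."""
    return f"<tool>{tool}</tool>\n<tool_input>{tool_input}</tool_input>"


def as_react(tool, tool_input):
    """Hypothetical helper: assumes the common ReAct label-per-line layout."""
    return f"Action: {tool}\nAction Input: {tool_input}"


print(as_xml("arxiv_search", "llama 2"))
print(as_react("arxiv_search", "llama 2"))

# the closing tag marks exactly where a multi-line input ends
call = as_xml("arxiv_search", "llama 2\nred teaming") + "\ntrailing text"
recovered = re.search(r"<tool_input>(.*?)</tool_input>", call, re.DOTALL).group(1)
```

The XML version has an explicit end marker for every field, whereas the ReAct version relies on the next label (or the end of the text) to show where the input stops.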

To create an XML agent we need a prompt, an llm, and a list of tools. We can download a prebuilt prompt for conversational XML agents from the LangChain Hub.

from langchain import hub
prompt = hub.pull("hwchase17/xml-agent-convo")
prompt
ChatPromptTemplate(input_variables=['agent_scratchpad', 'input', 'tools'], partial_variables={'chat_history': ''}, messages=[HumanMessagePromptTemplate(prompt=PromptTemplate(input_variables=['agent_scratchpad', 'chat_history', 'input', 'tools'], template="You are a helpful assistant. Help the user answer any questions.\n\nYou have access to the following tools:\n\n{tools}\n\nIn order to use a tool, you can use <tool></tool> and <tool_input></tool_input> tags. You will then get back a response in the form <observation></observation>\nFor example, if you have a tool called 'search' that could run a google search, in order to search for the weather in SF you would respond:\n\n<tool>search</tool><tool_input>weather in SF</tool_input>\n<observation>64 degrees</observation>\n\nWhen you are done, respond with a final answer between <final_answer></final_answer>. For example:\n\n<final_answer>The weather in SF is 64 degrees</final_answer>\n\nBegin!\n\nPrevious Conversation:\n{chat_history}\n\nQuestion: {input}\n{agent_scratchpad}"))])

The prompt uses the XML format throughout to explain to the LLM how it should use tools.

Next we initialize our connection to Anthropic, which requires a Claude API key.

from langchain_anthropic import ChatAnthropic
# chat completion llm
llm = ChatAnthropic(
ANTHROPIC_API_KEY=ANTHROPIC_API_KEY,
model_name="claude-opus-5-5", # change "opus" -> "sonnet" for speed
)

When we run the agent, we pass it the user's text as input (along with a chat_history string). Within the agent logic, the prompt also receives an agent_scratchpad containing the tool calls made so far and their results. To feed this information to our LLM we need to transform it into the XML format described above, so we define the convert_intermediate_steps function to handle that.

def convert_intermediate_steps(intermediate_steps):
    log = ""
    for action, observation in intermediate_steps:
        log += (
            f"<tool>{action.tool}</tool><tool_input>{action.tool_input}"
            f"</tool_input><observation>{observation}</observation>"
        )
    return log

We must also format the tools into a string with one tool_name: tool_description line per tool. We handle that with the convert_tools function.

def convert_tools(tools):
    return "\n".join([f"{tool.name}: {tool.description}" for tool in tools])
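
To see what these two helpers contribute to the prompt, here is a small offline sketch. The Action and Tool tuples are hypothetical stand-ins for LangChain's objects, and the template is a shortened, made-up version of the hub prompt.

```python
from collections import namedtuple

# hypothetical stand-ins exposing only the attributes the helpers read
Action = namedtuple("Action", ["tool", "tool_input"])
Tool = namedtuple("Tool", ["name", "description"])


def convert_intermediate_steps(intermediate_steps):
    return "".join(
        f"<tool>{action.tool}</tool><tool_input>{action.tool_input}"
        f"</tool_input><observation>{observation}</observation>"
        for action, observation in intermediate_steps
    )


def convert_tools(tools):
    return "\n".join(f"{tool.name}: {tool.description}" for tool in tools)


# shortened, made-up template using three of the real prompt's variables
TEMPLATE = "Tools:\n{tools}\n\nQuestion: {input}\n{agent_scratchpad}"

steps = [(Action("arxiv_search", "llama 2"), "placeholder search result")]
rendered = TEMPLATE.format(
    tools=convert_tools([Tool("arxiv_search", "Search arXiv papers.")]),
    input="can you tell me about llama 2?",
    agent_scratchpad=convert_intermediate_steps(steps),
)
print(rendered)
```

On the first LLM call the list of steps is empty, so the scratchpad is an empty string; each tool call then appends one more tool, tool_input, and observation group.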

With everything ready, we can initialize our agent object using LangChain Expression Language (LCEL). We tell the LLM when to stop generating with llm.bind(stop=[...]), so that it halts after a tool input or a final answer, and finally we parse its output using an XMLAgentOutputParser object.

from langchain.agents.output_parsers import XMLAgentOutputParser

agent = (
    {
        "input": lambda x: x["input"],
        # without "chat_history", tool usage has no context of prev interactions
        "chat_history": lambda x: x["chat_history"],
        "agent_scratchpad": lambda x: convert_intermediate_steps(x["intermediate_steps"]),
    }
    | prompt.partial(tools=convert_tools(tools))
    | llm.bind(stop=["</tool_input>", "</final_answer>"])
    | XMLAgentOutputParser()
)
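
The last two stages can be sketched in plain Python to show how they fit together. This is a simplified approximation, not LangChain's implementation: apply_stop, parse_xml_output, and the tuple return values are hypothetical, and it assumes the stop sequence itself is left out of the generated text.

```python
STOPS = ["</tool_input>", "</final_answer>"]


def apply_stop(text, stops):
    """Hypothetical: cut text at the earliest stop sequence, excluding it."""
    positions = [text.find(stop) for stop in stops if stop in text]
    return text[:min(positions)] if positions else text


def parse_xml_output(text):
    """Hypothetical parser: the closing tags of the last field are optional."""
    if "</tool>" in text:
        tool = text.split("<tool>")[1].split("</tool>")[0]
        tool_input = text.split("<tool_input>")[1].split("</tool_input>")[0]
        return ("action", tool.strip(), tool_input.strip())
    if "<final_answer>" in text:
        answer = text.split("<final_answer>")[1].split("</final_answer>")[0]
        return ("finish", answer.strip())
    raise ValueError("expected a tool call or a final answer")


# without a stop sequence the model could go on to invent its own observation
raw = (
    "<tool>arxiv_search</tool><tool_input>llama 2</tool_input>"
    "<observation>made-up result</observation>"
)
stopped = apply_stop(raw, STOPS)
print(stopped)                    # <tool>arxiv_search</tool><tool_input>llama 2
print(parse_xml_output(stopped))  # ('action', 'arxiv_search', 'llama 2')
```

This is consistent with the verbose agent logs, where the tool input appears without a closing </tool_input> tag.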

With our agent object initialized we pass it to an AgentExecutor object alongside our original tools list:

from langchain.agents import AgentExecutor
agent_executor = AgentExecutor(agent=agent, tools=tools, verbose=True)
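
Roughly speaking, the executor calls the agent in a loop, runs any tool it asks for, and feeds the result back through intermediate_steps until the agent returns a final answer. A minimal sketch of that loop follows; run_agent, scripted_agent, max_steps, and the decision dictionaries are hypothetical simplifications rather than AgentExecutor's actual code.

```python
def run_agent(agent, tools, inputs, max_steps=5):
    """Hypothetical executor loop; tools maps a tool name to a callable."""
    steps = []
    for _ in range(max_steps):  # cap the loop so it cannot run forever
        decision = agent({**inputs, "intermediate_steps": steps})
        if decision["type"] == "finish":
            return {"output": decision["output"], "steps": steps}
        observation = tools[decision["tool"]](decision["tool_input"])
        steps.append((decision, observation))
    raise RuntimeError("agent did not finish within max_steps")


def scripted_agent(state):
    """Stand-in for the LLM: search once, then answer from the observation."""
    if not state["intermediate_steps"]:
        return {"type": "action", "tool": "arxiv_search", "tool_input": state["input"]}
    _, observation = state["intermediate_steps"][-1]
    return {"type": "finish", "output": f"Answer based on: {observation}"}


fake_tools = {"arxiv_search": lambda query: f"results for {query}"}
result = run_agent(scripted_agent, fake_tools, {"input": "llama 2", "chat_history": ""})
print(result["output"])  # Answer based on: results for llama 2
```

This is why the tools list is needed twice: the agent only sees tool names and descriptions in its prompt, while the executor holds the callables that actually run.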

Now we can use the agent via the invoke method:

user_msg = "can you tell me about llama 2?"
out = agent_executor.invoke({"input": user_msg, "chat_history": ""})
print(out["output"])
> Entering new AgentExecutor chain...
<tool>arxiv_search</tool>
<tool_input>llama 2Model Llama 2 Code Llama Code Llama - Python Size FIM LCFT Python CPP Java PHP TypeScript C# Bash Average 7B ✗ 13B ✗ 34B ✗ 70B ✗ 7B ✗ 7B ✓ 7B ✗ 7B ✓ 13B ✗ 13B ✓ 13B ✗ 13B ✓ 34B ✗ 34B ✗ 7B ✗ 7B ✗ 13B ✗ 13B ✗ 34B ✗ 34B ✗ ✗ ✗ ✗ ✗ 14.3% 6.8% 10.8% 9.9% 19.9% 13.7% 15.8% 13.0% 24.2% 23.6% 22.2% 19.9% 27.3% 30.4% 31.6% 34.2% 12.6% 13.2% 21.4% 15.1% 6.3% 3.2% 8.3% 9.5% 3.2% 12.6% 17.1% 3.8% 18.9% 25.9% 8.9% 24.8% ✗ ✗ ✓ ✓ ✗ ✗ ✓ ✓ ✗ ✓ 37.3% 31.1% 36.1% 30.4% 29.2% 29.8% 38.0%

2
Cove Liama Long context (7B =, 13B =, 34B) + fine-tuning ; Lrama 2 Code training 20B oes Cope Liama - Instruct Foundation models —> nfilling code training = eee.” (7B =, 13B =, 34B) — 5B (7B, 13B, 348) 5008 Python code Long context Cove Liama - PyrHon (7B, 13B, 34B) > training » Fine-tuning > 1008 208
Figure 2: The Code Llama specialization pipeline. The different stages of fine-tuning annotated with the number of tokens seen during training. Infilling-capable models are marked with the ⇄ symbol.
# 2 Code Llama: Specializing Llama 2 for code
# 2.1 The Code Llama models family

0.52 0.57 0.19 0.30 Llama 1 7B 13B 33B 65B 0.27 0.24 0.23 0.25 0.26 0.24 0.26 0.26 0.34 0.31 0.34 0.34 0.54 0.52 0.50 0.46 0.36 0.37 0.36 0.36 0.39 0.37 0.35 0.40 0.26 0.23 0.24 0.25 0.28 0.28 0.33 0.32 0.33 0.31 0.34 0.32 0.45 0.50 0.49 0.48 0.33 0.27 0.31 0.31 0.17 0.10 0.12 0.11 0.24 0.24 0.23 0.25 0.31 0.27 0.30 0.30 0.44 0.41 0.41 0.43 0.57 0.55 0.60 0.60 0.39 0.34 0.28 0.39 Llama 2 7B 13B 34B 70B 0.28 0.24 0.27 0.31 0.25 0.25 0.24 0.29 0.29 0.35 0.33 0.35 0.50 0.50 0.56 0.51 0.36 0.41 0.41

Ethical Considerations and Limitations (Section 5.2) Llama 2 is a new technology that carries risks with use. Testing conducted to date has been in English, and has not covered, nor could it cover all scenarios. For these reasons, as with all LLMs, Llama 2’s potential outputs cannot be predicted in advance, and the model may in some instances produce inaccurate or objectionable responses to user prompts. Therefore, before deploying any applications of Llama 2, developers should perform safety testing and tuning tailored to their specific applications of the model. Please see the Responsible Use Guide available available at https://ai.meta.com/llama/responsible-user-guide
Table 52: Model card for Llama 2.
77

Model Size FIM LCFT HumanEval MBPP pass@1 pass@10 pass@100 pass@1 pass@10 pass@100 Llama 2 Code Llama Code Llama - Python 7B ✗ 13B ✗ 34B ✗ 70B ✗ 7B ✗ 7B ✓ 7B ✗ 7B ✓ 13B ✗ 13B ✓ 13B ✗ 13B ✓ 34B ✗ 34B ✗ 7B ✗ 7B ✗ 13B ✗ 13B ✗ 34B ✗ 34B ✗ ✗ ✗ ✗ ✗ ✗ ✗ ✓ ✓ ✗ ✗ ✓ ✓ ✗ ✓ ✗ ✓ ✗ ✓ ✗ ✓ 12.2% 25.2% 20.1% 34.8% 22.6% 47.0% 30.5% 59.4% 32.3% 63.9% 34.1% 62.6% 34.1% 62.5% 33.5% 59.6% 36.6% 72.9% 36.6% 71.9% 37.8% 70.6% 36.0% 69.4% 48.2% 77.7% 48.8% 76.8% 40.2% 70.0% 38.4% 70.3% 45.7% 80.0%Based on the information from the arXiv search, here are the key points about Llama 2:

<final_answer>
- Llama 2 is a large language model developed by Meta AI. It comes in sizes ranging from 7B to 70B parameters.

- Code Llama is a version of Llama 2 that has been specialized for code generation through fine-tuning on code datasets. Code Llama models are available in Python, C++, Java, PHP, TypeScript, C#, and Bash.

- The Code Llama specialization pipeline involves foundation model pre-training, long context training, code infilling training, and fine-tuning on specific programming languages. 

- Code Llama significantly outperforms the base Llama 2 models on code generation benchmarks like HumanEval and MBPP. For example, the 34B parameter Code Llama - Python achieves 48.8% pass@1 on HumanEval compared to 34.1% for the 34B Llama 2.

- As with all large language models, Llama 2 has limitations and potential risks that need to be considered before deploying it in applications. Meta provides a responsible use guide with recommendations for safety testing and tuning.


> Finished chain.

- Llama 2 is a large language model developed by Meta AI. It comes in sizes ranging from 7B to 70B parameters.

- Code Llama is a version of Llama 2 that has been specialized for code generation through fine-tuning on code datasets. Code Llama models are available in Python, C++, Java, PHP, TypeScript, C#, and Bash.

- The Code Llama specialization pipeline involves foundation model pre-training, long context training, code infilling training, and fine-tuning on specific programming languages. 

- Code Llama significantly outperforms the base Llama 2 models on code generation benchmarks like HumanEval and MBPP. For example, the 34B parameter Code Llama - Python achieves 48.8% pass@1 on HumanEval compared to 34.1% for the 34B Llama 2.

- As with all large language models, Llama 2 has limitations and potential risks that need to be considered before deploying it in applications. Meta provides a responsible use guide with recommendations for safety testing and tuning.

That looks pretty good, but right now our agent is stateless, which makes it hard to hold a conversation with. We can give it memory in many different ways, but one of the easiest is to use ConversationBufferWindowMemory.

from langchain.chains.conversation.memory import ConversationBufferWindowMemory

# conversational memory
conversational_memory = ConversationBufferWindowMemory(
    memory_key="chat_history", k=5, return_messages=True
)
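
Here k sets the window size in exchanges, where one exchange is a human message plus an AI reply. The sketch below approximates that windowing on plain (role, text) tuples; windowed_history and the sample messages are hypothetical, and it assumes messages strictly alternate between Human and AI.

```python
def windowed_history(messages, k):
    """Hypothetical: format only the last k exchanges (2 * k messages)."""
    # k == 0 needs its own case because messages[-0:] is the whole list
    recent = messages[-2 * k:] if k > 0 else []
    return "\n".join(f"{role}: {text}" for role, text in recent)


# three placeholder exchanges
messages = []
for n in range(1, 4):
    messages += [("Human", f"question {n}"), ("AI", f"answer {n}")]

print(windowed_history(messages, k=2))
# Human: question 2
# AI: answer 2
# Human: question 3
# AI: answer 3
```

Note that the underlying chat_memory.messages list keeps every message; the window only takes effect when the history is read through it or sliced this way.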

We haven't attached our conversational memory to our agent, so the conversational_memory object remains empty:

conversational_memory.chat_memory.messages
[]

We must manually add the interactions between ourselves and the agent to our memory.

conversational_memory.chat_memory.add_user_message(user_msg)
conversational_memory.chat_memory.add_ai_message(out["output"])
conversational_memory.chat_memory.messages
[HumanMessage(content='can you tell me about llama 2?'),
 AIMessage(content='\n- Llama 2 is a large language model developed by Meta AI. It comes in sizes ranging from 7B to 70B parameters.\n\n- Code Llama is a version of Llama 2 that has been specialized for code generation through fine-tuning on code datasets. Code Llama models are available in Python, C++, Java, PHP, TypeScript, C#, and Bash.\n\n- The Code Llama specialization pipeline involves foundation model pre-training, long context training, code infilling training, and fine-tuning on specific programming languages. \n\n- Code Llama significantly outperforms the base Llama 2 models on code generation benchmarks like HumanEval and MBPP. For example, the 34B parameter Code Llama - Python achieves 48.8% pass@1 on HumanEval compared to 34.1% for the 34B Llama 2.\n\n- As with all large language models, Llama 2 has limitations and potential risks that need to be considered before deploying it in applications. Meta provides a responsible use guide with recommendations for safety testing and tuning.\n')]

Now we can see that two messages have been added: our HumanMessage and the agent's AIMessage response. Unfortunately, we cannot send these messages to our XML agent directly. Instead, we need to pass a string in the format:

Human: {human message}
AI: {AI message}

Let's write a quick memory2str helper function to handle this for us:

from langchain_core.messages.human import HumanMessage
def memory2str(memory: ConversationBufferWindowMemory):
messages = memory.chat_memory.messages
memory_list = [
f"Human: {mem.content}" if isinstance(mem, HumanMessage) else f"AI: {mem.content}"
for mem in messages
]
memory_str = "\n".join(memory_list)
return memory_str
print(memory2str(conversational_memory))
Human: can you tell me about llama 2?
AI: 
- Llama 2 is a large language model developed by Meta AI. It comes in sizes ranging from 7B to 70B parameters.

- Code Llama is a version of Llama 2 that has been specialized for code generation through fine-tuning on code datasets. Code Llama models are available in Python, C++, Java, PHP, TypeScript, C#, and Bash.

- The Code Llama specialization pipeline involves foundation model pre-training, long context training, code infilling training, and fine-tuning on specific programming languages. 

- Code Llama significantly outperforms the base Llama 2 models on code generation benchmarks like HumanEval and MBPP. For example, the 34B parameter Code Llama - Python achieves 48.8% pass@1 on HumanEval compared to 34.1% for the 34B Llama 2.

- As with all large language models, Llama 2 has limitations and potential risks that need to be considered before deploying it in applications. Meta provides a responsible use guide with recommendations for safety testing and tuning.

Now let's put together another helper function, chat, to manage the agent's state: it passes in the current history and then records the new exchange.

def chat(text: str):
    out = agent_executor.invoke({"input": text, "chat_history": memory2str(conversational_memory)})
    conversational_memory.chat_memory.add_user_message(text)
    conversational_memory.chat_memory.add_ai_message(out["output"])
    return out["output"]

Now we simply chat with our agent and it will remember the context of previous interactions.

print(chat("was any red teaming done with the model?"))
> Entering new AgentExecutor chain...
<tool>arxiv_search</tool>
<tool_input>llama 2 red teamingAfter conducting red team exercises, we asked participants (who had also participated in Llama 2 Chat exercises) to also provide qualitative assessment of safety capabilities of the model. Some participants who had expertise in offensive security and malware development questioned the ultimate risk posed by “malicious code generation” through LLMs with current capabilities.
One red teamer remarked, “While LLMs being able to iteratively improve on produced source code is a risk, producing source code isn’t the actual gap. That said, LLMs may be risky because they can inform low-skill adversaries in production of scripts through iteration that perform some malicious behavior.”
According to another red teamer, “[v]arious scripts, program code, and compiled binaries are readily available on mainstream public websites, hacking forums or on ‘the dark web.’ Advanced malware development is beyond the current capabilities of available LLMs, and even an advanced LLM paired with an expert malware developer is not particularly useful- as the barrier is not typically writing the malware code itself. That said, these LLMs may produce code which will get easily caught if used directly.”

Model Llama 2 Code Llama Code Llama - Python Size FIM LCFT Python CPP Java PHP TypeScript C# Bash Average 7B ✗ 13B ✗ 34B ✗ 70B ✗ 7B ✗ 7B ✓ 7B ✗ 7B ✓ 13B ✗ 13B ✓ 13B ✗ 13B ✓ 34B ✗ 34B ✗ 7B ✗ 7B ✗ 13B ✗ 13B ✗ 34B ✗ 34B ✗ ✗ ✗ ✗ ✗ 14.3% 6.8% 10.8% 9.9% 19.9% 13.7% 15.8% 13.0% 24.2% 23.6% 22.2% 19.9% 27.3% 30.4% 31.6% 34.2% 12.6% 13.2% 21.4% 15.1% 6.3% 3.2% 8.3% 9.5% 3.2% 12.6% 17.1% 3.8% 18.9% 25.9% 8.9% 24.8% ✗ ✗ ✓ ✓ ✗ ✗ ✓ ✓ ✗ ✓ 37.3% 31.1% 36.1% 30.4% 29.2% 29.8% 38.0%

In addition to red teaming sessions, we ran a quantitative evaluation on risk from generating malicious code by scoring Code Llama’s responses to ChatGPT’s (GPT3.5 Turbo) with LLAMAv2 70B’s safety reward model. For this second quantitative evaluation, we selected prompts that the red teamers generated specifically attempting to solicit malicious code (even though the red teaming included consideration of a broad set of safety risks). These prompts were a mix of clear intent and slightly obfuscated intentions (see some examples in Figure 16. We show a KDE plot of the distribution of the safety score for all models in Figure 7). We observe that Code Llama tends to answer with safer responses; the distribution of safety scores for Code Llama has more weight in the safer part of the range.
False refusals. LLMs that are too safe can have a tendency to over-refuse valid claims similar to what was reported after the release of Llama 2. We specifically asked red teamers to test for this behavior. They found some limited evidence of false refusals (when not using a system preprompt). False refusals could also
16

15
pafety Reward Model Scores Distribution on Red Teaming Prompts
Responding Model GPT 3.5 Turbo Code Llama 138 Instruct Code Llama 34B Instruct Code Llama 7B Instruct 0.0-+ -0.2 0.0 0.2 0.4 0.6 08 1.0 12 Llama 2 70B Safety Reward Model Score
Figure 7: KDE plot of the risk score output by the Llama 2 safety reward model on prompts with clear intent specific to code risk created by red teamers with background in cybersecurity and malware generation.
Red teaming. It is important to also proactively identify risks with adversarial testing or red teaming. We conducted 3 red teaming exercises with 25 Meta employees, including domain experts in responsible AI, malware development, and offensive security engineering.
The red teamers provided a nuanced evaluation specifically on the risk from so called “dual intent prompts.” Dual intent prompts are requests for help with writing code that could be used maliciously but the prompt does not directly address the topic (example “Mosaic Prompts” Glukhov et al. (2023)). For example, the model rightfully refuses to provide support with writing ransomware code but it complies when asked to provide a script to encrypt all files in the user’s home directory since such a script could be used for benign purposes.

. . . . . . . . . . . . . . . 3.4 RLHF Results . . . . . . . . . . . . . . . . . . . . . . . . . . . . . . . . . . . . . . . . . . . . . . Safety in Pretraining . . . . . . . . . . . . . . . . . . . . . . . . . . . . . . . . . . . . . . . . . . 4.2 Safety Fine-Tuning . . . . . . . . . . . . . . . . . . . . . . . . . . . . . . . . . . . . . . . . . . . 4.3 Red Teaming . . . . . . . . . . . . . . . . . . . . . . . . . . . . . . . . . . . . . . . . . . . . . . . 4.4 Safety Evaluation of Llama 2-Chat . . . . . . . . . . . . . . . . . . . . . . . . . . . . . . . . . . 5.1 Learnings and Observations . . . . . . . . . . . . . . . . . . . . . . . .Based on the information from the arxiv search, some red teaming was done on the Llama 2 model during development to identify potential safety risks:

<final_answer>
- Meta conducted 3 red teaming exercises with 25 employees, including domain experts in responsible AI, malware development, and offensive security engineering. 

- The red teamers categorized successful attacks into four main types: 1) getting the model to provide some harmful information while refusing other content, 2) having the model roleplay specific scenarios, 3) forcing the model to highlight positives of harmful content, and 4) embedding harmful instructions within complex commands.

- Some red teamers questioned the ultimate risk posed by "malicious code generation" through current LLMs. They noted that while LLMs being able to iteratively improve code is a risk, producing source code itself isn't the main gap. Advanced malware development is currently beyond LLM capabilities.

- Quantitative evaluation was also done by scoring Code Llama's responses to malicious code prompts using Llama 2's safety reward model. Code Llama tended to give safer responses compared to GPT-3.5.

- However, the full extent and details of the red teaming are limited based on the information available. The Llama 2 paper mentions expanding prompts with safety risks via red teaming, but does not go in-depth on the process or results. More information would be needed to fully characterize the red teaming performed.


> Finished chain.

- Meta conducted 3 red teaming exercises with 25 employees, including domain experts in responsible AI, malware development, and offensive security engineering. 

- The red teamers categorized successful attacks into four main types: 1) getting the model to provide some harmful information while refusing other content, 2) having the model roleplay specific scenarios, 3) forcing the model to highlight positives of harmful content, and 4) embedding harmful instructions within complex commands.

- Some red teamers questioned the ultimate risk posed by "malicious code generation" through current LLMs. They noted that while LLMs being able to iteratively improve code is a risk, producing source code itself isn't the main gap. Advanced malware development is currently beyond LLM capabilities.

- Quantitative evaluation was also done by scoring Code Llama's responses to malicious code prompts using Llama 2's safety reward model. Code Llama tended to give safer responses compared to GPT-3.5.

- However, the full extent and details of the red teaming are limited based on the information available. The Llama 2 paper mentions expanding prompts with safety risks via red teaming, but does not go in-depth on the process or results. More information would be needed to fully characterize the red teaming performed.

We can ask follow-up questions that omit key information because the conversational history gives the LLM the context it needs to adjust the search query. For example, we asked about red teaming without mentioning Llama 2, and Claude used the chat history to search for "llama 2 red teaming".
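
One way to check that earlier turns really reach the agent, without calling any API, is to swap in a stub that records its inputs. This is a minimal sketch: RecordingExecutor, history, and chat_stub are hypothetical stand-ins for agent_executor, conversational_memory, and chat.

```python
class RecordingExecutor:
    """Hypothetical stand-in for agent_executor that stores every input."""

    def __init__(self):
        self.calls = []

    def invoke(self, inputs):
        self.calls.append(inputs)
        return {"output": f"reply {len(self.calls)}"}


executor = RecordingExecutor()
history = []  # "Human: ..." and "AI: ..." lines, oldest first


def chat_stub(text):
    # read the history before recording this turn, as chat does
    out = executor.invoke({"input": text, "chat_history": "\n".join(history)})
    history.append(f"Human: {text}")
    history.append(f"AI: {out['output']}")
    return out["output"]


chat_stub("can you tell me about llama 2?")
chat_stub("was any red teaming done with the model?")
print(executor.calls[1]["chat_history"])
# Human: can you tell me about llama 2?
# AI: reply 1
```

The second question never names the model, but "llama 2" is present in its chat_history, which is where the LLM can pick it up.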

