Claude Cookbook

Retrieval-augmented generation using Pinecone

Connect Claude with Pinecone vector database for retrieval-augmented generation and semantic search.

Alex Albert
@alexalbertt
Published on February 18, 2024

Retrieval-Augmented Generation using Pinecone

This notebook demonstrates how to connect Claude with the data in your Pinecone vector database through a technique called retrieval-augmented generation (RAG). We will cover the following steps:

  1. Embedding a dataset using Voyage AI's embedding model
  2. Uploading the embeddings to a Pinecone index
  3. Retrieving information from the vector database
  4. Using Claude to answer questions with information from the database
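
To see how these four steps fit together before we call any external service, here is a minimal offline sketch. Everything in it is a hypothetical stand-in: a word-count vector replaces Voyage AI's model, a Python list replaces the Pinecone index, and the final step only builds the prompt instead of sending it to Claude.

```python
import math
import re
from collections import Counter

# Assumption: a tiny fixed vocabulary stands in for a real embedding model
TOY_VOCAB = ["science", "kit", "magnet", "doll", "puzzle"]


def toy_embed(text):
    """Step 1: turn text into a word-count vector scaled to unit length."""
    counts = Counter(re.findall(r"[a-z]+", text.lower()))
    vector = [float(counts[word]) for word in TOY_VOCAB]
    norm = math.sqrt(sum(x * x for x in vector)) or 1.0  # avoid dividing by zero
    return [x / norm for x in vector]


# Step 2: "upload" (vector, text) pairs to an in-memory list (made-up products)
toy_docs = ["Wooden puzzle", "Science kit with magnet", "Doll house"]
toy_index = [(toy_embed(doc), doc) for doc in toy_docs]


def toy_retrieve(question, top_k=1):
    """Step 3: rank documents by dot product with the question vector."""
    query = toy_embed(question)
    ranked = sorted(
        toy_index,
        key=lambda item: sum(a * b for a, b in zip(query, item[0])),
        reverse=True,
    )
    return [doc for _, doc in ranked[:top_k]]


def toy_prompt(question):
    """Step 4: place the retrieved text in the prompt a model would answer."""
    context = "\n".join(toy_retrieve(question))
    return f"Context:\n{context}\n\nQuestion: {question}"


print(toy_prompt("Which science gift should I buy?"))
```

Word counts only match exact terms, whereas a trained embedding model can also match texts that share meaning but not vocabulary.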

Setup

First, let's install the necessary libraries and set the API keys this notebook uses. We will need a Claude API key, a free Pinecone API key, and a free Voyage AI API key.

%pip install anthropic datasets pinecone-client voyageai
# Insert your API keys here
ANTHROPIC_API_KEY = "<YOUR_ANTHROPIC_API_KEY>"
PINECONE_API_KEY = "<YOUR_PINECONE_API_KEY>"
VOYAGE_API_KEY = "<YOUR_VOYAGE_API_KEY>"
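
Keys pasted into a notebook are easy to share by accident. One alternative is to read them from environment variables, as in this small sketch. The helper load_keys is hypothetical, and it assumes you export environment variables with the same names as the Python variables.

```python
import os


def load_keys(names, env=None):
    """Hypothetical helper: read the named keys and report any that are unset or empty."""
    env = os.environ if env is None else env
    missing = [name for name in names if not env.get(name)]
    if missing:
        raise RuntimeError(f"Missing environment variables: {', '.join(missing)}")
    return {name: env[name] for name in names}


# Assumption: the environment variables share the names used in this notebook
KEY_NAMES = ["ANTHROPIC_API_KEY", "PINECONE_API_KEY", "VOYAGE_API_KEY"]

# Demonstrate with a placeholder mapping instead of the real environment
placeholder_env = {name: "placeholder" for name in KEY_NAMES}
print(sorted(load_keys(KEY_NAMES, env=placeholder_env)))
```

Calling load_keys(KEY_NAMES) without env reads the real environment and fails early if a key is missing, rather than at the first API call.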

Download the dataset

Now let's download the Amazon products dataset, which has over 10k product descriptions, and load it into a DataFrame.

import pandas as pd
# Download the JSONL file
!wget https://www-cdn.anthropic.com/48affa556a5af1de657d426bcc1506cdf7e2f68e/amazon-products.jsonl
data = []
with open("amazon-products.jsonl") as file:
for line in file:
try:
data.append(eval(line)) # noqa: S307
except (SyntaxError, ValueError):
# Skip malformed lines in the dataset
pass
df = pd.DataFrame(data)
display(df.head())
len(df)
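
The loading loop drops malformed lines silently. If you want to know how many were lost, a loader along these lines can count them. This sketch swaps in json.loads, so it assumes each good line is strict JSON; load_jsonl and the sample rows are hypothetical.

```python
import io
import json


def load_jsonl(lines):
    """Hypothetical helper: parse JSON lines, returning (records, skipped_count)."""
    records, skipped = [], 0
    for line in lines:
        line = line.strip()
        if not line:
            continue  # blank lines are ignored and not counted as malformed
        try:
            records.append(json.loads(line))  # assumption: good lines are strict JSON
        except json.JSONDecodeError:
            skipped += 1
    return records, skipped


# Made-up sample with one malformed line in the middle
sample = io.StringIO('{"text": "Magnet kit"}\nnot json\n{"text": "Atom model"}\n')
records, skipped = load_jsonl(sample)
print(len(records), skipped)  # 2 1
```

An open file object can be passed in place of sample. A large skipped count would suggest the parser does not match the file's format.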

Vector Database

To create our vector database, we first need a free API key from Pinecone. Once we have the key, we can initialize the Pinecone client as follows:

from pinecone import Pinecone
pc = Pinecone(api_key=PINECONE_API_KEY)

Next, we set up our index specification, which defines the cloud provider and region where the index will be deployed. You can find a list of all available providers and regions in the Pinecone documentation.

from pinecone import ServerlessSpec
spec = ServerlessSpec(cloud="aws", region="us-west-2")

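Then, we initialize the index. The index dimension must match the length of the vectors we store in it. We will create the embeddings with Voyage's "voyage-2" model, which returns 1024-dimensional vectors, so we set the dimension to 1024.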

import time

index_name = "amazon-products"
existing_indexes = [index_info["name"] for index_info in pc.list_indexes()]

# check if index already exists (it shouldn't if this is the first run)
if index_name not in existing_indexes:
    # if it does not exist, create the index
    pc.create_index(
        index_name,
        dimension=1024,  # dimensionality of voyage-2 embeddings
        metric="dotproduct",
        spec=spec,
    )
    # wait for index to be initialized
    while not pc.describe_index(index_name).status["ready"]:
        time.sleep(1)

# connect to index
index = pc.Index(index_name)
time.sleep(1)
# view index stats
index.describe_index_stats()

We should see that the new Pinecone index has a total_vector_count of 0, as we haven't added any vectors yet.
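
The index scores matches with the dotproduct metric. For unit-length vectors, the dot product equals cosine similarity; for other vectors, it also grows with vector length. This short sketch shows the difference on made-up 2-dimensional vectors, using hypothetical helper functions.

```python
import math


def dot(a, b):
    """Sum of element-wise products."""
    return sum(x * y for x, y in zip(a, b))


def normalize(v):
    """Scale a non-zero vector to unit length."""
    norm = math.sqrt(dot(v, v))
    return [x / norm for x in v]


def cosine(a, b):
    """Dot product divided by the product of the two lengths."""
    return dot(a, b) / (math.sqrt(dot(a, a)) * math.sqrt(dot(b, b)))


# Made-up vectors, each of length 5
a, b = [3.0, 4.0], [4.0, 3.0]
print(dot(a, b))  # 24.0
print(cosine(a, b))  # 0.96
# After normalizing, the dot product matches the cosine similarity
print(math.isclose(dot(normalize(a), normalize(b)), cosine(a, b)))  # True
```

If you switch embedding models, it is worth checking whether the new vectors are normalized before keeping dotproduct as the metric.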

Embeddings

To get started with Voyage's embeddings, get an API key from Voyage AI.

Now let's set up our Voyage client and create embeddings with the embed method. To learn more about using Voyage embeddings with Claude, see the related notebook in the Claude Cookbook.

import voyageai
vo = voyageai.Client(api_key=VOYAGE_API_KEY)
texts = ["Sample text 1", "Sample text 2"]
result = vo.embed(texts, model="voyage-2", input_type="document")
print(result.embeddings[0])
print(result.embeddings[1])
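
Before uploading anything, it can help to confirm that we got one vector per text and that each vector matches the index dimension of 1024. A minimal sketch of such a check, where check_embeddings is a hypothetical helper and the zero vectors are placeholders for real embeddings:

```python
def check_embeddings(embeddings, texts, expected_dim=1024):
    """Hypothetical helper: raise ValueError if the count or dimension is wrong."""
    if len(embeddings) != len(texts):
        raise ValueError(f"Got {len(embeddings)} embeddings for {len(texts)} texts")
    for i, vector in enumerate(embeddings):
        if len(vector) != expected_dim:
            raise ValueError(
                f"Embedding {i} has dimension {len(vector)}, expected {expected_dim}"
            )
    return True


# Placeholder vectors standing in for result.embeddings
fake_texts = ["Sample text 1", "Sample text 2"]
fake_embeddings = [[0.0] * 1024, [0.0] * 1024]
print(check_embeddings(fake_embeddings, fake_texts))  # True
```

In the notebook, the equivalent call would be check_embeddings(result.embeddings, texts).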

Uploading data to the Pinecone index

With our embedding model set up, we can now take our product descriptions, embed them, and upload the embeddings to the Pinecone index.

from time import sleep
from tqdm.auto import tqdm
descriptions = df["text"].tolist()
batch_size = 100 # how many embeddings we create and insert at once
for i in tqdm(range(0, len(descriptions), batch_size)):
# find end of batch
i_end = min(len(descriptions), i + batch_size)
descriptions_batch = descriptions[i:i_end]
# create embeddings (try-except added to avoid RateLimitError. Voyage currently allows 300/requests per minute.)
done = False
while not done:
try:
res = vo.embed(descriptions_batch, model="voyage-2", input_type="document")
done = True
except Exception:
sleep(5)
embeds = [record for record in res.embeddings]
# create unique IDs for each text
ids_batch = [f"description_{idx}" for idx in range(i, i_end)]
# Create metadata dictionaries for each text
metadata_batch = [{"description": description} for description in descriptions_batch]
to_upsert = list(zip(ids_batch, embeds, metadata_batch, strict=False))
# upsert to Pinecone
index.upsert(vectors=to_upsert)
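
The upload loop waits a fixed five seconds between retries. A common alternative is exponential backoff with jitter, which doubles the wait after each failure. The sketch below shows one way to write it; call_with_backoff, its default values, and the flaky function are all hypothetical.

```python
import random
import time


def call_with_backoff(fn, max_attempts=5, base_delay=1.0, wait=time.sleep):
    """Hypothetical helper: call fn(), retrying with exponentially growing delays."""
    for attempt in range(max_attempts):
        try:
            return fn()
        except Exception:
            if attempt == max_attempts - 1:
                raise  # out of attempts: re-raise the last error
            delay = base_delay * 2**attempt  # 1s, 2s, 4s, ... with the default base
            wait(delay + random.uniform(0, base_delay))  # jitter spreads out retries


# Made-up function that fails twice and then succeeds
calls = []


def flaky():
    calls.append(1)
    if len(calls) < 3:
        raise RuntimeError("simulated rate limit")
    return "ok"


waits = []  # record the delays instead of actually sleeping
print(call_with_backoff(flaky, wait=waits.append), len(waits))  # ok 2
```

To use it for the upload, wrap the vo.embed call in a lambda and pass it as fn. Catching only the client's rate-limit error, rather than every Exception, would avoid retrying failures such as an invalid API key.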

Making queries

With our index populated, we can start making queries to get results. We can take a natural language question, embed it, and query it against the index to return semantically similar product descriptions.

USER_QUESTION = (
"I want to get my daughter more interested in science. What kind of gifts should I get her?"
)
question_embed = vo.embed([USER_QUESTION], model="voyage-2", input_type="query")
results = index.query(vector=question_embed.embeddings, top_k=5, include_metadata=True)
results
{'matches': [{'id': 'description_1771',
              'metadata': {'description': 'Product Name: Scientific Explorer '
                                          'My First Science Kids Science '
                                          'Experiment Kit\n'
                                          '\n'
                                          'About Product: Experiments to spark '
                                          'creativity and curiosity | Grow '
                                          'watery crystals, create a rainbow '
                                          'in a plate, explore the science of '
                                          'color and more | Represents STEM '
                                          '(Science, Technology, Engineering, '
                                          'Math) principles – open ended toys '
                                          'to construct, engineer, explorer '
                                          'and experiment | Includes cross '
                                          'linked polyacrylamide, 3 color '
                                          'tablets, 3 mixing cups, 3 test '
                                          'tubes, caps and stand, pipette, '
                                          'mixing tray, magnifier and '
                                          'instructions | Recommended for '
                                          'children 4 years of age and older '
                                          'with adult supervision\n'
                                          '\n'
                                          'Categories: Toys & Games | Learning '
                                          '& Education | Science Kits & Toys'},
              'score': 0.772703767,
              'values': []},
             {'id': 'description_3133',
              'metadata': {'description': 'Product Name: Super Science Magnet '
                                          'Kit.\n'
                                          '\n'
                                          'About Product: \n'
                                          '\n'
                                          'Categories: Toys & Games | Learning '
                                          '& Education | Science Kits & Toys'},
              'score': 0.765997052,
              'values': []},
             {'id': 'description_1792',
              'metadata': {'description': 'Product Name: BRIGHT Atom Model - '
                                          'Student\n'
                                          '\n'
                                          'About Product: \n'
                                          '\n'
                                          'Categories: Toys & Games | Learning '
                                          '& Education | Science Kits & Toys'},
              'score': 0.765654,
              'values': []},
             {'id': 'description_1787',
              'metadata': {'description': 'Product Name: Thames & Kosmos '
                                          'Biology Genetics and DNA\n'
                                          '\n'
                                          'About Product: Learn the basics of '
                                          'genetics and DNA. | Assemble a '
                                          'model to see the elegant '
                                          'double-stranded Helical structure '
                                          "of DNA. | A parents' Choice Gold "
                                          'award winner | 20 experiments in '
                                          'the 48 page full color experiment '
                                          'manual and learning guide\n'
                                          '\n'
                                          'Categories: Toys & Games | Learning '
                                          '& Education | Science Kits & Toys'},
              'score': 0.765174091,
              'values': []},
             {'id': 'description_120',
              'metadata': {'description': 'Product Name: Educational Insights '
                                          "Nancy B's Science Club Binoculars "
                                          'and Wildlife Activity Journal\n'
                                          '\n'
                                          'About Product: From bird search and '
                                          'ecosystem challenges to creative '
                                          'writing and drawing exercises, this '
                                          'set is perfect for the nature lover '
                                          'in your life! | Includes 4x '
                                          'magnification binoculars and '
                                          '22-page activity journal packed '
                                          'with scientific activities! | '
                                          'Binoculars are lightweight, yet '
                                          'durable. | Supports STEM learning, '
                                          'providing hands-on experience with '
                                          'a key scientific tool. | Great '
                                          'introductory tool for young '
                                          'naturalists on-the-go! | Part of '
                                          "the Nancy B's Science Club line, "
                                          'designed to encourage scientific '
                                          'confidence. | Winner of the '
                                          "Parents' Choice Recommended Award. "
                                          '| Scientific experience designed '
                                          'specifically for kids ages 8-11.\n'
                                          '\n'
                                          'Categories: Electronics | Camera & '
                                          'Photo | Binoculars & Scopes | '
                                          'Binoculars'},
              'score': 0.765075564,
              'values': []}],
 'namespace': '',
 'usage': {'read_units': 6}}
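
The raw response is verbose, so a compact view of ID, score, and product name can make it easier to scan. This is a minimal sketch: summarize_matches is a hypothetical helper, and it assumes every description begins with a "Product Name: " line, as the matches returned here do.

```python
def summarize_matches(matches):
    """Hypothetical helper: return (id, rounded score, product name) per match."""
    rows = []
    for match in matches:
        # Assumption: the first line has the form "Product Name: <name>"
        first_line = match["metadata"]["description"].split("\n", 1)[0]
        name = first_line.removeprefix("Product Name: ")
        rows.append((match["id"], round(match["score"], 4), name))
    return rows


# Two matches from the query output, with descriptions shortened
sample_matches = [
    {
        "id": "description_3133",
        "score": 0.765997052,
        "metadata": {"description": "Product Name: Super Science Magnet Kit.\n\nAbout Product: "},
    },
    {
        "id": "description_1792",
        "score": 0.765654,
        "metadata": {"description": "Product Name: BRIGHT Atom Model - Student\n\nAbout Product: "},
    },
]

for row in summarize_matches(sample_matches):
    print(row)
```

Passing results.matches in place of sample_matches should summarize the live query.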

These results are relevant, but a single query only covers one region of the embedding space. Using Claude, we can generate several search keywords from the user's question and query the index once per keyword. This gives us a wider, more diverse set of relevant product descriptions.

import anthropic

client = anthropic.Anthropic(api_key=ANTHROPIC_API_KEY)


def get_completion(prompt):
    completion = client.completions.create(
        model="claude-2.1",
        prompt=prompt,
        max_tokens_to_sample=1024,
    )
    return completion.completion


def create_keyword_prompt(question):
    return f"""\n\nHuman: Given a question, generate a list of 5 very diverse search keywords that can be used to search for products on Amazon.
The question is: {question}
Output your keywords as a JSON that has one property "keywords" that is a list of strings. Only output valid JSON.\n\nAssistant:{{"""
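
get_completion uses the legacy Text Completions API, which takes a single Human/Assistant prompt string. If you are working with a model served through the Messages API instead, a rough equivalent might look like the sketch below. The name get_message_completion is hypothetical, and the model name is left as a parameter for you to fill in.

```python
def get_message_completion(client, prompt, model, max_tokens=1024):
    """Hypothetical helper: send one user turn through the Messages API."""
    response = client.messages.create(
        model=model,  # assumption: the caller supplies a model available to them
        max_tokens=max_tokens,
        messages=[{"role": "user", "content": prompt}],
    )
    # The response content is a list of blocks; keep and join the text blocks
    return "".join(block.text for block in response.content if block.type == "text")
```

With this variant, the prompt should be plain text without the Human: and Assistant: markers. Because nothing is prefilled, a JSON reply would include its own opening brace.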

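With our Anthropic client set up and our prompt created, we can now generate keywords from the question. We ask for the keywords as a JSON object so we can easily parse them from Claude's output. The prompt already ends with the opening brace of that object, so Claude continues from there and we add the brace back before parsing.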

import json

keyword_json = "{" + get_completion(create_keyword_prompt(USER_QUESTION))
print(keyword_json)

# Extract the keywords from the JSON
data = json.loads(keyword_json)
keywords_list = data["keywords"]
print(keywords_list)
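
json.loads raises an error if the model adds any text after the closing brace. A more tolerant parser can read just the first JSON object and check its shape, as in this sketch. The helper parse_keywords and the sample completion are hypothetical.

```python
import json


def parse_keywords(completion):
    """Hypothetical helper: parse a completion whose opening brace was prefilled."""
    # raw_decode reads one JSON value from the start and ignores whatever follows
    parsed, _ = json.JSONDecoder().raw_decode("{" + completion)
    keywords = parsed.get("keywords")
    if not isinstance(keywords, list) or not all(isinstance(k, str) for k in keywords):
        raise ValueError('Expected "keywords" to be a list of strings')
    return keywords


# Made-up completion with extra text after the JSON object
sample_completion = '"keywords": ["science kit", "telescope"]}\nHope this helps!'
print(parse_keywords(sample_completion))  # ['science kit', 'telescope']
```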

Now that our keywords are in a list, let's embed each one, query it against the index, and collect the 3 most relevant product descriptions per keyword.

results_list = []
for keyword in keywords_list:
# get the embeddings for the keywords
query_embed = vo.embed([keyword], model="voyage-2", input_type="query")
# search for the embeddings in the Pinecone index
search_results = index.query(vector=query_embed.embeddings, top_k=3, include_metadata=True)
# append the search results to the list
for search_result in search_results.matches:
results_list.append(search_result["metadata"]["description"])
print(len(results_list))
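
Different keywords can return the same product, so results_list may contain duplicates. One way to handle this is to merge the matches by ID and keep the best score for each, as sketched below. The helper merge_matches and the sample matches are hypothetical.

```python
def merge_matches(match_lists):
    """Hypothetical helper: deduplicate by ID and return descriptions, best score first."""
    best = {}
    for matches in match_lists:
        for match in matches:
            current = best.get(match["id"])
            # keep the match if the ID is new or this score beats the stored one
            if current is None or match["score"] > current["score"]:
                best[match["id"]] = match
    ranked = sorted(best.values(), key=lambda m: m["score"], reverse=True)
    return [m["metadata"]["description"] for m in ranked]


def make_match(match_id, score, description):
    """Build a made-up match with the same fields as a query result."""
    return {"id": match_id, "score": score, "metadata": {"description": description}}


# "a" is returned by both keywords but should appear only once
first_keyword = [make_match("a", 0.70, "Magnet kit"), make_match("b", 0.75, "Atom model")]
second_keyword = [make_match("a", 0.80, "Magnet kit"), make_match("c", 0.60, "Binoculars")]
print(merge_matches([first_keyword, second_keyword]))  # ['Magnet kit', 'Atom model', 'Binoculars']
```

Scores from different keyword queries are only roughly comparable, so the merged order is best treated as a heuristic.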

Answering with Claude

Now that we have a list of product descriptions, let's format them with a search-results template Claude has been trained on and pass them into a second prompt that asks the user's question.

# Formatting search results
def format_results(extracted: list[str]) -> str:
    result = "\n".join(
        [
            f'<item index="{i + 1}">\n<page_content>\n{r}\n</page_content>\n</item>'
            for i, r in enumerate(extracted)
        ]
    )
    return f"\n<search_results>\n{result}\n</search_results>"


def create_answer_prompt(results_list, question):
    return f"""\n\nHuman: {format_results(results_list)} Using the search results provided within the <search_results></search_results> tags, please answer the following question <question>{question}</question>. Do not reference the search results in your answer.\n\nAssistant:"""
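
To preview what the template looks like once rendered, this standalone sketch applies the same layout to two made-up descriptions. The function preview_results is a hypothetical copy of the formatting logic, included only so the snippet runs by itself.

```python
def preview_results(descriptions):
    """Hypothetical copy of the search-results layout, numbering items from 1."""
    items = "\n".join(
        f'<item index="{i}">\n<page_content>\n{text}\n</page_content>\n</item>'
        for i, text in enumerate(descriptions, start=1)
    )
    return f"\n<search_results>\n{items}\n</search_results>"


# Made-up descriptions; each one is wrapped in its own numbered item
preview = preview_results(["Magnet kit", "Atom model"])
print(preview)
```

The tags mark where each description starts and ends, which keeps the retrieved text separate from the instructions and the question.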

Finally, let's ask the user's original question and get our answer from Claude.

answer = get_completion(create_answer_prompt(results_list, USER_QUESTION))
print(answer)

To get your daughter more interested in science, I would recommend getting her an age-appropriate science kit or set that allows for hands-on exploration and experimentation. For example, for a younger child you could try a beginner chemistry set, magnet set, or crystal growing kit. For an older child, look for kits that tackle more advanced scientific principles like physics, engineering, robotics, etc. The key is choosing something that sparks her natural curiosity and lets her actively investigate concepts through activities, observations, and discovery. Supplement the kits with science books, museum visits, documentaries, and conversations about science she encounters in everyday life. Making science fun and engaging is crucial for building her interest.