Claude Cookbook

Using the Wolfram Alpha LLM API as a tool with Claude

Integrate the Wolfram Alpha LLM API as a tool Claude can call to answer computational queries.

Alex Albert
@alexalbertt
Published on April 3, 2024

In this recipe, we'll show you how to integrate the Wolfram Alpha LLM API as a tool for Claude. Claude decides what to ask, our code sends that query to the Wolfram Alpha API, and Claude uses the computed response to answer the user's question.

Step 1: Set up the environment

First, let's install the required libraries and set up the Claude API client. We also need an App ID to call Wolfram Alpha. You can sign up with Wolfram Alpha and create a new App ID for this project for free.

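# Install the dependencies first: pip install anthropic requests
import json
import urllib.parse

import requests
from anthropic import Anthropic

# The client reads your API key from the ANTHROPIC_API_KEY environment variable
client = Anthropic()

# Replace 'YOUR_APP_ID' with your actual Wolfram Alpha App ID
WOLFRAM_APP_ID = "YOUR_APP_ID"
MODEL_NAME = "claude-haiku-5-5"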
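
Hard-coding the App ID is fine for a quick experiment, but it is easy to commit by accident. Here is a minimal sketch of one alternative, assuming you export the ID in an environment variable. The variable name WOLFRAM_APP_ID and the load_app_id helper are hypothetical choices for this example, not part of the Wolfram Alpha or Anthropic APIs.

```python
import os


def load_app_id(env=None, name="WOLFRAM_APP_ID"):
    """Hypothetical helper: return the App ID or fail with a clear message."""
    # Assumption: the App ID is stored in an environment variable called `name`
    env = os.environ if env is None else env
    value = env.get(name, "").strip()
    # Treat a missing value and the unedited placeholder as the same mistake
    if not value or value == "YOUR_APP_ID":
        raise RuntimeError(f"Set {name} to your Wolfram Alpha App ID")
    return value
```

With this helper, the assignment becomes WOLFRAM_APP_ID = load_app_id(), and a missing ID fails at startup instead of surfacing later as an API error.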

Step 2: Define the Wolfram Alpha LLM API tool

We'll define a tool that allows Claude to send queries to the Wolfram Alpha LLM API and receive the computed response.

import urllib.parse

import requests


def wolfram_alpha_query(query):
    # URL-encode the query
    encoded_query = urllib.parse.quote(query)

    # Make a request to the Wolfram Alpha LLM API
    url = (
        f"https://www.wolframalpha.com/api/v1/llm-api?input={encoded_query}&appid={WOLFRAM_APP_ID}"
    )
    response = requests.get(url, timeout=30)

    if response.status_code == 200:
        return response.text
    else:
        return f"Error: {response.status_code}: {response.text}"


tools = [
    {
        "name": "wolfram_alpha",
        "description": "A tool that allows querying the Wolfram Alpha knowledge base. Useful for mathematical calculations, scientific data, and general knowledge questions.",
        "input_schema": {
            "type": "object",
            "properties": {
                "search_query": {
                    "type": "string",
                    "description": "The query to send to the Wolfram Alpha API.",
                }
            },
            "required": ["search_query"],
        },
    }
]

The wolfram_alpha_query function takes a query, URL-encodes it, and sends it to the Wolfram Alpha LLM API along with your App ID. It returns the response text when the API answers with HTTP status 200, and otherwise returns an error message containing the status code and response body.
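
The encoding step matters for math queries, because characters such as + and & have special meanings in a query string. This small sketch builds the same URL with the standard library's urlencode instead of string formatting, then parses it back to show the difference. The build_query_url helper and the DEMO App ID are made up for illustration, and no request is sent.

```python
from urllib.parse import parse_qs, quote, urlencode, urlsplit

BASE_URL = "https://www.wolframalpha.com/api/v1/llm-api"


def build_query_url(query, app_id):
    """Hypothetical helper: percent-encode both parameters into the request URL."""
    params = {"input": query, "appid": app_id}
    # quote_via=quote encodes spaces as %20, like urllib.parse.quote does
    return f"{BASE_URL}?{urlencode(params, quote_via=quote)}"


url = build_query_url("2+2", "DEMO")  # "DEMO" is a placeholder App ID

# Encoded: the plus sign survives the round trip
print(parse_qs(urlsplit(url).query)["input"])  # ['2+2']

# Not encoded: a standard query-string parser reads the plus sign as a space
print(parse_qs("input=2+2")["input"])  # ['2 2']
```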

We then define the wolfram_alpha tool with an input schema that requires a single string property, search_query.
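
To see what that schema accepts, here is a rough sketch of a check you could run on Claude's tool input before calling the API. The check_tool_input helper is hypothetical and covers only the required-property and string-type rules this tool uses; it is not a full JSON Schema validator.

```python
INPUT_SCHEMA = {
    "type": "object",
    "properties": {"search_query": {"type": "string"}},
    "required": ["search_query"],
}


def check_tool_input(tool_input, schema):
    """Hypothetical helper: return a list of problems (empty means valid)."""
    if not isinstance(tool_input, dict):
        return ["input must be an object"]
    # Every required property must be present
    problems = [
        f"missing required property: {key}"
        for key in schema.get("required", [])
        if key not in tool_input
    ]
    # Assumption: only string-typed properties need checking for this tool
    for key, spec in schema["properties"].items():
        if key in tool_input and spec["type"] == "string":
            if not isinstance(tool_input[key], str):
                problems.append(f"{key} must be a string")
    return problems


print(check_tool_input({"search_query": "square root of 1764"}, INPUT_SCHEMA))  # []
print(check_tool_input({"query": "square root of 1764"}, INPUT_SCHEMA))
# ['missing required property: search_query']
```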

Step 3: Interact with Claude

Now, let's see how Claude can interact with the Wolfram Alpha tool to answer user questions.

def process_tool_call(tool_name, tool_input):
    # Dispatch Claude's tool request to the matching Python function
    if tool_name == "wolfram_alpha":
        return wolfram_alpha_query(tool_input["search_query"])
    raise ValueError(f"Unknown tool: {tool_name}")


def chat_with_claude(user_message):
    print(f"\n{'=' * 50}\nUser Message: {user_message}\n{'=' * 50}")

    prompt = f"""Here is a question: {user_message}. Please use the Wolfram Alpha tool to answer it. Do not reflect on the quality of the returned search results in your response."""

    # First request: Claude either answers directly or asks to use the tool
    message = client.messages.create(
        model=MODEL_NAME,
        max_tokens=4096,
        tools=tools,
        messages=[{"role": "user", "content": prompt}],
    )

    print("\nInitial Response:")
    print(f"Stop Reason: {message.stop_reason}")
    print(f"Content: {message.content}")

    if message.stop_reason == "tool_use":
        # Handle the first tool call in the response
        tool_use = next(block for block in message.content if block.type == "tool_use")
        tool_name = tool_use.name
        tool_input = tool_use.input

        print(f"\nTool Used: {tool_name}")
        print("Tool Input:")
        print(json.dumps(tool_input, indent=2))

        tool_result = process_tool_call(tool_name, tool_input)

        print("\nTool Result:")
        print(json.dumps(tool_result, indent=2))

        # Second request: replay the conversation and attach the tool result,
        # matched to the tool call by its id
        response = client.messages.create(
            model=MODEL_NAME,
            max_tokens=2000,
            tools=tools,
            messages=[
                {"role": "user", "content": prompt},
                {"role": "assistant", "content": message.content},
                {
                    "role": "user",
                    "content": [
                        {
                            "type": "tool_result",
                            "tool_use_id": tool_use.id,
                            "content": str(tool_result),
                        }
                    ],
                },
            ],
        )

        print("\nResponse:")
        print(f"Stop Reason: {response.stop_reason}")
        print(f"Content: {response.content}")
    else:
        # Claude answered without calling the tool
        response = message

    # Use the first text block as the final answer
    final_response = None
    for block in response.content:
        if block.type == "text":
            final_response = block.text
            break

    print(f"\nFinal Response: {final_response}")
    return final_response
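
chat_with_claude handles only the first tool_use block and makes a single round trip. If Claude requests several queries at once, or needs a follow-up query, one way to generalize is to loop until it stops asking for tools. The sketch below does that under a few assumptions: run_tool_loop and max_turns are hypothetical names, and scripted replies stand in for the real API so the example runs offline.

```python
from types import SimpleNamespace as NS


def run_tool_loop(create, run_tool, prompt, max_turns=5):
    """Hypothetical helper: call `create` until the model stops requesting tools."""
    messages = [{"role": "user", "content": prompt}]
    for _ in range(max_turns):
        response = create(messages=messages)
        if response.stop_reason != "tool_use":
            # No more tool calls: join the text blocks into the final answer
            return "".join(b.text for b in response.content if b.type == "text")
        messages.append({"role": "assistant", "content": response.content})
        # Return one tool_result per tool_use block, matched by id
        results = [
            {
                "type": "tool_result",
                "tool_use_id": block.id,
                "content": str(run_tool(block.name, block.input)),
            }
            for block in response.content
            if block.type == "tool_use"
        ]
        messages.append({"role": "user", "content": results})
    raise RuntimeError("Too many tool-use turns")


# These scripted replies mimic the shape of real API responses
replies = iter([
    NS(stop_reason="tool_use", content=[
        NS(type="tool_use", id="toolu_011CkyJcwahqGaL513uFhdYJ", name="wolfram_alpha",
           input={"search_query": "square root of 1764"}),
    ]),
    NS(stop_reason="end_turn", content=[NS(type="text", text="42")]),
])

answer = run_tool_loop(
    create=lambda messages: next(replies),
    run_tool=lambda name, tool_input: "Result:\n42",
    prompt="Calculate the square root of 1764.",
)
print(answer)  # 42
```

To try it against the real API, you could pass functools.partial(client.messages.create, model=MODEL_NAME, max_tokens=4096, tools=tools) as create and process_tool_call as run_tool. The max_turns cap keeps a model that keeps requesting tools from looping forever.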

Step 4: Try it out!

Let's try giving Claude a few example questions now that it has access to Wolfram Alpha.

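# Example usage. chat_with_claude prints its final response and also returns it,
# so each answer appears twice in the output.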
print(chat_with_claude("What are the 5 largest countries in the world by population?"))
print(chat_with_claude("Calculate the square root of 1764."))
print(chat_with_claude("What is the distance between Earth and Mars?"))
==================================================
User Message: What are the 5 largest countries in the world by population?
==================================================

Initial Response:
Stop Reason: tool_use
Content: [ContentBlock(text='<thinking>\nThe query "What are the 5 largest countries in the world by population?" can be answered well using the wolfram_alpha tool, which has knowledge about countries and populations. The search_query parameter is the only required parameter, and the query text provided by the user can be used directly as the search_query value without any additional information needed. \n</thinking>', type='text'), ContentBlockToolUse(id='toolu_01VCQ5xAzMNdyXYsepbSAJLY', input={'search_query': 'What are the 5 largest countries in the world by population?'}, name='wolfram_alpha', type='tool_use')]

Tool Used: wolfram_alpha
Tool Input:
{
  "search_query": "What are the 5 largest countries in the world by population?"
}

Tool Result:
"Query:\n\"What are the 5 largest countries in the world by population?\"\n\nInput interpretation:\n5 largest countries | by population\nin all countries, dependencies, and territories\n\nResult:\n1 | India | 1.43 billion people | \n2 | China | 1.43 billion people | \n3 | United States | 340 million people | \n4 | Indonesia | 278 million people | \n5 | Pakistan | 241 million people | \n\nNames:\n | full name | full native name\nIndia | Republic of India | Bh\u0101rat\u012bya Ga\u1e47ar\u0101jya\nChina | People's Republic of China | Zhonghua Renmin Gongheguo\nUnited States | United States of America | \nIndonesia | Republic of Indonesia | Republik Indonesia\nPakistan | Islamic Republic of Pakistan | Isl\u0101m\u012b Jumh\u016br\u012b-ye P\u0101kist\u0101n\n\nFlags:\nimage: https://www6b3.wolframalpha.com/Calculate/MSP/MSP2444241bhh00e1he97fd0000383004g53722f9bd?MSPStoreType=image/png&s=14\nWolfram Language code: Dataset[EntityValue[{Entity[\"Country\", \"India\"], Entity[\"Country\", \"China\"], Entity[\"Country\", \"UnitedStates\"], Entity[\"Country\", \"Indonesia\"], Entity[\"Country\", \"Pakistan\"]}, EntityProperty[\"Country\", \"Flag\"], \"EntityAssociation\"]]\n\nLocations:\nimage: https://www6b3.wolframalpha.com/Calculate/MSP/MSP2445241bhh00e1he97fd00002684a23aaahea47d?MSPStoreType=image/png&s=14\n\nGeographic properties:\ntotal area | total | 9.736 million mi^2 (square miles)\n | largest | 3.719 million mi^2 (square miles) (world rank: 3rd) (United States)\n | smallest | 307374 mi^2 (square miles) (world rank: 36th) (Pakistan)\nland area | total | 9.283 million mi^2 (square miles)\n | largest | 3.601 million mi^2 (square miles) (world rank: 2nd) (China)\n | smallest | 297637 mi^2 (square miles) (world rank: 36th) (Pakistan)\ncontinent | all | Asia | North America\n\nDemographics:\npopulation | total | 3.71 billion people\n | highest | 1.43 billion people (world rank: 1st) (2023 estimate) (India)\n | lowest | 241 million people (world rank: 5th) (2023 
estimate) (Pakistan)\npopulation density | average | 390 people/mi^2\n | median | 385 people/mi^2\n | highest | 1226 people/mi^2 (world rank: 31st) (2021 estimate) (India)\n | lowest | 95.4 people/mi^2 (world rank: 183rd) (2021 estimate) (United States)\npopulation growth | average | 0.455 %/yr\n | median | 0.631 %/yr\n | highest | 1.83 %/yr (world rank: 56th) (2021 estimate) (Pakistan)\n | lowest | 0.004 %/yr (world rank: 188th) (2021 estimate) (China)\nlife expectancy | mean | 73 yr\n | median | 71.9 yr\n | highest | 78.9 yr (world rank: 66th) (2020 estimate) (United States)\n | lowest | 67.4 yr (world rank: 186th) (2020 estimate) (Pakistan)\nmedian age | median | 29.4 yr\n | highest | 37.9 yr (world rank: 70th) (2021 estimate) (China)\n | lowest | 20.2 yr (world rank: 191st) (2021 estimate) (Pakistan)\n\nCapital cities:\nIndia | New Delhi, Delhi\nChina | Beijing\nUnited States | Washington, District of Columbia\nIndonesia | Jakarta\nPakistan | Islamabad, F.C.T.\n\nEconomic properties:\nGDP | total | $48.51 trillion per year\n | median | $3.385 trillion per year\n | highest | $25.46 trillion per year (world rank: 1st) (2022 estimates) (United States)\n | lowest | $376.5 billion per year (world rank: 43rd) (2022 estimates) (Pakistan)\nGDP at parity | total | $73.22 trillion per year\n | median | $11.87 trillion per year\n | highest | $30.33 trillion per year (world rank: 1st) (2022 estimates) (China)\n | lowest | $1.518 trillion per year (world rank: 22nd) (2022 estimates) (Pakistan)\nreal GDP | total | $41.72 trillion per year\n | median | $2.955 trillion per year\n | highest | $20.95 trillion per year (world rank: 1st) (2022 estimates) (United States)\n | lowest | $362.2 billion per year (world rank: 37th) (2022 estimates) (Pakistan)\nGDP per capita | average | $13203 per year per person\n | median | $4788 per year per person\n | highest | $76399 per year per person (world rank: 12th) (2022 estimates) (United States)\n | lowest | $1597 per year per person (world 
rank: 197th) (2022 estimates) (Pakistan)\nGDP real growth | mean | +4.71% per year\n | median | +5.309% per year\n | highest | +7.003% per year (world rank: 38th) (2022 estimates) (India)\n | lowest | +2.062% per year (world rank: 157th) (2022 estimates) (United States)\nGini index | median | 0.371\n | highest | 0.398 (world rank: 102nd) (2018, 2020, 2021, and 2022 estimates) (United States)\n | lowest | 0.296 (world rank: 24th) (2018, 2020, 2021, and 2022 estimates) (Pakistan)\n | distribution | \nconsumer price inflation | mean | +8.15% per year\n | median | +6.7% per year\n | highest | +19.87% per year (world rank: 21st) (2022 estimates) (Pakistan)\n | lowest | +1.97% per year (world rank: 175th) (2022 estimates) (China)\n\nEmployment:\nunemployment rate | mean | 5.16%\n | median | 4.89%\n | highest | 7.33% (world rank: 74th highest) (2022 estimates) (India)\n | lowest | 3.55% (world rank: 162nd highest) (2022 estimates) (Indonesia)\nlong-term unemployment rate | mean | 1.57%\n | median | 1.42%\n | highest | 3.18% (world rank: 44th highest) (2010 and 2014 estimates) (India)\n | lowest | 0.127% (world rank: 111th highest) (2010 and 2014 estimates) (Pakistan)\nlabor force | highest | 781.8 million people (58.24% of population) (world rank: 1st) (2022 estimates) (China)\n | lowest | 78.91 million people (35.22% of population) (world rank: 6th) (2022 estimates) (Pakistan)\n | distribution | \neconomically active children | median | 3.7%\n | highest | 13% (world rank: 50th) (2010, 2011, and 2012 estimates) (Pakistan)\n | lowest | 1.7% (world rank: 90th) (2010, 2011, and 2012 estimates) (India)\n\nUN Human Development Index:\n | India | China | United States | Indonesia | Pakistan\nhealth | 0.743 (world rank: 131st) | 0.861 (world rank: 58th) | 0.911 (world rank: 36th) | 0.755 (world rank: 126th) | 0.713 (world rank: 137th)\neducation | 0.535 (world rank: 131st) | 0.631 (world rank: 108th) | 0.9 (world rank: 8th) | 0.622 (world rank: 112th) | 0.395 (world rank: 
169th)\nliving standards | 0.61 (world rank: 126th) | 0.739 (world rank: 82nd) | 0.948 (world rank: 11th) | 0.696 (world rank: 103rd) | 0.592 (world rank: 133rd)\ntotal | 0.624 (world rank: 131st) | 0.738 (world rank: 90th) | 0.92 (world rank: 10th) | 0.689 (world rank: 113th) | 0.55 (world rank: 147th)\n(2015 estimate)\n\nWikipedia page hits history:\nimage: https://www6b3.wolframalpha.com/Calculate/MSP/MSP2448241bhh00e1he97fd00006a6g1ee3gbhghh18?MSPStoreType=image/png&s=14\n\nWolfram|Alpha website result for \"What are the 5 largest countries in the world by population?\":\nhttps://www6b3.wolframalpha.com/input?i=What+are+the+5+largest+countries+in+the+world+by+population%3F"

Response:
Stop Reason: end_turn
Content: [ContentBlock(text='According to Wolfram Alpha, the 5 largest countries in the world by population are:\n\n1. India - 1.43 billion people\n2. China - 1.43 billion people \n3. United States - 340 million people\n4. Indonesia - 278 million people\n5. Pakistan - 241 million people\n\nTogether these 5 countries account for about 3.71 billion people. India and China have the largest populations, each with around 1.43 billion people. The United States has the 3rd largest population at 340 million. Indonesia and Pakistan round out the top 5 with 278 million and 241 million people respectively.', type='text')]

Final Response: According to Wolfram Alpha, the 5 largest countries in the world by population are:

1. India - 1.43 billion people
2. China - 1.43 billion people 
3. United States - 340 million people
4. Indonesia - 278 million people
5. Pakistan - 241 million people

Together these 5 countries account for about 3.71 billion people. India and China have the largest populations, each with around 1.43 billion people. The United States has the 3rd largest population at 340 million. Indonesia and Pakistan round out the top 5 with 278 million and 241 million people respectively.
According to Wolfram Alpha, the 5 largest countries in the world by population are:

1. India - 1.43 billion people
2. China - 1.43 billion people 
3. United States - 340 million people
4. Indonesia - 278 million people
5. Pakistan - 241 million people

Together these 5 countries account for about 3.71 billion people. India and China have the largest populations, each with around 1.43 billion people. The United States has the 3rd largest population at 340 million. Indonesia and Pakistan round out the top 5 with 278 million and 241 million people respectively.

==================================================
User Message: Calculate the square root of 1764.
==================================================

Initial Response:
Stop Reason: tool_use
Content: [ContentBlock(text='<thinking>\nThe relevant tool to use for this query is wolfram_alpha, since the question is asking for a mathematical calculation. The wolfram_alpha tool takes a single required parameter:\nsearch_query: The query to send to the Wolfram Alpha API\n\nThe user\'s request directly provides the search query needed, which is "square root of 1764". So all the required parameters are available to make the API call.\n</thinking>', type='text'), ContentBlockToolUse(id='toolu_011CkyJcwahqGaL513uFhdYJ', input={'search_query': 'square root of 1764'}, name='wolfram_alpha', type='tool_use')]

Tool Used: wolfram_alpha
Tool Input:
{
  "search_query": "square root of 1764"
}

Tool Result:
"Query:\n\"square root of 1764\"\n\nInput:\nsqrt(1764)\n\nResult:\n42\n\nNumber line:\nimage: https://www6b3.wolframalpha.com/Calculate/MSP/MSP191312396298479fhh7a0000212h885f5h3d6gig?MSPStoreType=image/png&s=4\nWolfram Language code: NumberLinePlot[42]\n\nNumber name:\nforty-two\n\nAll 2nd roots of 1764:\n42 e^0 = 42 (real, principal root)\n\n42 e^(i \u03c0) = -42 (real root)\n\nPlot of all roots in the complex plane:\nimage: https://www6b3.wolframalpha.com/Calculate/MSP/MSP191412396298479fhh7a0000282bg11dc3e822ca?MSPStoreType=image/png&s=4\n\nWolfram|Alpha website result for \"square root of 1764\":\nhttps://www6b3.wolframalpha.com/input?i=square+root+of+1764"

Response:
Stop Reason: end_turn
Content: [ContentBlock(text='So the square root of 1764 is 42.', type='text')]

Final Response: So the square root of 1764 is 42.
So the square root of 1764 is 42.

==================================================
User Message: What is the distance between Earth and Mars?
==================================================

Initial Response:
Stop Reason: tool_use
Content: [ContentBlock(text='<thinking>\nThe wolfram_alpha tool is the relevant tool for answering this question about the distance between Earth and Mars, as it can provide scientific data like astronomical distances.\nThe search_query parameter can be filled in directly with the user\'s question "What is the distance between Earth and Mars?". No additional information is needed to fill the parameter.\nSince the search_query parameter is provided, the function can be called to answer the question.\n</thinking>', type='text'), ContentBlockToolUse(id='toolu_01PotM7Z1ooJ1PdK8QK1WgEu', input={'search_query': 'What is the distance between Earth and Mars?'}, name='wolfram_alpha', type='tool_use')]

Tool Used: wolfram_alpha
Tool Input:
{
  "search_query": "What is the distance between Earth and Mars?"
}

Tool Result:
"Query:\n\"What is the distance between Earth and Mars?\"\n\nInput interpretation:\nMars | distance from Earth\n\nCurrent result:\n2.078 au (astronomical units)\n\nHistory:\nimage: https://www6b3.wolframalpha.com/Calculate/MSP/MSP101d6f8bccif83bf9800004259ii3cbcih744h?MSPStoreType=image/png&s=19\n\nUnit conversions:\n3.109\u00d710^8 km (kilometers)\n\n3.109\u00d710^11 meters\n\n193.2 million miles\n\nComparisons as distance:\n \u2248 ( 0.024 \u2248 1/42 ) \u00d7 smallest distance from the Sun to the heliosheath ( 79 to 100 au )\n\n \u2248 2.1 \u00d7 mean Earth-Sun distance ( 1.0000010178 au )\n\nCorresponding quantities:\nLight travel time t in vacuum from t = x/c:\n | 17 minutes\n\nLight travel time t in an optical fiber t = 1.48x/c:\n | 26 minutes\n\nSolar radiation pressure from P = L_\u2609/(c4\u03c0r^2):\n | 1.1 \u03bcPa (micropascals)\n | (assuming solar constant \u2248 1.36 kW/m^2)\n\nOrbital properties:\ncurrent distance from Earth | 2.078 au\n17.29 light minutes\naverage distance from Earth | 1.7 au\n14.1 light minutes\ncurrent distance from Sun | 1.39 au\n11.56 light minutes\nlargest distance from Sun | 154.863553 million mi\n1.66599116 au\nsmallest distance from Sun | 128.402967 million mi\n1.38133346 au\norbital period | 1.8808476 a\n\nWolfram|Alpha website result for \"What is the distance between Earth and Mars?\":\nhttps://www6b3.wolframalpha.com/input?i=What+is+the+distance+between+Earth+and+Mars%3F"

Response:
Stop Reason: end_turn
Content: [ContentBlock(text='The current distance between Earth and Mars is 2.078 astronomical units (au), which is equivalent to 3.109×10^8 km or 193.2 million miles. \n\nThe average distance between the two planets is about 1.7 au or 140 million miles.\n\nMars orbits the Sun at an average distance of 1.52 au, ranging from a minimum of 1.38 au to a maximum of 1.67 au. Its orbital period is 1.88 Earth years.\n\nAt the current Earth-Mars distance of 2.078 au, light takes about 17 minutes to travel between the two planets. The solar radiation pressure at that distance is approximately 1.1 μPa (micropascals).', type='text')]

Final Response: The current distance between Earth and Mars is 2.078 astronomical units (au), which is equivalent to 3.109×10^8 km or 193.2 million miles. 

The average distance between the two planets is about 1.7 au or 140 million miles.

Mars orbits the Sun at an average distance of 1.52 au, ranging from a minimum of 1.38 au to a maximum of 1.67 au. Its orbital period is 1.88 Earth years.

At the current Earth-Mars distance of 2.078 au, light takes about 17 minutes to travel between the two planets. The solar radiation pressure at that distance is approximately 1.1 μPa (micropascals).
The current distance between Earth and Mars is 2.078 astronomical units (au), which is equivalent to 3.109×10^8 km or 193.2 million miles. 

The average distance between the two planets is about 1.7 au or 140 million miles.

Mars orbits the Sun at an average distance of 1.52 au, ranging from a minimum of 1.38 au to a maximum of 1.67 au. Its orbital period is 1.88 Earth years.

At the current Earth-Mars distance of 2.078 au, light takes about 17 minutes to travel between the two planets. The solar radiation pressure at that distance is approximately 1.1 μPa (micropascals).
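
Because the tool result is printed alongside Claude's answer, you can spot-check the numbers. Here is a quick sketch that redoes the Mars conversions using standard constants for the astronomical unit, the mile, and the speed of light; the helper names are made up for this example.

```python
AU_KM = 149_597_870.7        # kilometers per astronomical unit
KM_PER_MILE = 1.609344       # kilometers per international mile
LIGHT_KM_S = 299_792.458     # speed of light in km/s


def au_to_million_miles(au):
    """Hypothetical helper: convert astronomical units to millions of miles."""
    return au * AU_KM / KM_PER_MILE / 1e6


def light_minutes(au):
    """Hypothetical helper: one-way light travel time in minutes."""
    return au * AU_KM / LIGHT_KM_S / 60


print(f"{2.078 * AU_KM:.3e} km")              # 3.109e+08 km
print(round(au_to_million_miles(2.078), 1))   # 193.2
print(round(light_minutes(2.078), 1))         # 17.3
print(round(au_to_million_miles(1.7), 1))     # 158.0
```

The figures for the current distance agree with the tool result. The average distance does not: 1.7 au is about 158 million miles, while the answer says 140 million, a figure that does not appear in the Wolfram Alpha output.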