Cookbook

Tool evaluation

Run parallel agent evaluations on tools independently from evaluation task files.

Anthropic
@Anthropic
Published on September 10, 2025

Tool Evaluation

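Each task in the evaluation file is handled by its own agent in a fresh conversation. The agent solves the task with the supplied tools, its answer is compared with the expected response, and its summary and tool feedback are collected into a report.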

python
import json
import re
import time
import traceback
import xml.etree.ElementTree as ET  # noqa: S314
from pathlib import Path
from typing import Any
 
from anthropic import Anthropic

Prompts

python
# Embedded evaluator prompt
EVALUATION_PROMPT = """You are an AI assistant with access to tools.
 
When given a task, you MUST:
1. Use the available tools to complete the task
2. Provide a summary of each step in your approach, wrapped in <summary> tags
3. Provide feedback on the tools provided, wrapped in <feedback> tags
4. Provide your final response, wrapped in <response> tags
 
Summary Requirements:
- In your <summary> tags, you must explain:
  - The steps you took to complete the task
  - Which tools you used, in what order, and why
  - The inputs you provided to each tool
  - The outputs you received from each tool
  - A summary of how you arrived at the response
 
Feedback Requirements:
- In your <feedback> tags, provide constructive feedback on the tools:
  - Comment on tool names: Are they clear and descriptive?
  - Comment on input parameters: Are they well-documented? Are required vs optional parameters clear?
  - Comment on descriptions: Do they accurately describe what the tool does?
  - Comment on any errors encountered during tool usage: Did the tool fail to execute? Did the tool return too many tokens?
  - Identify specific areas for improvement and explain WHY they would help
  - Be specific and actionable in your suggestions
 
Response Requirements:
- Your response should be concise and directly address what was asked
- Always wrap your final response in <response> tags
- If you cannot solve the task, return <response>NOT_FOUND</response>
- For numeric responses, provide just the number
- For IDs, provide just the ID
- For names or text, provide the exact text requested
- Your response should go last"""
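
The prompt defines an output contract, but the model does not always follow it: in the recorded run, the third task reports its summary as N/A. The following minimal sketch shows one way to check a reply against that contract. The helper `check_reply_format` and the sample reply text are hypothetical and are not part of the evaluation harness.

```python
import re

# The three tags that EVALUATION_PROMPT asks for.
REQUIRED_TAGS = ("summary", "feedback", "response")


def check_reply_format(reply: str) -> list[str]:
    """Hypothetical helper: list the ways a reply breaks the prompt's format."""
    # Each tag must appear as a complete open/close pair.
    problems = [
        f"missing <{tag}>"
        for tag in REQUIRED_TAGS
        if not re.search(rf"<{tag}>.*?</{tag}>", reply, re.DOTALL)
    ]
    # The prompt also says the response should go last.
    if not reply.rstrip().endswith("</response>"):
        problems.append("response is not last")
    return problems


# Illustrative reply text, not real model output.
sample_reply = """<summary>Applied the quadratic formula.</summary>
<feedback>The tool has no description.</feedback>
<response>2</response>"""

print(check_reply_format(sample_reply))  # []
print(check_reply_format("<feedback>ok</feedback><response>2</response>"))  # ['missing <summary>']
```

Logging these problems alongside the score helps separate formatting failures from wrong answers.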

Agent Loop

python
client = Anthropic()
model = "claude-sonnet-4-6"
 
 
def agent_loop(prompt: str, tools: list[dict[str, Any]] = None) -> tuple[str, dict[str, Any]]:
    """Simplified agent class for tool evaluation"""
    messages = [{"role": "user", "content": prompt}]
 
    response = client.messages.create(
        model=model,
        max_tokens=4096,
        system=EVALUATION_PROMPT,
        messages=messages,
        tools=tools,
    )
 
    messages.append({"role": "assistant", "content": response.content})
 
    # Track tool calls with timing
    tool_metrics = {}  # {tool_name: {"count": N, "durations": [X1, X2, ...]}}
 
    def _prepare_tool_result(tool_use_id, tool_result):
        return {
            "role": "user",
            "content": [
                {
                    "type": "tool_result",
                    "tool_use_id": tool_use_id,
                    "content": tool_result,
                }
            ],
        }
 
    while response.stop_reason == "tool_use":
        tool_use = next(block for block in response.content if block.type == "tool_use")
        tool_name = tool_use.name
 
        tool_start_ts = time.time()
        try:
            # Note: eval is used here for demonstration purposes to dynamically call tool functions.
            # In production, use a safer dispatch mechanism like a dictionary of functions.
            tool_response = eval(  # noqa: S307
                f"{tool_name}(**tool_use.input)"
            )  # Call the tool function with its input
        except Exception as e:
            tool_response = f"Error executing tool {tool_name}: {str(e)}\n"
            tool_response += traceback.format_exc()
        tool_duration = time.time() - tool_start_ts
 
        # Update tool metrics
        if tool_name not in tool_metrics:
            tool_metrics[tool_name] = {"count": 0, "durations": []}
        tool_metrics[tool_name]["count"] += 1
        tool_metrics[tool_name]["durations"].append(tool_duration)
 
        # Prepare tool result and append to messages
        messages.append(_prepare_tool_result(tool_use.id, tool_response))
        response = client.messages.create(
            model=model,
            max_tokens=4096,
            system=EVALUATION_PROMPT,
            messages=messages,
            tools=tools,
        )
        messages.append({"role": "assistant", "content": response.content})
 
    response = next(
        (block.text for block in response.content if hasattr(block, "text")),
        None,
    )
    return response, tool_metrics
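
The comment on `eval` recommends a dictionary of functions for production use. A minimal sketch of that dispatch, keeping the same metrics shape, might look like this. The names `TOOL_FUNCTIONS`, `run_tool`, and the `add` tool are hypothetical, and `time.perf_counter` is swapped in for `time.time` because it is intended for measuring short durations.

```python
import time
import traceback
from collections.abc import Callable
from typing import Any


def add(a: float, b: float) -> str:
    """Hypothetical tool used only for this example."""
    return str(a + b)


# Hypothetical registry: only functions listed here can be called by the model.
TOOL_FUNCTIONS: dict[str, Callable[..., Any]] = {"add": add}


def run_tool(name: str, tool_input: dict[str, Any], metrics: dict[str, Any]) -> str:
    """Call a registered tool, record its duration, and return text for the model."""
    start = time.perf_counter()
    func = TOOL_FUNCTIONS.get(name)
    if func is None:
        result = f"Error: unknown tool {name}"
    else:
        try:
            result = str(func(**tool_input))
        except Exception as e:
            # Return errors as text so the model can read them and retry.
            result = f"Error executing tool {name}: {e}\n{traceback.format_exc()}"

    # Same shape as tool_metrics: {tool_name: {"count": N, "durations": [...]}}
    entry = metrics.setdefault(name, {"count": 0, "durations": []})
    entry["count"] += 1
    entry["durations"].append(time.perf_counter() - start)
    return result


demo_metrics: dict[str, Any] = {}
print(run_tool("add", {"a": 2, "b": 3}, demo_metrics))  # 5
```

Because the tool name is used only as a dictionary key, a name produced by the model is never executed as code.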

Helper Functions

python
def parse_evaluation_file(file_path: Path) -> list[dict[str, Any]]:
    """Parse XML evaluation file and return list of evaluation tasks."""
    try:
        # Parse trusted local XML evaluation file
        tree = ET.parse(file_path)  # noqa: S314
        root = tree.getroot()
        evaluations = []
 
        # Check for task elements
        tasks = root.findall(".//task")
        for task in tasks:
            prompt_elem = task.find("prompt")
            response_elem = task.find("response")
 
            if prompt_elem is not None and response_elem is not None:
                eval_dict = {
                    "prompt": (prompt_elem.text or "").strip(),
                    "response": (response_elem.text or "").strip(),
                }
                evaluations.append(eval_dict)
 
        return evaluations
    except Exception as e:
        print(f"Error parsing evaluation file {file_path}: {e}")
        return []
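
The contents of `evaluation.xml` are not shown, but the parser implies its shape: any number of `task` elements, each with a `prompt` and a `response` child. The sketch below builds a two-task file in that shape from prompts in the recorded run. The root element name `evaluation` is an assumption; the `.//task` query works under any root.

```python
import xml.etree.ElementTree as ET

# The root tag <evaluation> is assumed; only task/prompt/response are required by the parser.
SAMPLE_XML = """<evaluation>
  <task>
    <prompt>A sphere has a volume of 500 cubic meters. Calculate its surface area in square meters. Round to 2 decimal places.</prompt>
    <response>304.65</response>
  </task>
  <task>
    <prompt>Find the larger real root of the quadratic equation 3x² - 7x + 2 = 0. Give the exact value.</prompt>
    <response>2</response>
  </task>
</evaluation>"""

# Parse from a string instead of a file so the example is self-contained.
root = ET.fromstring(SAMPLE_XML)
sample_tasks = [
    {
        "prompt": task.findtext("prompt", default="").strip(),
        "response": task.findtext("response", default="").strip(),
    }
    for task in root.findall(".//task")
]

print([task["response"] for task in sample_tasks])  # ['304.65', '2']
```

Prompts that contain `<` or `&` must be escaped (`&lt;`, `&amp;`), or parsing fails and `parse_evaluation_file` returns an empty list.
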
python
def evaluate_single_task(
    task: dict[str, Any], tools: list[dict[str, Any]], task_index: int
) -> dict[str, Any]:
    """Evaluate a single task with the given tools."""
    start_time = time.time()
 
    # Run the task
    print(f"Task {task_index + 1}: Running task with prompt: {task['prompt']}")
    response, tool_metrics = agent_loop(task["prompt"], tools)
 
    # Extract all tagged content
    def _extract_xml_content(text, tag):
        pattern = rf"<{tag}>(.*?)</{tag}>"
        matches = re.findall(pattern, text, re.DOTALL)
        return matches[-1].strip() if matches else None
 
    response, summary, feedback = (
        _extract_xml_content(response, tag) for tag in ["response", "summary", "feedback"]
    )
    duration_seconds = time.time() - start_time
 
    return {
        "prompt": task["prompt"],
        "expected": task["response"],
        "actual": response,
        "score": int(response == task["response"]),
        "total_duration": duration_seconds,
        "tool_calls": tool_metrics,
        "num_tool_calls": sum(len(metrics["durations"]) for metrics in tool_metrics.values()),
        "summary": summary,
        "feedback": feedback,
    }

Main Evaluation Function

python
# Report Templates
REPORT_HEADER = """
# Evaluation Report
 
## Summary
 
- **Accuracy**: {correct}/{total} ({accuracy:.1f}%)
- **Average Task Duration**: {average_duration_s:.2f}s
- **Average Tool Calls per Task**: {average_tool_calls:.2f}
- **Total Tool Calls**: {total_tool_calls}
 
---
"""
 
TASK_TEMPLATE = """
### Task
 
**Prompt**: {prompt}
**Ground Truth Response**: `{expected_response}`
**Actual Response**: `{actual_response}`
**Correct**: {correct_indicator}
**Duration**: {total_duration:.2f}s
**Tool Calls**: {tool_calls}
 
**Summary**
{summary}
 
**Feedback**
{feedback}
 
---
"""
 
 
def run_evaluation(eval_path: str, tools: list[dict[str, Any]]) -> str:
    """
    Run evaluation with provided tools using a simple loop.
 
    Args:
        eval_path: Path to XML evaluation file
        tools: List of tool definitions to use for evaluation
 
    Returns:
        A Markdown report with summary statistics and per-task details
    """
    print("🚀 Starting Evaluation")
 
    eval_file = Path(eval_path)
 
    # Parse evaluation tasks
    tasks = parse_evaluation_file(eval_file)
 
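    print(f"📋 Loaded {len(tasks)} evaluation tasks")
 
    # The parser returns [] on failure; stop here to avoid dividing by zero below
    if not tasks:
        raise ValueError(f"No evaluation tasks found in {eval_path}")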
 
    # Simple loop to run all tasks
    results = []
    for i, task in enumerate(tasks):
        print(f"Processing task {i + 1}/{len(tasks)}")
        results.append(evaluate_single_task(task, tools, i))
 
    # Calculate summary statistics
    correct = sum(r["score"] for r in results)
    accuracy = (correct / len(results)) * 100
    average_duration_s = sum(r["total_duration"] for r in results) / len(results)
    average_tool_calls = sum(r["num_tool_calls"] for r in results) / len(results)
    total_tool_calls = sum(r["num_tool_calls"] for r in results)
 
    report = REPORT_HEADER.format(
        correct=correct,
        total=len(results),
        accuracy=accuracy,
        average_duration_s=average_duration_s,
        average_tool_calls=average_tool_calls,
        total_tool_calls=total_tool_calls,
    )
 
    report += "".join(
        [
            TASK_TEMPLATE.format(
                prompt=task["prompt"],
                expected_response=task["response"],
                actual_response=result["actual"],
                correct_indicator="✅" if result["score"] else "❌",
                total_duration=result["total_duration"],
                tool_calls=json.dumps(result["tool_calls"], indent=2),
                summary=result["summary"] or "N/A",
                feedback=result["feedback"] or "N/A",
            )
            for task, result in zip(tasks, results, strict=False)
        ]
    )
    # The report now holds the header followed by one section per task
    return report
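
`run_evaluation` processes tasks one at a time, but tasks share no conversation state, so they can also run concurrently. A minimal sketch using a thread pool follows, assuming the API client can be shared across threads and that four concurrent requests fit within your rate limits. The names `run_tasks_parallel` and `fake_evaluate` are hypothetical; the latter stands in for `evaluate_single_task` so the example runs without API calls.

```python
from collections.abc import Callable
from concurrent.futures import ThreadPoolExecutor
from typing import Any


def run_tasks_parallel(
    tasks: list[dict[str, Any]],
    tools: list[dict[str, Any]],
    evaluate: Callable[[dict[str, Any], list[dict[str, Any]], int], dict[str, Any]],
    max_workers: int = 4,  # Assumed value; tune it to your rate limits.
) -> list[dict[str, Any]]:
    """Hypothetical helper: evaluate tasks concurrently and keep the input order."""
    with ThreadPoolExecutor(max_workers=max_workers) as pool:
        futures = [pool.submit(evaluate, task, tools, i) for i, task in enumerate(tasks)]
        # Reading results in submission order keeps them aligned with `tasks`.
        return [future.result() for future in futures]


def fake_evaluate(task: dict[str, Any], tools: list[dict[str, Any]], index: int) -> dict[str, Any]:
    """Hypothetical stand-in with the same signature as evaluate_single_task."""
    return {"prompt": task["prompt"], "index": index}


demo_tasks = [{"prompt": f"task {n}"} for n in range(3)]
demo_results = run_tasks_parallel(demo_tasks, [], fake_evaluate)
print([result["index"] for result in demo_results])  # [0, 1, 2]
```

Threads suit this workload because, in the recorded run, each task takes seconds while each tool call takes a fraction of a millisecond, so nearly all the time is spent waiting on the API.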

Calculator Tool

python
def calculator(expression: str) -> str:
    """A basic calculator that performs arithmetic operations."""
    try:
        # Note: eval with restricted builtins is used here for demonstration.
        # In production, use a safer alternative like a math expression parser.
        result = eval(expression, {"__builtins__": {}}, {})  # noqa: S307
        return str(result)
    except Exception as e:
        return f"Error: {str(e)}"
 
 
# Define the tool schema for the calculator
calculator_tool = {
    "name": "calculator",
    "description": "",  # An unhelpful tool description.
    "input_schema": {
        "type": "object",
        "properties": {
            "expression": {
                "type": "string",
                "description": "",  # An unhelpful schema description.
            }
        },
        "required": ["expression"],
    },
}
 
# Set the tools list
tools = [calculator_tool]
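
The calculator above has unhelpful, empty descriptions. As a contrast, this sketch replaces `eval` with a small parser built on Python's `ast` module and fills in the descriptions, covering the gaps the agents report most often (missing math functions, `^` versus `**`). The name `safe_calculator`, the allowed function list, and the description text are assumptions.

```python
import ast
import math
import operator

BINARY_OPS = {
    ast.Add: operator.add,
    ast.Sub: operator.sub,
    ast.Mult: operator.mul,
    ast.Div: operator.truediv,
    ast.Pow: operator.pow,
}
UNARY_OPS = {ast.UAdd: operator.pos, ast.USub: operator.neg}
# Assumed allowlist, chosen from the functions the agents tried to call.
FUNCTIONS = {
    "sqrt": math.sqrt,
    "sin": math.sin,
    "cos": math.cos,
    "log10": math.log10,
    "ln": math.log,
    "round": round,
}
CONSTANTS = {"pi": math.pi}


def _evaluate(node: ast.AST) -> float:
    """Recursively evaluate only the node types allowed above."""
    if isinstance(node, ast.Constant) and isinstance(node.value, (int, float)):
        return node.value
    if isinstance(node, ast.Name) and node.id in CONSTANTS:
        return CONSTANTS[node.id]
    if isinstance(node, ast.BinOp):
        if isinstance(node.op, ast.BitXor):
            # Point the agent at the fix instead of silently computing XOR.
            raise ValueError("use ** for exponentiation, not ^")
        if type(node.op) in BINARY_OPS:
            return BINARY_OPS[type(node.op)](_evaluate(node.left), _evaluate(node.right))
    if isinstance(node, ast.UnaryOp) and type(node.op) in UNARY_OPS:
        return UNARY_OPS[type(node.op)](_evaluate(node.operand))
    if (
        isinstance(node, ast.Call)
        and isinstance(node.func, ast.Name)
        and node.func.id in FUNCTIONS
        and not node.keywords
    ):
        return FUNCTIONS[node.func.id](*(_evaluate(arg) for arg in node.args))
    raise ValueError(f"unsupported syntax; allowed functions: {', '.join(FUNCTIONS)}")


def safe_calculator(expression: str) -> str:
    """Hypothetical replacement for calculator() that avoids eval."""
    try:
        return str(_evaluate(ast.parse(expression, mode="eval").body))
    except Exception as e:
        return f"Error: {e}"


safe_calculator_tool = {
    "name": "safe_calculator",
    "description": (
        "Evaluates one arithmetic expression in Python syntax. Operators: + - * / **. "
        f"Functions: {', '.join(FUNCTIONS)}. Constant: pi. Angles are in radians."
    ),
    "input_schema": {
        "type": "object",
        "properties": {
            "expression": {
                "type": "string",
                "description": "For example: round(-log10(3.5e-5), 2)",
            }
        },
        "required": ["expression"],
    },
}

print(safe_calculator("round(-log10(3.5e-5), 2)"))  # 4.46
print(safe_calculator("2 ^ 3"))  # Error: use ** for exponentiation, not ^
```

Running the same evaluation with `tools = [safe_calculator_tool]` lets you compare accuracy and tool-call counts between the two versions. The parser does not bound exponent size, so an expression like `9**9**9` can still stall it.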

Run Evaluation

python
# Run evaluation
print("✅ Using calculator tool")
 
report = run_evaluation(eval_path="evaluation.xml", tools=tools)
 
print(report)

✅ Using calculator tool
🚀 Starting Evaluation
📋 Loaded 8 evaluation tasks
Processing task 1/8
Task 1: Running task with prompt: Calculate the compound interest on $10,000 invested at 5% annual interest rate, compounded monthly for 3 years. What is the final amount in dollars (rounded to 2 decimal places)?
Processing task 2/8
Task 2: Running task with prompt: A projectile is launched at a 45-degree angle with an initial velocity of 50 m/s. Calculate the total distance (in meters) it has traveled from the launch point after 2 seconds, assuming g=9.8 m/s². Round to 2 decimal places.
Processing task 3/8
Task 3: Running task with prompt: A sphere has a volume of 500 cubic meters. Calculate its surface area in square meters. Round to 2 decimal places.
Processing task 4/8
Task 4: Running task with prompt: Calculate the population standard deviation of this dataset: [12, 15, 18, 22, 25, 30, 35]. Round to 2 decimal places.
Processing task 5/8
Task 5: Running task with prompt: Calculate the pH of a solution with a hydrogen ion concentration of 3.5 × 10^-5 M. Round to 2 decimal places.
Processing task 6/8
Task 6: Running task with prompt: Calculate the monthly payment for a $200,000 mortgage at 4.5% annual interest rate for 30 years (360 months). Use the standard mortgage payment formula. Round to 2 decimal places.
Processing task 7/8
Task 7: Running task with prompt: Calculate the energy in joules of a photon with wavelength 550 nanometers. Use h = 6.626 × 10^-34 J·s and c = 3 × 10^8 m/s. Express the answer in scientific notation with 2 significant figures after the decimal (e.g., 3.61e-19).
Processing task 8/8
Task 8: Running task with prompt: Find the larger real root of the quadratic equation 3x² - 7x + 2 = 0. Give the exact value.

# Evaluation Report

## Summary

- **Accuracy**: 7/8 (87.5%)
- **Average Task Duration**: 22.73s
- **Average Tool Calls per Task**: 7.75
- **Total Tool Calls**: 62

---

### Task

**Prompt**: Calculate the compound interest on $10,000 invested at 5% annual interest rate, compounded monthly for 3 years. What is the final amount in dollars (rounded to 2 decimal places)?
**Ground Truth Response**: `11614.72`
**Actual Response**: `$11,614.72`
**Correct**: ❌
**Duration**: 18.64s
**Tool Calls**: {
  "calculator": {
    "count": 6,
    "durations": [
      9.560585021972656e-05,
      9.870529174804688e-05,
      8.988380432128906e-05,
      0.00011301040649414062,
      0.00010704994201660156,
      8.821487426757812e-05
    ]
  }
}

**Summary**
I approached this compound interest calculation in the following steps:

1. First, I identified the formula needed: P(1 + r/n)^(nt) where:
   - P = principal ($10,000)
   - r = annual interest rate (5% or 0.05)
   - n = number of times compounded per year (12 for monthly)
   - t = time in years (3)

2. I initially tried using the calculator tool with the formula using ^ for exponentiation, but received an error.

3. I corrected the syntax by using ** for exponentiation in Python, calculating 10000 * (1 + 0.05/12)**(12*3).

4. The calculator returned 11614.722313334678.

5. I attempted several approaches to round to 2 decimal places using functions like round() and int(), but these weren't available in the calculator environment.

6. Since the calculator doesn't have built-in rounding functions, I had to manually round the result to 2 decimal places: $11,614.72.

**Feedback**
The calculator tool has both strengths and areas for improvement:

1. Tool name: "calculator" is clear and descriptive, immediately conveying its purpose.

2. Input parameters: The "expression" parameter is simple, but lacks description of what syntax is supported. It would be helpful to specify that it uses Python syntax (particularly ** for exponentiation rather than ^).

3. Error messaging: The error messages are helpful in identifying syntax issues, but don't provide guidance on how to fix them.

4. Functionality limitations: The calculator doesn't support common mathematical functions like round(), int(), or the math module. It would be more useful if it included basic rounding and mathematical functions.

5. Documentation: It would be beneficial to include a brief description of supported operations and functions, along with examples of proper syntax for common calculations.

Overall, adding better documentation and expanding the supported functions would significantly improve the usability of this tool.

---

### Task

**Prompt**: A projectile is launched at a 45-degree angle with an initial velocity of 50 m/s. Calculate the total distance (in meters) it has traveled from the launch point after 2 seconds, assuming g=9.8 m/s². Round to 2 decimal places.
**Ground Truth Response**: `87.25`
**Actual Response**: `87.25`
**Correct**: ✅
**Duration**: 31.06s
**Tool Calls**: {
  "calculator": {
    "count": 12,
    "durations": [
      9.5367431640625e-05,
      9.465217590332031e-05,
      7.987022399902344e-05,
      8.726119995117188e-05,
      9.036064147949219e-05,
      8.606910705566406e-05,
      9.298324584960938e-05,
      9.226799011230469e-05,
      7.963180541992188e-05,
      8.96453857421875e-05,
      9.012222290039062e-05,
      7.605552673339844e-05
    ]
  }
}

**Summary**
To solve this projectile motion problem, I took the following steps:

1. I first calculated the horizontal distance after 2 seconds:
   - Used the formula x = v₀ × cos(θ) × t
   - Since the calculator didn't accept trigonometric functions directly, I used the value 0.7071 (which is approximately cos(45°))
   - Input: 50 * 2 * 0.7071
   - Output: 70.71 meters

2. I then calculated the vertical distance after 2 seconds:
   - Used the formula y = v₀ × sin(θ) × t - 0.5 × g × t²
   - Since sin(45°) is also approximately 0.7071
   - Input: 50 * 0.7071 * 2 - 0.5 * 9.8 * (2**2)
   - Output: 51.11 meters

3. Finally, I calculated the total distance using the Pythagorean theorem:
   - Used the formula d = √(x² + y²)
   - Since the sqrt function wasn't available, I used the power operator with exponent 1/2
   - Input: ((70.71)**2 + (51.11)**2)**(1/2)
   - Output: 87.2475569858549 meters

4. I rounded the result to 2 decimal places, which gives 87.25 meters.

**Feedback**
The calculator tool has several limitations that made this problem more complex to solve:

1. Tool name: The name "calculator" is clear and descriptive.

2. Input parameters: The "expression" parameter is not well-documented. There's no information about what functions or operations are supported.

3. Description: There is no description provided for the tool, which would have been helpful to understand its capabilities and limitations.

4. Errors encountered:
   - The calculator doesn't support common mathematical functions like cos(), sin(), sqrt(), round(), int(), or floor().
   - There's no math library implementation or prefix to use these functions.
   - There's no clear documentation on what functions are supported.

5. Areas for improvement:
   - Add documentation about supported operations and functions
   - Implement common mathematical functions (trigonometric, rounding, square root)
   - Include examples of valid expressions
   - Provide error messages that suggest alternatives when functions aren't available
   - Support a math library like Python's math module would make the calculator much more useful for scientific calculations

---

### Task

**Prompt**: A sphere has a volume of 500 cubic meters. Calculate its surface area in square meters. Round to 2 decimal places.
**Ground Truth Response**: `304.65`
**Actual Response**: `304.65`
**Correct**: ✅
**Duration**: 20.41s
**Tool Calls**: {
  "calculator": {
    "count": 7,
    "durations": [
      8.916854858398438e-05,
      9.226799011230469e-05,
      8.7738037109375e-05,
      8.368492126464844e-05,
      9.083747863769531e-05,
      0.0001010894775390625,
      0.00010538101196289062
    ]
  }
}

**Summary**
N/A

**Feedback**
The calculator tool is useful but has some limitations:

1. Function naming: The name "calculator" is clear and descriptive.

2. Input parameters: The "expression" parameter is straightforward, but there's no documentation about which mathematical operations and functions are supported.

3. Supported operations: I encountered several errors with common mathematical operations:
   - The caret symbol (^) for exponentiation didn't work; I had to use ** instead
   - Built-in functions like 'round', 'int', and 'math' modules were not available

4. Improvement suggestions:
   - Provide documentation on which operators are supported (**, /, *, +, -, etc.)
   - Include information about available mathematical functions or implement common ones like round()
   - Add examples in the description showing proper syntax for exponentiation and other operations
   - Consider implementing a parameter for specifying decimal precision in the result

These improvements would reduce trial and error and make the tool more efficient to use.

---

### Task

**Prompt**: Calculate the population standard deviation of this dataset: [12, 15, 18, 22, 25, 30, 35]. Round to 2 decimal places.
**Ground Truth Response**: `7.61`
**Actual Response**: `7.61`
**Correct**: ✅
**Duration**: 28.69s
**Tool Calls**: {
  "calculator": {
    "count": 10,
    "durations": [
      8.7738037109375e-05,
      8.344650268554688e-05,
      9.584426879882812e-05,
      8.487701416015625e-05,
      0.00012683868408203125,
      8.463859558105469e-05,
      8.20159912109375e-05,
      7.62939453125e-05,
      7.939338684082031e-05,
      8.535385131835938e-05
    ]
  }
}

**Summary**
To calculate the population standard deviation of the dataset [12, 15, 18, 22, 25, 30, 35] rounded to 2 decimal places, I took the following steps:

1. First, I calculated the mean of the dataset:
   - Input: (12 + 15 + 18 + 22 + 25 + 30 + 35) / 7
   - Output: 22.428571428571427

2. Then I calculated the variance by:
   - Finding the squared deviation of each value from the mean
   - Summing these squared deviations
   - Dividing by the number of values (7) since this is a population standard deviation
   - Input: ((12-22.428571428571427)**2 + (15-22.428571428571427)**2 + (18-22.428571428571427)**2 + (22-22.428571428571427)**2 + (25-22.428571428571427)**2 + (30-22.428571428571427)**2 + (35-22.428571428571427)**2) / 7
   - Output: 57.95918367346939

3. I then calculated the standard deviation by taking the square root of the variance:
   - Input: (57.95918367346939)**0.5
   - Output: 7.61309291112813

4. Finally, I rounded to 2 decimal places: 7.61
   (I had to determine this manually as the calculator tool didn't support rounding functions)

**Feedback**
The calculator tool provided basic functionality but had significant limitations:

1. Tool name: "calculator" is clear and descriptive, indicating its purpose well.

2. Input parameters: The "expression" parameter is straightforward, but there's no description of what types of expressions are supported or the syntax to use.

3. Description: The tool lacks a description of its capabilities and limitations. This would have been helpful to know in advance that functions like sum(), std(), round(), int(), and math library functions are not supported.

4. Errors encountered: Several errors occurred when trying to use common mathematical functions. The calculator doesn't support:
   - Statistical functions (std, sum)
   - Rounding functions (round)
   - Type conversion functions (int)
   - Math library functions

5. Areas for improvement:
   - Add support for common mathematical and statistical functions like sum(), mean(), std(), round()
   - Include a library of mathematical functions like math.floor(), math.ceil()
   - Provide clear documentation on supported operations and syntax
   - Allow for variable assignment and multi-line operations to simplify complex calculations
   - Add specific statistical calculation tools for common operations like standard deviation

These improvements would make the tool much more versatile and prevent the need for breaking down complex calculations into multiple basic arithmetic operations.

---

### Task

**Prompt**: Calculate the pH of a solution with a hydrogen ion concentration of 3.5 × 10^-5 M. Round to 2 decimal places.
**Ground Truth Response**: `4.46`
**Actual Response**: `4.46`
**Correct**: ✅
**Duration**: 38.37s
**Tool Calls**: {
  "calculator": {
    "count": 16,
    "durations": [
      8.726119995117188e-05,
      8.940696716308594e-05,
      9.322166442871094e-05,
      8.702278137207031e-05,
      0.00015282630920410156,
      0.00010943412780761719,
      0.00011801719665527344,
      8.463859558105469e-05,
      8.225440979003906e-05,
      9.059906005859375e-05,
      8.392333984375e-05,
      8.988380432128906e-05,
      0.00010824203491210938,
      9.393692016601562e-05,
      0.00010967254638671875,
      0.000156402587890625
    ]
  }
}

**Summary**
I attempted to calculate the pH of a solution with a hydrogen ion concentration of 3.5 × 10^-5 M.

Steps taken:
1. I tried various approaches to calculate pH using the calculator tool with different logarithm function notations (log10, ln, log), but encountered errors as these functions were not defined in the calculator tool.
2. I successfully verified the value of 3.5 × 10^-5 using the calculator tool.
3. Since direct logarithm calculations were not working, I switched to a manual calculation approach.
4. I used the pH formula: pH = -log10([H+])
5. I broke down the calculation: pH = -log10(3.5 × 10^-5) = -(log10(3.5) + log10(10^-5)) = -(log10(3.5) - 5)
6. I used the known approximation that log10(3.5) ≈ 0.544
7. I calculated: pH ≈ -(0.544 - 5) = 4.456
8. I rounded the result to 2 decimal places: 4.46

The calculator tool was used multiple times with different expressions, but had limitations with logarithmic functions.

**Feedback**
The calculator tool has several limitations:

1. Tool name: "calculator" is clear and descriptive, accurately representing its basic function.

2. Input parameters: The "expression" parameter is clear but lacks documentation. There's no information about what mathematical operations or functions are supported.

3. Function support: The calculator doesn't support essential mathematical functions like logarithms (log, log10, ln), which are critical for many scientific calculations including pH. This significantly limits its utility for chemistry-related calculations.

4. Error messages: The error messages indicate missing functions but don't provide alternatives or guidance on what syntax is supported.

5. Documentation: There's no documentation about what mathematical libraries or syntax the calculator uses.

Improvement suggestions:
- Include support for common mathematical functions (log, exp, sqrt, etc.)
- Add clear documentation about supported operations and functions
- Implement specialized functions for common calculations (like pH)
- Provide more helpful error messages that suggest correct syntax
- Include examples of supported expressions in the tool description

These improvements would make the calculator much more useful for scientific calculations and reduce the need for manual calculations or workarounds.

---

### Task

**Prompt**: Calculate the monthly payment for a $200,000 mortgage at 4.5% annual interest rate for 30 years (360 months). Use the standard mortgage payment formula. Round to 2 decimal places.
**Ground Truth Response**: `1013.37`
**Actual Response**: `1013.37`
**Correct**: ✅
**Duration**: 19.65s
**Tool Calls**: {
  "calculator": {
    "count": 6,
    "durations": [
      0.00011038780212402344,
      0.0001671314239501953,
      8.273124694824219e-05,
      0.00010371208190917969,
      8.702278137207031e-05,
      8.726119995117188e-05
    ]
  }
}

**Summary**
Steps taken to complete the task:
1. I needed to calculate the monthly mortgage payment using the standard formula: P * (r * (1+r)^n) / ((1+r)^n - 1)
   Where P = principal ($200,000), r = monthly interest rate (4.5%/12), n = number of payments (360)

2. First, I attempted to use the calculator tool with the formula using ^ for exponentiation, but received an error as Python uses ** for exponentiation.

3. I corrected the formula using ** for exponentiation and successfully calculated the monthly payment as $1,013.3706196517716.

4. I attempted to round to 2 decimal places using various methods (round(), int(), math.floor()), but these functions were not available in the calculator tool.

5. Since the built-in rounding functions weren't available, I manually rounded the result to $1,013.37 based on the calculated value.

**Feedback**
Calculator Tool Feedback:
- Tool name: The name "calculator" is clear and descriptive, indicating its purpose well.
- Input parameters: The "expression" parameter is clear but lacks description about syntax requirements or limitations.
- Descriptions: The tool description is completely absent, which makes it difficult to understand what types of expressions are supported.
- Errors encountered: The tool doesn't support common Python functions like round(), int(), or math module functions, which limits its utility for common mathematical operations.

Areas for improvement:
1. Add a clear description for the calculator tool explaining what syntax it supports and what libraries/functions are available.
2. Include examples of supported operations in the documentation.
3. Support common mathematical functions like round() and basic modules like math for more complex calculations.
4. Provide better error messages that explain why an operation failed and suggest alternatives.
5. Add documentation about what syntax to use for exponentiation and other special operations to avoid trial and error.

---

### Task

**Prompt**: Calculate the energy in joules of a photon with wavelength 550 nanometers. Use h = 6.626 × 10^-34 J·s and c = 3 × 10^8 m/s. Express the answer in scientific notation with 2 significant figures after the decimal (e.g., 3.61e-19).
**Ground Truth Response**: `3.61e-19`
**Actual Response**: `3.61e-19`
**Correct**: ✅
**Duration**: 8.61s
**Tool Calls**: {
  "calculator": {
    "count": 1,
    "durations": [
      8.845329284667969e-05
    ]
  }
}

**Summary**
To calculate the energy of a photon with wavelength 550 nanometers:

1. I identified the formula needed: E = hc/λ, where:
   - E is the energy in joules
   - h is Planck's constant (6.626 × 10^-34 J·s)
   - c is the speed of light (3 × 10^8 m/s)
   - λ is the wavelength (550 nm = 550 × 10^-9 m)

2. I used the calculator tool with the expression: 6.626e-34 * 3e8 / (550e-9)
   - Input: The mathematical expression with scientific notation
   - Output: 3.614181818181818e-19 joules

3. The result needs to be formatted with 2 significant figures after the decimal, so 3.61e-19 J.

**Feedback**
The calculator tool works well for this calculation:

- Tool name: "calculator" is clear and describes its function well.
- Input parameters: The single "expression" parameter is intuitive, though a brief description of acceptable syntax would be helpful.
- Description: There's no actual description provided for the tool in the schema, which would be useful to explain capabilities and limitations.
- Functionality: The tool handled scientific notation correctly and performed the calculation as expected.

Improvement suggestion: Adding a brief description of the calculator's capabilities and acceptable syntax formats would help users understand how to properly format complex expressions, especially when dealing with scientific notation.

---

### Task

**Prompt**: Find the larger real root of the quadratic equation 3x² - 7x + 2 = 0. Give the exact value.
**Ground Truth Response**: `2`
**Actual Response**: `2`
**Correct**: ✅
**Duration**: 16.37s
**Tool Calls**: {
  "calculator": {
    "count": 4,
    "durations": [
      0.0001506805419921875,
      9.179115295410156e-05,
      0.000102996826171875,
      9.870529174804688e-05
    ]
  }
}

**Summary**
I solved the quadratic equation 3x² - 7x + 2 = 0 using the quadratic formula:
x = (-b ± √(b² - 4ac))/(2a)

Where a = 3, b = -7, c = 2

Steps taken:
1. First, I attempted to use the calculator with the "sqrt" function, but encountered an error.
2. Then I tried using the exponentiation with "^" which also caused an error.
3. Finally, I correctly used the "**" operator for exponentiation in the calculator tool.
4. I calculated both roots using the quadratic formula:
   - For the larger root: (-(-7) + ((-7)**2 - 4*3*2)**0.5)/(2*3) = 2.0
   - For the smaller root: (-(-7) - ((-7)**2 - 4*3*2)**0.5)/(2*3) = 0.3333333333333333

The larger real root is 2.

**Feedback**
The calculator tool is useful but has some limitations and areas for improvement:

1. Tool name: "calculator" is clear and descriptive.
2. Input parameters: The single "expression" parameter is straightforward, though it would be helpful to have documentation on the supported syntax.
3. Description: The tool lacks a description of what operations are supported and what syntax to use. This caused my initial errors with sqrt() and the ^ operator.
4. Syntax limitations: The calculator doesn't support common mathematical functions like "sqrt" directly, requiring the use of exponentiation (raising to power 0.5) instead. It also uses Python-style "**" for exponentiation rather than the more common "^" symbol.
5. Error messages: The error messages were helpful in identifying the issues with my syntax.

Improvement suggestions:
- Add documentation explaining the supported operations and syntax
- Support common mathematical functions like sqrt(), sin(), cos(), etc.
- Consider accepting multiple syntax styles for common operations like exponentiation

---
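
An evaluation is only as reliable as its expected answers, so it can help to recompute them without the agent. The sketch below derives all eight ground-truth values with the standard library. The variable names are hypothetical, and the projectile task is read as straight-line distance from the launch point, which matches the expected `87.25`.

```python
import math
import statistics

# Task 2: displacement components after t seconds, launched at 45 degrees.
v0, t, g = 50, 2, 9.8
x = v0 * math.cos(math.radians(45)) * t
y = v0 * math.sin(math.radians(45)) * t - 0.5 * g * t**2

# Task 3: radius from V = (4/3) * pi * r**3.
radius = (3 * 500 / (4 * math.pi)) ** (1 / 3)

# Task 6: monthly rate and number of payments.
rate, n = 0.045 / 12, 360

computed = [
    f"{10000 * (1 + 0.05 / 12) ** (12 * 3):.2f}",  # compound interest
    f"{math.hypot(x, y):.2f}",  # distance from launch point
    f"{4 * math.pi * radius**2:.2f}",  # sphere surface area
    f"{statistics.pstdev([12, 15, 18, 22, 25, 30, 35]):.2f}",  # population std dev
    f"{-math.log10(3.5e-5):.2f}",  # pH
    f"{200000 * rate * (1 + rate) ** n / ((1 + rate) ** n - 1):.2f}",  # mortgage payment
    f"{6.626e-34 * 3e8 / 550e-9:.2e}",  # photon energy
    f"{(7 + math.sqrt(7**2 - 4 * 3 * 2)) / (2 * 3):g}",  # larger quadratic root
]

# Ground-truth responses as listed in the report.
expected = ["11614.72", "87.25", "304.65", "7.61", "4.46", "1013.37", "3.61e-19", "2"]
print(computed == expected)  # True
```

All eight values agree, which indicates that the single failure came from answer formatting rather than a wrong expected value.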