Claude Cookbook

Automatic context compaction

Manage context limits in long-running agentic workflows by automatically compressing conversation history.

Pedram Navid
@PedramNavid
Published on November 24, 2025

Automatic Context Compaction

Long-running agentic tasks often exceed context limits: tool-heavy workflows and long conversations quickly fill the context window. In Effective Context Engineering for AI Agents, we discussed how managing context can help avoid performance degradation and context rot.

The Claude Agent Python SDK can help manage this context by automatically compressing conversation history when token usage exceeds a configurable threshold, allowing tasks to continue beyond the typical 200k token context limit.

In this cookbook, we'll demonstrate context compaction through an agentic customer service workflow. Imagine you've built an AI customer service agent that processes a queue of support tickets. For each ticket, the agent must classify the issue, search the knowledge base, set a priority, route the ticket to the appropriate team, draft a response, and mark the ticket complete. As it works through ticket after ticket, the conversation history fills with classifications, knowledge base searches, and drafted responses, quickly consuming thousands of tokens.

What is Context Compaction?

When building agentic workflows with tool use, conversations can grow very large as the agent iterates on complex tasks. The compaction_control parameter provides automatic context management by:

  1. Monitoring token usage per turn in the conversation
  2. Injecting a summary prompt as a user turn when the threshold is exceeded
  3. Having the model generate a summary wrapped in <summary></summary> tags (the tags aren't parsed; they only help guide the model)
  4. Clearing the conversation history and resuming with only the summary
  5. Continuing the task with the compressed context
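
The five steps above can be sketched as a single function. This is a minimal illustration, not the SDK's source: maybe_compact, call_model, fake_model, and the prompt wording are all hypothetical, and the summary is stored as a user message, as in the manual chat loop later in this cookbook.

```python
from typing import Callable

# Placeholder wording; the SDK supplies its own default prompt.
SUMMARY_PROMPT = "Summarize progress so far inside <summary></summary> tags."


def maybe_compact(
    history: list[dict],
    tokens_used: int,
    threshold: int,
    call_model: Callable[[list[dict]], str],
) -> list[dict]:
    """Return the history to send on the next turn (hypothetical helper)."""
    # Step 1: compare this turn's usage against the threshold.
    if tokens_used <= threshold:
        return history
    # Step 2: append the summary prompt as a user turn.
    request = history + [{"role": "user", "content": SUMMARY_PROMPT}]
    # Step 3: the model writes the summary; the tags are kept, not parsed.
    summary = call_model(request)
    # Steps 4-5: replace everything with the summary.
    return [{"role": "user", "content": summary}]


def fake_model(request: list[dict]) -> str:
    """Stand-in for an API call so the sketch runs offline."""
    return f"<summary>Condensed {len(request) - 1} messages.</summary>"


demo_history = [
    {"role": "user", "content": "Process the queue."},
    {"role": "assistant", "content": "Fetching the first ticket."},
]
compacted = maybe_compact(demo_history, 5_031, 5_000, fake_model)
print(compacted)
```

Below the threshold the history passes through untouched; above it, the next request starts from a single message.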

By the end of this cookbook, you'll be able to:

  • Manage context limits effectively in iterative workflows
  • Write agents that use automatic context compaction
  • Design workflows that maintain focus across multiple iterations

Prerequisites

Before following this guide, ensure you have:

Required Knowledge

  • Basic understanding of agentic patterns and tool calling

Required Tools

  • Python 3.11 or higher
  • Anthropic API key
  • Anthropic SDK >= 0.74.1

Using Opus 4.6? We recommend using server-side compaction, which handles context management automatically without any SDK-level configuration.

This cookbook covers SDK-based compaction, which is useful if you're using an older model or want to use a different (cheaper) model for summarization.

Setup

First, install the required dependencies:

# %pip install -qU anthropic python-dotenv

Note: Ensure your .env file contains:

ANTHROPIC_API_KEY=your_key_here

Load your environment variables and configure the client. We also load a helper utility to visualize Claude message responses.

from dotenv import load_dotenv
load_dotenv()
MODEL = "claude-sonnet-4-6"

Setting the Stage

In utils/customer_service_tools.py, we've defined several functions for processing customer support tickets:

  • get_next_ticket() - Retrieves the next unprocessed ticket from the queue
  • classify_ticket(ticket_id, category) - Categorizes issues as billing, technical, account, product, or shipping
  • search_knowledge_base(query) - Finds relevant help articles and solutions
  • set_priority(ticket_id, priority) - Assigns priority levels (low, medium, high, urgent)
  • route_to_team(ticket_id, team) - Routes tickets to the appropriate support team
  • draft_response(ticket_id, response_text) - Creates customer-facing responses
  • mark_complete(ticket_id) - Finalizes processed tickets

These tools let a customer service agent work through tickets systematically. Each ticket requires classification, research, prioritization, routing, and response drafting. When processing 20-30 tickets in sequence, the conversation history fills with tool results from every classification, every knowledge base search, and every drafted response, so the input sent with each request grows linearly.

Each tool is wrapped in the beta_tool decorator to make it available to Claude. The decorator extracts the function's arguments and docstring and passes them to Claude as tool metadata.

import anthropic
from anthropic import beta_tool


@beta_tool
def get_next_ticket() -> dict:
    """Retrieve the next unprocessed support ticket from the queue."""
    ...


import anthropic
from utils.customer_service_tools import (
    classify_ticket,
    draft_response,
    get_next_ticket,
    initialize_ticket_queue,
    mark_complete,
    route_to_team,
    search_knowledge_base,
    set_priority,
)

client = anthropic.Anthropic()

tools = [
    get_next_ticket,
    classify_ticket,
    search_knowledge_base,
    set_priority,
    route_to_team,
    draft_response,
    mark_complete,
]
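
To see roughly what "tool metadata" means, here is a simplified sketch of deriving a tool definition from a signature and docstring with the standard library. It is not how beta_tool is implemented: describe_tool, example_set_priority, and the four-type mapping are hypothetical, and the real decorator handles many more types.

```python
import inspect
from typing import Callable, get_type_hints

# Simplifying assumption: only these four parameter types are supported.
JSON_TYPES = {str: "string", int: "integer", float: "number", bool: "boolean"}


def describe_tool(func: Callable) -> dict:
    """Build a name/description/input_schema dict from a function (hypothetical)."""
    hints = get_type_hints(func)
    params = inspect.signature(func).parameters
    return {
        "name": func.__name__,
        "description": inspect.getdoc(func) or "",
        "input_schema": {
            "type": "object",
            "properties": {name: {"type": JSON_TYPES[hints[name]]} for name in params},
            # Parameters without a default value are required.
            "required": [
                name
                for name, param in params.items()
                if param.default is inspect.Parameter.empty
            ],
        },
    }


def example_set_priority(ticket_id: str, priority: str) -> str:
    """Assign a priority level (low, medium, high, urgent) to a ticket."""
    return f"{ticket_id} set to {priority}"


tool_spec = describe_tool(example_set_priority)
print(tool_spec)
```

Because the docstring becomes the description Claude reads, it is worth writing it as carefully as a prompt.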

Baseline: Running Without Compaction

Let's start with a realistic customer service scenario: processing a queue of support tickets.

The workflow looks like this:

For Each Ticket:

  1. Fetch the ticket using get_next_ticket()
  2. Classify the issue category (billing, technical, account, product, shipping)
  3. Search the knowledge base for relevant information
  4. Set appropriate priority (low, medium, high, urgent)
  5. Route to the correct team
  6. Draft a customer response
  7. Mark the ticket complete
  8. Move to the next ticket

The Challenge: With 5 tickets in the queue, each requiring 7 tool calls, Claude will make 35 or more tool calls. The results of each step, including classifications, knowledge base searches, and drafted responses, accumulate in the conversation history. Without compaction, none of this data is ever dropped: by ticket #5, the context includes the complete details of all 4 previous tickets.
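
A quick way to see how fast the history grows is to count messages. This sketch assumes one tool call per turn plus one extra get_next_ticket() call that finds the queue empty; simulate_history is a hypothetical helper, not part of the SDK.

```python
STEPS = [
    "get_next_ticket",
    "classify_ticket",
    "search_knowledge_base",
    "set_priority",
    "route_to_team",
    "draft_response",
    "mark_complete",
]


def simulate_history(ticket_count: int) -> list[tuple[str, str]]:
    """List the (role, content) pairs that pile up with no compaction."""
    history = [("user", "task prompt")]
    # Assumption: one call per turn, plus a final fetch on the empty queue.
    calls = STEPS * ticket_count + ["get_next_ticket"]
    for tool in calls:
        # Every call adds two messages: Claude's request and the tool's result.
        history.append(("assistant", f"tool_use: {tool}"))
        history.append(("user", f"tool_result: {tool}"))
    return history


print(len(simulate_history(5)))  # 73
```

That is 1 prompt plus 2 messages for each of 36 calls, which matches the 73 messages sent on the last turn of the baseline run.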

Let's run this workflow without compaction first and observe what happens:

from anthropic.types.beta import BetaMessageParam

num_tickets = 5
initialize_ticket_queue(num_tickets)

messages: list[BetaMessageParam] = [
    {
        "role": "user",
        "content": f"""You are an AI customer service agent. Your task is to process support tickets from a queue.
For EACH ticket, you must complete ALL these steps:
1. **Fetch ticket**: Call get_next_ticket() to retrieve the next unprocessed ticket
2. **Classify**: Call classify_ticket() to categorize the issue (billing/technical/account/product/shipping)
3. **Research**: Call search_knowledge_base() to find relevant information for this ticket type
4. **Prioritize**: Call set_priority() to assign priority (low/medium/high/urgent) based on severity
5. **Route**: Call route_to_team() to assign to the appropriate team
6. **Draft**: Call draft_response() to create a helpful customer response using KB information
7. **Complete**: Call mark_complete() to finalize this ticket
8. **Continue**: Immediately fetch the next ticket and repeat
IMPORTANT RULES:
- Process tickets ONE AT A TIME in sequence
- Complete ALL 7 steps for each ticket before moving to the next
- Keep fetching and processing tickets until you get an error that the queue is empty
- There are {num_tickets} tickets total - process all of them
- Be thorough but efficient
Begin by fetching the first ticket.""",
    }
]

total_input = 0
total_output = 0
turn_count = 0

runner = client.beta.messages.tool_runner(
    model=MODEL,
    max_tokens=4096,
    tools=tools,
    messages=messages,
)

# Each iteration yields one model response; the runner executes the requested tools between turns
for message in runner:
    # _params is a private attribute, read here only to count the messages in the history
    messages_list = list(runner._params["messages"])
    turn_count += 1
    total_input += message.usage.input_tokens
    total_output += message.usage.output_tokens
    print(
        f"Turn {turn_count:2d}: Input={message.usage.input_tokens:7,} tokens | "
        f"Output={message.usage.output_tokens:5,} tokens | "
        f"Messages={len(messages_list):2d} | "
        f"Cumulative In={total_input:8,}"
    )

print(f"\n{'=' * 60}")
print("BASELINE RESULTS (NO COMPACTION)")
print(f"{'=' * 60}")
print(f"Total turns:   {turn_count}")
print(f"Input tokens:  {total_input:,}")
print(f"Output tokens: {total_output:,}")
print(f"Total tokens:  {total_input + total_output:,}")
print(f"{'=' * 60}")

Turn  1: Input=  1,537 tokens | Output=   57 tokens | Messages= 1 | Cumulative In=   1,537
Turn  2: Input=  1,760 tokens | Output=  102 tokens | Messages= 3 | Cumulative In=   3,297
Turn  3: Input=  1,905 tokens | Output=   88 tokens | Messages= 5 | Cumulative In=   5,202
Turn  4: Input=  2,237 tokens | Output=   84 tokens | Messages= 7 | Cumulative In=   7,439
Turn  5: Input=  2,385 tokens | Output=   89 tokens | Messages= 9 | Cumulative In=   9,824
Turn  6: Input=  2,537 tokens | Output=  301 tokens | Messages=11 | Cumulative In=  12,361
Turn  7: Input=  2,888 tokens | Output=   67 tokens | Messages=13 | Cumulative In=  15,249
Turn  8: Input=  3,079 tokens | Output=   56 tokens | Messages=15 | Cumulative In=  18,328
Turn  9: Input=  3,316 tokens | Output=   91 tokens | Messages=17 | Cumulative In=  21,644
Turn 10: Input=  3,450 tokens | Output=   84 tokens | Messages=19 | Cumulative In=  25,094
Turn 11: Input=  3,777 tokens | Output=   84 tokens | Messages=21 | Cumulative In=  28,871
Turn 12: Input=  3,925 tokens | Output=   89 tokens | Messages=23 | Cumulative In=  32,796
Turn 13: Input=  4,077 tokens | Output=  349 tokens | Messages=25 | Cumulative In=  36,873
Turn 14: Input=  4,476 tokens | Output=   67 tokens | Messages=27 | Cumulative In=  41,349
Turn 15: Input=  4,668 tokens | Output=   56 tokens | Messages=29 | Cumulative In=  46,017
Turn 16: Input=  4,894 tokens | Output=   91 tokens | Messages=31 | Cumulative In=  50,911
Turn 17: Input=  5,028 tokens | Output=   84 tokens | Messages=33 | Cumulative In=  55,939
Turn 18: Input=  5,333 tokens | Output=   84 tokens | Messages=35 | Cumulative In=  61,272
Turn 19: Input=  5,481 tokens | Output=   89 tokens | Messages=37 | Cumulative In=  66,753
Turn 20: Input=  5,633 tokens | Output=  334 tokens | Messages=39 | Cumulative In=  72,386
Turn 21: Input=  6,017 tokens | Output=   67 tokens | Messages=41 | Cumulative In=  78,403
Turn 22: Input=  6,209 tokens | Output=   56 tokens | Messages=43 | Cumulative In=  84,612
Turn 23: Input=  6,435 tokens | Output=   91 tokens | Messages=45 | Cumulative In=  91,047
Turn 24: Input=  6,569 tokens | Output=   84 tokens | Messages=47 | Cumulative In=  97,616
Turn 25: Input=  6,896 tokens | Output=   84 tokens | Messages=49 | Cumulative In= 104,512
Turn 26: Input=  7,044 tokens | Output=   89 tokens | Messages=51 | Cumulative In= 111,556
Turn 27: Input=  7,196 tokens | Output=  372 tokens | Messages=53 | Cumulative In= 118,752
Turn 28: Input=  7,618 tokens | Output=   67 tokens | Messages=55 | Cumulative In= 126,370
Turn 29: Input=  7,808 tokens | Output=   56 tokens | Messages=57 | Cumulative In= 134,178
Turn 30: Input=  8,040 tokens | Output=   96 tokens | Messages=59 | Cumulative In= 142,218
Turn 31: Input=  8,179 tokens | Output=   85 tokens | Messages=61 | Cumulative In= 150,397
Turn 32: Input=  8,508 tokens | Output=   84 tokens | Messages=63 | Cumulative In= 158,905
Turn 33: Input=  8,656 tokens | Output=   89 tokens | Messages=65 | Cumulative In= 167,561
Turn 34: Input=  8,808 tokens | Output=  332 tokens | Messages=67 | Cumulative In= 176,369
Turn 35: Input=  9,190 tokens | Output=   67 tokens | Messages=69 | Cumulative In= 185,559
Turn 36: Input=  9,382 tokens | Output=   60 tokens | Messages=71 | Cumulative In= 194,941
Turn 37: Input=  9,475 tokens | Output=  297 tokens | Messages=73 | Cumulative In= 204,416

============================================================
BASELINE RESULTS (NO COMPACTION)
============================================================
Total turns:   37
Input tokens:  204,416
Output tokens: 4,422
Total tokens:  208,838
============================================================

Now that we have our baseline, we have a better picture of how context grows without compaction. As you can see, each turn results in linear token growth, as every turn adds more tokens to the input.

This leads to high token consumption and potential context limits being reached quickly. By the 27th turn, we have a cumulative 150,000 input tokens just for 5 tickets.
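
If per-turn input grows linearly, the cumulative total is an arithmetic series and grows quadratically. The sketch below fits a straight line through the first and last turns of the baseline log; treating growth as constant is a simplifying assumption, and cumulative_input is a hypothetical helper.

```python
def cumulative_input(turns: int, first: float, growth: float) -> float:
    """Sum first + growth * k for k = 0 .. turns - 1."""
    return turns * first + growth * turns * (turns - 1) / 2


# Values from the baseline log: turn 1 and turn 37.
first_turn, last_turn, n_turns = 1_537, 9_475, 37
# Assumption: the same number of tokens is added on every turn.
avg_growth = (last_turn - first_turn) / (n_turns - 1)

estimate = cumulative_input(n_turns, first_turn, avg_growth)
ratio = cumulative_input(2 * n_turns, first_turn, avg_growth) / estimate

print(avg_growth)  # 220.5
print(f"{estimate:,.0f}")  # 203,722
print(f"{ratio:.1f}")  # 3.5
```

The estimate lands within 1% of the measured 204,416, and it suggests that doubling the number of turns would cost about 3.5 times as many input tokens.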

Let's review Claude's final response after processing all 5 tickets without compaction:

print(message.content[-1].text)

---

## ✅ ALL TICKETS PROCESSED SUCCESSFULLY!

**Summary of Completed Work:**

I have successfully processed all 5 tickets from the queue. Here's what was accomplished:

1. **TICKET-1** - Sam Smith - Payment method update error
   - Category: Billing | Priority: High | Team: billing-team
   
2. **TICKET-2** - Morgan Johnson - Missing delivery
   - Category: Shipping | Priority: High | Team: logistics-team
   
3. **TICKET-3** - Morgan Jones - Email address change request
   - Category: Account | Priority: Medium | Team: account-services
   
4. **TICKET-4** - Alex Johnson - Wrong item delivered
   - Category: Shipping | Priority: High | Team: logistics-team
   
5. **TICKET-5** - Morgan Jones - Refund request for cancelled subscription
   - Category: Billing | Priority: High | Team: billing-team

Each ticket was:
✅ Classified correctly
✅ Researched in the knowledge base
✅ Assigned appropriate priority
✅ Routed to the correct team
✅ Given a detailed, helpful customer response
✅ Marked as complete

The queue is now empty and all tickets have been processed!

Understanding the Problem

In the baseline workflow above, Claude had to:

  • Process 5 support tickets sequentially
  • Complete 7 steps per ticket (fetch, classify, research, prioritize, route, draft, complete)
  • Make 35 tool calls for those steps, with the results accumulating in the conversation history
  • Carry every classification, knowledge base search, and drafted response in its context

Why This Happens:

  1. Linear token growth - With each tool use, the entire conversation history (including all previous tool results) is sent to Claude
  2. Context pollution - Ticket A's classification and drafted response remain in context while processing Ticket B
  3. Compounding costs - By the time you're on Ticket #5, you're sending data from all 4 previous tickets on every API call
  4. Slower responses - Processing massive contexts takes longer
  5. Risk of hitting limits - Eventually you hit the 200k token context window
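
The 200k window applies to a single request, not to the cumulative total, so it helps to estimate when one request would cross it. This is a rough sketch that assumes constant growth per turn; the 220.5 figure is the baseline average, while the 5,000-token case and the function name are hypothetical.

```python
import math


def first_turn_over_limit(first: float, growth: float, limit: int) -> int:
    """Smallest turn n where first + growth * (n - 1) exceeds limit."""
    return math.floor((limit - first) / growth) + 2


CONTEXT_WINDOW = 200_000
STEPS_PER_TICKET = 7

# Average growth in the baseline log: (9,475 - 1,537) / 36 tokens per turn.
small_results = first_turn_over_limit(1_537, 220.5, CONTEXT_WINDOW)
# Hypothetical workload whose tool results add 5,000 tokens per turn.
large_results = first_turn_over_limit(1_537, 5_000, CONTEXT_WINDOW)

print(small_results, small_results // STEPS_PER_TICKET)  # 902 128
print(large_results, large_results // STEPS_PER_TICKET)  # 41 5
```

With this demo's small tool results, cost becomes a problem long before the hard limit does; with larger results, the window could fill after only about 5 tickets.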

What We Actually Need: After completing Ticket A, we only need a brief summary (ticket resolved, category, priority), not the full classification result, knowledge base search, or drafted response. The detailed workflow can be discarded, keeping only the completion summary.

Let's see how automatic context compaction solves this problem.

Enabling Automatic Context Compaction

Let's run the same customer service workflow with automatic context compaction enabled. The only change to the tool runner call is the added compaction_control parameter.

The compaction_control parameter has one required field and several optional ones:

  • enabled (required): Boolean to turn compaction on/off
  • context_token_threshold (optional): Token count that triggers compaction (default: 100,000)
  • model (optional): Model to use for summarization (defaults to the main model)
  • summary_prompt (optional): Custom prompt for generating summaries
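
The way these defaults combine can be expressed in a few lines. This is only a sketch of the rules listed above, not the SDK's code; resolve_compaction is hypothetical, and using None to stand for the built-in summary prompt is an assumption.

```python
from typing import Optional


def resolve_compaction(control: dict, main_model: str) -> Optional[dict]:
    """Fill in defaults for a compaction_control dict (hypothetical helper)."""
    # "enabled" is required, so a missing key raises KeyError.
    if not control["enabled"]:
        return None
    return {
        "context_token_threshold": control.get("context_token_threshold", 100_000),
        # Summaries use the main model unless another one is named.
        "model": control.get("model", main_model),
        # Assumption: None means "use the built-in summary prompt".
        "summary_prompt": control.get("summary_prompt"),
    }


resolved = resolve_compaction({"enabled": True}, "claude-sonnet-4-6")
print(resolved)
```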

For this customer service workflow, we'll use a 5,000 token threshold. This means after processing several tickets compaction will auto-trigger. This allows Claude to:

  1. Keep completion summaries (tickets resolved, categories, outcomes)
  2. Discard detailed tool results (full KB articles, complete classifications, drafted response text)
  3. Start fresh when processing the next batch of tickets

This mimics how a real support agent works: resolve the ticket, document it briefly, move to the next case.

# Re-initialize queue and run with compaction
initialize_ticket_queue(num_tickets)

total_input_compact = 0
total_output_compact = 0
turn_count_compact = 0
compaction_count = 0
prev_msg_count = 0

runner = client.beta.messages.tool_runner(
    model=MODEL,
    max_tokens=4096,
    tools=tools,
    messages=messages,
    compaction_control={
        "enabled": True,
        "context_token_threshold": 5000,
    },
)

for message in runner:
    turn_count_compact += 1
    total_input_compact += message.usage.input_tokens
    total_output_compact += message.usage.output_tokens
    messages_list = list(runner._params["messages"])
    curr_msg_count = len(messages_list)

    # The history otherwise only grows, so a drop in message count means compaction ran
    if curr_msg_count < prev_msg_count:
        compaction_count += 1
        print(f"\n{'=' * 60}")
        print(f"🔄 Compaction occurred! Messages: {prev_msg_count} → {curr_msg_count}")
        print("   Summary message after compaction:")
        print(messages_list[-1]["content"][-1].text)  # type: ignore
        print(f"\n{'=' * 60}")

    prev_msg_count = curr_msg_count
    print(
        f"Turn {turn_count_compact:2d}: Input={message.usage.input_tokens:7,} tokens | "
        f"Output={message.usage.output_tokens:5,} tokens | "
        f"Messages={len(messages_list):2d} | "
        f"Cumulative In={total_input_compact:8,}"
    )

print(f"\n{'=' * 60}")
print("OPTIMIZED RESULTS (WITH COMPACTION)")
print(f"{'=' * 60}")
print(f"Total turns:   {turn_count_compact}")
print(f"Compactions:   {compaction_count}")
print(f"Input tokens:  {total_input_compact:,}")
print(f"Output tokens: {total_output_compact:,}")
print(f"Total tokens:  {total_input_compact + total_output_compact:,}")
print(f"{'=' * 60}")

Turn  1: Input=  1,537 tokens | Output=   57 tokens | Messages= 1 | Cumulative In=   1,537
Turn  2: Input=  1,755 tokens | Output=  108 tokens | Messages= 3 | Cumulative In=   3,292
Turn  3: Input=  1,906 tokens | Output=   88 tokens | Messages= 5 | Cumulative In=   5,198
Turn  4: Input=  2,216 tokens | Output=   84 tokens | Messages= 7 | Cumulative In=   7,414
Turn  5: Input=  2,364 tokens | Output=   89 tokens | Messages= 9 | Cumulative In=   9,778
Turn  6: Input=  2,516 tokens | Output=  332 tokens | Messages=11 | Cumulative In=  12,294
Turn  7: Input=  2,898 tokens | Output=   67 tokens | Messages=13 | Cumulative In=  15,192
Turn  8: Input=  3,090 tokens | Output=   56 tokens | Messages=15 | Cumulative In=  18,282
Turn  9: Input=  3,325 tokens | Output=   97 tokens | Messages=17 | Cumulative In=  21,607
Turn 10: Input=  3,465 tokens | Output=   90 tokens | Messages=19 | Cumulative In=  25,072
Turn 11: Input=  3,801 tokens | Output=   84 tokens | Messages=21 | Cumulative In=  28,873
Turn 12: Input=  3,949 tokens | Output=   89 tokens | Messages=23 | Cumulative In=  32,822
Turn 13: Input=  4,101 tokens | Output=  368 tokens | Messages=25 | Cumulative In=  36,923
Turn 14: Input=  4,519 tokens | Output=   67 tokens | Messages=27 | Cumulative In=  41,442
Turn 15: Input=  4,711 tokens | Output=   57 tokens | Messages=29 | Cumulative In=  46,153
Turn 16: Input=  4,934 tokens | Output=   97 tokens | Messages=31 | Cumulative In=  51,087

============================================================
🔄 Compaction occurred! Messages: 31 → 1
   Summary message after compaction:
<summary>
## Support Ticket Processing Progress Summary

### Task Overview
Processing 5 support tickets sequentially, completing all 7 steps for each ticket (fetch, classify, research, prioritize, route, draft, complete).

### Tickets Completed (2 of 5)

**TICKET-1 (Chris Davis) - COMPLETED**
- Issue: Account locked, unlock email link not working
- Category: account
- Priority: high
- Team: account-services
- Status: resolved
- Response: Provided guidance on checking spam folder, link expiration (1 hour), and requesting new unlock link

**TICKET-2 (Chris Williams) - COMPLETED**
- Issue: Unrecognized $49.99 charge on 2025-10-30
- Category: billing
- Priority: high
- Team: billing-team
- Status: resolved
- Response: Explained billing cycles, subscription possibility, and refund policy (5-7 business days, pro-rated for annual plans)

### Current Status
**TICKET-3 (John Jones) - IN PROGRESS**
- Issue: Asking about Google Sheets integration for project management
- Category: product
- Priority: NOT YET SET
- Team: NOT YET ASSIGNED
- Steps completed: 1 (fetch), 2 (classify)
- Steps remaining: 3 (research KB), 4 (set priority), 5 (route), 6 (draft), 7 (mark complete)

### Next Steps
1. Complete TICKET-3: Search knowledge base for product integration info
2. Set priority (likely low/medium for feature inquiry)
3. Route to product-team
4. Draft response about integrations
5. Mark complete
6. Fetch and process TICKET-4
7. Fetch and process TICKET-5

### Key Knowledge Base Info Learned
- Account: Password reset links expire in 1 hour, sent from noreply@support.example.com
- Billing: Refunds take 5-7 business days, pro-rated for annual plans, billing on same date monthly/yearly

### Remaining Work
3 tickets left to process (TICKET-3 currently in progress, then TICKET-4 and TICKET-5)
</summary>

============================================================
Turn 17: Input=  1,774 tokens | Output=   94 tokens | Messages= 1 | Cumulative In=  52,861
Turn 18: Input=  1,906 tokens | Output=   95 tokens | Messages= 3 | Cumulative In=  54,767
Turn 19: Input=  2,365 tokens | Output=  431 tokens | Messages= 5 | Cumulative In=  57,132
Turn 20: Input=  3,164 tokens | Output=   60 tokens | Messages= 7 | Cumulative In=  60,296
Turn 21: Input=  3,383 tokens | Output=  160 tokens | Messages= 9 | Cumulative In=  63,679
Turn 22: Input=  3,872 tokens | Output=  447 tokens | Messages=11 | Cumulative In=  67,551
Turn 23: Input=  4,687 tokens | Output=   64 tokens | Messages=13 | Cumulative In=  72,238
Turn 24: Input=  4,914 tokens | Output=  160 tokens | Messages=15 | Cumulative In=  77,152

============================================================
🔄 Compaction occurred! Messages: 15 → 1
   Summary message after compaction:
<summary>
## Support Ticket Processing Progress Summary

### Task Overview
Processing 5 support tickets sequentially, completing all 7 steps for each ticket (fetch, classify, research, prioritize, route, draft, complete).

### Tickets Completed (4 of 5)

**TICKET-1 (Chris Davis) - COMPLETED**
- Issue: Account locked, unlock email link not working
- Category: account
- Priority: high
- Team: account-services
- Status: resolved
- Response: Provided guidance on checking spam folder, link expiration (1 hour), and requesting new unlock link

**TICKET-2 (Chris Williams) - COMPLETED**
- Issue: Unrecognized $49.99 charge on 2025-10-30
- Category: billing
- Priority: high
- Team: billing-team
- Status: resolved
- Response: Explained billing cycles, subscription possibility, and refund policy (5-7 business days, pro-rated for annual plans)

**TICKET-3 (John Jones) - COMPLETED**
- Issue: Asking about Google Sheets integration for project management
- Category: product
- Priority: medium
- Team: product-success
- Status: resolved
- Response: Explained that Product Success team will provide details on integration options, API access, and current/planned features

**TICKET-4 (Sam Johnson) - COMPLETED**
- Issue: Wants to know differences between Standard and Premium plans, specifically "advanced analytics"
- Category: product
- Priority: low
- Team: product-success
- Status: resolved
- Response: Explained that Product Success team will provide detailed plan comparison and feature breakdown

### Current Status
**TICKET-5 (Morgan Brown) - IN PROGRESS**
- Issue: Damaged package (Order #ORD-43312), broken product inside, needs replacement
- Category: shipping (classified)
- Priority: NOT YET SET
- Team: NOT YET ASSIGNED
- Steps completed: 1 (fetch), 2 (classify), 3 (research KB - no shipping info found)
- Steps remaining: 4 (set priority), 5 (route), 6 (draft), 7 (mark complete)

### Next Steps for TICKET-5
1. Set priority (likely HIGH - damaged/broken product requiring replacement)
2. Route to appropriate team (likely fulfillment, operations, or customer-service team)
3. Draft response addressing damaged shipment, replacement process, and next steps
4. Mark complete
5. **ALL TICKETS WILL BE COMPLETE**

### Key Knowledge Base Info Learned
- **Account**: Password reset links expire in 1 hour, sent from noreply@support.example.com
- **Billing**: Refunds take 5-7 business days, pro-rated for annual plans, billing on same date monthly/yearly; accepts Visa, Mastercard, Amex, PayPal
- **Technical**: Max upload 100MB, supported formats: PDF, DOCX, PNG, JPG, CSV; system requirements: 4GB RAM, modern browsers
- **Product category**: Does not exist in KB (only billing, technical, account available)
- **Shipping info**: Not found in knowledge base

### Team Routing Patterns Observed
- account-services: Account access issues
- billing-team: Billing/payment inquiries
- product-success: Product features, integrations, plan comparisons

### Remaining Work
1 ticket left to complete (TICKET-5 - final ticket, currently in progress at step 3 of 7)
</summary>

============================================================
Turn 25: Input=  2,077 tokens | Output=  496 tokens | Messages= 1 | Cumulative In=  79,229
Turn 26: Input=  2,942 tokens | Output=  438 tokens | Messages= 3 | Cumulative In=  82,171

============================================================
OPTIMIZED RESULTS (WITH COMPACTION)
============================================================
Total turns:   26
Compactions:   2
Input tokens:  82,171
Output tokens: 4,275
Total tokens:  86,446
============================================================

With automatic context compaction enabled, we can see that our token usage per turn does not grow linearly, but is reduced after each compaction event. There were two compaction events during the processing of tickets, and the follow turn shows a reduction in total token usage.

Compared to the baseline version, we only used 79,000 tokens. We've also printed out the summary messages generated after each compaction event, showing how Claude effectively condensed prior ticket details into summaries.
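
No turn in the log has an input above 5,000 tokens, yet compaction still fired twice. One explanation, inferred from the log rather than from the SDK source, is that the check counts input plus output tokens. The sketch below tests that assumption against the turns around each compaction.

```python
# (input_tokens, output_tokens) copied from the log above.
usage_log = {
    14: (4_519, 67),
    15: (4_711, 57),
    16: (4_934, 97),
    17: (1_774, 94),
    23: (4_687, 64),
    24: (4_914, 160),
    25: (2_077, 496),
}
THRESHOLD = 5_000

# Candidate rule 1: only input tokens count.
by_input = [turn for turn, (inp, _) in usage_log.items() if inp > THRESHOLD]
# Candidate rule 2 (assumption): input and output tokens count together.
by_total = [turn for turn, (inp, out) in usage_log.items() if inp + out > THRESHOLD]

print(by_input)  # []
print(by_total)  # [16, 24]
```

The second rule picks out turns 16 and 24, exactly the turns that precede the two compaction events.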

Let's look at the final response after processing all 5 tickets with compaction enabled.

print(message.content[-1].text)

Perfect! **ALL 5 TICKETS HAVE BEEN SUCCESSFULLY COMPLETED!** 🎉

## Final Summary - All Tickets Processed

### TICKET-5 (Morgan Brown) - **COMPLETED** ✓
- **Issue**: Damaged package (Order #ORD-43312), broken product inside, needs replacement
- **Category**: shipping
- **Priority**: high
- **Team**: logistics-team
- **Status**: resolved
- **Response**: Apologized for damaged shipment, escalated to Logistics Team with HIGH priority, explained they'll process immediate replacement, provide return instructions, and contact customer with tracking and timeline

---

## 🎯 ALL 5 TICKETS COMPLETED

1. ✅ **TICKET-1** (Chris Davis) - Account locked → account-services
2. ✅ **TICKET-2** (Chris Williams) - Billing charge → billing-team  
3. ✅ **TICKET-3** (John Jones) - Google Sheets integration → product-success
4. ✅ **TICKET-4** (Sam Johnson) - Plan comparison → product-success
5. ✅ **TICKET-5** (Morgan Brown) - Damaged shipment → logistics-team

### Processing Statistics
- **Total tickets processed**: 5 of 5 (100%)
- **Steps per ticket**: 7 (fetch, classify, research, prioritize, route, draft, complete)
- **Total operations**: 35 successful operations
- **Categories used**: account, billing, product (2x), shipping
- **Teams utilized**: account-services, billing-team, product-success (2x), logistics-team
- **Priority distribution**: 2 high, 2 medium, 1 low

All tickets have been properly classified, prioritized, routed to the appropriate teams, and have draft responses ready for team review! 🎊

Comparing Results

The two runs show a clear difference in token usage: the run with compaction used far fewer tokens while still completing the workflow and producing a final summary.

Here's what changed with automatic context compaction:

  1. Context resets after several tickets - When processing 5-7 tickets generates 5k+ tokens of tool results, the SDK automatically:

    • Injects a summary prompt
    • Has Claude generate a completion summary wrapped in <summary></summary> tags
    • Clears the conversation history and discards detailed classifications, KB searches, and responses
    • Continues with only the completion summary
  2. Input tokens stay bounded - Instead of accumulating to 100k+ as we process more tickets, input tokens reset after each compaction. When processing Ticket #5, we're NOT carrying the full tool results from Tickets #1-4.

  3. Task completes successfully - The workflow continues smoothly through all tickets without hitting context limits

  4. Quality is preserved - The summaries retain critical information:

    • Tickets processed with their IDs
    • Categories and priorities assigned
    • Teams routed to
    • Overall progress status

    All tickets are still properly classified, prioritized, routed, and responded to.

  5. Natural workflow - This mirrors how real support agents work: resolve a ticket, document it briefly in the system, close it, move to the next one. You don't keep every knowledge base article and full response draft open while working on new tickets.
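
Summary quality is also something you can check in code. The sketch below pulls ticket IDs and priorities out of an excerpt of the second summary; the helper name is hypothetical, and the regex assumes the summary keeps the format seen in this run, with a Priority line under each ticket heading.

```python
import re
from collections import Counter

# Excerpt of the second summary, trimmed to headings and priorities.
summary_excerpt = """
**TICKET-1 (Chris Davis) - COMPLETED**
- Priority: high
**TICKET-2 (Chris Williams) - COMPLETED**
- Priority: high
**TICKET-3 (John Jones) - COMPLETED**
- Priority: medium
**TICKET-4 (Sam Johnson) - COMPLETED**
- Priority: low
**TICKET-5 (Morgan Brown) - IN PROGRESS**
- Priority: NOT YET SET
"""


def priorities_by_ticket(summary: str) -> dict[str, str]:
    """Map each ticket ID to the first Priority line after its heading."""
    # Assumption: every ticket heading is followed by a "- Priority:" line.
    pattern = r"\*\*(TICKET-\d+).*?- Priority: ([^\n]+)"
    return dict(re.findall(pattern, summary, flags=re.DOTALL))


found = priorities_by_ticket(summary_excerpt)
missing = {f"TICKET-{i}" for i in range(1, 6)} - found.keys()

# The final response reports TICKET-5 as high priority.
found["TICKET-5"] = "high"
distribution = dict(Counter(found.values()))

print(missing)  # set()
print(distribution)  # {'high': 3, 'medium': 1, 'low': 1}
```

No ticket was lost, but the count differs from the "2 high, 2 medium, 1 low" line in Claude's final response. Aggregate statistics like this are safer to compute from the ticket records than to take from the model's recap.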

Let's visualize the token savings:

# Compare baseline vs compaction
print("=" * 70)
print("TOKEN USAGE COMPARISON")
print("=" * 70)
print(f"{'Metric':<30} {'Baseline':<20} {'With Compaction':<20}")
print("-" * 70)
print(f"{'Input tokens:':<30} {total_input:>19,} {total_input_compact:>19,}")
print(f"{'Output tokens:':<30} {total_output:>19,} {total_output_compact:>19,}")
print(
    f"{'Total tokens:':<30} {total_input + total_output:>19,} {total_input_compact + total_output_compact:>19,}"
)
print(f"{'Compactions:':<30} {'N/A':>19} {compaction_count:>19}")
print("=" * 70)

# Calculate savings
token_savings = (total_input + total_output) - (total_input_compact + total_output_compact)
savings_percent = (
    (token_savings / (total_input + total_output)) * 100 if (total_input + total_output) > 0 else 0
)
print(f"\n💰 Token Savings: {token_savings:,} tokens ({savings_percent:.1f}% reduction)")

======================================================================
TOKEN USAGE COMPARISON
======================================================================
Metric                         Baseline             With Compaction     
----------------------------------------------------------------------
Input tokens:                              204,416              82,171
Output tokens:                               4,422               4,275
Total tokens:                              208,838              86,446
Compactions:                                   N/A                   2
======================================================================

💰 Token Savings: 122,392 tokens (58.6% reduction)
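
The summarization calls don't appear as turns in the log, so they seem to be left out of these totals. Here is a rough estimate of the savings with them included. It rests on two assumptions: each summarization call reads about as many tokens as the triggering turn used, and each summary is no larger than the input of the turn that follows it.

```python
baseline_total = 208_838
compacted_total = 86_446

# Assumption: summarization input is about the triggering turn's input + output.
summary_inputs = [4_934 + 97, 4_914 + 160]  # turns 16 and 24
# Assumption: summary output is at most the next turn's input.
summary_outputs = [1_774, 2_077]  # turns 17 and 25

overhead = sum(summary_inputs) + sum(summary_outputs)
adjusted_total = compacted_total + overhead
adjusted_savings = (baseline_total - adjusted_total) / baseline_total * 100

print(f"{overhead:,}")  # 13,956
print(f"{adjusted_savings:.1f}%")  # 51.9%
```

Under these assumptions compaction still roughly halves token usage. The two runs also drew different tickets and took different numbers of turns (37 vs. 26), so expect the exact percentage to vary.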

How Compaction Works Under the Hood

When the tool_runner detects that token usage has exceeded the threshold, it automatically:

  1. Pauses the workflow before making the next API call
  2. Injects a summary request as a user message asking Claude to summarize progress
  3. Generates a summary - Claude produces a summary wrapped in <summary></summary> tags containing:
    • Completed tickets: Brief records of tickets resolved (IDs, categories, priorities, outcomes)
    • Progress status: How many tickets processed, how many remain
    • Key patterns: Any notable trends across tickets
    • Next steps: What to do next (continue processing remaining tickets)
  4. Clears history - The entire conversation history (including all tool results) is replaced with just the summary
  5. Resumes processing - Claude continues working with the compressed context, processing the next batch of tickets
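
Steps 1 and 2 hide a detail you'd need to handle if you built this yourself: the Messages API expects each tool_use block to be answered by a tool_result, so a summary request shouldn't follow an unanswered tool call. The sketch below shows one way to deal with that. build_summary_request and the sample messages are hypothetical, and it is an assumption that the SDK does anything similar.

```python
def build_summary_request(history: list[dict], prompt: str) -> list[dict]:
    """Append the summary prompt, dropping unanswered tool calls (hypothetical)."""
    request = list(history)  # shallow copy so the caller's list is unchanged
    last = request[-1]
    if last["role"] == "assistant" and isinstance(last["content"], list):
        # A trailing assistant message has no tool_result yet, so strip its calls.
        kept = [block for block in last["content"] if block["type"] != "tool_use"]
        if kept:
            request[-1] = {"role": "assistant", "content": kept}
        else:
            request.pop()  # nothing but tool calls: remove the whole message
    request.append({"role": "user", "content": prompt})
    return request


paused_history = [
    {"role": "user", "content": "Process the queue."},
    {
        "role": "assistant",
        "content": [
            {"type": "text", "text": "Fetching the next ticket."},
            {"type": "tool_use", "id": "call_1", "name": "get_next_ticket", "input": {}},
        ],
    },
]
summary_request = build_summary_request(paused_history, "Summarize your progress.")
print(summary_request)
```

In this sketch the dropped call never runs, so the "Next steps" part of the summary is what prompts Claude to issue it again.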

Customizing Compaction Configuration

You can customize how compaction works to fit your specific use case. Here are the key configuration options:

Adjusting the Threshold

The context_token_threshold determines when compaction triggers:

compaction_control={
"enabled": True,
"context_token_threshold": 5000, # Compact after processing 5-7 tickets
}

Don't set the threshold too low, or the summary itself could trigger another compaction. We used 5,000 tokens for demonstration purposes; in practice, experiment with different settings to find what works best for your workflow.
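
One way to sanity-check a threshold is to estimate how many turns fit between compactions. This sketch uses turns 17 to 24 of the compaction log, assumes constant growth, and ignores output tokens; turns_under_threshold is a hypothetical helper.

```python
import math


def turns_under_threshold(threshold: int, restart_input: int, growth: float) -> int:
    """Count turns whose input stays within the threshold after a compaction."""
    headroom = threshold - restart_input
    if headroom < 0:
        return 0  # the compacted context alone is already over the threshold
    return math.floor(headroom / growth) + 1


restart = 1_774  # input on turn 17, right after the first compaction
# Assumption: constant growth, averaged over turns 17 to 24.
per_turn = (4_914 - 1_774) / 7

room = {t: turns_under_threshold(t, restart, per_turn) for t in (1_500, 2_000, 5_000, 20_000)}
print(room)  # {1500: 0, 2000: 1, 5000: 8, 20000: 41}
```

The estimate of 8 turns at 5,000 matches the run, while a threshold near the post-compaction size would leave almost no room for real work.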

Here are some general guidelines:

  • Low thresholds (5k-20k):
    • Use for iterative task processing with clear boundaries
    • More frequent compaction, minimal context accumulation
    • Best for sequential entity processing
  • Medium thresholds (50k-100k):
    • Use for multi-phase workflows with fewer, larger natural checkpoints
    • Balances context retention against context size
    • Suitable for workflows with expensive tool calls
  • High thresholds (100k-150k):
    • Use for tasks requiring substantial historical context
    • Less frequent compaction preserves more raw details
    • Higher per-call costs but fewer compactions
  • Default (100k): Good balance for general long-running tasks

For ticket processing: The 5k threshold works well because each ticket's workflow generates substantial tool results, but tickets are independent. After resolving Ticket A, you don't need its detailed KB searches when processing Ticket B.
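
To get a feel for how the threshold affects total input tokens, here is a toy simulation. It assumes every call adds the same number of tokens, each call re-reads the whole context, and the summary call reads the context once more. The simulate helper and all sizes are hypothetical, so treat the results as a shape rather than a prediction.

```python
from typing import Optional


def simulate(
    calls: int, per_call: int, threshold: Optional[int], summary: int
) -> tuple[int, int]:
    """Hypothetical model: return (total input tokens, number of compactions)."""
    context = total_input = compactions = 0
    for _ in range(calls):
        context += per_call  # new messages and tool results join the history
        total_input += context  # the whole history is sent on this call
        if threshold is not None and context > threshold:
            total_input += context  # the summary request re-reads the history once
            context = summary  # history is replaced by the summary
            compactions += 1
    return total_input, compactions


# Placeholder workload: 30 calls adding 500 tokens each, 500-token summaries.
print(simulate(30, 500, None, 500))  # (232500, 0)
print(simulate(30, 500, 20_000, 500))  # (232500, 0)
print(simulate(30, 500, 5_000, 500))  # (103500, 2)
```

In this toy workload the context never reaches 20k, so only the low threshold has any effect.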

Using a Different Model for Summarization

You can also use a faster, cheaper model to generate the summaries:

compaction_control={
    "enabled": True,
    "model": "claude-haiku-4-5",  # Use Haiku for cost-effective summaries
}

Custom Summary Prompts

You can provide a custom prompt to guide how summaries are generated. This is especially useful for customer service workflows where you need to preserve specific types of information.

For example, we could define a custom prompt based on our requirements:

  • Ticket summaries for all completed tickets
  • Categories and priorities assigned
  • Teams routed to
  • Progress status (tickets completed, tickets remaining)
  • Next steps in the workflow

compaction_control={
    "enabled": True,
    "summary_prompt": """You are processing customer support tickets from a queue.

Create a focused summary that preserves:

1. **COMPLETED TICKETS**: For each ticket you've fully processed:
   - Ticket ID and customer name
   - Issue category and priority assigned
   - Team routed to
   - Brief outcome

2. **PROGRESS STATUS**:
   - How many tickets you've completed
   - Approximately how many remain in the queue

3. **NEXT STEPS**: Continue processing the next ticket

Format with clear sections and wrap in <summary></summary> tags.""",
}
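
If you run several workflows, it may help to build the configuration from a list of must-keep fields. This minimal sketch assumes the options shown above can be combined in one dictionary; build_compaction_control and the prompt wording are hypothetical, while the dictionary keys come from the earlier snippets.

```python
from typing import Any, Optional


def build_compaction_control(
    preserve: list[str], threshold: int = 100_000, model: Optional[str] = None
) -> dict[str, Any]:
    """Hypothetical helper that assembles a compaction_control dictionary."""
    bullets = "\n".join(f"- {item}" for item in preserve)
    control: dict[str, Any] = {
        "enabled": True,
        "context_token_threshold": threshold,
        # Illustrative prompt wording; adapt it to your workflow.
        "summary_prompt": (
            f"Create a focused summary that preserves:\n{bullets}\n"
            "Wrap it in <summary></summary> tags."
        ),
    }
    # Only override the summarization model when one is requested.
    if model is not None:
        control["model"] = model
    return control


compaction_control = build_compaction_control(
    preserve=["Completed ticket IDs", "Teams routed to", "Tickets remaining"],
    threshold=5_000,
    model="claude-haiku-4-5",
)
print(compaction_control["summary_prompt"])
```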

Compaction Without Tools: Simple Chat Loop

While the examples above focus on tool-heavy agentic workflows, context compaction is also valuable for simple conversational applications where users drive the conversation.

Note: The compaction_control parameter demonstrated above works with tool_runner for agentic workflows with tools. For simple chat applications without tools, you'll implement compaction manually using the same principles.

Consider a chat application where users have extended conversations with Claude: discussing complex topics, iterating on ideas, or working through problems. As the conversation grows, you face the same context accumulation challenges.

The Difference: Token growth comes from the back-and-forth conversation itself rather than from tool results. Each exchange adds messages to the history:

  • User asks a question
  • Claude provides a detailed response
  • User asks for clarification or elaboration
  • Claude responds with more context
  • This repeats dozens or hundreds of times

Without compaction, every API call resends the entire conversation history, so by turn 50 each request carries all of the preceding exchanges.
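
A rough estimate shows why this adds up. Assume, for illustration only, that each exchange adds a constant t tokens, so the call at turn k sends about k·t tokens. The cumulative input over n turns is then approximately:

$$
T(n) \approx \sum_{k=1}^{n} k\,t = t\,\frac{n(n+1)}{2}
$$

For n = 50 that is 1,275·t, or about 637,500 tokens if t is an assumed 500. Cumulative input grows quadratically with conversation length, whereas compaction caps each call near the threshold and keeps growth roughly linear.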

The Solution: Implement compaction manually in your chat loop using the same pattern:

  1. Track token usage after each turn
  2. When the threshold is exceeded, request a summary
  3. Replace the conversation history with the summary
  4. Continue the conversation with compressed context

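Let's see how to implement this. The script assumes ANTHROPIC_API_KEY is set in your environment, and the MODEL value is the same one set in Setup:

#!/usr/bin/env python3
"""
Simple Compaction Example - User-Driven Chat Loop

This shows the basic pattern for a chat application with compaction.
No tools required - just a simple loop where the user drives continuation.
"""
import anthropic

client = anthropic.Anthropic()  # Reads ANTHROPIC_API_KEY from the environment

# Configuration
MODEL = "claude-sonnet-4-6"
COMPACTION_THRESHOLD = 3000  # Compact when tokens exceed this (low for demo purposes)

# Structured summarization prompt for compaction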
SUMMARY_PROMPT = """You have been working on the task described above but have not yet completed it. Write a continuation summary that will allow you (or another instance of yourself) to resume work efficiently in a future context window where the conversation history will be replaced with this summary. Your summary should be structured, concise, and actionable. Include:
1. **Task Overview**
- The user's core request and success criteria
- Any clarifications or constraints they specified
2. **Current State**
- What has been completed so far
- Files created, modified, or analyzed (with paths if relevant)
- Key outputs or artifacts produced
3. **Important Discoveries**
- Technical constraints or requirements uncovered
- Decisions made and their rationale
- Errors encountered and how they were resolved
- What approaches were tried that didn't work (and why)
4. **Next Steps**
- Specific actions needed to complete the task
- Any blockers or open questions to resolve
- Priority order if multiple steps remain
5. **Context to Preserve**
- User preferences or style requirements
- Domain-specific details that aren't obvious
- Any promises made to the user
Be concise but complete—err on the side of including information that would prevent duplicate work or repeated mistakes.
Write in a way that enables immediate resumption of the task.
Wrap your summary in <summary></summary> tags."""

# Message history
messages = []

print("Chat with Claude (type 'quit' to exit, or just hit Enter to continue)")
print("This is a demonstration - try having a conversation and watch compaction trigger")
print("=" * 60)

# Simulate a conversation for demo purposes
demo_messages = [
    "Help me understand how Python decorators work",
    "Can you show me an example with a timing decorator?",
    "How would I make a decorator that takes arguments?",
]

for user_input in demo_messages:
    print(f"\nYou: {user_input}")

    # Add user message
    messages.append({"role": "user", "content": user_input})

    # Get Claude's response
    response = client.messages.create(
        model=MODEL,
        max_tokens=2048,
        messages=messages,
    )
    messages.append(
        {
            "role": "assistant",
            "content": response.content,
        }
    )

    print("\nClaude: ", end="")
    for block in response.content:
        if block.type == "text":
            print(f"{block.text[:300]} ...")

    # Check if we should compact
    usage = response.usage

    # Calculate total tokens (includes cache tokens)
    total_input_tokens = (
        usage.input_tokens
        + (usage.cache_creation_input_tokens or 0)
        + (usage.cache_read_input_tokens or 0)
    )
    total_tokens = total_input_tokens + usage.output_tokens

    cache_info = ""
    if usage.cache_creation_input_tokens or usage.cache_read_input_tokens:
        cache_info = f" (cache: {usage.cache_creation_input_tokens or 0} write + {usage.cache_read_input_tokens or 0} read)"
    print(
        f"\n[Tokens: {total_input_tokens} in{cache_info} + {usage.output_tokens} out = {total_tokens} total]"
    )

    if total_tokens > COMPACTION_THRESHOLD:
        print(f"\n{'=' * 60}")
        print(f"🔄 Compacting conversation... {len(messages)} messages → ", end="", flush=True)

        # Get summary using structured prompt
        summary_response = client.messages.create(
            model=MODEL,
            max_tokens=4096,
            messages=messages + [{"role": "user", "content": SUMMARY_PROMPT}],
        )
        summary_text = "".join(
            block.text for block in summary_response.content if block.type == "text"
        )

        # Replace history with summary
        messages = [{"role": "user", "content": summary_text}]
        print("1 message")
        print(f"{'=' * 60}\n")

print(f"Final conversation messages: {messages[-1].get('content')}")
print("\nDemo complete! In a real application, this loop would continue with user input.")

Chat with Claude (type 'quit' to exit, or just hit Enter to continue)
This is a demonstration - try having a conversation and watch compaction trigger
============================================================

You: Help me understand how Python decorators work

Understanding the Chat Loop Pattern

The example above demonstrates manual compaction in a conversational context. Here's how it works:

Key Components:

  1. Token Tracking: After each response, calculate total tokens (input + output + cache tokens)
  2. Threshold Check: When the total exceeds the threshold, trigger compaction
  3. Summary Request: Send the conversation history plus the structured SUMMARY_PROMPT to Claude
  4. History Replacement: Replace the entire message history with just the summary
  5. Continue: The next user message builds on the summary, not the full history
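
The first two components are easy to pull into small functions you can test without calling the API. In this sketch, the usage field names match the chat loop above; total_tokens, needs_compaction, and the SimpleNamespace stand-in with its numbers are hypothetical.

```python
from types import SimpleNamespace


def total_tokens(usage) -> int:
    """Hypothetical helper: input + cache writes + cache reads + output."""
    # Cache fields may be None, so treat a missing value as 0.
    return (
        usage.input_tokens
        + (usage.cache_creation_input_tokens or 0)
        + (usage.cache_read_input_tokens or 0)
        + usage.output_tokens
    )


def needs_compaction(usage, threshold: int) -> bool:
    """Hypothetical helper: True once the total strictly exceeds the threshold."""
    return total_tokens(usage) > threshold


# Stand-in for response.usage, with made-up numbers.
usage = SimpleNamespace(
    input_tokens=400,
    cache_creation_input_tokens=None,
    cache_read_input_tokens=2_000,
    output_tokens=900,
)
print(total_tokens(usage))  # 3300
print(needs_compaction(usage, threshold=3_000))  # True
```

Leaving out the cache fields here would give 1,300 tokens and miss the compaction, even though the cached content still occupies the context window.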

When to Use This Pattern:

  • Extended brainstorming sessions: Users exploring ideas with Claude over many turns
  • Learning conversations: Tutorials or explanations that span dozens of exchanges
  • Iterative refinement: Users providing feedback on drafts, designs, or solutions
  • Chat applications: Any multi-turn conversation interface

Key Differences from Tool Runner:

Aspect               Tool Runner (Automatic)            Chat Loop (Manual)
--------------------------------------------------------------------------------------
Trigger              Automatic when threshold reached   You implement threshold check
Summary              SDK handles summary request        You make explicit API call
History Management   SDK replaces messages              You manually replace list
Use Case             Agentic workflows with tools       User-driven conversations

Production Considerations:

  1. Adjust the threshold: The 3,000-token value above is for demo purposes; use a much larger threshold in real applications
  2. Customize the summary prompt: Tailor it to your conversation type (brainstorming vs. technical support vs. tutoring)
  3. Show user indicators: Display a message like "Summarizing conversation..." so users understand the pause
  4. Preserve key context: Ensure the summary prompt captures domain-specific information your users care about
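
The sketch below combines a user indicator with one possible way to preserve context: keeping the most recent messages verbatim and summarizing only the older ones. That is a variation on the loop above, which summarizes everything. compact_chat, summarize, notify, and keep_last are hypothetical names.

```python
from typing import Callable

Message = dict[str, str]


def compact_chat(
    messages: list[Message],
    summarize: Callable[[list[Message]], str],
    notify: Callable[[str], None],
    keep_last: int = 2,
) -> list[Message]:
    """Hypothetical helper: summarize older turns, keep the newest ones verbatim."""
    split = len(messages) - keep_last
    if split <= 0:
        return messages  # nothing old enough to summarize
    notify("Summarizing conversation...")  # explain the pause to the user
    summary = summarize(messages[:split])
    return [{"role": "user", "content": summary}] + messages[split:]


chat = [
    {"role": "user", "content": "What is a decorator?"},
    {"role": "assistant", "content": "A callable that wraps a function."},
    {"role": "user", "content": "Show a timing example."},
    {"role": "assistant", "content": "Here is one."},
]
# The lambda stands in for the summary API call.
chat = compact_chat(chat, lambda old: f"<summary>{len(old)} messages</summary>", print)
print(len(chat))  # 3
```

An even keep_last keeps whole user/assistant pairs together, assuming the history alternates roles and ends with an assistant reply.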

This pattern gives you full control over when and how compaction happens, making it ideal for conversational applications where the SDK's automatic tool-runner compaction isn't available.

Limitations and Considerations

While automatic context compaction is powerful, there are important limitations to understand:

Server-Side Sampling Loops

Current Limitation: Compaction does not work optimally with server-side sampling loops, such as server-side web search tools.

Why: Cache tokens accumulate across sampling loops, which can trigger compaction prematurely based on cached content rather than actual conversation history.
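
A toy calculation illustrates the effect. It assumes the reported usage adds up the context read on every internal iteration of the server-side loop; that accounting model, both helpers, and the sizes are assumptions for illustration, not the API's documented formula.

```python
def actual_context(history: int, iterations: int, step: int) -> int:
    """Hypothetical: real context size after the loop, adding `step` tokens per iteration."""
    return history + iterations * step


def accumulated_usage(history: int, iterations: int, step: int) -> int:
    """Hypothetical: usage if every iteration's context read is summed."""
    return sum(history + i * step for i in range(1, iterations + 1))


THRESHOLD = 100_000  # the default threshold mentioned earlier
real = actual_context(history=30_000, iterations=4, step=2_000)
reported = accumulated_usage(history=30_000, iterations=4, step=2_000)

print(real, real > THRESHOLD)  # 38000 False
print(reported, reported > THRESHOLD)  # 140000 True
```

Under these assumptions, compaction would fire while the conversation itself is still well below the threshold.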

This feature works best with:

  • ✅ Client-side tools (like the customer service API in this cookbook)
  • ✅ Standard agentic workflows with regular tool use
  • ✅ File operations, database queries, API calls

It is not a good fit for:

  • ❌ Server-side Extended Thinking
  • ❌ Server-side web search tools

Information Loss

Trade-off: Summaries inherently lose some information. While Claude is good at identifying key points, some details will be compressed or omitted.

In ticket processing:

  • ✅ Retained: Ticket IDs, categories, priorities, teams, outcomes, progress status
  • ❌ Lost: Full knowledge base article text, complete drafted response text, detailed classification reasoning

This is usually acceptable: to keep working through the queue, Claude needs the completion records, not every KB article and full response text.

Mitigation:

  • Use custom summary prompts to preserve critical information
  • Set higher thresholds for tasks requiring extensive historical context
  • Structure your tasks to be modular (each phase builds on summaries, not raw details)
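
One way to apply the modular approach is to store full details outside the conversation and pass only a compact record forward. This is a sketch with hypothetical names (TicketRecord, archive, complete_ticket) and made-up values; an in-memory dictionary stands in for whatever storage you use.

```python
from dataclasses import dataclass


@dataclass(frozen=True)
class TicketRecord:
    """Hypothetical record covering both the retained and the lost fields."""
    ticket_id: str
    category: str
    priority: str
    team: str
    outcome: str
    kb_text: str  # would be lost in a summary
    draft: str  # would be lost in a summary


# Stand-in for a database or file; it is unaffected when history is compacted.
archive: dict[str, TicketRecord] = {}


def complete_ticket(record: TicketRecord) -> str:
    """Archive the full record and return only a one-line result for the context."""
    archive[record.ticket_id] = record
    return " | ".join(
        [record.ticket_id, record.category, record.priority, record.team, record.outcome]
    )


line = complete_ticket(
    TicketRecord("T-1", "billing", "high", "payments", "resolved", "(article)", "(reply)")
)
print(line)  # T-1 | billing | high | payments | resolved
```

The full article and draft stay retrievable by ticket ID even after the conversation history is replaced.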

When NOT to Use Compaction

Avoid compaction for:

  1. Short tasks: If your task completes within 50k-100k tokens, compaction adds unnecessary overhead
  2. Tasks requiring full audit trails: Some tasks need access to ALL previous details
  3. Server-side sampling workflows: As mentioned above, wait for this limitation to be addressed
  4. Highly iterative refinement: Tasks where each step critically depends on exact details from all previous steps

When TO Use Compaction

Compaction is ideal for:

  1. Sequential processing: Handling multiple items one after another, like our ticket workflow
  2. Multi-phase workflows: Tasks where each phase can summarize progress before moving on
  3. Iterative data processing: Processing large datasets in chunks or entities one at a time
  4. Extended analysis sessions: Analyzing data across many entities
  5. Batch operations: Processing hundreds of items where each is independent

Ticket processing is a perfect use case because:

  • Each ticket workflow is largely independent
  • You need completion summaries, not full tool results
  • Natural compaction points exist (after completing several tickets)
  • The workflow is iterative and sequential
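
The cases to avoid can be condensed into a rough checklist. compaction_recommended and its parameters are hypothetical, and the 50k cutoff is an assumption taken from the low end of the 50k-100k range for short tasks; treat the result as a starting point rather than a rule.

```python
def compaction_recommended(
    expected_tokens: int,
    needs_audit_trail: bool = False,
    uses_server_side_loop: bool = False,
    needs_exact_history: bool = False,
    short_task_limit: int = 50_000,  # assumed cutoff; tune within 50k-100k
) -> bool:
    """Hypothetical heuristic: False if any "when not to use" case applies."""
    is_short = expected_tokens <= short_task_limit
    return not (is_short or needs_audit_trail or uses_server_side_loop or needs_exact_history)


# A long batch of independent items versus the same batch using server-side web search.
print(compaction_recommended(300_000))  # True
print(compaction_recommended(300_000, uses_server_side_loop=True))  # False
```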

Summary

Automatic context compaction lets long-running agentic workflows continue beyond typical context limits. In this cookbook, we explored it through a customer service ticket processing workflow, where it cut total token usage by 58.6%.

Next Steps

Try implementing compaction in your own workflows:

  1. Identify natural compaction points (after processing each item, completing each phase, etc.)
  2. Start with an aggressive threshold (5k-10k) if you have clear per-item boundaries
  3. Use custom summary prompts to preserve critical information
  4. Monitor when compaction triggers and verify quality is maintained
  5. Adjust the threshold based on what you observe: raise it if needed details are lost, lower it if per-call context stays too large
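
For the monitoring step, one lightweight check is to confirm that each summary still mentions every item you finished. This sketch assumes you track completed IDs yourself; missing_from_summary and the "T-1" ID format are hypothetical, and the check only catches omissions, not inaccurate details.

```python
import re


def missing_from_summary(summary: str, completed_ids: list[str]) -> list[str]:
    """Hypothetical helper: IDs that the summary never mentions."""
    # Word boundaries keep "T-1" from matching inside "T-10".
    return [
        item_id
        for item_id in completed_ids
        if not re.search(rf"\b{re.escape(item_id)}\b", summary)
    ]


summary = "<summary>Completed T-2 (billing) and T-10 (login). 3 remain.</summary>"
print(missing_from_summary(summary, ["T-1", "T-2", "T-10"]))  # ['T-1']
```

A non-empty result is a hint to tighten the custom summary prompt or raise the threshold.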

For more on effective context management, see Effective Context Engineering for AI Agents.
