Cookbook

Using a calculator tool with Claude

Provide Claude with a calculator tool for arithmetic operations and mathematical problem solving.

Alex Albert
@alexalbertt
Published on April 3, 2024

In this recipe, we'll give Claude a simple calculator tool for performing arithmetic based on user input. We'll define the tool, then show how Claude calls it to solve mathematical problems.

Step 1: Set up the environment

First, let's install the required libraries and set up the Claude API client.

python
%pip install anthropic

python
from anthropic import Anthropic
 
# With no arguments, the client reads the API key from the ANTHROPIC_API_KEY environment variable
client = Anthropic()
MODEL_NAME = "claude-opus-4-1"

Step 2: Define the calculator tool

We'll define a simple calculator tool that can perform basic arithmetic operations. The tool will take a mathematical expression as input and return the result.

Note that we call eval on the expression Claude outputs. This is bad practice because eval executes its input as Python code; we use it here only for demonstration.
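
One way to avoid eval is to parse the expression into a syntax tree and evaluate only an allowlist of node types. Here is a minimal sketch of that swapped-in approach, assuming only +, -, *, / and numeric literals are needed. The names safe_calculate, BINARY_OPS, and UNARY_OPS are hypothetical and not part of the original recipe.

```python
import ast
import operator

# Assumption: only these operators are needed. ** is left out so that
# inputs such as 9**9**9 are rejected instead of tying up the process.
BINARY_OPS = {
    ast.Add: operator.add,
    ast.Sub: operator.sub,
    ast.Mult: operator.mul,
    ast.Div: operator.truediv,
}
UNARY_OPS = {ast.UAdd: operator.pos, ast.USub: operator.neg}


def _evaluate(node):
    # Accept plain int and float literals only (the exact type check excludes bool)
    if isinstance(node, ast.Constant) and type(node.value) in (int, float):
        return node.value
    if isinstance(node, ast.BinOp) and type(node.op) in BINARY_OPS:
        return BINARY_OPS[type(node.op)](_evaluate(node.left), _evaluate(node.right))
    if isinstance(node, ast.UnaryOp) and type(node.op) in UNARY_OPS:
        return UNARY_OPS[type(node.op)](_evaluate(node.operand))
    # Names, calls, attributes, tuples, and all other syntax end up here
    raise ValueError("unsupported syntax")


def safe_calculate(expression):
    # Hypothetical eval-free calculator that returns its result as a string
    try:
        tree = ast.parse(expression.strip(), mode="eval")
        return str(_evaluate(tree.body))
    except (SyntaxError, ValueError, ZeroDivisionError, OverflowError, RecursionError):
        return "Error: Invalid expression"


print(safe_calculate("2 + 3 * 4"))  # 14
print(safe_calculate("__import__('os')"))  # Error: Invalid expression
```

Because unsupported input is rejected rather than cleaned up, an expression with thousands separators such as 1,984 also returns the error string. The rest of this recipe keeps the simpler eval version.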

python
import re
 
 
def calculate(expression):
    # Keep only digits, the operators + - * /, parentheses, and decimal points
    expression = re.sub(r"[^0-9+\-*/().]", "", expression)
 
    try:
        # Evaluate the expression using the built-in eval() function
        # Note: eval is used here for demonstration purposes only.
        # In production, use a safer alternative like ast.literal_eval or a math parser.
        result = eval(expression)  # noqa: S307
        return str(result)
    except (SyntaxError, ZeroDivisionError, NameError, TypeError, OverflowError):
        return "Error: Invalid expression"
 
 
tools = [
    {
        "name": "calculator",
        "description": "A simple calculator that performs basic arithmetic operations.",
        "input_schema": {
            "type": "object",
            "properties": {
                "expression": {
                    "type": "string",
                    "description": "The mathematical expression to evaluate (e.g., '2 + 3 * 4').",
                }
            },
            "required": ["expression"],
        },
    }
]

In this example, we define a calculate function that takes a mathematical expression as input, uses a regular expression to remove every character other than digits, the operators + - * /, parentheses, and decimal points, and then evaluates what remains with the built-in eval() function. If evaluation succeeds, the result is returned as a string; if it fails, an error message is returned instead.
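
The regular expression deletes unexpected characters instead of rejecting them, which helps in some cases and silently changes the meaning in others. The short sketch below isolates that filter so you can see both effects; the helper name sanitize is hypothetical, while the pattern is the one used in calculate.

```python
import re


def sanitize(expression):
    # Hypothetical helper: applies the same pattern as calculate(), without evaluating
    return re.sub(r"[^0-9+\-*/().]", "", expression)


# Helpful: thousands separators and spaces are dropped
print(sanitize("1,984,135 * 9,343,116"))  # 1984135*9343116

# Misleading: letters are dropped, so the expression means something else
print(sanitize("2 x 3"))  # 23
print(sanitize("1e3 + 1"))  # 13+1
print(sanitize("sqrt(16)"))  # (16)

# Unchanged: exponentiation passes the filter and could be very slow to evaluate
print(sanitize("9 ** 9 ** 9"))  # 9**9**9
```

For anything beyond a demo, returning an error for unexpected characters is likely safer, since it gives Claude a chance to retry rather than report a wrong number.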

We then define the calculator tool with an input schema that expects a single expression property of type string.
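
To make the schema concrete, here is a minimal sketch of which tool inputs satisfy it. The matches_schema helper is hypothetical and assumes only the two rules this schema uses (required keys and string-typed properties); it is not a full JSON Schema validator.

```python
# The calculator's input schema, with the description field omitted for brevity
INPUT_SCHEMA = {
    "type": "object",
    "properties": {"expression": {"type": "string"}},
    "required": ["expression"],
}

# Assumption: "string" is the only property type that needs to be supported
JSON_TYPES = {"string": str}


def matches_schema(tool_input, schema):
    # Hypothetical helper: the input must be an object (a dict in Python)
    if not isinstance(tool_input, dict):
        return False
    # Every required key must be present
    if any(key not in tool_input for key in schema["required"]):
        return False
    # Each declared property that is present must have the declared type
    return all(
        isinstance(tool_input[name], JSON_TYPES[spec["type"]])
        for name, spec in schema["properties"].items()
        if name in tool_input
    )


print(matches_schema({"expression": "2 + 3 * 4"}, INPUT_SCHEMA))  # True
print(matches_schema({"expression": 14}, INPUT_SCHEMA))  # False
print(matches_schema({}, INPUT_SCHEMA))  # False
```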

Step 3: Interact with Claude

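Now, let's see how Claude uses the calculator tool to solve mathematical problems. We send the user's message along with the tool definition. If the response's stop reason is tool_use, we run the calculator on Claude's input and send the output back in a tool_result block so Claude can write its final answer.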

python
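def process_tool_call(tool_name, tool_input):
    # Route the tool call to the matching Python function
    if tool_name == "calculator":
        return calculate(tool_input["expression"])
    # Return an error string rather than None for an unrecognized tool name
    return f"Error: Unknown tool '{tool_name}'"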
 
 
def chat_with_claude(user_message):
    print(f"\n{'=' * 50}\nUser Message: {user_message}\n{'=' * 50}")
 
    message = client.messages.create(
        model=MODEL_NAME,
        max_tokens=4096,
        messages=[{"role": "user", "content": user_message}],
        tools=tools,
    )
 
    print("\nInitial Response:")
    print(f"Stop Reason: {message.stop_reason}")
    print(f"Content: {message.content}")
 
    if message.stop_reason == "tool_use":
        # Only the first tool_use block in the response is handled
        tool_use = next(block for block in message.content if block.type == "tool_use")
        tool_name = tool_use.name
        tool_input = tool_use.input
 
        print(f"\nTool Used: {tool_name}")
        print(f"Tool Input: {tool_input}")
 
        tool_result = process_tool_call(tool_name, tool_input)
 
        print(f"Tool Result: {tool_result}")
 
        # Replay the conversation and append the result, linked to the call by tool_use_id
        response = client.messages.create(
            model=MODEL_NAME,
            max_tokens=4096,
            messages=[
                {"role": "user", "content": user_message},
                {"role": "assistant", "content": message.content},
                {
                    "role": "user",
                    "content": [
                        {
                            "type": "tool_result",
                            "tool_use_id": tool_use.id,
                            "content": tool_result,
                        }
                    ],
                },
            ],
            tools=tools,
        )
    else:
        response = message
 
    # Take the first text block as the answer, or None if there is no text block
    final_response = next(
        (block.text for block in response.content if hasattr(block, "text")),
        None,
    )
    print(response.content)
    print(f"\nFinal Response: {final_response}")
 
    return final_response
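
The chat_with_claude function handles a single tool call. If Claude splits a problem into several calculations, one option is to loop until the stop reason is no longer tool_use, answering every tool_use block along the way. The sketch below shows that loop under stated assumptions: run_tool_loop and max_turns are hypothetical names, and scripted stand-in responses replace the API so that it runs offline.

```python
from types import SimpleNamespace


def run_tool_loop(create_message, run_tool, user_message, max_turns=5):
    # Hypothetical helper; max_turns is an assumed cap that prevents endless loops
    messages = [{"role": "user", "content": user_message}]
    for _ in range(max_turns):
        response = create_message(messages)
        if response.stop_reason != "tool_use":
            return "".join(b.text for b in response.content if b.type == "text")
        messages.append({"role": "assistant", "content": response.content})
        # Build one tool_result per tool_use block and send them in one user message
        results = [
            {
                "type": "tool_result",
                "tool_use_id": block.id,
                "content": run_tool(block.name, block.input),
            }
            for block in response.content
            if block.type == "tool_use"
        ]
        messages.append({"role": "user", "content": results})
    raise RuntimeError("No final answer within max_turns")


def tool_turn(call_id, expression):
    # Stand-in for an API response that requests one calculator call
    block = SimpleNamespace(
        type="tool_use", id=call_id, name="calculator", input={"expression": expression}
    )
    return SimpleNamespace(stop_reason="tool_use", content=[block])


# Scripted stand-in responses (not real model output): two tool calls, then text
script = iter(
    [
        tool_turn("call_1", "12851 - 593"),
        tool_turn("call_2", "12258 * 301 + 76"),
        SimpleNamespace(
            stop_reason="end_turn",
            content=[SimpleNamespace(type="text", text="The result is 3689734.")],
        ),
    ]
)
canned = {"12851 - 593": "12258", "12258 * 301 + 76": "3689734"}
calls = []


def fake_tool(name, tool_input):
    # Records each expression and returns its precomputed result
    calls.append(tool_input["expression"])
    return canned[tool_input["expression"]]


answer = run_tool_loop(lambda messages: next(script), fake_tool, "Calculate (12851 - 593) * 301 + 76")
print(answer)  # The result is 3689734.
```

To try it against the API, you could pass process_tool_call as run_tool and wrap client.messages.create (with the same model, max_tokens, and tools arguments) in a function that takes the messages list.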

Step 4: Try it out!

Let's try giving Claude a few example math questions now that it has access to a calculator.

python
chat_with_claude("What is the result of 1,984,135 * 9,343,116?")
chat_with_claude("Calculate (12851 - 593) * 301 + 76")
chat_with_claude("What is 15910385 divided by 193053?")
==================================================
User Message: What is the result of 1,984,135 * 9,343,116?
==================================================

Initial Response:
Stop Reason: tool_use
Content: [ContentBlock(text='<thinking>\nThe calculator function is the relevant tool to answer this request, since it involves evaluating a mathematical expression.\n\nThe required parameter for the calculator function is:\nexpression: The mathematical expression to evaluate.\n\nThe human has directly provided the full expression to evaluate in their request: "1,984,135 * 9,343,116". This contains all the information needed for the required expression parameter.\n\nSo I have the necessary information to invoke the calculator tool.\n</thinking>', type='text'), ContentBlockToolUse(id='toolu_01V2mzqp5qkB5QucRFjJUJLD', input={'expression': '1984135 * 9343116'}, name='calculator', type='tool_use')]

Tool Used: calculator
Tool Input: {'expression': '1984135 * 9343116'}
Tool Result: 18538003464660
[ContentBlock(text='Therefore, the result of 1,984,135 * 9,343,116 is 18,538,003,464,660.', type='text')]

Final Response: Therefore, the result of 1,984,135 * 9,343,116 is 18,538,003,464,660.

==================================================
User Message: Calculate (12851 - 593) * 301 + 76
==================================================

Initial Response:
Stop Reason: tool_use
Content: [ContentBlock(text='<thinking>\nThe user has provided a mathematical expression to be evaluated: (12851 - 593) * 301 + 76\nThis can be handled by the calculator tool. Let\'s check if the required "expression" parameter is provided:\nexpression: "(12851 - 593) * 301 + 76" - This is directly provided by the user.\nSince the required parameter is present, we can proceed with calling the calculator tool.\n</thinking>', type='text'), ContentBlockToolUse(id='toolu_01Mrrfy9adBzzxvhfZwnyJAe', input={'expression': '(12851 - 593) * 301 + 76'}, name='calculator', type='tool_use')]

Tool Used: calculator
Tool Input: {'expression': '(12851 - 593) * 301 + 76'}
Tool Result: 3689734
[ContentBlock(text='So the final result of evaluating the expression (12851 - 593) * 301 + 76 is 3689734.', type='text')]

Final Response: So the final result of evaluating the expression (12851 - 593) * 301 + 76 is 3689734.

==================================================
User Message: What is 15910385 divided by 193053?
==================================================

Initial Response:
Stop Reason: tool_use
Content: [ContentBlock(text='<thinking>\nThe calculator function is the appropriate tool to answer this request, since it can perform basic arithmetic operations like division.\n\nThe calculator function requires a single parameter:\n- expression: The mathematical expression to evaluate\n\nIn this case, the user has provided the full expression to evaluate (15910385 divided by 193053). Since all the required information has been provided, we can proceed with calling the calculator function.\n</thinking>', type='text'), ContentBlockToolUse(id='toolu_01BfnN4LKp7oPRgmRzWeYdBG', input={'expression': '15910385 / 193053'}, name='calculator', type='tool_use')]

Tool Used: calculator
Tool Input: {'expression': '15910385 / 193053'}
Tool Result: 82.41459599177428
[ContentBlock(text='So 15910385 divided by 193053 equals 82.41459599177428.', type='text')]

Final Response: So 15910385 divided by 193053 equals 82.41459599177428.

'So 15910385 divided by 193053 equals 82.41459599177428.'
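
As a quick sanity check, you can recompute the three expressions directly in Python and compare them with the tool results above. This small sketch assumes nothing beyond the numbers in the output; the variable names are illustrative.

```python
import math

# Recompute the expressions Claude sent to the calculator (variable names are illustrative)
product = 1984135 * 9343116
combined = (12851 - 593) * 301 + 76
quotient = 15910385 / 193053

# Integer arithmetic is exact in Python, so == is appropriate
print(product == 18538003464660)  # True
print(combined == 3689734)  # True

# Division returns a float, so compare within a tolerance
print(math.isclose(quotient, 82.41459599177428))  # True
```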