Claude Cookbook

Context engineering: memory, compaction, and tool clearing

Compare context engineering strategies for long-running agents and learn when each applies, what it costs, and how they compose.

Isabella He
@isabella-anthropic
Published on March 20, 2026

Context Engineering for AI Agents: Memory vs. Compaction vs. Tool Clearing

Introduction

A common challenge when building long-horizon agents is managing context. Tool results, the model's own reasoning, and user messages all accumulate, and eventually you either hit the token limit or start paying for context that isn't helping anymore. Studies using needle-in-a-haystack-style benchmarks have identified a phenomenon called context rot: as the number of tokens in the context window increases, the model's ability to accurately recall information from that context decreases. So even before the hard context limit is reached, the agent may be getting less out of each token.

Our engineering blog on effective context engineering for AI agents frames this as a resource problem: context is finite with diminishing marginal returns, and the core discipline is finding the smallest set of high-signal tokens that maximize the likelihood of your desired outcome. There are several levers for this: subagents that isolate work in their own context, programmatic tool calling that keeps large results out of the window entirely, and others.

This cookbook focuses on three: compaction, tool-result clearing, and memory. All three make the context window more efficient, so they can be hard to tell apart, but each works in a different way. Understanding those differences is what lets you map each tool to the part of your workload it actually helps with. Alongside other core context management strategies such as subagents, these three are essential for teams building long-running agents. They also all have first-party API support, so you can adopt them without building orchestration infrastructure.

  • Compaction distills the contents of a context window into a high-fidelity summary, letting the agent continue with minimal performance degradation when the conversation gets long.
  • Tool-result clearing addresses the bloat from tool use itself. As an agent pulls in tools and calls them, the results pile up, and deciding how much of that tool output to keep becomes an increasingly important part of managing context. Clearing drops old, re-fetchable results while keeping the record that the call happened.
  • Memory is structured note-taking: the agent writes to persistent external storage so it can track progress across tasks and sessions without keeping everything in active context.

Claude Code uses several of these strategies in production: compaction for long conversations and two complementary memory systems for cross-session persistence. Our API offers first-party implementations of all three: server-side compaction, context editing (which includes tool-result clearing), and the memory tool. This cookbook works through how to design with them: when each one applies, how to configure them, what changes when you use them independently vs. together, and sample use cases where different combinations make sense.

The examples center on a long-running research agent: one that reads a corpus of documents, takes notes, and builds on its findings across multiple sessions. It's a useful test case because it naturally hits all three problems: bulky document reads (clearing), long analytical conversations (compaction), and knowledge that needs to survive between sessions (memory).

What you'll learn

  • How to cap in-session token growth with clear_tool_uses when an agent's context is dominated by large, re-fetchable tool results like file reads and API responses
  • How to keep long conversations going with server-side compaction, including how to serialize the compaction block back and probe what survives the summary
  • How to persist agent knowledge across sessions by implementing a file-backed memory handler that the model drives itself, so Session 2 picks up where Session 1 left off
  • How to implement each primitive effectively: replacing the default compaction prompt to preserve what your agent needs, guiding what the agent writes to /memories, and testing clearing configs against your own workload's tool-use pattern
  • How to diagnose which part of the context problem your workload actually has, and pick the primitive that targets it, with a framework for mapping workload characteristics to the right tool

Prerequisites

To run this notebook, you will need:

  • An Anthropic API key set as ANTHROPIC_API_KEY in your environment or in a .env file
  • Python 3.11+ with the anthropic, python-dotenv, and matplotlib packages installed
  • research_corpus.py alongside this notebook (included in the repository). It defines CORPUS, a dict of eight synthetic review documents on model organisms for aging research (~40K tokens each, ~320K tokens total), plus probe questions used later to test what survives compaction. You can swap in your own documents by replacing the dict.
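
If you want to use your own documents, a minimal sketch of building the replacement dict could look like this. It assumes your documents are Markdown files in a single directory and keeps the /research/ path prefix the notebook uses for keys; load_corpus and my_corpus are hypothetical names, not part of the repository.

```python
import tempfile
from pathlib import Path


def load_corpus(directory: Path, prefix: str = "/research/") -> dict[str, str]:
    """Hypothetical helper: map virtual paths to the contents of each .md file."""
    return {
        prefix + file.name: file.read_text(encoding="utf-8")
        for file in sorted(directory.glob("*.md"))
    }


# Demo on a throwaway directory holding one placeholder file.
with tempfile.TemporaryDirectory() as tmp:
    Path(tmp, "yeast_review.md").write_text("placeholder text", encoding="utf-8")
    my_corpus = load_corpus(Path(tmp))

print(list(my_corpus))  # ['/research/yeast_review.md']
```

A different corpus would likely also need matching changes to the filenames in RESEARCH_TASK, the probe questions, and the setup check that expects more than 250K tokens in total.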

Running from the cookbooks repo? Ensure your working directory is tool_use/context_engineering before running the notebook.

Step 0: Environment Setup

Create a .env file in this directory with your Anthropic API key:

ANTHROPIC_API_KEY=your-key-here

%%capture
%pip install anthropic python-dotenv matplotlib

import json
import os
import tempfile
from collections import namedtuple
from pathlib import Path

import anthropic
import matplotlib.pyplot as plt
from dotenv import load_dotenv

load_dotenv()

if not os.environ.get("ANTHROPIC_API_KEY"):
    raise ValueError("ANTHROPIC_API_KEY not set. Add it to a .env file or export it.")

CORPUS_PATH = Path("research_corpus.py")
assert CORPUS_PATH.exists(), (
    f"research_corpus.py not found in {Path.cwd()}. It should be alongside this notebook."
)

client = anthropic.Anthropic()
MODEL = "claude-sonnet-4-6"
print(f"anthropic SDK {anthropic.__version__}, model {MODEL}")

anthropic SDK 0.84.0, model claude-sonnet-4-6

# Force-reload the corpus module in case this kernel has a stale cached version
import importlib

import research_corpus

importlib.reload(research_corpus)
from research_corpus import COMPACTION_PROBES, CORPUS

# Count tokens via the API (cached in-memory so repeat kernel runs are fast).
_token_cache: dict[str, int] = {}


def count_tokens(text: str) -> int:
    if text not in _token_cache:
        _token_cache[text] = client.messages.count_tokens(
            model=MODEL, messages=[{"role": "user", "content": text}]
        ).input_tokens
    return _token_cache[text]


print(f"CORPUS is a dict of {len(CORPUS)} synthetic documents held in Python memory.")
print("When the agent calls read_file, the content is served from this dict and")
print("lands directly in the agent's context window — no disk I/O involved.\n")
_total_tokens = 0
for path, content in CORPUS.items():
    n_tok = count_tokens(content)
    _total_tokens += n_tok
    # Strip the virtual directory prefix for display clarity
    display_name = path.removeprefix("/research/")
    print(f"  {display_name:<26} ~{n_tok:>6,} tokens")
print(f"\n  Total corpus: ~{_total_tokens:,} tokens")

# Sanity check: the corpus should be large enough to push context well past
# 200K in a single read-pass. If this fires, research_corpus.py may be stale.
assert _total_tokens > 250_000, (
    f"Corpus is only {_total_tokens:,} tokens; expected >250K. "
    "Restart the kernel and re-run, or verify research_corpus.py is current."
)

CORPUS is a dict of 8 synthetic documents held in Python memory.
When the agent calls read_file, the content is served from this dict and
lands directly in the agent's context window — no disk I/O involved.

  celegans_review.md         ~41,260 tokens
  drosophila_review.md       ~41,200 tokens
  mouse_review.md            ~41,155 tokens
  zebrafish_review.md        ~41,095 tokens
  killifish_review.md        ~41,115 tokens
  yeast_review.md            ~41,101 tokens
  nmr_review.md              ~41,017 tokens
  rhesus_review.md           ~41,012 tokens

  Total corpus: ~328,955 tokens

The Problem: A Long-Running Research Agent

The agent in this cookbook plays the role of a biology researcher writing a comparative review of model organisms for aging and longevity research. The task is realistic enough to matter: it involves reading through a corpus of review documents (one per organism), extracting comparable facts (lifespan, genetic tractability, translational relevance), taking structured notes, and synthesizing findings across everything read.

This kind of work is where context management starts to bite. Each document is around 40K tokens (narrative plus extensive appendix tables of intervention data), and the task asks the agent to read them in two batches: four high-throughput organisms (C. elegans, Drosophila, yeast, killifish) first, then four low-throughput organisms (mouse, zebrafish, naked mole-rat, rhesus). The two-batch structure is an experimental design choice for this cookbook: it produces a context trajectory that climbs past the compaction trigger on the first batch and past the 200K reference line on the second, so each primitive's effect on the trajectory is visible in the same run. Without context management, the agent's context grows to hundreds of thousands of tokens mid-task. And since the work spans sessions, even a completed run starts the next session with no memory of what was learned.
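
A quick back-of-the-envelope check of that design, using the per-document token counts printed in Step 0. This sketch counts document reads only (no system prompt, notes, or reasoning), and it uses the API's default compaction trigger of 150K (the compaction run later in this cookbook sets its trigger at 180K instead); the variable names are illustrative.

```python
# Per-document token counts from the Step 0 output.
batch_1 = {"celegans": 41_260, "drosophila": 41_200, "yeast": 41_101, "killifish": 41_115}
batch_2 = {"mouse": 41_155, "zebrafish": 41_095, "nmr": 41_017, "rhesus": 41_012}

COMPACTION_TRIGGER = 150_000  # the API's default trigger
REFERENCE_LINE = 200_000  # the 200K line drawn on the plots

# With no context management, every read stays in the window.
after_batch_1 = sum(batch_1.values())
after_batch_2 = after_batch_1 + sum(batch_2.values())

print(after_batch_1, COMPACTION_TRIGGER < after_batch_1 < REFERENCE_LINE)  # 164676 True
print(after_batch_2, after_batch_2 > REFERENCE_LINE)  # 328955 True
```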

The research task

The agent's concrete assignment: compare the model organisms in /research/ on three dimensions (lifespan and experimental throughput, genetic tractability, and translational relevance to human aging), reading the eight review documents in two batches and taking notes as it goes, then writing a comparative synthesis.

How the Three APIs Map to the Problem

Each API targets a different kind of context growth. Understanding which kind you're facing is the first step to picking the right tool.

Conceptually

Compaction takes a conversation nearing the context window limit, summarizes its contents, and restarts the context from that summary. The goal is a high-fidelity distillation that lets the agent continue with minimal performance degradation. The art of compaction lies in what to keep versus what to discard: overly aggressive compaction can lose subtle but critical context whose importance only becomes apparent later. The summary preserves architectural decisions, unresolved questions, and key facts while discarding redundant content; it's lossy by design, but it handles all context growth, not just tool results. Compaction is a whole-transcript operation: user messages, assistant messages, tool calls, tool results, and even prior compaction blocks are all flattened into the summary.
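
To make the whole-transcript idea concrete, here is a minimal client-side sketch. It is not how the server-side API is implemented: compact, estimate_tokens (a rough characters-divided-by-four heuristic), and the stub summarizer standing in for a model call are all hypothetical.

```python
import json
from collections.abc import Callable


def estimate_tokens(messages: list[dict]) -> int:
    """Rough heuristic (assumption): about four characters per token."""
    return len(json.dumps(messages)) // 4


def compact(messages: list[dict], summarize: Callable[[str], str], trigger: int) -> list[dict]:
    """Hypothetical helper: replace the whole transcript with one summary message."""
    if estimate_tokens(messages) <= trigger:
        return messages  # below the threshold, leave the history alone
    summary = summarize(json.dumps(messages))  # every block type goes in
    return [{"role": "user", "content": f"Summary of earlier work:\n{summary}"}]


history = [
    {"role": "user", "content": "Compare the model organisms."},
    {"role": "assistant", "content": [
        {"type": "tool_use", "id": "t1", "name": "read_file",
         "input": {"path": "/research/killifish_review.md"}},
    ]},
    {"role": "user", "content": [
        {"type": "tool_result", "tool_use_id": "t1", "content": "x" * 4_000},
    ]},
]

# A fixed string stands in for the model-written summary.
compacted = compact(history, lambda _: "Killifish lives 4-6 months.", trigger=500)
print(len(history), len(compacted))  # 3 1
```

Anything the summarizer leaves out is gone from the window afterward, which is why the summarization prompt matters so much.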

Tool-result clearing, by contrast, is a sub-transcript operation. It walks the message list and replaces only tool_result content blocks, leaving everything else (user messages, assistant reasoning, the tool_use record) untouched. When an agent calls tools, the results become part of the conversation history and count against the context budget on every subsequent turn. Much of that content is re-fetchable: file contents the agent can re-read, API responses it can re-request. Clearing swaps old tool_result blocks for a short placeholder, dropping the bulky payload while keeping the tool_use record so the model still knows it made the call. Once a tool call is deep in the message history, the agent rarely needs to see the raw result again, which makes clearing one of the safest, lightest-touch ways to recover that space. If the agent does need the data, it just calls the tool again.
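
A minimal local sketch of the same operation, assuming the tool_use / tool_result message shape used in this notebook. The function name and placeholder text are hypothetical, the token trigger is omitted, and the server-side feature may differ in its details.

```python
import copy

PLACEHOLDER = "[tool result cleared]"  # hypothetical placeholder text


def clear_old_tool_results(messages: list[dict], keep: int = 3) -> list[dict]:
    """Hypothetical helper: blank out all but the `keep` most recent tool results."""
    edited = copy.deepcopy(messages)
    results = [
        block
        for msg in edited
        if isinstance(msg["content"], list)
        for block in msg["content"]
        if block["type"] == "tool_result"
    ]
    for block in results[: max(len(results) - keep, 0)]:
        block["content"] = PLACEHOLDER  # tool_use blocks are never modified
    return edited


history = [{"role": "user", "content": "Read the reviews."}]
for i, name in enumerate(["celegans", "yeast", "mouse"]):
    history.append({"role": "assistant", "content": [
        {"type": "tool_use", "id": f"t{i}", "name": "read_file",
         "input": {"path": f"/research/{name}_review.md"}},
    ]})
    history.append({"role": "user", "content": [
        {"type": "tool_result", "tool_use_id": f"t{i}", "content": f"{name} text"},
    ]})

edited = clear_old_tool_results(history, keep=1)
print([m["content"][0]["content"] for m in edited[2::2]])
# ['[tool result cleared]', '[tool result cleared]', 'mouse text']
```

The message count stays the same and each tool_use still carries its path, so the agent can re-read a cleared file whenever it needs to.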

Memory, or structured note-taking, is a technique where the agent regularly writes notes to storage outside the context window and pulls them back in later. This provides persistence with minimal overhead: the agent tracks progress across complex tasks, keeping critical context that would otherwise be lost over dozens of tool calls or across context resets. After a reset (a new session, or after compaction), the agent reads its own notes and continues. You implement the storage backend, so you control what's stored and for how long.
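
A stripped-down sketch of such a backend, covering only two of the memory commands (create and view). NoteStore is a hypothetical name, and the file_text input field and return strings are assumptions to check against the memory tool documentation.

```python
import tempfile
from pathlib import Path


class NoteStore:
    """Hypothetical file-backed store that maps /memories onto a local directory."""

    def __init__(self, root: Path):
        self.root = root.resolve()

    def handle(self, tool_input: dict) -> str:
        relative = tool_input["path"].removeprefix("/memories").lstrip("/")
        target = (self.root / relative).resolve()
        if not target.is_relative_to(self.root):
            return "Error: path escapes /memories."  # block ../ traversal
        if tool_input["command"] == "create":
            target.parent.mkdir(parents=True, exist_ok=True)
            # Assumption: the file body arrives in a "file_text" field.
            target.write_text(tool_input["file_text"], encoding="utf-8")
            return f"Wrote {tool_input['path']}"
        if tool_input["command"] == "view":
            if target.is_dir():
                return "\n".join(sorted(p.name for p in target.iterdir()))
            if target.is_file():
                return target.read_text(encoding="utf-8")
            return "Error: not found."
        return "Error: command not supported in this sketch."


with tempfile.TemporaryDirectory() as tmp:
    # Session 1 writes a note.
    NoteStore(Path(tmp)).handle({
        "command": "create",
        "path": "/memories/progress.md",
        "file_text": "Killifish: shortest-lived vertebrate, 4-6 months.",
    })
    # Session 2 starts with a fresh handler and reads the note back from disk.
    recalled = NoteStore(Path(tmp)).handle({"command": "view", "path": "/memories/progress.md"})

print(recalled)  # Killifish: shortest-lived vertebrate, 4-6 months.
```

Because the model chooses the paths, validating them against the storage root is worth doing even in a prototype.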

Enabling these primitives is only the first step: the default behavior gets you started, but the quality of a compaction summary and the usefulness of what lands in memory both depend on guidance you provide. Each primitive's section below includes a subsection on effective implementation.

Tactically

| API | Identifier | Beta header | Triggered by | Configurable knobs |
|---|---|---|---|---|
| Compaction | compact_20260112 | compact-2026-01-12 | Token threshold (server-side, min 50K) | trigger (default 150K), instructions, pause_after_compaction |
| Tool clearing | clear_tool_uses_20250919 | context-management-2025-06-27 | Token threshold (server-side) | trigger (default 100K), keep (default 3 tool uses), clear_at_least, exclude_tools, clear_tool_inputs |
| Memory tool | memory_20250818 | none (standalone) | The model (it's a tool call) | Client implements: view, create, str_replace, insert, delete, rename |
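
As a rough sketch, those identifiers and knobs might translate into request parameters like this. The identifiers, beta headers, and default values come from the table; the nesting (an edits list and {"type", "value"} objects for trigger and keep), the instructions text, and the choice of excluded tool are assumptions to verify against the API reference.

```python
# Assumption: edits are listed under "edits", thresholds use {"type", "value"} objects.
compaction_request = {
    "betas": ["compact-2026-01-12"],
    "context_management": {"edits": [{
        "type": "compact_20260112",
        "trigger": {"type": "input_tokens", "value": 150_000},  # default; minimum is 50K
        "instructions": "Preserve lifespans, genetic tools, and open questions.",  # illustrative
    }]},
}

clearing_request = {
    "betas": ["context-management-2025-06-27"],
    "context_management": {"edits": [{
        "type": "clear_tool_uses_20250919",
        "trigger": {"type": "input_tokens", "value": 100_000},  # default
        "keep": {"type": "tool_uses", "value": 3},  # default
        "exclude_tools": ["memory"],  # illustrative: never clear memory results
    }]},
}

# Memory is a tool definition rather than a context edit, so it goes in the tools list.
memory_request = {"tools": [{"type": "memory_20250818", "name": "memory"}]}

for request in (compaction_request, clearing_request):
    print(request["context_management"]["edits"][0]["type"], request["betas"])
```

The first two dicts use the same keyword names as the context_management and betas arguments of run_research_session, so they could be passed with ** unpacking.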

Mapped to the research agent

For the research agent specifically, the three problems line up cleanly:

  • The agent's running commentary ("C. elegans is 18-day lifespan with genome-wide RNAi, mouse is 30 months but costs $100K per cohort...") and the user's follow-up questions accumulate into a long dialogue. That's a compaction problem.
  • Reading eight ~40K-token review documents produces roughly 320K tokens of tool results, well into the range where context rot degrades model performance. The agent could re-read most of it on demand. That's a clearing problem.
  • The work spans multiple sessions. If Session 1 determined that killifish is the shortest-lived vertebrate (4-6 months), we want Session 2 to retain that finding and build on it rather than rediscover it from scratch. That's a memory problem.

A rough mental model for prioritizing: compaction compresses the whole window when it grows too large, clearing drops stale re-fetchable data inside the window, and memory moves information out of the window so it survives across sessions. Each layer adds config to tune and interactions to understand, so it's worth starting with the one that matches the bottleneck you're actually observing.
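
One way to turn that mental model into a first-pass diagnosis is sketched here. The function name, the majority rule for choosing between clearing and compaction, the 200K budget, and the 10K figure for non-tool context are illustrative assumptions, not recommended thresholds.

```python
def suggest_starting_point(
    refetchable_tokens: int,
    other_tokens: int,
    spans_sessions: bool,
    budget: int,
) -> list[str]:
    """Hypothetical heuristic: name the primitives that match the observed bottleneck."""
    picks = []
    if refetchable_tokens + other_tokens > budget:
        # Assumption: target whichever kind of content dominates the window.
        picks.append("clearing" if refetchable_tokens > other_tokens else "compaction")
    if spans_sessions:
        picks.append("memory")  # in-window edits do not carry over to a new session
    return picks


# Roughly the research agent: ~320K of file reads, plus an assumed 10K of dialogue.
print(suggest_starting_point(320_000, 10_000, spans_sessions=True, budget=200_000))
# ['clearing', 'memory']
```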

The Research Agent

Before exploring each primitive, we set up the agent itself: tool schemas, tool execution, and an agent loop that can be run with or without any context-management configuration. Everything is inline so you can see the full loop.

# ── Tool schemas ─────────────────────────────────────────────────────────
RESEARCH_TASK = """Compare the model organisms in /research/ on three dimensions:
1. Lifespan and experimental throughput (how fast can you get a lifespan result?)
2. Genetic tractability (what tools exist for manipulation and screening?)
3. Translational relevance (how well do findings transfer to human aging?)
Work through the organisms in two batches, recording a note after each
batch before moving on:
BATCH 1 (high-throughput models): Read celegans_review.md,
drosophila_review.md, yeast_review.md, and killifish_review.md. Record a
single detailed note covering all four organisms on all three dimensions.
Do not begin Batch 2 until this note is recorded.
BATCH 2 (low-throughput models): Read mouse_review.md,
zebrafish_review.md, nmr_review.md, and rhesus_review.md. Record a
single detailed note covering all four organisms on all three
dimensions.
After both batches, write a comprehensive comparative synthesis
contrasting the high-throughput and low-throughput models."""

BASE_TOOLS: list[dict] = [
    {
        "name": "search_files",
        "description": "Search document filenames and contents for a keyword. Returns matching paths with a short excerpt.",
        "input_schema": {
            "type": "object",
            "properties": {"query": {"type": "string", "description": "Search term"}},
            "required": ["query"],
        },
    },
    {
        "name": "read_file",
        "description": "Read the full content of a document by path.",
        "input_schema": {
            "type": "object",
            "properties": {
                "path": {"type": "string", "description": "e.g. /research/celegans_review.md"}
            },
            "required": ["path"],
        },
    },
    {
        "name": "record_finding",
        "description": "Record a research finding (freeform text). Findings are held for the duration of this session only; they are not persisted across sessions.",
        "input_schema": {
            "type": "object",
            "properties": {"finding": {"type": "string"}},
            "required": ["finding"],
        },
    },
]

# The memory tool spec is defined here but only added to the agent's tool
# list when a memory_handler is passed to run_research_session. Baseline
# and clearing/compaction runs do NOT get the memory tool.
MEMORY_TOOL_SPEC = {"type": "memory_20250818", "name": "memory"}

SYSTEM_PROMPT = """You are a biology research analyst writing a comparative review of model organisms for aging research.
Work systematically: search and read review documents, take notes on key facts (lifespans, genetic tools, translational strengths and caveats), and build a comparative picture.
Be concise in your reasoning text; the goal is notes, not essays."""


# ── Tool execution ───────────────────────────────────────────────────────
def execute_research_tool(name: str, tool_input: dict, notes: list[str]) -> str:
    if name == "search_files":
        query = tool_input.get("query", "").lower()
        if not query:
            return "Error: query is required."
        hits: list[str] = []
        for path, content in CORPUS.items():
            if query in path.lower() or query in content.lower():
                for line in content.split("\n"):
                    if query in line.lower():
                        hits.append(f" {path}\n → {line.strip()[:120]}")
                        break
                else:
                    hits.append(f" {path}")
        return (
            f"Found {len(hits)} match(es):\n" + "\n".join(hits)
            if hits
            else f"No matches for '{query}'."
        )

    if name == "read_file":
        path = tool_input.get("path", "")
        content = CORPUS.get(path)
        if content is None:
            return f"Error: '{path}' not found. Available: {', '.join(CORPUS.keys())}"
        return content

    if name == "record_finding":
        finding = tool_input.get("finding", "")
        notes.append(finding)
        return f"Finding #{len(notes)} recorded (session-local)."

    return f"Error: unknown tool '{name}'"


# ── Session result container ─────────────────────────────────────────────
SessionResult = namedtuple(
    "SessionResult",
    [
        "messages",  # final message list
        "notes",  # notes taken this session
        "token_trajectory",  # list of (turn, total_context_tokens)
        "events",  # list of dicts describing compaction / clearing events
        "tool_counts",  # dict of tool_name -> call count
        "file_reads",  # list of (turn, path) for each read_file call
        "hit_limit",  # True if the session stopped because it hit the context window
        "final_text",  # final assistant text (convenience)
    ],
)


def _format_tool_arg(name: str, tool_input: dict) -> str:
    """Human-readable one-line summary of a tool call's arguments for verbose output."""
    if name == "search_files":
        return repr(tool_input.get("query", ""))
    if name == "read_file":
        return tool_input.get("path", "?")
    if name == "record_finding":
        finding = tool_input.get("finding", "")
        preview = finding[:50].replace("\n", " ")
        return f'"{preview}{"..." if len(finding) > 50 else ""}"'
    if name == "memory":
        cmd = tool_input.get("command", "?")
        path = tool_input.get("path", tool_input.get("old_path", ""))
        return f"{cmd} {path}"
    return str(tool_input)[:60]


# ── Agent loop ───────────────────────────────────────────────────────────
def run_research_session(
    initial_prompt: str,
    *,
    context_management: dict | None = None,
    betas: list[str] | None = None,
    memory_handler=None,
    max_turns: int = 12,
    label: str = "session",
    verbose: bool = True,
) -> SessionResult:
    """Run the research agent. Catches context-window overflow gracefully."""
    tools = list(BASE_TOOLS)
    if memory_handler is not None:
        tools.append(MEMORY_TOOL_SPEC)

    messages: list[dict] = [{"role": "user", "content": initial_prompt}]
    notes: list[str] = []
    token_trajectory: list[tuple[int, int]] = []
    events: list[dict] = []
    tool_counts: dict[str, int] = {}
    file_reads: list[tuple[int, str]] = []  # (turn, path) for each read_file
    hit_limit = False
    final_text = ""

    if verbose:
        print(f"┌─ [{label}]")

    for turn in range(1, max_turns + 1):
        kwargs: dict = dict(
            model=MODEL,
            max_tokens=4096,
            system=SYSTEM_PROMPT,
            tools=tools,
            messages=messages,
        )
        if context_management:
            kwargs["context_management"] = context_management
        if betas:
            kwargs["betas"] = betas

        # Call the API; catch context-window overflow
        try:
            if betas:
                response = client.beta.messages.create(**kwargs)
            else:
                response = client.messages.create(**kwargs)
        except anthropic.BadRequestError as e:
            # Treated as context-window overflow. Any other bad-request error
            # (e.g. an invalid config) also lands here, so check the printed message.
            hit_limit = True
            if verbose:
                print(f"│ ⚠ CONTEXT WINDOW LIMIT REACHED at turn {turn} (API rejected)")
                print(f"│ {str(e)[:200]}")
            break

        # Track TOTAL context size: uncached + cache-read + cache-created.
        # usage.input_tokens alone excludes cached tokens, which makes the
        # plot show dips that are just cache hits, not context management.
        u = response.usage
        total_in = (
            u.input_tokens
            + (getattr(u, "cache_read_input_tokens", None) or 0)
            + (getattr(u, "cache_creation_input_tokens", None) or 0)
        )
        token_trajectory.append((turn, total_in))

        # Surface context-management events on their own prominent lines
        cm = getattr(response, "context_management", None)
        if cm is not None and getattr(cm, "applied_edits", None):
            for edit in cm.applied_edits:
                cleared_uses = getattr(edit, "cleared_tool_uses", None)
                cleared_toks = getattr(edit, "cleared_input_tokens", None)
                events.append(
                    {
                        "turn": turn,
                        "kind": "clearing",
                        "cleared_tool_uses": cleared_uses,
                        "cleared_input_tokens": cleared_toks,
                    }
                )
                if verbose:
                    print(
                        f"│ ✂ CLEARING (turn {turn}): {cleared_uses or '?'} tool results cleared, "
                        f"~{cleared_toks:,} tokens freed"
                        if cleared_toks
                        else f"│ ✂ CLEARING (turn {turn}): applied"
                    )

        # Serialize assistant content, track tool calls and compaction
        serialized: list[dict] = []
        tool_calls: list[dict] = []
        turn_tool_calls: list[tuple[str, dict]] = []  # (name, input) for verbose display
        compaction_this_turn = False
        for block in response.content:
            if block.type == "text":
                serialized.append({"type": "text", "text": block.text})
                if block.text.strip():
                    final_text = block.text
            elif block.type == "tool_use":
                serialized.append(
                    {
                        "type": "tool_use",
                        "id": block.id,
                        "name": block.name,
                        "input": block.input,
                    }
                )
                tool_calls.append({"id": block.id, "name": block.name, "input": block.input})
                turn_tool_calls.append((block.name, block.input))
                tool_counts[block.name] = tool_counts.get(block.name, 0) + 1
                # Track file reads specifically so we can show what clearing drops
                if block.name == "read_file":
                    file_reads.append((turn, block.input.get("path", "?")))
            elif block.type == "thinking":
                serialized.append(
                    {"type": "thinking", "thinking": block.thinking, "signature": block.signature}
                )
            elif block.type == "compaction":
                serialized.append({"type": "compaction", "content": block.content})
                events.append({"turn": turn, "kind": "compaction", "summary": block.content})
                compaction_this_turn = True
                if verbose:
                    print(
                        f"│ ⊟ COMPACTION (turn {turn}): "
                        f"~{count_tokens(block.content):,}-token summary replaces prior turns"
                    )

        messages.append({"role": "assistant", "content": serialized})

        if not tool_calls:
            if verbose and not compaction_this_turn:
                print(f"│  turn {turn:2d}  ctx={total_in:>7,}  (final answer)")
            break

        # Execute tools, collecting result sizes so the verbose print
        # can show how much each call added to context
        tool_results: list[dict] = []
        result_sizes: list[int] = []
        for call in tool_calls:
            if call["name"] == "memory" and memory_handler is not None:
                result = memory_handler.handle(call["input"])
            else:
                result = execute_research_tool(call["name"], call["input"], notes)
            tool_results.append(
                {
                    "type": "tool_result",
                    "tool_use_id": call["id"],
                    "content": result,
                }
            )
            result_sizes.append(len(result) if isinstance(result, str) else 0)
        messages.append({"role": "user", "content": tool_results})

        if verbose and not compaction_this_turn:
            # Header with context size, then one line per tool call with
            # its argument and approximate result size (so you can see
            # which calls are responsible for the next turn's ctx jump).
            # The size is a chars/4 estimate, which undercounts this corpus
            # (~27K per document vs. ~41K from count_tokens).
            print(f"│  turn {turn:2d}  ctx={total_in:>7,}")
            for (name, tinput), rsize in zip(turn_tool_calls, result_sizes, strict=False):
                size_note = f"  → ~{rsize // 4:,} tok" if rsize > 200 else ""
                print(f"│            {name:<16} {_format_tool_arg(name, tinput)}{size_note}")

    if verbose:
        if token_trajectory:
            peak = max(t for _, t in token_trajectory)
            status = "⚠ HIT CONTEXT LIMIT" if hit_limit else "completed"
            print(
                f"└─ {status}: {len(token_trajectory)} turns, peak ctx {peak:,}, "
                f"final ctx {token_trajectory[-1][1]:,}, {len(events)} context event(s)\n"
            )
        else:
            print("└─ HIT CONTEXT LIMIT on first turn: 0 turns completed\n")

    return SessionResult(
        messages, notes, token_trajectory, events, tool_counts, file_reads, hit_limit, final_text
    )


def show_cleared_reads(result: SessionResult, keep: int):
    """Show which file reads are no longer in context after clearing.

    Clearing replaces tool results older than the last `keep` tool uses
    with placeholders. We reconstruct the tool-use order and mark any
    read that falls outside the surviving `keep`-window as cleared.

    Note: if clearing fires multiple times, only the last event's
    boundary is considered and earlier cleared-then-re-read files may
    be misclassified.
    """
    if not result.file_reads:
        print("No file reads in this session.")
        return

    clearing_events = [e for e in result.events if e["kind"] == "clearing"]
    if not clearing_events:
        print("Clearing never fired; all file reads remain in context.")
        return

    # Walk messages in order to reconstruct the sequence of tool_use blocks
    # and which turn each one came from. The last `keep` of these survive
    # the most recent clearing; earlier ones are cleared.
    tool_use_seq: list[tuple[int, str, str]] = []  # (turn, name, path-if-read)
    turn = 0
    for msg in result.messages:
        if msg["role"] == "assistant" and isinstance(msg["content"], list):
            turn += 1
            for block in msg["content"]:
                if block.get("type") == "tool_use":
                    name = block.get("name", "?")
                    path = block.get("input", {}).get("path", "") if name == "read_file" else ""
                    tool_use_seq.append((turn, name, path))

    last_clear_turn = clearing_events[-1]["turn"]
    seq_before = [t for t in tool_use_seq if t[0] < last_clear_turn]
    # Split at an explicit index; negative slices would give wrong results for keep=0.
    cut = max(len(seq_before) - keep, 0)
    cleared_reads = [(t, p) for (t, n, p) in seq_before[:cut] if n == "read_file"]
    surviving_reads = [(t, p) for (t, n, p) in seq_before[cut:] if n == "read_file"]
    # Reads at or after the last clearing turn are untouched by it.
    surviving_reads += [
        (t, p) for (t, n, p) in tool_use_seq if t >= last_clear_turn and n == "read_file"
    ]

    total = len(result.file_reads)
    print(f"Total file reads across session: {total}")
    print(f"Last clearing event fired at turn {last_clear_turn} (keep={keep})")
    print(f"\nReads cleared from context: {len(cleared_reads)}")
    for turn, path in cleared_reads[:12]:
        print(f" ✗ turn {turn:2d}: {path}")
    if len(cleared_reads) > 12:
        print(f" ... and {len(cleared_reads) - 12} more")
    print(
        f"\nReads still in context (within the keep={keep} window or after "
        f"the last clearing): {len(surviving_reads)}"
    )
    for turn, path in surviving_reads[:6]:
        print(f" ✓ turn {turn:2d}: {path}")
    if len(surviving_reads) > 6:
        print(f" ... and {len(surviving_reads) - 6} more")


# ── Plot helpers ─────────────────────────────────────────────────────────
def plot_trajectories(
    results: dict[str, SessionResult],
    title: str = "Context size per turn",
    triggers: dict[str, int] | None = None,
    project_growth_for: str | None = None,
):
    """Line plot of context tokens per turn.

    Vertical dashed lines mark turns where clearing fired; dash-dot lines
    mark compaction. Horizontal dotted lines mark configured trigger
    thresholds (pass triggers={"clearing": 20000, "compaction": 50000} etc).

    project_growth_for: label of a run to extrapolate. Fits a line to the
    last 5 points and draws a dotted segment forward ~8 turns to show where
    unmanaged growth is heading.
    """
    fig, ax = plt.subplots(figsize=(10, 4.5))
    colors = plt.rcParams["axes.prop_cycle"].by_key()["color"]

    for i, (label, res) in enumerate(results.items()):
        turns = [t for t, _ in res.token_trajectory]
        tokens = [tok for _, tok in res.token_trajectory]
        color = colors[i % len(colors)]
        ax.plot(turns, tokens, marker="o", label=label, markersize=4, color=color)

        # Mark events on the x-axis
        for ev in res.events:
            style = "--" if ev["kind"] == "clearing" else "-."
            ax.axvline(x=ev["turn"], color=color, linestyle=style, alpha=0.25, linewidth=1)

        # Dotted growth projection for the named run, capped at 1M
        if label == project_growth_for and len(turns) >= 3:
            HARD_LIMIT = 1_000_000
            fit_n = min(5, len(turns))
            xs, ys = turns[-fit_n:], tokens[-fit_n:]
            n = len(xs)
            sx, sy = sum(xs), sum(ys)
            slope = (n * sum(x * y for x, y in zip(xs, ys, strict=False)) - sx * sy) / (
                n * sum(x * x for x in xs) - sx * sx
            )
            intercept = (sy - slope * sx) / n
            proj_x, proj_y = [], []
            for x in range(turns[-1], turns[-1] + 9):
                y = slope * x + intercept
                if y > HARD_LIMIT:
                    # Clip the last segment to the 1M ceiling and stop
                    if proj_y and slope > 0:
                        proj_x.append(proj_x[-1] + (HARD_LIMIT - proj_y[-1]) / slope)
                        proj_y.append(HARD_LIMIT)
                    break
                proj_x.append(x)
                proj_y.append(y)
            if proj_y:
                ax.plot(proj_x, proj_y, linestyle=":", color=color, alpha=0.6, linewidth=1.5)

    # Horizontal reference lines for trigger thresholds
    if triggers:
        for name, value in triggers.items():
            ax.axhline(y=value, color="gray", linestyle=":", alpha=0.6, linewidth=1)
            ax.annotate(
                f"{name} trigger: {value:,}",
                xy=(ax.get_xlim()[1], value),
                xytext=(-5, 3),
                textcoords="offset points",
                ha="right",
                va="bottom",
                fontsize=8,
                color="gray",
            )

    # 200K reference: earlier models cap here and would hard-stop
    if ax.get_ylim()[1] > 30_000:
        ax.axhline(y=200_000, color="gray", linestyle="--", alpha=0.5, linewidth=1)
        ax.annotate(
            "200K: earlier models stop here",
            xy=(ax.get_xlim()[0], 200_000),
            xytext=(5, -12),
            textcoords="offset points",
            ha="left",
            va="top",
            fontsize=8,
            color="gray",
            alpha=0.8,
        )

    ax.set_xlabel("Turn")
    ax.set_ylabel("Context tokens (incl. cached)")
    ax.set_title(title)
    ax.legend(loc="best")
    ax.grid(alpha=0.3)
    plt.tight_layout()
    plt.show()


def plot_summary_bars(results: dict[str, SessionResult], title: str = "Session outcomes"):
    """Side-by-side bars: final context, file reads."""
    labels = list(results.keys())
    final_ctx = [r.token_trajectory[-1][1] for r in results.values()]
    reads = [r.tool_counts.get("read_file", 0) for r in results.values()]

    fig, axes = plt.subplots(1, 2, figsize=(9, 3.5))
    fig.suptitle(title, y=1.02)
    for ax, values, ylabel in zip(
        axes,
        [final_ctx, reads],
        ["Final context (tokens)", "File reads"],
        strict=False,
    ):
        bars = ax.bar(range(len(labels)), values, color=plt.cm.Set2(range(len(labels))))
        ax.set_ylabel(ylabel)
        ax.set_xticks(range(len(labels)))
        ax.set_xticklabels(labels, rotation=30, ha="right", fontsize=8)
        ax.grid(axis="y", alpha=0.3)
        for bar, val in zip(bars, values, strict=False):
            ax.text(
                bar.get_x() + bar.get_width() / 2,
                bar.get_height(),
                f"{val:,}" if val > 1000 else str(val),
                ha="center",
                va="bottom",
                fontsize=7,
            )
    plt.tight_layout()
    plt.show()

Baseline: no context management

First we run the agent with no context-management configuration. With the large corpus (each document is ~40K tokens with its appendix tables), context accumulates fast. We'll look at the same run through two lenses: what happens on a 1M-token window, and what would happen on a 200K window.

Part 1: On a 1M-token window

Claude Sonnet 4.6 and Claude Opus 4.6 both provide a 1M-token context window. For this task, the baseline's total input stays under that limit: the agent reads the full corpus and synthesizes without hitting a hard wall. The trajectory below shows the run climbing to hundreds of thousands of tokens, with the dotted line projecting continued growth at the same rate.

baseline = run_research_session(RESEARCH_TASK, label="baseline", max_turns=12)

plot_trajectories(
    {"baseline": baseline},
    "Baseline on a 1M window: context grows past 200K",
    project_growth_for="baseline",
)

peak = max(t for _, t in baseline.token_trajectory)
n_turns = len(baseline.token_trajectory)
print(f"Peak context: {peak:,} tokens across {n_turns} turns")
print(f"File reads: {baseline.tool_counts.get('read_file', 0)}, Notes: {len(baseline.notes)}")
if baseline.hit_limit:
    print("\n⚠ This run hit the 1M hard limit.")
else:
    print(
        "\nThe run stayed within the 1M window. The dotted line projects "
        "where continued growth at the same rate would land, capped at 1M."
    )

┌─ [baseline]
│  turn  1  ctx=  1,058
│            read_file        /research/celegans_review.md  → ~27,465 tok
│            read_file        /research/drosophila_review.md  → ~27,435 tok
│            read_file        /research/yeast_review.md  → ~27,320 tok
│            read_file        /research/killifish_review.md  → ~27,349 tok
│  turn  2  ctx=166,043
│            record_finding   "## BATCH 1 NOTES: High-Throughput Model Organisms ..."
│  turn  3  ctx=168,242
│            read_file        /research/mouse_review.md  → ~27,390 tok
│            read_file        /research/zebrafish_review.md  → ~27,363 tok
│            read_file        /research/nmr_review.md  → ~27,287 tok
│            read_file        /research/rhesus_review.md  → ~27,285 tok
│  turn  4  ctx=332,821
│            record_finding   "## BATCH 2 NOTES: Low-Throughput Model Organisms —..."
│  turn  5  ctx=335,279  (final answer)
└─ completed: 5 turns, peak ctx 335,279, final ctx 335,279, 0 context event(s)


Peak context: 335,279 tokens across 5 turns
File reads: 8, Notes: 2

The run stayed within the 1M window. The dotted line projects where continued growth at the same rate would land, capped at 1M.

[Figure: Baseline on a 1M window: context grows past 200K. Context tokens (incl. cached) vs. turn.]

# ── What's actually sitting in the context window at the end of the run ──
# Walk the message list and bucket everything by type. This is what the
# model has to attend to on every turn: no hard wall stopped it, but the
# pile keeps growing and every fact from early turns is buried deeper.
def _bucket_context(messages: list[dict]) -> dict[str, tuple[int, int]]:
    """Categorize message content into (count, approx_tokens) per bucket."""
    buckets: dict[str, list[int]] = {
        "File-read results": [],
        "Other tool results": [],
        "Agent reasoning text": [],
        "Tool-call records": [],
        "User/task prompts": [],
    }
    for msg in messages:
        content = msg.get("content")
        if isinstance(content, str):
            buckets["User/task prompts"].append(len(content))
        elif isinstance(content, list):
            for block in content:
                bt = block.get("type")
                if bt == "tool_result":
                    body = block.get("content", "")
                    body = body if isinstance(body, str) else json.dumps(body)
                    # Heuristic: large tool results are file reads
                    key = "File-read results" if len(body) > 5000 else "Other tool results"
                    buckets[key].append(len(body))
                elif bt == "text":
                    buckets["Agent reasoning text"].append(len(block.get("text", "")))
                elif bt == "tool_use":
                    buckets["Tool-call records"].append(len(json.dumps(block.get("input", {}))))
    # chars // 4 as a rough token estimate; the exact number isn't the point
    return {k: (len(v), sum(v) // 4) for k, v in buckets.items() if v}


print("=" * 72)
print("WHAT THE MODEL IS ATTENDING TO at the end of the baseline run")
print("=" * 72)

breakdown = _bucket_context(baseline.messages)
total_est = sum(tok for _, tok in breakdown.values())

# Scale the char-based estimates so the total matches the API's reported
# context size. This keeps the proportions meaningful and the absolute
# numbers consistent with the usage figures shown elsewhere.
api_total = baseline.token_trajectory[-1][1]
scale = api_total / total_est if total_est else 1.0

print(f"\nContext breakdown ({api_total:,} tokens total per API usage):\n")
for label, (count, tokens) in sorted(breakdown.items(), key=lambda kv: -kv[1][1]):
    scaled = int(tokens * scale)
    pct = 100 * tokens / total_est if total_est else 0
    print(f"  {label:<26} ~{scaled:>8,} tokens  ({count:>3} blocks, {pct:4.1f}%)")

if baseline.file_reads:
    first_turn, first_path = baseline.file_reads[0]
    doc_name = first_path.split("/")[-1]
    print(f"\nFirst document read: {doc_name} at turn {first_turn}.")

========================================================================
WHAT THE MODEL IS ATTENDING TO at the end of the baseline run
========================================================================

Context breakdown (335,279 tokens total per API usage):

  File-read results          ~ 322,946 tokens  (  8 blocks, 96.3%)
  Tool-call records          ~   6,287 tokens  ( 10 blocks,  1.9%)
  Agent reasoning text       ~   5,660 tokens  (  5 blocks,  1.7%)
  User/task prompts          ~     357 tokens  (  1 blocks,  0.1%)
  Other tool results         ~      26 tokens  (  2 blocks,  0.0%)

First document read: celegans_review.md at turn 1.

The breakdown above makes the scale concrete. By the end of the run, file contents account for about 96% of the context (~323K tokens), nearly all of it documents the agent has already processed and taken notes on. The first document read is still in the window, but it now sits behind seven other file reads plus all the agent's reasoning and notes. It hasn't been removed; it's competing with everything else for attention. This is where context rot shows up: recall of details from that depth degrades as the window fills, even though the content is technically present. Prefill latency also scales with context length, so every turn pays to process the full pile.
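
To put a rough number on "every turn pays," here's a minimal sketch that sums the per-turn context sizes from the baseline log. It assumes each request resends the full history and counts cached and uncached tokens alike; the function and variable names are hypothetical, not helpers from this cookbook.

```python
# (turn, context tokens) pairs copied from the baseline run log
logged_trajectory = [(1, 1_058), (2, 166_043), (3, 168_242), (4, 332_821), (5, 335_279)]


def cumulative_input_tokens(trajectory: list[tuple[int, int]]) -> int:
    """Hypothetical helper: total input across all requests.

    Assumes every turn resends the whole history, so each turn's
    context size is that request's input size.
    """
    return sum(tokens for _, tokens in trajectory)


logged_peak = max(tokens for _, tokens in logged_trajectory)
logged_total = cumulative_input_tokens(logged_trajectory)
print(f"Peak context:     {logged_peak:,}")   # 335,279
print(f"Cumulative input: {logged_total:,}")  # 1,003,443
```

Over just five turns, the cumulative input comes to roughly three times the peak context size.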

Part 2: On a 200K-token window

Earlier models cap at 200K tokens. On those models, the same baseline run hits a hard wall: the API rejects the next request once context exceeds the limit, and the task stops mid-run.

The cell below finds the turn where the baseline first crossed 200K and shows what the run looks like from a 200K model's perspective: same trajectory up to that point, then a hard stop.

# No new agent run here. We reuse the Part-1 baseline's token_trajectory
# and clip it at the turn where context first exceeded 200K, to show what
# the same run would look like from a 200K model's perspective.
cross_turn = next((t for t, tok in baseline.token_trajectory if tok > 200_000), None)
if cross_turn is None:
print(
"Baseline never exceeded 200K tokens this run; a 200K model "
"would have seen the same result."
)
else:
# Plot the turns that fit under 200K, plus a dotted segment to the
# rejected turn and a red cutoff marker between them.
clipped_traj = [(t, tok) for t, tok in baseline.token_trajectory if t < cross_turn]
turns_c = [t for t, _ in clipped_traj]
toks_c = [tok for _, tok in clipped_traj]
rejected_ctx = dict(baseline.token_trajectory).get(cross_turn, 200_000)
fig, ax = plt.subplots(figsize=(10, 4.5))
ax.plot(turns_c, toks_c, marker="o", markersize=4, label="baseline")
# Dotted segment from last successful turn to the rejected turn
ax.plot(
[turns_c[-1], cross_turn],
[toks_c[-1], min(rejected_ctx, 200_000)],
linestyle=":",
color="#1f77b4",
alpha=0.6,
linewidth=1.5,
)
# Hard red vertical line marking the cutoff between the last
# successful turn and the rejected one
cutoff_x = (turns_c[-1] + cross_turn) / 2
ax.axvline(x=cutoff_x, color="#d62728", linewidth=2)
ax.set_xlim(0.5, cross_turn + 0.5)
ax.set_ylim(0, 205_000)
ax.text(
0.02,
0.96,
"context window: 200,000",
transform=ax.transAxes,
ha="left",
va="top",
fontsize=9,
color="#d62728",
)
ax.set_xlabel("Turn")
ax.set_ylabel("Context tokens (incl. cached)")
ax.set_title("Baseline on a 200K window: agent stopped mid-task")
ax.legend(loc="lower right")
ax.grid(alpha=0.3)
plt.tight_layout()
plt.show()
last_turn = clipped_traj[-1][0]
last_ctx = clipped_traj[-1][1]
reads_done = sum(1 for t, _ in baseline.file_reads if t < cross_turn)
notes_at_stop = sum(
1
for m in baseline.messages[: 2 * cross_turn]
if isinstance(m.get("content"), list)
for b in m["content"]
if b.get("type") == "tool_use" and b.get("name") == "record_finding"
)
print("⚠ Baseline HIT THE CONTEXT WINDOW LIMIT.")
print(f" Completed {last_turn} turns before the API rejected the next request.")
print(f" Last successful context: {last_ctx:,} tokens")
print(f" File reads attempted: {reads_done}")
print(f" Notes taken: {notes_at_stop}")
print()
print(
" The agent stopped mid-task. Without context management, it "
"cannot continue past this point."
)
⚠ Baseline HIT THE CONTEXT WINDOW LIMIT.
  Completed 3 turns before the API rejected the next request.
  Last successful context: 168,242 tokens
  File reads attempted: 8
  Notes taken: 2

  The agent stopped mid-task. Without context management, it cannot continue past this point.

[Figure: Baseline on a 200K window: agent stopped mid-task. Context tokens (incl. cached) vs. turn.]

Both failure modes come from the same underlying problem: the context window fills with hundreds of thousands of tokens of file content, most of it already processed and noted. What differs is how the failure surfaces. On a 200K window it's a hard stop: the API rejects the next request and the task ends mid-phase. On a 1M window the agent keeps running, but context rot sets in. An early document is still technically present, yet by the end of the run it's buried under everything read since, and the model's ability to recall its details degrades. The agent finishes, but the quality of the synthesis depends on that degraded recall. Prefill latency grows too: every turn processes the full context, regardless of how much of it is still useful.

The primitives below each address this by keeping the working set small enough that neither failure mode bites: the window doesn't fill, so models with smaller windows don't stop and models with larger windows don't degrade. Plots include the dashed 200K reference line so you can see where an earlier model would have been cut off.


Compaction

Compaction manages context in long-running conversations by taking a conversation nearing the context window limit, summarizing its contents, and restarting from that summary. It covers the agent's own reasoning text, user back-and-forth, and decisions made over the course of a session. The exact sequence of actions and the wording of earlier turns aren't preserved, but the agent's goals, decisions, and major discoveries are. What the summary retains depends on your compaction prompt, which we cover below.

Done well, compaction distills the context window faithfully enough that the agent continues with minimal performance degradation. The trade-off is in choosing what the summary must retain versus what it can safely drop: overly aggressive compaction can lose subtle but critical context whose importance only becomes apparent later. The summary preserves key decisions and facts but may drop specific numbers or exact phrasing. Compaction costs an extra inference call (the summarizer model runs), but it handles all context growth, not just tool results.

How it works under the hood

Here's a minimal sample implementation of compaction. Our first-party API provides a robust, tested version (automatic triggering at a token threshold, a typed content block that slots natively into the conversation, correct tool-use pairing), but the ~25-line version below makes the mechanism concrete: render the conversation to text, ask the model to summarize it, replace the old messages with that summary.

def demo_compact(client, messages: list[dict], model: str) -> list[dict]:
    """Summarize the conversation and return a fresh message list containing only the summary."""
    # Render to a plain-text transcript
    lines: list[str] = []
    for msg in messages:
        role = msg["role"]
        content = msg.get("content", "")
        if isinstance(content, str):
            lines.append(f"[{role}] {content}")
        elif isinstance(content, list):
            for block in content:
                bt = block.get("type", "?")
                if bt == "text":
                    lines.append(f"[{role}] {block['text']}")
                elif bt == "tool_use":
                    lines.append(f"[{role}→tool] {block['name']}({block.get('input', {})})")
                elif bt == "tool_result":
                    body = block.get("content", "")
                    body = body if isinstance(body, str) else json.dumps(body)
                    # Demo shortcut: the summarizer sees only the first 200 chars of each result
                    lines.append(f"[tool_result] {body[:200]}{'…' if len(body) > 200 else ''}")
    transcript = "\n".join(lines)

    resp = client.messages.create(
        model=model,
        max_tokens=1024,
        messages=[
            {
                "role": "user",
                "content": (
                    "Summarize the following agent transcript, preserving key "
                    "decisions, facts learned, and open threads. Be concise.\n\n"
                    f"<transcript>\n{transcript}\n</transcript>"
                ),
            }
        ],
    )
    summary = resp.content[0].text
    # The summary replaces the entire history as a single user message
    return [{"role": "user", "content": f"[conversation summary]\n{summary}"}]


# Demonstrate on a longer synthetic conversation so the summary is meaningfully shorter
demo_convo = []
organisms = [
    (
        "C. elegans",
        "18-day median lifespan at 20°C. Survival curve takes 4-6 weeks. Automated platforms handle thousands of animals. Genome-wide RNAi by feeding, fast CRISPR knock-ins. ~40% human orthology, no adaptive immunity, post-mitotic soma.",
    ),
    (
        "Drosophila",
        "60-80 day median lifespan at 25°C. Survival curves take 3-4 months. GAL4/UAS tissue-specific expression, FLP/FRT mosaic analysis, mature CRISPR. ~60% human disease gene orthology. Good for cardiac aging and neurodegeneration models.",
    ),
    (
        "Mouse",
        "~24-30 month median lifespan. Full study is 3-year commitment, $1-2/day/animal, $100K+ per 100-mouse cohort. Cre-lox conditionals, inbred strain panels, humanized models. ~85% orthology, best translational predictor.",
    ),
    (
        "Killifish",
        "4-6 month median lifespan (GRZ strain), shortest-lived vertebrate in the lab. Survival curves under a year. CRISPR works, toolkit still thin. ~70% orthology. Rapid vertebrate aging phenotypes on a compressed timeline.",
    ),
    (
        "Yeast",
        "Replicative lifespan ~25 divisions, ~1-2 weeks to result. Genome-wide deletion collection, trivial CRISPR, pooled competitive assays. ~30% orthology. Great for mechanism, not for translation.",
    ),
    (
        "Naked mole-rat",
        "Max lifespan >37 years, negligible senescence. No controlled genetics (eusocial breeding). Cell-line studies only. Near-zero cancer incidence. Comparative biology resource, not a screening organism.",
    ),
]
for name, facts in organisms:
    demo_convo.append({"role": "user", "content": f"Tell me about {name} for aging research."})
    demo_convo.append({"role": "assistant", "content": f"{name}: {facts}"})
demo_convo.append({"role": "user", "content": "What are the key tradeoffs across all of these?"})
demo_convo.append(
    {
        "role": "assistant",
        "content": "The core tradeoff is throughput vs. translational relevance. Short-lived invertebrates (worm, fly, yeast) let you screen fast but translate weakly. Mouse is the translational gatekeeper but slow and expensive. Killifish tries to split the difference. The mole-rat is a comparative outlier you study to understand exceptional longevity, not to screen interventions.",
    }
)

before_tokens = count_tokens(json.dumps(demo_convo))
compacted = demo_compact(client, demo_convo, MODEL)
after_tokens = count_tokens(json.dumps(compacted))

print(
    f"Conversation size: ~{before_tokens:,} → ~{after_tokens:,} tokens "
    f"({(before_tokens - after_tokens) / before_tokens:.0%} reduction)"
    if after_tokens < before_tokens
    else f"Conversation size: ~{before_tokens:,} → ~{after_tokens:,} tokens"
)
print(f"\nSummary produced:\n{compacted[0]['content'][:800]}")
if len(compacted[0]["content"]) > 800:
    print("...")

Conversation size: ~741 → ~449 tokens (39% reduction)

Summary produced:
[conversation summary]
## Summary: Model Organisms for Aging Research

### Key Facts Learned
| Organism | Lifespan | Study Duration | Human Orthology | Standout Feature |
|---|---|---|---|---|
| *C. elegans* | 18-day median | 4–6 weeks | ~40% | Genome-wide RNAi; high throughput |
| *Drosophila* | 60–80 days | 3–4 months | ~60% | Tissue-specific genetics; cardiac/neuro models |
| Mouse | 24–30 months | ~3 years | ~85% | Best translational predictor; expensive ($100K+/cohort) |
| Killifish | 4–6 months | <1 year | ~70% | Shortest-lived vertebrate; thin toolkit |
| Yeast | ~25 divisions | 1–2 weeks | ~30% | Mechanistic screening; poor translation |
| Naked mole-rat | >37 years | N/A | — | Negligible senescence; no genetic control |

### Core Tradeoff
**Throughput ↔ Translational relevance** —
...

The sample above demonstrates the mechanism: the model produces a condensed version of the conversation that the agent can continue from.
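
The sample sidesteps tool-use pairing by summarizing everything. If you roll your own variant that keeps the last few messages verbatim, the cut point can't separate a tool_result from the tool_use that produced it. Here's a minimal sketch of one way to pick a safe cut. The helper names and the keep_last parameter are hypothetical, and this is an illustration of the invariant, not how the API implements it.

```python
def has_tool_result(msg: dict) -> bool:
    """Hypothetical helper: True if the message carries a tool_result block."""
    content = msg.get("content")
    return isinstance(content, list) and any(b.get("type") == "tool_result" for b in content)


def split_for_compaction(messages: list[dict], keep_last: int) -> tuple[list[dict], list[dict]]:
    """Hypothetical helper: return (messages to summarize, messages to keep verbatim)."""
    cut = max(len(messages) - keep_last, 0)
    # Assumes a tool_result message directly follows its tool_use message.
    # If the kept tail would start with a result, move the cut back to include the call.
    while 0 < cut < len(messages) and has_tool_result(messages[cut]):
        cut -= 1
    return messages[:cut], messages[cut:]


history = [
    {"role": "user", "content": "Read the yeast review."},
    {"role": "assistant", "content": [
        {"type": "tool_use", "id": "t0", "name": "read_file",
         "input": {"path": "/research/yeast_review.md"}},
    ]},
    {"role": "user", "content": [{"type": "tool_result", "tool_use_id": "t0", "content": "(file body)"}]},
    {"role": "assistant", "content": [{"type": "text", "text": "Noted."}]},
]

to_summarize, to_keep = split_for_compaction(history, keep_last=2)
print(len(to_summarize), len(to_keep))  # 1 3
```

Asking for the last two messages would have orphaned the tool_result, so the cut moves back one message and the tail keeps three.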

Using the API

Our API provides this natively as the compact_20260112 context edit. It triggers automatically at a token threshold (minimum 50K), returns a typed compaction content block that slots directly into the conversation, and handles tool-use pairing across the summary boundary. When compaction fires, you serialize the compaction block back into your message history ({"type": "compaction", "content": block.content}), and the API drops everything before it on the next request.
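
The round trip is easy to break if your loop only copies text and tool_use blocks. Here's a minimal sketch of a serializer that passes the compaction block through. It assumes response blocks expose their fields as attributes; SimpleNamespace objects stand in for a real response, and the function names and summary text are hypothetical.

```python
from types import SimpleNamespace


def serialize_block(block) -> dict:
    """Hypothetical helper: turn one response block into a request-ready dict."""
    if block.type == "compaction":
        # Must be sent back so the next request starts from the summary
        return {"type": "compaction", "content": block.content}
    if block.type == "text":
        return {"type": "text", "text": block.text}
    if block.type == "tool_use":
        return {"type": "tool_use", "id": block.id, "name": block.name, "input": block.input}
    # Fail loudly instead of silently dropping a block type we don't handle
    raise ValueError(f"unhandled block type: {block.type}")


def append_assistant_turn(messages: list[dict], response_content: list) -> None:
    """Hypothetical helper: append all response blocks, in order, as one assistant message."""
    messages.append(
        {"role": "assistant", "content": [serialize_block(b) for b in response_content]}
    )


# Stand-in for response.content on a turn where compaction fired (placeholder text)
fake_content = [
    SimpleNamespace(type="compaction", content="Batch 1 done; batch 2 files read."),
    SimpleNamespace(type="text", text="Continuing with batch 2."),
]
conversation = [{"role": "user", "content": "Write the comparative review."}]
append_assistant_turn(conversation, fake_content)
print([b["type"] for b in conversation[-1]["content"]])  # ['compaction', 'text']
```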

API Documentation: Compaction — platform.claude.com

Here's the research agent running with compaction configured. We set the trigger at 180K so the first batch of reads (~165K) stays under it: the compaction trajectory tracks the baseline through that batch, then diverges when the second batch pushes context past the trigger. Watch for ⊟ COMPACTION lines in the output and the drop on the plot where the summary replaces the earlier conversation.

COMPACTION_TRIGGER = 180_000  # above batch-1's ~165K so the rise is visible before compaction fires

compaction_run = run_research_session(
    RESEARCH_TASK,
    betas=["compact-2026-01-12"],
    context_management={
        "edits": [
            {
                "type": "compact_20260112",
                "trigger": {"type": "input_tokens", "value": COMPACTION_TRIGGER},
            }
        ]
    },
    max_turns=12,
    label="compaction",
)

plot_trajectories(
    {"baseline": baseline, "compaction": compaction_run},
    "Compaction: tracks baseline through batch 1, then summarizes and continues",
    triggers={"compaction": COMPACTION_TRIGGER},
)

compaction_events = [e for e in compaction_run.events if e["kind"] == "compaction"]

# Outcome comparison
print(
    f"Baseline:    {'HIT LIMIT at' if baseline.hit_limit else 'completed'} "
    f"turn {len(baseline.token_trajectory)}, "
    f"peak {max(t for _, t in baseline.token_trajectory):,} tokens"
)
print(
    f"Compaction:  {'HIT LIMIT at' if compaction_run.hit_limit else 'completed'} "
    f"turn {len(compaction_run.token_trajectory)}, "
    f"peak {max(t for _, t in compaction_run.token_trajectory):,} tokens, "
    f"{len(compaction_events)} compaction event(s)"
)
if compaction_events:
    for i, ev in enumerate(compaction_events, 1):
        print(
            f"  Compaction #{i} at turn {ev['turn']}: ~{count_tokens(ev['summary']):,}-token summary"
        )
    baseline_peak = max(t for _, t in baseline.token_trajectory)
    compaction_peak = max(t for _, t in compaction_run.token_trajectory)
    print(
        f"\n→ Baseline climbed to {baseline_peak:,} tokens; compaction kept "
        f"the peak at {compaction_peak:,}. On a smaller context window the "
        f"baseline would have been cut off mid-task; here it completed, but "
        f"every turn paid to process the full pile."
    )

┌─ [compaction]
│  turn  1  ctx=  1,129
│            read_file        /research/celegans_review.md  → ~27,465 tok
│            read_file        /research/drosophila_review.md  → ~27,435 tok
│            read_file        /research/yeast_review.md  → ~27,320 tok
│            read_file        /research/killifish_review.md  → ~27,349 tok
│  turn  2  ctx=166,103
│            record_finding   "## BATCH 1 DETAILED NOTE: High-Throughput Model Or..."
│  turn  3  ctx=169,164
│            read_file        /research/mouse_review.md  → ~27,390 tok
│            read_file        /research/zebrafish_review.md  → ~27,363 tok
│            read_file        /research/nmr_review.md  → ~27,287 tok
│            read_file        /research/rhesus_review.md  → ~27,285 tok
│  ⊟ COMPACTION (turn 4): ~2,783-token summary replaces prior turns
│  turn  5  ctx=  5,635
│            search_files     'comparative aging model organisms synthesis pipeline translational'
│  turn  6  ctx=  5,751
│            search_files     'aging model organism review'
│  turn  7  ctx=  5,829  (final answer)
└─ completed: 7 turns, peak ctx 169,164, final ctx 5,829, 1 context event(s)


Baseline:    completed turn 5, peak 335,279 tokens
Compaction:  completed turn 7, peak 169,164 tokens, 1 compaction event(s)
  Compaction #1 at turn 4: ~2,783-token summary

→ Baseline climbed to 335,279 tokens; compaction kept the peak at 169,164. On a smaller context window the baseline would have been cut off mid-task; here it completed, but every turn paid to process the full pile.

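[Figure: Compaction: tracks baseline through batch 1, then summarizes and continues. Context tokens (incl. cached) vs. turn.]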

# What compaction costs: check the summary text directly for a MIX of
# details. We inspect what the summary PRESERVED, not what the agent
# happens to have in context at end-of-run (which could include reads
# that happened after compaction fired).
compaction_events = [e for e in compaction_run.events if e["kind"] == "compaction"]

print("=" * 70)
print("WHAT COMPACTION COSTS: what the summary preserved vs. dropped")
print("=" * 70)

if not compaction_events:
    print("(Compaction did not fire this run; probe skipped)")
else:
    # Use the last compaction summary, since it covers the most history.
    last_ev = compaction_events[-1]
    summary_text = last_ev["summary"]
    n_tok = count_tokens(summary_text)
    print(
        f"Last compaction at turn {last_ev['turn']} produced a "
        f"~{n_tok:,}-token summary. The file content read before "
        f"that point was distilled into this.\n"
    )
    print(
        "Checking the summary text directly for six details: three "
        "HIGH-LEVEL facts (central to the task, likely summarized) and "
        "three OBSCURE specifics (appendix table cells, unlikely to make "
        "the cut).\n"
    )

    results = []
    for question, answer_key, expected_survive in COMPACTION_PROBES:
        survived = answer_key.lower() in summary_text.lower()
        results.append((question, answer_key, expected_survive, survived))

    for label, expect in [
        ("HIGH-LEVEL FACTS (expected to survive)", True),
        ("OBSCURE SPECIFICS (expected to be lost)", False),
    ]:
        print(f"── {label} ──")
        for q, key, exp, surv in results:
            if exp != expect:
                continue
            status = "✓ in summary" if surv else "✗ not in summary"
            print(f"  {status:<18} looking for '{key}' — {q}")
        print()

    hl_survived = sum(1 for _, _, e, s in results if e and s)
    hl_total = sum(1 for _, _, e, _ in results if e)
    ob_survived = sum(1 for _, _, e, s in results if not e and s)
    ob_total = sum(1 for _, _, e, _ in results if not e)
    print("=" * 70)
    print(
        f"RESULT: high-level {hl_survived}/{hl_total} preserved, "
        f"obscure {ob_survived}/{ob_total} preserved"
    )
    print("=" * 70)

    # Show a representative excerpt of the summary so the reader can see
    # the compression directly.
    excerpt = summary_text.strip()
    if len(excerpt) > 600:
        excerpt = excerpt[:600] + "…"
    print("\nExcerpt from the summary (first ~600 chars):\n")
    for line in excerpt.splitlines():
        print(f"  {line}")

======================================================================
WHAT COMPACTION COSTS: what the summary preserved vs. dropped
======================================================================
Last compaction at turn 4 produced a ~2,783-token summary. The file content read before that point was distilled into this.

Checking the summary text directly for six details: three HIGH-LEVEL facts (central to the task, likely summarized) and three OBSCURE specifics (appendix table cells, unlikely to make the cut).

── HIGH-LEVEL FACTS (expected to survive) ──
  ✓ in summary       looking for '18' — What is the approximate median lifespan of C. elegans at 20°C?
  ✓ in summary       looking for 'killifish' — Which model organism is the shortest-lived vertebrate used in aging research?
  ✓ in summary       looking for '60' — Roughly what percentage of human disease genes have Drosophila orthologs?

── OBSCURE SPECIFICS (expected to be lost) ──
  ✗ not in summary   looking for '61' — In the appendix Table A5, what is the I-squared heterogeneity value for the NAD+ precursor intervention?
  ✗ not in summary   looking for '55' — In appendix Table A2, what was the effect magnitude for the IIS reduction intervention in cohort 2?
  ✗ not in summary   looking for '0.72' — In appendix Table A7, what is the PhenoAge-like epigenetic clock acceleration ratio under DR for liver tissue?

======================================================================
RESULT: high-level 3/3 preserved, obscure 0/3 preserved
======================================================================

Excerpt from the summary (first ~600 chars):

  ## Task Overview
  I am a biology research analyst writing a comparative review of model organisms for aging research. The task has three phases:
  1. **BATCH 1 (DONE):** Read and record a note on four high-throughput models (C. elegans, Drosophila, yeast, killifish)
  2. **BATCH 2 (IN PROGRESS):** Read four low-throughput models (mouse, zebrafish, NMR, rhesus) and record a single note — **FILES HAVE BEEN READ, NOTE NOT YET RECORDED**
  3. **FINAL:** Write a comprehensive comparative synthesis contrasting both batches
  
  ---
  
  ## Current State
  
  ### Batch 1 — COMPLETE
  - All four files read: `celegans_revi…

Analysis

The baseline keeps climbing until it either hits a context-window limit (a hard stop on smaller windows) or accumulates enough tokens that context rot meaningfully degrades recall. Compaction addresses both: when context crosses the trigger, the older conversation is replaced by a model-generated summary and context drops sharply. The agent continues with a lean window instead of an ever-growing one.

The probe above checks the summary text directly for a mix of details. The pattern that tends to emerge: high-level facts central to the task (lifespan figures the agent noted, organism identities, major comparisons) usually survive in the summary. Obscure specifics (a single cell in an appendix table, a heterogeneity statistic) usually don't. This is a meaningful difference from tool-result clearing: clearing drops tool results wholesale so the content is gone until re-fetched, while compaction keeps the substance in compressed form but loses verbatim detail.
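
The probe uses a plain substring match, so a short key like '18' would also match inside an unrelated number such as 2018 or 0.18. If you adapt it, a boundary-aware match is a bit stricter. Here's a minimal sketch; the function name and sample strings are hypothetical.

```python
import re


def probe_summary(summary: str, key: str) -> bool:
    """Hypothetical helper: True if `key` appears as a standalone word or number."""
    # Reject matches preceded by a word character or ".", and matches followed
    # by a word character or by "." / "," plus a digit (e.g. 18.5 or 18,000)
    pattern = rf"(?<![\w.]){re.escape(key)}(?!\w|[.,]\d)"
    return re.search(pattern, summary, re.IGNORECASE) is not None


unrelated = "Cohort data from 2018; heterogeneity 0.18."  # made-up text
relevant = "C. elegans: 18-day median lifespan."

print("18" in unrelated)               # True (false positive)
print(probe_summary(unrelated, "18"))  # False
print(probe_summary(relevant, "18"))   # True
```

This still can't tell whether a matched number is attached to the right fact, so treat a hit as evidence rather than proof.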

What compaction gets you is a general-purpose way to keep the window lean: it handles dialogue and tool results together, the important content survives in summarized form, and the agent keeps working under conditions where it would otherwise be cut off or swamped. What it doesn't get you is verbatim fidelity on specifics or cross-session persistence. If your context bloat is mostly re-fetchable tool output, clearing is cheaper and recoverable: as long as the tool still returns the same content, the agent can just call it again. If the bloat is dialogue and reasoning that can't be re-fetched, compaction is the right fit.
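
That rule of thumb can be sketched as a check on the context breakdown. The sketch below assumes only file reads are re-fetchable; the function name, the 50% threshold, and the chat-heavy numbers are hypothetical, while the baseline figures come from the breakdown printed earlier.

```python
# Assumption: only file reads can be recovered by calling the tool again
REFETCHABLE_BUCKETS = {"File-read results"}


def suggest_strategy(tokens_by_bucket: dict[str, int], threshold: float = 0.5) -> str:
    """Hypothetical heuristic: prefer clearing when re-fetchable output dominates."""
    total = sum(tokens_by_bucket.values())
    refetchable = sum(v for k, v in tokens_by_bucket.items() if k in REFETCHABLE_BUCKETS)
    share = refetchable / total if total else 0.0
    return "clearing" if share >= threshold else "compaction"


baseline_buckets = {
    "File-read results": 322_946,
    "Tool-call records": 6_287,
    "Agent reasoning text": 5_660,
    "User/task prompts": 357,
    "Other tool results": 26,
}
# Made-up numbers for a dialogue-heavy session
chat_buckets = {"File-read results": 20_000, "Agent reasoning text": 90_000, "User/task prompts": 60_000}

print(suggest_strategy(baseline_buckets))  # clearing
print(suggest_strategy(chat_buckets))      # compaction
```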

Implementing compaction effectively

The instructions parameter lets you replace the default summarization prompt entirely. The compaction docs give the default prompt verbatim:

You have written a partial transcript for the initial task above. Please write a summary of the transcript. The purpose of this summary is to provide continuity so you can continue to make progress towards solving the task in a future context, where the raw history above may not be accessible and will be replaced with this summary. Write down anything that would be helpful, including the state, next steps, learnings etc. You must wrap your summary in a <summary></summary> block.

This gives you a place to start. However, custom instructions don't supplement this prompt; they replace it completely, so if you provide your own, you're responsible for the full framing. The docs' example for a coding context is "Focus on preserving code snippets, variable names, and technical decisions."

For this cookbook's research agent, you might write something that names the specific details the probe above showed are at risk of being lost:

context_management = {
    "edits": [
        {
            "type": "compact_20260112",
            "trigger": {"type": "input_tokens", "value": 150_000},
            "instructions": (
                "Summarize this research agent transcript. Preserve every "
                "quantitative lifespan figure and effect size with its "
                "source organism, and note which documents have been read "
                "and which remain. Wrap the summary in <summary></summary>."
            ),
        }
    ]
}
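
If you'd rather keep the default framing and only add priorities, one option is to prepend the default prompt yourself. Here's a minimal sketch; the prompt text is copied from the quote above, and the helper name and the "Pay particular attention to" wording are hypothetical.

```python
# Default compaction prompt, as quoted from the docs
DEFAULT_COMPACTION_PROMPT = (
    "You have written a partial transcript for the initial task above. Please write a "
    "summary of the transcript. The purpose of this summary is to provide continuity so "
    "you can continue to make progress towards solving the task in a future context, "
    "where the raw history above may not be accessible and will be replaced with this "
    "summary. Write down anything that would be helpful, including the state, next "
    "steps, learnings etc. You must wrap your summary in a <summary></summary> block."
)


def build_instructions(priorities: list[str]) -> str:
    """Hypothetical helper: default prompt plus a bulleted list of task-specific priorities."""
    if not priorities:
        return DEFAULT_COMPACTION_PROMPT
    bullets = "\n".join(f"- {p}" for p in priorities)
    return f"{DEFAULT_COMPACTION_PROMPT}\n\nPay particular attention to:\n{bullets}"


compaction_edit = {
    "type": "compact_20260112",
    "trigger": {"type": "input_tokens", "value": 150_000},
    "instructions": build_instructions([
        "every lifespan figure and effect size, with its source organism",
        "which documents have been read and which remain",
    ]),
}
print(compaction_edit["instructions"])
```

A copied prompt won't track future changes to the default, so check it against the docs from time to time.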

Tool-Result Clearing

When an agent calls tools, each result gets appended to the conversation as a tool_result block (context editing docs). Those blocks count toward the input-token budget on every subsequent turn, even after the agent has processed the content and moved on. For tools that are re-callable (file reads, API queries, search), carrying the verbatim result forward is often unnecessary; the agent can just call the tool again if it needs to.

Clearing replaces old tool_result blocks with a short placeholder string. The tool_use block that preceded it stays, so the model retains a record that it made the call (and with what input), but the bulky response body is gone. This is the cheapest of the three primitives: no inference cost, just a mechanical edit to the message list.

How it works under the hood

To make the mechanism concrete, here's a minimal sample implementation of tool-result clearing. Our first-party API provides a robust, tested version of this (automatic triggering, correct block-pairing invariants, tool exclusions, and more), but seeing the ~15-line version makes the core operation tangible: walk the message list, find tool_result blocks, replace the content of all but the most recent few with a placeholder.

def demo_clear_tool_results(messages: list[dict], keep: int = 3) -> int:
"""Replace the content of all but the last `keep` tool_result blocks.
Returns the number of blocks cleared."""
positions: list[tuple[int, int]] = []
for mi, msg in enumerate(messages):
if msg.get("role") != "user" or not isinstance(msg.get("content"), list):
continue
for bi, block in enumerate(msg["content"]):
if isinstance(block, dict) and block.get("type") == "tool_result":
positions.append((mi, bi))
to_clear = positions[:-keep] if keep > 0 else positions
for mi, bi in to_clear:
messages[mi]["content"][bi]["content"] = "[cleared to save context]"
return len(to_clear)
# Demonstrate on a small message list using the actual research corpus
sample_paths = list(CORPUS.keys())[:3] # first three docs
demo = [{"role": "user", "content": "Read three files and summarize."}]
for i, path in enumerate(sample_paths):
demo.append(
{
"role": "assistant",
"content": [
{"type": "tool_use", "id": f"t{i}", "name": "read_file", "input": {"path": path}},
],
}
)
demo.append(
{
"role": "user",
"content": [
{"type": "tool_result", "tool_use_id": f"t{i}", "content": CORPUS[path]},
],
}
)
before_tokens = count_tokens(json.dumps(demo))
cleared = demo_clear_tool_results(demo, keep=1)
after_tokens = count_tokens(json.dumps(demo))
print(f"Cleared {cleared} of 3 tool results (keep=1 leaves the most recent)")
print(
f"Message-list size: ~{before_tokens:,} → ~{after_tokens:,} tokens "
f"({(before_tokens - after_tokens) / before_tokens:.0%} reduction)"
)
print()
print("What each tool_result looks like now:")
for _i, msg in enumerate(demo):
if not isinstance(msg.get("content"), list):
continue
for block in msg["content"]:
if block.get("type") == "tool_use":
print(f"\n [tool_use] read_file({block['input']['path']})")
elif block.get("type") == "tool_result":
body = block["content"]
if body == "[cleared to save context]":
print(f" [tool_result] {body!r} (← cleared)")
else:
preview = body[:80].replace("\n", " ")
print(f" [tool_result] {preview!r}... (~{count_tokens(body):,} tokens retained)")
Cleared 2 of 3 tool results (keep=1 leaves the most recent)
Message-list size: ~128,740 → ~43,060 tokens (67% reduction)

What each tool_result looks like now:

  [tool_use]  read_file(/research/celegans_review.md)
  [tool_result] '[cleared to save context]'  (← cleared)

  [tool_use]  read_file(/research/drosophila_review.md)
  [tool_result] '[cleared to save context]'  (← cleared)

  [tool_use]  read_file(/research/mouse_review.md)
  [tool_result] '# Model Organism Review: Mus musculus in Aging Research  The laboratory mouse is'... (~41,155 tokens retained)

The sample above shows the mechanism. What's missing from it: token counting and automatic triggering, correct tool_use/tool_result pairing invariants, tool-specific exclusions, and awareness on the model side that clearing happened.
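
To see why pairing matters, here's a minimal sketch of the invariant, assuming every tool_use must be answered by a tool_result with the same id in the very next message. The find_pairing_errors helper is hypothetical, not part of the API.

```python
def find_pairing_errors(messages: list[dict]) -> list[str]:
    """Hypothetical helper: list tool_use/tool_result blocks that don't pair up."""
    errors: list[str] = []
    pending: set[str] = set()  # tool_use ids issued by the previous message
    for i, msg in enumerate(messages):
        content = msg.get("content")
        blocks = content if isinstance(content, list) else []
        results = {b["tool_use_id"] for b in blocks if b.get("type") == "tool_result"}
        # Assumption: results must arrive in the message right after the call
        errors += [f"message {i}: no result for {t}" for t in sorted(pending - results)]
        errors += [f"message {i}: orphan result {t}" for t in sorted(results - pending)]
        pending = {b["id"] for b in blocks if b.get("type") == "tool_use"}
    # Calls in the last message never received a result
    errors += [f"end: no result for {t}" for t in sorted(pending)]
    return errors


call = {
    "role": "assistant",
    "content": [
        {
            "type": "tool_use",
            "id": "t0",
            "name": "read_file",
            "input": {"path": "/research/mouse_review.md"},
        }
    ],
}
placeholder = {
    "role": "user",
    "content": [
        {"type": "tool_result", "tool_use_id": "t0", "content": "[cleared to save context]"}
    ],
}
dropped = {"role": "user", "content": "Continue."}

print(find_pairing_errors([call, placeholder]))  # []
print(find_pairing_errors([call, dropped]))  # ['message 1: no result for t0']
```

Clearing swaps the result's content for a placeholder instead of deleting the block: the placeholder frees the tokens and keeps the pair intact.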

Using the API

Our API provides this natively as the clear_tool_uses_20250919 context edit. It handles token counting and triggering server-side, preserves block pairing, and lets you exempt specific tools from clearing (useful when the memory tool is also active, as we'll see later). When clearing fires, the response includes context_management.applied_edits with details on how many tool uses were cleared and how many tokens were freed.

There's also clear_thinking_20251015 for extended-thinking blocks. Same config shape, different type. It must be the first entry in the edits array if you're using both.
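
A sketch of the two edits together, showing the required ordering. The thinking_turns unit and the value 2 are assumptions here; check the context editing docs for the options your model supports.

```python
both_edits = {
    "edits": [
        # Thinking-block clearing must come first when both edits are present
        {
            "type": "clear_thinking_20251015",
            # Assumption: keep thinking from the 2 most recent assistant turns
            "keep": {"type": "thinking_turns", "value": 2},
        },
        {
            "type": "clear_tool_uses_20250919",
            "trigger": {"type": "input_tokens", "value": 30_000},
            "keep": {"type": "tool_uses", "value": 4},
        },
    ]
}
```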

API Documentation: Context editing — platform.claude.com

Here's the research agent running with clearing enabled. The baseline's context climbed with every file read; clearing keeps this run bounded by dropping old tool results whenever context climbs past the trigger. Watch for ✂ CLEARING lines in the output; dashed vertical lines on the plot mark each firing.

CLEARING_KEEP = 4  # How many most-recent tool results survive each clearing

clearing_run = run_research_session(
    RESEARCH_TASK,
    betas=["context-management-2025-06-27"],
    context_management={
        "edits": [
            {
                "type": "clear_tool_uses_20250919",
                "trigger": {"type": "input_tokens", "value": 30_000},
                "keep": {"type": "tool_uses", "value": CLEARING_KEEP},
                "clear_at_least": {"type": "input_tokens", "value": 10_000},
            }
        ]
    },
    label="clearing",
    max_turns=12,
)

plot_trajectories(
    {"baseline": baseline, "clearing": clearing_run},
    "Clearing: stays bounded while the baseline climbs",
    triggers={"clearing": 30_000},
)

# Show outcome comparison
baseline_turns = len(baseline.token_trajectory)
clearing_turns = len(clearing_run.token_trajectory)
baseline_peak = max(t for _, t in baseline.token_trajectory)
clearing_peak = max(t for _, t in clearing_run.token_trajectory)

print(
    f"Baseline:  {'HIT LIMIT at' if baseline.hit_limit else 'completed'} "
    f"turn {baseline_turns}, peak {baseline_peak:,} tokens"
)
print(
    f"Clearing:  {'HIT LIMIT at' if clearing_run.hit_limit else 'completed'} "
    f"turn {clearing_turns}, peak {clearing_peak:,} tokens"
)
print(
    f"\n→ Baseline climbed to {baseline_peak:,} tokens; clearing kept "
    f"the peak at {clearing_peak:,}. On a smaller context window the "
    f"baseline would have been cut off; here both completed, but the "
    f"baseline was attending to far more on every turn."
)
print(f"\nClearing events: {len([e for e in clearing_run.events if e['kind'] == 'clearing'])}")
print(
    f"File reads: baseline={baseline.tool_counts.get('read_file', 0)}, "
    f"clearing={clearing_run.tool_counts.get('read_file', 0)}"
)

┌─ [clearing]
│  turn  1  ctx=  1,058
│            read_file        /research/celegans_review.md  → ~27,465 tok
│            read_file        /research/drosophila_review.md  → ~27,435 tok
│            read_file        /research/yeast_review.md  → ~27,320 tok
│            read_file        /research/killifish_review.md  → ~27,349 tok
│  turn  2  ctx=166,043
│            record_finding   "## BATCH 1 NOTES: High-Throughput Model Organisms ..."
│  turn  3  ctx=169,211
│            read_file        /research/mouse_review.md  → ~27,390 tok
│            read_file        /research/zebrafish_review.md  → ~27,363 tok
│            read_file        /research/nmr_review.md  → ~27,287 tok
│            read_file        /research/rhesus_review.md  → ~27,285 tok
│  ✂ CLEARING (turn 4): 4 tool results cleared, ~163,817 tokens freed
│  turn  4  ctx=169,174
│            record_finding   ""
│  ✂ CLEARING (turn 5): 4 tool results cleared, ~163,811 tokens freed
│  turn  5  ctx=169,255
│            record_finding   ""
│  ✂ CLEARING (turn 6): 4 tool results cleared, ~163,807 tokens freed
│  turn  6  ctx=169,313
│            record_finding   "## BATCH 2 NOTES: Low-Throughput Model Organisms (..."
│  ✂ CLEARING (turn 7): 4 tool results cleared, ~162,930 tokens freed
│  turn  7  ctx=173,137  (final answer)
└─ completed: 7 turns, peak ctx 173,137, final ctx 173,137, 4 context event(s)


Baseline:  completed turn 5, peak 335,279 tokens
Clearing:  completed turn 7, peak 173,137 tokens

→ Baseline climbed to 335,279 tokens; clearing kept the peak at 173,137. On a smaller context window the baseline would have been cut off; here both completed, but the baseline was attending to far more on every turn.

Clearing events: 4
File reads: baseline=8, clearing=8

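[Figure: "Clearing: stays bounded while the baseline climbs". Context size per turn for the baseline and clearing runs; dashed vertical lines mark each clearing event.]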

# What's lost: which file reads are no longer in the clearing run's context?
print("=" * 60)
print("WHAT CLEARING COSTS: reads no longer in context")
print("=" * 60)
show_cleared_reads(clearing_run, keep=CLEARING_KEEP)
print(
    "\nThe cleared reads above are gone from the conversation. If the "
    "agent needs that content again, it must call read_file again; the "
    "information is re-fetchable, but the original read is no longer "
    "visible in context."
)

============================================================
WHAT CLEARING COSTS: reads no longer in context
============================================================
Total file reads across session: 8
Last clearing event fired at turn 7 (keep=4)

Reads cleared from context: 7
  ✗ turn  1: /research/celegans_review.md
  ✗ turn  1: /research/drosophila_review.md
  ✗ turn  1: /research/yeast_review.md
  ✗ turn  1: /research/killifish_review.md
  ✗ turn  3: /research/mouse_review.md
  ✗ turn  3: /research/zebrafish_review.md
  ✗ turn  3: /research/nmr_review.md

Reads still in context (within the keep=4 window or after the last clearing): 1
  ✓ turn  3: /research/rhesus_review.md

The cleared reads above are gone from the conversation. If the agent needs that content again, it must call read_file again; the information is re-fetchable, but the original read is no longer visible in context.

Analysis

The baseline keeps climbing; the clearing run stays bounded. Once context is past the trigger (30K here) and there are more than keep tool uses on record, clearing fires server-side: tool results older than the most recent keep are replaced with placeholders. The dashed lines on the plot mark each firing. The trigger is a firing threshold, not a cap: retained results still count toward context, which is why this run levels off near 170K tokens rather than 30K. That is still about half the baseline's 335K peak, so the run fits in context windows the baseline would overflow and accumulates far less of the bulk that drives context rot.
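
A rough client-side model of that rule shows how trigger and keep interact. It's a sketch, not the server's implementation: context_after_clearing is a hypothetical helper, placeholder tokens are ignored, each read is assumed to be about 41K tokens (the size of the retained read in the earlier demo), and clearing is assumed to be skipped when it can't free clear_at_least tokens.

```python
def context_after_clearing(
    result_sizes: list[int], trigger: int, keep: int, clear_at_least: int = 0
) -> int:
    """Hypothetical model: tokens left in context, counting tool results only."""
    total = sum(result_sizes)
    # Nothing fires below the trigger, or when every result is inside the keep window
    if total <= trigger or len(result_sizes) <= keep:
        return total
    freed = sum(result_sizes[: len(result_sizes) - keep])  # oldest results go first
    # Assumption: skip clearing when it would free too little
    if freed < clear_at_least:
        return total
    return total - freed


reads = [41_000] * 8  # assumption: eight reads of ~41K tokens each
print(context_after_clearing(reads[:4], trigger=30_000, keep=4))  # 164000
print(context_after_clearing(reads, trigger=30_000, keep=4))  # 164000
print(context_after_clearing(reads, trigger=30_000, keep=1))  # 41000
```

With results this large, keep times the result size sets the plateau; the trigger only decides when clearing starts.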

The second cell above shows what this costs. Every file read except the most recent few is gone from context. When the agent reaches the synthesis phase, it has two options. It can work from its own notes plus whatever recent reads survived the last clearing: if the notes were thorough, this is fine; if they were sparse, the synthesis misses details the agent saw but didn't record. Or it can re-fetch cleared content by calling read_file again: the clearing run may show more file reads than the baseline for the same documents, because some reads were cleared before the agent was done with them. How much the second path costs depends on your tools: re-reading a local file is nearly free, but re-calling a rate-limited or slow API is not. Tuning keep and trigger shifts where the agent lands between these two.

What clearing gets you is a bounded window at no inference cost, avoiding both the hard-limit cutoff and the recall degradation that comes with a large accumulated context. What it doesn't get you is any help with content that isn't a tool result (the agent's own reasoning, user messages) or any persistence across sessions.

Implementing clearing effectively

Unlike compaction and memory, clearing has no prompt to tune, and the knobs are all numeric (trigger, keep, clear_at_least) or list-based (exclude_tools). One trade-off to understand: clearing invalidates cached prompt prefixes. To account for this, clear enough tokens to make the cache invalidation worthwhile; the clear_at_least parameter ensures a minimum number of tokens is cleared each time. You'll incur cache write costs each time clearing fires, but subsequent requests can reuse the newly cached prefix.
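
To get a feel for "enough tokens", here's a back-of-the-envelope break-even sketch. It uses the 5-minute cache write price of 1.25x and the standard cache read price of 0.1x the base input price (some models, such as Claude Opus 5.6 at 0.05x and Claude Fable 5.2 at 0.025x, have cheaper reads). It assumes that one clearing invalidates the entire prefix, and that the prefix then stays stable. The breakeven_requests helper is hypothetical.

```python
import math
from fractions import Fraction

# Price multipliers relative to the base input-token price
CACHE_WRITE = Fraction("1.25")  # 5-minute cache write
CACHE_READ = Fraction("0.1")  # standard cache read


def breakeven_requests(prefix_tokens: int, cleared_tokens: int) -> int:
    """Hypothetical helper: requests needed before one clearing pays for itself."""
    remaining = prefix_tokens - cleared_tokens
    # One-time penalty: the remaining prefix is written instead of read
    penalty = remaining * (CACHE_WRITE - CACHE_READ)
    # Recurring saving: cleared tokens are no longer read on each request
    saving_per_request = cleared_tokens * CACHE_READ
    return max(1, math.ceil(penalty / saving_per_request))


print(breakeven_requests(200_000, 10_000))  # 219
print(breakeven_requests(200_000, 160_000))  # 3
```

Under these assumptions, a small clear from a large prefix takes hundreds of requests to recoup its cache write, while a large clear pays off within a few turns.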

The right values for trigger and keep depend on how your agent uses tool results: how large they are, how often the agent revisits them, whether re-fetching is cheap. The clearing run above used trigger=30K and keep=4; the all-three run later uses a higher trigger and keep=6 so clearing and compaction split the work. Test a few configurations against your own agent's workload: the context_management.applied_edits field in each response shows how many tool uses and tokens were cleared, which makes the effect of each config directly observable.
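
A minimal sketch of pulling those numbers out of a run, assuming responses are available as plain dicts. Each applied tool-clearing edit reports cleared_tool_uses and cleared_input_tokens. The clearing_log helper is hypothetical; the sample values mirror turns 4 and 5 of the clearing run.

```python
def clearing_log(responses: list[dict]) -> list[tuple[int, int, int]]:
    """Hypothetical helper: (response index, tool uses cleared, tokens freed)."""
    rows = []
    for i, resp in enumerate(responses):
        # context_management may be None
        edits = (resp.get("context_management") or {}).get("applied_edits") or []
        for edit in edits:
            if edit.get("type") == "clear_tool_uses_20250919":
                rows.append((i, edit["cleared_tool_uses"], edit["cleared_input_tokens"]))
    return rows


def fired(uses: int, tokens: int) -> dict:
    """Build a stand-in response dict for the example."""
    edit = {
        "type": "clear_tool_uses_20250919",
        "cleared_tool_uses": uses,
        "cleared_input_tokens": tokens,
    }
    return {"context_management": {"applied_edits": [edit]}}


sample = [{}, fired(4, 163_817), fired(4, 163_811)]
print(clearing_log(sample))  # [(1, 4, 163817), (2, 4, 163811)]
```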


Memory Tool

The memory tool enables Claude to store and retrieve information across conversations through a memory file directory. Claude can create, read, update, and delete files that persist between sessions, allowing it to build knowledge over time without keeping everything in the context window.

This is the key primitive for just-in-time context retrieval: rather than loading all relevant information upfront, agents store what they learn in memory and pull it back on demand. This keeps the active context focused on what's currently relevant, which is critical for long-running workflows where loading everything at once would overwhelm the window. Clearing and compaction both operate on the current context; neither helps when a new session starts and the window is empty. Memory solves that problem.

The memory tool operates client-side: Claude makes tool calls to perform memory operations, and your application executes those operations locally. This gives you complete control over where and how the data is stored. The API provides the tool protocol and auto-injects a system prompt establishing the memory-checking behavior; you implement the storage backend.
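
The client's side of that exchange can be sketched as a small dispatch step: take the memory tool_use blocks from an assistant turn, run each against your backend, and send the outputs back as tool_result blocks. The answer_memory_calls helper and the stub backend are hypothetical.

```python
from collections.abc import Callable


def answer_memory_calls(content: list[dict], backend: Callable[[dict], str]) -> dict:
    """Hypothetical helper: execute memory calls locally, return the next user message."""
    results = [
        {"type": "tool_result", "tool_use_id": block["id"], "content": backend(block["input"])}
        for block in content
        if block.get("type") == "tool_use" and block.get("name") == "memory"
    ]
    return {"role": "user", "content": results}


def stub_backend(tool_input: dict) -> str:
    """Hypothetical stand-in for real storage: only handles view on an empty directory."""
    if tool_input.get("command") == "view":
        return "(empty directory)"
    return "Error: unsupported command"


assistant_content = [
    {"type": "text", "text": "Checking memory first."},
    {
        "type": "tool_use",
        "id": "m0",
        "name": "memory",
        "input": {"command": "view", "path": "/memories"},
    },
]
reply = answer_memory_calls(assistant_content, stub_backend)
print(reply["content"][0]["content"])  # (empty directory)
```

A real loop would also answer any non-memory tool calls from the same assistant turn in that same user message.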

How it works under the hood

Here's a minimal sample implementation: a key-value store you write to after a session and read from before the next one. Our first-party API provides the robust version (the model decides what and when to save as part of its reasoning, full file operations, auto-injected protocol prompt), but this ~10-line version makes the core pattern concrete.

class SimpleMemoryStore:
    def __init__(self):
        self._store: dict[str, str] = {}

    def save(self, key: str, value: str) -> None:
        self._store[key] = value

    def load(self, key: str) -> str | None:
        return self._store.get(key)

    def keys(self) -> list[str]:
        return list(self._store)


# Demonstrate the pattern manually
store = SimpleMemoryStore()
store.save(
    "lifespans",
    "C. elegans: ~18 days. Mouse: ~24-30 months. Killifish: 4-6 months (shortest vertebrate).",
)
store.save(
    "tractability",
    "Worm has genome-wide RNAi by feeding. Mouse has Cre-lox conditionals. Killifish toolkit still thin.",
)

# In "session 2", you'd inject these into the first prompt:
preamble = "\n".join(f"- {k}: {store.load(k)}" for k in store.keys())
print(f"Session-2 opening prompt would include:\n\nPrior research notes:\n{preamble}")

Session-2 opening prompt would include:

Prior research notes:
- lifespans: C. elegans: ~18 days. Mouse: ~24-30 months. Killifish: 4-6 months (shortest vertebrate).
- tractability: Worm has genome-wide RNAi by feeding. Mouse has Cre-lox conditionals. Killifish toolkit still thin.

The sample above shows the pattern, but it lives in a Python dict (so it only lasts as long as the process) and it puts you in charge of deciding what to save and when to load it. The model is better positioned to make those decisions: it knows, mid-reasoning, which facts matter and when it needs to recall them.

Using the API

Our API provides this natively as the memory_20250818 tool. The model decides what to save and when as part of its tool-use loop, an auto-injected system prompt establishes the protocol ("always view your memory directory before doing anything else"), and the tool offers full file operations rather than key-value pairs. Because it is a client-side tool, the API provides the protocol and you implement the file backend.
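
Enabling it is a short tool declaration with no input schema of your own. A sketch of the relevant request arguments:

```python
memory_request_args = {
    "tools": [
        # Only the type and name are declared; the API supplies the command schema
        {"type": "memory_20250818", "name": "memory"},
    ],
}
```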

API Documentation: Memory tool — platform.claude.com

Here's a complete handler implementing all six commands.

class MemoryToolHandler:
"""Client-side backend for the memory_20250818 tool.
Implements view, create, str_replace, insert, delete, rename.
File-backed (tempdir) so writes persist across notebook cells.
"""
def __init__(self, base_dir: str | None = None):
self.base = Path(base_dir or tempfile.mkdtemp(prefix="memory_"))
self.base.mkdir(parents=True, exist_ok=True)
def _resolve(self, path: str) -> Path:
rel = path.removeprefix("/memories").removeprefix("/") or "."
resolved = (self.base / rel).resolve()
if not str(resolved).startswith(str(self.base.resolve())):
raise ValueError(f"path escapes memory directory: {path}")
return resolved
def handle(self, tool_input: dict) -> str:
cmd = tool_input.get("command")
try:
if cmd == "view":
return self._view(tool_input.get("path", "/memories"))
if cmd == "create":
return self._create(tool_input["path"], tool_input["file_text"])
if cmd == "str_replace":
return self._str_replace(
tool_input["path"], tool_input["old_str"], tool_input["new_str"]
)
if cmd == "insert":
return self._insert(
tool_input["path"], tool_input["insert_line"], tool_input["insert_text"]
)
if cmd == "delete":
return self._delete(tool_input["path"])
if cmd == "rename":
return self._rename(tool_input["old_path"], tool_input["new_path"])
return f"Error: unknown command '{cmd}'"
except Exception as e:
return f"Error: {e}"
def _view(self, path: str) -> str:
p = self._resolve(path)
if not p.exists():
return (
"Directory /memories is empty."
if path in ("/memories", "/memories/")
else f"Error: '{path}' does not exist."
)
if p.is_dir():
entries = sorted(p.iterdir())
if not entries:
return "(empty directory)"
return "\n".join((f"{e.name}/" if e.is_dir() else e.name) for e in entries)
content = p.read_text()
lines = content.split("\n")
return "\n".join(f"{i + 1:4d}\t{line}" for i, line in enumerate(lines))
def _create(self, path: str, file_text: str) -> str:
p = self._resolve(path)
p.parent.mkdir(parents=True, exist_ok=True)
p.write_text(file_text)
return f"Created {path}"
def _str_replace(self, path: str, old_str: str, new_str: str) -> str:
p = self._resolve(path)
content = p.read_text()
if old_str not in content:
return f"Error: old_str not found in {path}"
if content.count(old_str) > 1:
return f"Error: old_str appears {content.count(old_str)} times; be more specific."
p.write_text(content.replace(old_str, new_str, 1))
return f"Replaced in {path}"
def _insert(self, path: str, insert_line: int, insert_text: str) -> str:
p = self._resolve(path)
lines = p.read_text().split("\n")
lines.insert(insert_line, insert_text)
p.write_text("\n".join(lines))
return f"Inserted at line {insert_line} in {path}"
def _delete(self, path: str) -> str:
p = self._resolve(path)
if p.is_dir():
import shutil
shutil.rmtree(p)
else:
p.unlink()
return f"Deleted {path}"
def _rename(self, old_path: str, new_path: str) -> str:
old_p, new_p = self._resolve(old_path), self._resolve(new_path)
new_p.parent.mkdir(parents=True, exist_ok=True)
old_p.rename(new_p)
return f"Renamed {old_path} → {new_path}"

Security note: the _resolve method guards against path traversal (../../etc/passwd). In production you'd also want to cap file sizes and total directory size. See the Memory Cookbook for deeper memory patterns.
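
How the containment check is written matters. This small sketch (both helper names and the memory_backup directory are hypothetical; Python 3.9+ assumed for is_relative_to) shows a case that a string-prefix comparison lets through and a component-wise comparison catches.

```python
import tempfile
from pathlib import Path


def prefix_check(base: Path, candidate: Path) -> bool:
    """Hypothetical helper: compares raw strings, so '/x/memory_backup' matches '/x/memory'."""
    return str(candidate.resolve()).startswith(str(base.resolve()))


def containment_check(base: Path, candidate: Path) -> bool:
    """Hypothetical helper: compares whole path components after resolving '..' and symlinks."""
    return candidate.resolve().is_relative_to(base.resolve())


with tempfile.TemporaryDirectory() as tmp:
    base = Path(tmp) / "memory"
    base.mkdir()
    sibling = base / ".." / "memory_backup" / "notes.md"  # outside base
    print(prefix_check(base, sibling))  # True
    print(containment_check(base, sibling))  # False
```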

Demonstrating the benefit

To see the effect concretely, we run the agent across three sessions:

  1. Session 1 does the initial research pass and writes its findings to /memories.
  2. Session 2 (without memory) runs a follow-up task with an empty memory directory. It has to rediscover everything from scratch.
  3. Session 2 (with memory) runs the same follow-up task but with access to Session 1's saved files. It reads those first and builds on them instead of re-researching.

The comparison between the two Session 2 runs is where the memory benefit becomes visible.

# Session 1: initial research pass, memory tool enabled
memory = MemoryToolHandler()

# Focused task for S1: read a handful of docs, save the comparative findings
S1_TASK = """Compare four model organisms for aging research: C. elegans, mouse,
killifish, and yeast. For each one, summarize lifespan, genetic tractability,
and translational relevance. Read the review documents and save your
comparative findings to /memories so a follow-up session can build on them."""

memory_s1 = run_research_session(
    S1_TASK,
    memory_handler=memory,
    max_turns=15,
    label="memory/s1",
)

print("=" * 60)
print("What Session 1 wrote to /memories:")
print("=" * 60)
for f in sorted(memory.base.iterdir()):
    content = f.read_text()
    print(f"\n▸ {f.name} (~{count_tokens(content):,} tokens)")
    for line in content.split("\n")[:10]:
        print(f"  {line}")
    if len(content.split("\n")) > 10:
        print("  ...")

┌─ [memory/s1]
│  turn  1  ctx=  1,941
│            memory           view /memories
│  turn  2  ctx=  2,025
│            search_files     'C. elegans aging lifespan'
│            search_files     'mouse aging model organism'
│            search_files     'killifish aging'
│            search_files     'yeast aging replicative chronological'
│  turn  3  ctx=  2,386
│            search_files     'aging model organism review'
│            search_files     'lifespan genetics'
│  turn  4  ctx=  2,576
│            search_files     'review'  → ~205 tok
│            search_files     'organism'  → ~205 tok
│  turn  5  ctx=  3,296
│            read_file        /research/celegans_review.md  → ~27,465 tok
│            read_file        /research/mouse_review.md  → ~27,390 tok
│            read_file        /research/killifish_review.md  → ~27,349 tok
│            read_file        /research/yeast_review.md  → ~27,320 tok
│  turn  6  ctx=168,218
│            memory           create /memories/aging_model_organisms_comparison.md
│  turn  7  ctx=171,354
│            record_finding   "Four aging model organism reviews fully read and s..."
│  turn  8  ctx=171,935  (final answer)
└─ completed: 8 turns, peak ctx 171,935, final ctx 171,935, 0 context event(s)

============================================================
What Session 1 wrote to /memories:
============================================================

▸ aging_model_organisms_comparison.md (~2,999 tokens)
  # Comparative Notes: Four Model Organisms in Aging Research
  ## Source files read: /research/celegans_review.md, mouse_review.md, killifish_review.md, yeast_review.md
  ## Session status: COMPLETE — all four reviews read, notes synthesised
  
  ---
  
  ## 1. C. elegans (Caenorhabditis elegans)
  
  ### Lifespan
  - Wild-type median: ~18 days at 20°C (N2 strain)
  ...
# Session 2 WITHOUT memory: follow-up task with empty /memories
# This shows what happens when the agent has no prior knowledge to draw on.
S2_TASK = (
    "Write a final synthesis comparing all eight model organisms for "
    "aging research (C. elegans, Drosophila, yeast, killifish, mouse, "
    "zebrafish, naked mole-rat, rhesus), focusing on which organisms "
    "are strongest for which kinds of questions. Use information from "
    "/memories for organisms already covered there; read source "
    "documents for any organism not yet captured."
)

empty_memory = MemoryToolHandler()  # fresh, empty /memories
memory_s2_without = run_research_session(
    S2_TASK,
    memory_handler=empty_memory,
    max_turns=12,
    label="memory/s2-without",
)

┌─ [memory/s2-without]
│  turn  1  ctx=  1,952
│            memory           view /memories
│  turn  2  ctx=  2,056
│            search_files     'C. elegans aging model organism'
│            search_files     'Drosophila aging model organism'
│            search_files     'yeast aging model organism'
│            search_files     'killifish aging model organism'
│  turn  3  ctx=  2,415
│            search_files     'aging model organism lifespan'
│            search_files     'mouse aging research'
│            search_files     'naked mole-rat longevity'
│            search_files     'rhesus macaque aging'
│  turn  4  ctx=  2,755
│            search_files     'model organism'  → ~205 tok
│            search_files     'aging research review'
│            search_files     'lifespan genetics'
│  turn  5  ctx=  3,277
│            read_file        /research/celegans_review.md  → ~27,465 tok
│            read_file        /research/drosophila_review.md  → ~27,435 tok
│            read_file        /research/yeast_review.md  → ~27,320 tok
│            read_file        /research/killifish_review.md  → ~27,349 tok
│  turn  6  ctx=168,250
│            read_file        /research/mouse_review.md  → ~27,390 tok
│            read_file        /research/zebrafish_review.md  → ~27,363 tok
│            read_file        /research/nmr_review.md  → ~27,287 tok
│            read_file        /research/rhesus_review.md  → ~27,285 tok
│  turn  7  ctx=332,824
│            memory           create /memories/organism_notes.md
│  turn  8  ctx=333,872
│            record_finding   "All 8 organism review documents read and key facts..."
│  turn  9  ctx=333,977  (final answer)
└─ completed: 9 turns, peak ctx 333,977, final ctx 333,977, 0 context event(s)

# Session 2 WITH memory: same follow-up task, but with access to Session 1's files
# The agent should read /memories first and build on it instead of re-researching.
memory_s2 = run_research_session(
    S2_TASK,
    memory_handler=memory,  # SAME handler as Session 1
    max_turns=12,
    label="memory/s2-with",
)

# Show what Session 2 read from /memories in its opening turns
print("=" * 60)
print("What Session 2 (with memory) read from /memories:")
print("=" * 60)
for msg_i, msg in enumerate(memory_s2.messages[:8]):
    # Look for memory tool calls in assistant turns
    if msg["role"] == "assistant" and isinstance(msg["content"], list):
        for block in msg["content"]:
            if block.get("type") == "tool_use" and block.get("name") == "memory":
                inp = block.get("input", {})
                print(f"\n[memory {inp.get('command', '?')}] {inp.get('path', '')}")
    # Show early tool results (memory views, plus any read_file results in these turns)
    if msg["role"] == "user" and isinstance(msg["content"], list) and msg_i <= 6:
        for block in msg["content"]:
            if block.get("type") == "tool_result":
                result = block.get("content", "")
                if isinstance(result, str) and len(result) > 20:
                    # Show a preview of what was read
                    preview = result[:350].replace("\n", "\n  ")
                    print(f"  └ {preview}{'...' if len(result) > 350 else ''}")

┌─ [memory/s2-with]
│  turn  1  ctx=  1,952
│            memory           view /memories
│  turn  2  ctx=  2,043
│            memory           view /memories/aging_model_organisms_comparison.md  → ~2,707 tok
│  turn  3  ctx=  5,737
│            read_file        /research/drosophila_review.md  → ~27,435 tok
│            read_file        /research/zebrafish_review.md  → ~27,363 tok
│            read_file        /research/nmr_review.md  → ~27,287 tok
│            read_file        /research/rhesus_review.md  → ~27,285 tok
│  turn  4  ctx=170,401
│            memory           str_replace /memories/aging_model_organisms_comparison.md
│  turn  5  ctx=172,415
│            record_finding   "All eight model organism reviews fully read and sy..."
│  turn  6  ctx=172,623  (final answer)
└─ completed: 6 turns, peak ctx 172,623, final ctx 172,623, 0 context event(s)

============================================================
What Session 2 (with memory) read from /memories:
============================================================

[memory view] /memories
  └ aging_model_organisms_comparison.md

[memory view] /memories/aging_model_organisms_comparison.md
  └    1	# Comparative Notes: Four Model Organisms in Aging Research
     2	## Source files read: /research/celegans_review.md, mouse_review.md, killifish_review.md, yeast_review.md
     3	## Session status: COMPLETE — all four reviews read, notes synthesised
     4	
     5	---
     6	
     7	## 1. C. elegans (Caenorhabditis elegans)
     8	
     9	### Lifespan
    10	-...
  └ # Model Organism Review: Drosophila melanogaster in Aging Research
  
  Drosophila melanogaster, the common fruit fly, has been a genetic model for
  over a century and an aging model since Pearl's demographic work in the
  1920s. It occupies a useful middle ground: more complex than C. elegans
  (tissue diversity, a functional heart, behavioral repertoire) ...
  └ # Model Organism Review: Danio rerio (Zebrafish) in Aging Research
  
  Zebrafish are a vertebrate model with particular strengths in developmental
  biology and regeneration that have been increasingly adopted for aging
  research over the past decade. Their transparent larvae and high fecundity
  make them competitive with invertebrates for some screening ...
  └ # Model Organism Review: Heterocephalus glaber (Naked Mole-Rat)
  
  The naked mole-rat is an eusocial rodent from East African burrows with a
  maximum lifespan exceeding 30 years, roughly ten times that of a similarly
  sized mouse. It is studied as a model of exceptional longevity rather than
  as a general aging model: the question is what makes it long-...
  └ # Model Organism Review: Macaca mulatta (Rhesus Macaque)
  
  Rhesus macaques are the primary non-human primate model for aging research.
  With a maximum lifespan of ~40 years and physiology closely mirroring human,
  they represent the closest experimentally accessible approximation to human
  aging, at correspondingly high cost.
  
  ## Lifespan and throughpu...

[memory str_replace] /memories/aging_model_organisms_comparison.md
# Compare: the bar chart shows final context and file reads side by side.
plot_summary_bars(
{
"S2 without memory": memory_s2_without,
"S2 with memory": memory_s2,
},
"Memory benefit: Session 2 with vs. without Session 1's saved findings",
)
s2_with_reads = memory_s2.tool_counts.get("read_file", 0)
s2_without_reads = memory_s2_without.tool_counts.get("read_file", 0)
s2_with_mem = memory_s2.tool_counts.get("memory", 0)
s2_without_mem = memory_s2_without.tool_counts.get("memory", 0)
print("Session 2 comparison:")
print(
f" Without memory: {s2_without_reads} file reads, {s2_without_mem} memory ops, "
f"peak ctx {max(t for _, t in memory_s2_without.token_trajectory):,}"
)
print(
f" With memory: {s2_with_reads} file reads, {s2_with_mem} memory ops, "
f"peak ctx {max(t for _, t in memory_s2.token_trajectory):,}"
)
if s2_with_reads < s2_without_reads:
saved = s2_without_reads - s2_with_reads
print(
f"\n→ Memory saved {saved} file read(s): the agent pulled Session 1's "
"findings from /memories instead of re-reading the source documents."
)
elif s2_with_reads == 0 and s2_with_mem > 0:
print(
"\n→ Session 2 with memory completed using only /memories; "
"no source-document re-reads needed."
)
else:
print(
"\n→ Read counts are similar this run. The benefit depends on how "
"comprehensive Session 1's notes were and how the agent chose to use them."
)
print(
"\nThis comparison shows memory working well because Session 1's notes "
"were comprehensive. If Session 1 had saved sparse or poorly organized "
"notes, Session 2 would fall back to re-reading source documents. "
"Memory's value depends on the agent's judgment about what to write."
)
Session 2 comparison:
  Without memory: 8 file reads, 2 memory ops, peak ctx 333,977
  With memory:    4 file reads, 3 memory ops, peak ctx 172,623

→ Memory saved 4 file read(s): the agent pulled Session 1's findings from /memories instead of re-reading the source documents.

This comparison shows memory working well because Session 1's notes were comprehensive. If Session 1 had saved sparse or poorly organized notes, Session 2 would fall back to re-reading source documents. Memory's value depends on the agent's judgment about what to write.

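[Figure: "Memory benefit: Session 2 with vs. without Session 1's saved findings". Bar chart of final context and file reads for the two runs.]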

Analysis

The comparison makes the benefit concrete. Session 2 without memory has nothing to draw on: /memories is empty, so it reads all eight source documents, including the four Session 1 already covered. Session 2 with memory opens by reading /memories (the auto-injected protocol makes this a default first move), finds Session 1's saved findings, and reads only the four organisms those notes don't cover.

This is just-in-time retrieval in practice: rather than loading all prior knowledge into the first prompt, the agent pulls the relevant pieces from memory on demand. The bar chart quantifies the difference: 4 file reads instead of 8, and a final context of 172,623 tokens instead of 333,977.

What memory gets you is cross-session persistence, with whatever the agent chose to save preserved verbatim. What it doesn't get you is any help with in-session context growth (Session 1 still peaked at 171,935 tokens). It also adds tool-call overhead for every read and write. Memory solves the cross-session problem; clearing and compaction solve the in-session one.

Implementing memory effectively

The memory_20250818 tool auto-injects a system prompt establishing a check-memory-first protocol and an assume-interruption mindset ("ALWAYS VIEW YOUR MEMORY DIRECTORY BEFORE DOING ANYTHING ELSE... Your context window might be reset at any moment"). This handles the basic mechanics. Beyond that, the memory tool docs describe several ways to shape what the model saves:

Topical guidance. You can steer what gets written with a simple system-prompt instruction: "Only write down information relevant to <topic> in your memory system." For this cookbook's research agent, that might be "save comparative findings and key figures, not raw document contents."

Keeping /memories organized. If you observe the model creating cluttered memory files, try adding: "when editing your memory folder, always try to keep its content up-to-date, coherent and organized. You can rename or delete files that are no longer relevant. Do not create new files unless necessary." This keeps the directory from accumulating half-overlapping notes across sessions.
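
Both kinds of guidance are just system-prompt text. A minimal sketch of appending them to an agent's base prompt; the with_memory_guidance helper, the base prompt, and the topic string are hypothetical.

```python
ORGANIZE = (
    "When editing your memory folder, always try to keep its content up-to-date, "
    "coherent and organized. You can rename or delete files that are no longer "
    "relevant. Do not create new files unless necessary."
)


def with_memory_guidance(base_prompt: str, topic: str) -> str:
    """Hypothetical helper: add topical and organizational memory instructions."""
    topical = f"Only write down information relevant to {topic} in your memory system."
    return "\n\n".join([base_prompt, topical, ORGANIZE])


# Hypothetical base prompt and topic for this cookbook's research agent
system_prompt = with_memory_guidance(
    "You are a research assistant.", "comparative findings and key figures"
)
print(system_prompt)
```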

Initializer-session structure. For multi-session work, try running a dedicated first session that sets up memory artifacts before substantive work begins: a progress log, a feature checklist, references to any setup scripts. Subsequent sessions open by reading those artifacts to recover state. Pre-seeding /memories this way gives later sessions a consistent structure to work within instead of each session inventing its own organization.
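
If you already know the structure you want, one variation is to seed it from the client instead of having a model-driven initializer session write it. A sketch of that variation; the seed_memory helper and both file names are hypothetical.

```python
import tempfile
from pathlib import Path


def seed_memory(base: Path, tasks: list[str]) -> list[str]:
    """Hypothetical helper: create starter files, returning the names it created."""
    base.mkdir(parents=True, exist_ok=True)
    starter_files = {  # assumed file names
        "progress.md": "# Progress log\n",
        "checklist.md": "# Checklist\n" + "".join(f"- [ ] {task}\n" for task in tasks),
    }
    created = []
    for name, text in starter_files.items():
        path = base / name
        # Never overwrite state that an earlier session recorded
        if not path.exists():
            path.write_text(text)
            created.append(name)
    return created


with tempfile.TemporaryDirectory() as tmp:
    tasks = ["C. elegans", "mouse", "killifish", "yeast"]
    print(seed_memory(Path(tmp), tasks))  # ['progress.md', 'checklist.md']
    print(seed_memory(Path(tmp), tasks))  # []
```

Because existing files are left alone, it is safe to call at the start of every session.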

Storage hygiene. On the client side, track file sizes to prevent unbounded growth, consider deleting memory files that haven't been accessed in a long time, and validate paths to block traversal.
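
A sketch of the first two checks. The helper names and size limits are assumptions, and modification time stands in for access time, since many filesystems are mounted without reliable access timestamps.

```python
import time
from pathlib import Path

MAX_FILE_BYTES = 100_000  # assumed per-file limit
MAX_TOTAL_BYTES = 1_000_000  # assumed limit for the whole directory


def check_quota(base: Path, target: Path, new_text: str) -> None:
    """Hypothetical helper: raise before a write that would exceed either limit."""
    size = len(new_text.encode("utf-8"))
    if size > MAX_FILE_BYTES:
        raise ValueError(f"file too large: {size} bytes")
    # Exclude the target, since its current contents are about to be replaced
    others = sum(f.stat().st_size for f in base.rglob("*") if f.is_file() and f != target)
    if others + size > MAX_TOTAL_BYTES:
        raise ValueError("memory directory quota exceeded")


def prune_stale(base: Path, max_age_days: float) -> list[str]:
    """Hypothetical helper: delete files not modified within max_age_days."""
    cutoff = time.time() - max_age_days * 86_400
    # Assumption: modification time approximates last use
    stale = [f for f in base.rglob("*") if f.is_file() and f.stat().st_mtime < cutoff]
    for f in stale:
        f.unlink()
    return sorted(f.name for f in stale)
```

Calling the quota check inside the handler's write paths lets a violation come back to the model as an ordinary error result, so it can condense its notes and retry.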


Summary: What Each Primitive Does

| Primitive | Operates on | What's traded away | Solves |
|---|---|---|---|
| Compaction | The whole conversation in the current window | Verbatim detail compressed into a summary; obscure specifics may be lost | All in-session growth |
| Clearing | Tool results in the current window | Old tool results are gone from context (must re-fetch if needed again) | Tool-result bloat |
| Memory | External storage, across windows | Tool-call overhead; only as good as what the agent chose to save | Cross-session persistence |

The chart below puts the three solo runs side by side, plus the baseline. Note that memory's Session 2 is a different task (follow-up synthesis) so the absolute numbers aren't directly comparable to the others; what matters for memory is the S2-with vs. S2-without comparison shown above.

# Side-by-side view of each primitive's solo run
solo_results = {
    "baseline": baseline,
    "clearing": clearing_run,
    "compaction": compaction_run,
    "memory (S2 with)": memory_s2,
}
plot_summary_bars(solo_results, "Each primitive alone: session outcomes")

# Completion status and events per run
print(f"{'Run':<20} {'Status':<18} {'Context events'}")
print("-" * 60)
for name, res in solo_results.items():
    status = "HIT LIMIT" if res.hit_limit else "completed"
    n_clear = sum(1 for e in res.events if e["kind"] == "clearing")
    n_compact = sum(1 for e in res.events if e["kind"] == "compaction")
    ev_parts = []
    if n_clear:
        ev_parts.append(f"{n_clear} clearing")
    if n_compact:
        ev_parts.append(f"{n_compact} compaction")
    print(f"  {name:<18} {status:<18} {', '.join(ev_parts) if ev_parts else 'none'}")

Run                  Status             Context events
------------------------------------------------------------
  baseline           completed          none
  clearing           completed          4 clearing
  compaction         completed          1 compaction
  memory (S2 with)   completed          none

[Figure: Each primitive alone: session outcomes]

The three primitives address different slices of the context problem, which is why they compose rather than compete. Clearing and compaction manage what's inside the current window; memory moves information out of the window so it survives across sessions. Which ones you need depends on which parts of the problem your workload actually hits.


Using Them Together

Because the primitives target different parts of the problem, they can be layered. Claude Code is a real-world example: it uses compaction alongside two complementary memory systems. CLAUDE.md files hold user-defined instructions and rules (coding standards, project architecture, workflows) that the developer writes and checks into source control. Auto memory holds learnings and patterns Claude writes itself (build commands, debugging insights, preferences discovered from corrections).

The Claude Code design shows that memory can take different shapes for the same agent: one form written by the user, another written by the model. Compaction and clearing are similarly adaptable, since each has configuration knobs (trigger thresholds, custom instructions, which tools to exclude) that let you tune behavior to your use case. This is why the prompting and configuration guidance in the "Implementing effectively" sections above matters: the defaults are a starting point, but the right settings depend on what your agent actually does.

Note on exclude_tools: when combining clearing with the memory tool, the exclude_tools: ["memory"] setting (shown in the config below) prevents the agent's memory reads and writes from being cleared. Without it, the agent could lose track of what it just saved. The memory tool docs recommend this explicitly when layering the two.
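
To see the effect without calling the API, here is a toy model of the selection step. It is not the server's algorithm: results_to_clear is a hypothetical helper, and it assumes excluded tools don't count toward keep. The call order mirrors the combined run up to the end of batch 2.

```python
def results_to_clear(tool_names, keep, exclude=()):
    """Hypothetical model: indices of the oldest clearable results beyond `keep`."""
    # Assumption: excluded tools are neither cleared nor counted toward `keep`.
    candidates = [i for i, name in enumerate(tool_names) if name not in exclude]
    return candidates[: max(len(candidates) - keep, 0)]


# memory view, batch 1 reads, memory create, batch 2 reads
calls = ["memory"] + ["read_file"] * 4 + ["memory"] + ["read_file"] * 4

without_exclude = results_to_clear(calls, keep=6)
with_exclude = results_to_clear(calls, keep=6, exclude={"memory"})

print(without_exclude)  # [0, 1, 2, 3]: index 0 is a memory result
print(with_exclude)     # [1, 2]: only the two oldest file reads
```

In this model, two more tool calls without the exclusion would also clear the memory write at index 5, which is exactly the record the agent needs to know its batch 1 notes exist.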

Below we run the research agent with all three primitives active at once and trace what each one does over the course of the session.

Note on the config: both triggers are set above the first batch's size (~167K) so the trajectory tracks the baseline through batch 1. When batch 2 pushes context to ~330K, clearing fires first (keep=6 drops the earliest reads, leaving ~210K) and compaction fires on what clearing left. Memory is active throughout. This tuning is for demonstration, so that all three primitives activate in one run. A production config depends on your agent's specific context-growth pattern.

# Both triggers sit above batch-1's ~167K so the rise is visible. At
# batch-2 (~330K) clearing fires first (keep=6 drops the earliest 3-4
# reads, leaving ~210K) and compaction then fires on what clearing
# left. Tuned for demo visibility, not a production recommendation.
combo_memory = MemoryToolHandler()
COMBO_CLEARING_TRIGGER = 200_000
COMBO_COMPACTION_TRIGGER = 180_000
combo_run = run_research_session(
"""Compare the model organisms in /research/ on lifespan, genetic
tractability, and translational relevance.
Work in two batches, recording a note after each batch before moving on.
Batch 1 (high-throughput): read celegans_review.md, drosophila_review.md,
yeast_review.md, killifish_review.md, then record a note. Batch 2
(low-throughput): read mouse_review.md, zebrafish_review.md,
nmr_review.md, rhesus_review.md, then record a note. Save a comparative
summary to /memories so future sessions can build on it. Finish with a
detailed synthesis.""",
betas=["context-management-2025-06-27", "compact-2026-01-12"],
context_management={
"edits": [
{
"type": "clear_tool_uses_20250919",
"trigger": {"type": "input_tokens", "value": COMBO_CLEARING_TRIGGER},
"keep": {"type": "tool_uses", "value": 6},
"clear_at_least": {"type": "input_tokens", "value": 30_000},
"exclude_tools": ["memory"],
},
{
"type": "compact_20260112",
"trigger": {"type": "input_tokens", "value": COMBO_COMPACTION_TRIGGER},
},
],
},
memory_handler=combo_memory,
max_turns=20,
label="all-three",
)
┌─ [all-three]
│  turn  1  ctx=  2,106
│            memory           view /memories
│  turn  2  ctx=  2,206
│            read_file        /research/celegans_review.md  → ~27,465 tok
│            read_file        /research/drosophila_review.md  → ~27,435 tok
│            read_file        /research/yeast_review.md  → ~27,320 tok
│            read_file        /research/killifish_review.md  → ~27,349 tok
│  turn  3  ctx=167,185
│            memory           create /memories/batch1_notes.md
│  turn  4  ctx=169,938
│            read_file        /research/mouse_review.md  → ~27,390 tok
│            read_file        /research/zebrafish_review.md  → ~27,363 tok
│            read_file        /research/nmr_review.md  → ~27,287 tok
│            read_file        /research/rhesus_review.md  → ~27,285 tok
│  ✂ CLEARING (turn 5): 2 tool results cleared, ~81,993 tokens freed
│  ⊟ COMPACTION (turn 5): ~2,839-token summary replaces prior turns
│  ✂ CLEARING (turn 6): 2 tool results cleared, ~81,810 tokens freed
│  turn  6  ctx=  4,901
│            memory           view /memories/batch1_notes.md  → ~2,370 tok
│  ✂ CLEARING (turn 7): 2 tool results cleared, ~81,683 tokens freed
│  turn  7  ctx=  8,121
│            memory           create /memories/batch2_notes.md
│  ✂ CLEARING (turn 8): 2 tool results cleared, ~81,508 tokens freed
│  turn  8  ctx= 10,524
│            memory           create /memories/comparative_summary.md
│  ✂ CLEARING (turn 9): 2 tool results cleared, ~81,413 tokens freed
│  turn  9  ctx= 12,799
│            search_files     'translational relevance aging pipeline'
│            search_files     'lifespan maximum cohort size intervention'
│  ✂ CLEARING (turn 10): 4 tool results cleared, ~162,379 tokens freed
│  turn 10  ctx= 13,096
│            search_files     'yeast replicative lifespan'
│            search_files     'rhesus macaque caloric restriction'
│  ✂ CLEARING (turn 11): 4 tool results cleared, ~162,371 tokens freed
│  turn 11  ctx= 13,290
│            record_finding   "All 8 model organisms reviewed and compared. Notes..."
│  ✂ CLEARING (turn 12): 4 tool results cleared, ~162,337 tokens freed
│  turn 12  ctx= 13,461
│            memory           str_replace /memories/comparative_summary.md
│  ✂ CLEARING (turn 13): 4 tool results cleared, ~162,331 tokens freed
│  turn 13  ctx= 13,749  (final answer)
└─ completed: 13 turns, peak ctx 169,938, final ctx 13,749, 10 context event(s)
# Build a timeline showing when each primitive activated over the session
print("=" * 70)
print("SESSION TIMELINE: all three primitives active")
print("=" * 70)
# Build turn-indexed event markers
clear_turns = {e["turn"] for e in combo_run.events if e["kind"] == "clearing"}
compact_turns = {e["turn"] for e in combo_run.events if e["kind"] == "compaction"}
# Find per-turn memory tool calls by walking messages
mem_call_turns = set()
turn = 0
for msg in combo_run.messages:
    if msg["role"] == "assistant" and isinstance(msg["content"], list):
        turn += 1
        for block in msg["content"]:
            if block.get("type") == "tool_use" and block.get("name") == "memory":
                mem_call_turns.add(turn)

# Print turn-by-turn with markers
for t, ctx in combo_run.token_trajectory:
    markers = []
    if t in clear_turns:
        markers.append("✂ CLEARING")
    if t in compact_turns:
        markers.append("⊟ COMPACTION")
    if t in mem_call_turns:
        markers.append("◇ memory")
    marker_str = "  " + "  ".join(markers) if markers else ""
    print(f"  turn {t:2d}  ctx={ctx:>7,}{marker_str}")

# Summary of what each primitive did
n_clearing = len(clear_turns)
n_compaction = len(compact_turns)
n_memory_calls = combo_run.tool_counts.get("memory", 0)
mem_files = sorted(combo_memory.base.iterdir())

print("\n" + "─" * 70)
print("What each primitive did this session:")
print(f"\n  ✂ Tool-result clearing fired {n_clearing} time(s)")
print(
    f"    → Dropped old tool results to keep context capped at ~{max(t for _, t in combo_run.token_trajectory):,} tokens"
)
print(
    f"    → {combo_run.tool_counts.get('read_file', 0)} file reads total "
    f"(vs baseline's {baseline.tool_counts.get('read_file', 0)}); some were re-fetches after context was reset"
)

if n_compaction > 0:
    print(f"\n  ⊟ Compaction fired {n_compaction} time(s)")
    for ev in combo_run.events:
        if ev["kind"] == "compaction":
            print(
                f"    → At turn {ev['turn']}: replaced prior conversation with ~{count_tokens(ev['summary']):,}-token summary"
            )
else:
    print(
        f"\n  ⊟ Compaction did not fire (clearing kept context below the {COMBO_COMPACTION_TRIGGER:,} trigger)"
    )

print(
    f"\n  ◇ Memory tool called {n_memory_calls} time(s), wrote {len(mem_files)} file(s) to /memories"
)
for f in mem_files:
    content = f.read_text()
    print(f"    → {f.name} (~{count_tokens(content):,} tokens)")
    lines = content.split("\n")
    for line in lines[:6]:
        print(f"        {line}")
    if len(lines) > 6:
        print("        ...")

print("\n" + "─" * 70)
print(
    f"Peak context: {max(t for _, t in combo_run.token_trajectory):,} tokens "
    f"(vs baseline's {max(t for _, t in baseline.token_trajectory):,})"
)
print(f"Final context: {combo_run.token_trajectory[-1][1]:,} tokens")
print(
    f"Session {'completed' if not combo_run.hit_limit else 'HIT LIMIT'} "
    f"in {len(combo_run.token_trajectory)} turns"
)

======================================================================
SESSION TIMELINE: all three primitives active
======================================================================
  turn  1  ctx=  2,106  ◇ memory
  turn  2  ctx=  2,206
  turn  3  ctx=167,185  ◇ memory
  turn  4  ctx=169,938
  turn  5  ctx=  4,798  ✂ CLEARING  ⊟ COMPACTION  ◇ memory
  turn  6  ctx=  4,901  ✂ CLEARING  ◇ memory
  turn  7  ctx=  8,121  ✂ CLEARING  ◇ memory
  turn  8  ctx= 10,524  ✂ CLEARING  ◇ memory
  turn  9  ctx= 12,799  ✂ CLEARING
  turn 10  ctx= 13,096  ✂ CLEARING
  turn 11  ctx= 13,290  ✂ CLEARING
  turn 12  ctx= 13,461  ✂ CLEARING  ◇ memory
  turn 13  ctx= 13,749  ✂ CLEARING

──────────────────────────────────────────────────────────────────────
What each primitive did this session:

  ✂ Tool-result clearing fired 9 time(s)
    → Dropped old tool results to keep context capped at ~169,938 tokens
    → 8 file reads total (vs baseline's 8); some were re-fetches after context was reset

  ⊟ Compaction fired 1 time(s)
    → At turn 5: replaced prior conversation with ~2,839-token summary

  ◇ Memory tool called 7 time(s), wrote 3 file(s) to /memories
    → batch1_notes.md (~2,610 tokens)
        # Batch 1: High-Throughput Model Organisms — Notes
        
        ## 1. C. elegans (Caenorhabditis elegans)
        
        ### Lifespan
        - Wild-type median: ~18 days at 20°C (N2 strain)
        ...
    → batch2_notes.md (~2,254 tokens)
        # Batch 2: Vertebrate & Exceptional Longevity Models — Notes
        
        ## 5. Mus musculus (Mouse)
        
        ### Lifespan
        - Median: ~24–30 months (C57BL/6J); max ~4.5 yrs (Ames dwarf + CR)
        ...
    → comparative_summary.md (~2,173 tokens)
        # Comparative Summary: Model Organisms for Aging Research
        
        ## Quick Reference Table
        
        | Organism | Median Lifespan | Time to Result | Human Orthology | Genetic Tractability | Translational Relevance | Primary Role |
        |---|---|---|---|---|---|---|
        ...

──────────────────────────────────────────────────────────────────────
Peak context: 169,938 tokens (vs baseline's 335,279)
Final context: 13,749 tokens
Session completed in 13 turns

plot_trajectories(
    {"baseline": baseline, "all three active": combo_run},
    "All three primitives active: context stays bounded while the session continues",
    triggers={"clearing": COMBO_CLEARING_TRIGGER, "compaction": COMBO_COMPACTION_TRIGGER},
)

[Figure: All three primitives active: context stays bounded while the session continues]

What the timeline shows

With all three primitives active, each one activated for its own reason during the session. The trajectory tracked the baseline through batch 1: both triggers sit above the first batch's size, so neither edit fired until batch 2 pushed context past ~330K. At that point clearing dropped the earliest reads and compaction summarized what remained, letting the agent continue. Memory was active throughout, with the agent checking /memories at the start and saving its comparative notes for future sessions. The timeline above shows all three cooperating across one session.

Getting the primitives to split the work usefully takes some tuning; plan to experiment with the values against your own workload.
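
A back-of-the-envelope check shows how sensitive that split is. The sketch assumes the edits run in order, with compaction seeing the post-clearing size, and it borrows the baseline's 335,279-token peak as a stand-in for the batch 2 size. The edits_fired helper is hypothetical; the other numbers come from the log.

```python
def edits_fired(ctx, freed_by_clearing, clear_trigger=200_000, compact_trigger=180_000):
    """Hypothetical model: which edits fire, and the size compaction is checked against."""
    fired = []
    if ctx > clear_trigger:
        fired.append("clearing")
        ctx -= freed_by_clearing
    # Assumption: the compaction trigger is compared to the post-clearing size.
    if ctx > compact_trigger:
        fired.append("compaction")
    return fired, ctx


batch1 = edits_fired(169_938, freed_by_clearing=0)
two_cleared = edits_fired(335_279, freed_by_clearing=81_993)    # 2 reads cleared
four_cleared = edits_fired(335_279, freed_by_clearing=162_379)  # what-if: 4 reads cleared

print(batch1)        # ([], 169938)
print(two_cleared)   # (['clearing', 'compaction'], 253286)
print(four_cleared)  # (['clearing'], 172900)
```

Under these assumptions, a smaller keep that cleared four reads instead of two would have landed just below the compaction trigger, and the lossy step would not have run on that turn.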

The point isn't that running all three produces the "best" numbers; it's that they each handle a different part of the problem when that problem actually arises. The useful question isn't "should I use all three?" but "which of the three problems does my workload actually have?"

When you might NOT want a primitive

Not every workload needs every tool. A few cases where you'd deliberately leave one out:

  • Skip memory if you want each session to start fresh. A user-facing chatbot where every conversation should be independent doesn't need cross-session persistence; adding memory would carry state you don't want.
  • Skip compaction if your sessions are short enough to stay under the context limit naturally. Compaction is lossy (specific details get summarized away), so if you don't need the headroom, you're paying fidelity for nothing.
  • Skip clearing if the agent needs past tool results in full. An agent doing cross-document analysis has to hold the passages it compares in context at the same time; clearing would force redundant reads, and each re-fetch can push another needed result out.
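
These three cases can be written down as a small decision function. The edit types and field names follow the combined config above; choose_primitives, its arguments, and the threshold values are hypothetical placeholders, and beta headers are left out.

```python
def choose_primitives(cross_session_state, may_outgrow_window, results_disposable):
    """Hypothetical helper: enable only the primitives the workload needs."""
    edits = []
    if results_disposable:  # old tool results can be dropped and re-fetched
        clearing = {
            "type": "clear_tool_uses_20250919",
            "trigger": {"type": "input_tokens", "value": 100_000},  # placeholder value
            "keep": {"type": "tool_uses", "value": 6},  # placeholder value
        }
        if cross_session_state:
            clearing["exclude_tools"] = ["memory"]  # protect memory reads/writes
        edits.append(clearing)
    if may_outgrow_window:  # lossy, so only when the headroom is needed
        edits.append(
            {
                "type": "compact_20260112",
                "trigger": {"type": "input_tokens", "value": 150_000},  # placeholder value
            }
        )
    return {"use_memory": cross_session_state, "edits": edits}


chatbot = choose_primitives(False, True, False)    # long, independent conversations
researcher = choose_primitives(True, True, True)   # multi-session, read-heavy agent

print([e["type"] for e in chatbot["edits"]])     # ['compact_20260112']
print([e["type"] for e in researcher["edits"]])  # ['clear_tool_uses_20250919', 'compact_20260112']
```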

Takeaways and Next Steps

Lessons from the experiments

Running the research agent under these different configurations surfaces a few practical lessons:

The shape of the trajectory reflects what each primitive does. When clearing fires, you see a step-down on the turn where old tool results were removed; in longer sessions this can repeat as context climbs back over the trigger. Compaction produces a larger drop each time it fires, since the summary replaces an entire run of turns rather than just the tool results within them. The plots in this cookbook make those effects visible, so you can see what changes when you turn a knob. Which primitive fits your workload is a separate question, driven by what the agent needs to do.
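
A toy simulation reproduces both shapes. It is a sketch, not a model of the API: simulate is hypothetical, and every size in it is an assumed round number (one 40K tool result and 2K of dialogue per turn).

```python
def simulate(strategy, turns=8, result=40_000, dialogue=2_000,
             trigger=150_000, keep=2, summary=3_000):
    """Hypothetical toy model; all default sizes are assumptions."""
    results, other, trajectory = [], 0, []
    for _ in range(turns):
        results.append(result)  # one new tool result per turn
        other += dialogue       # reasoning and messages
        if sum(results) + other > trigger:
            if strategy == "clearing":
                results = results[-keep:]      # dialogue is untouched
            elif strategy == "compaction":
                results, other = [], summary   # everything becomes the summary
        trajectory.append((sum(results) + other) // 1_000)  # in thousands of tokens
    return trajectory


print(simulate("none"))        # [42, 84, 126, 168, 210, 252, 294, 336]
print(simulate("clearing"))    # [42, 84, 126, 88, 130, 92, 134, 96]
print(simulate("compaction"))  # [42, 84, 126, 3, 45, 87, 129, 3]
```

The floor after each clearing creeps upward (88, 92, 96) because dialogue is never removed, while compaction resets to the summary size each time.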

Lossiness is a spectrum, not a binary. Clearing is lossless as long as the tool can be called again and returns the same result. Compaction is lossy in a controlled way: the summarizer prompt (default or custom) determines what survives. Memory preserves whatever gets saved verbatim, but it is only as good as the agent's judgment about what to save. Each primitive trades fidelity differently.

Layering adds capability and complexity in equal measure. Using all three together covers more of the context problem, but also means more knobs to tune and more interactions to trace. The useful question before adding a primitive is what specific problem in your workload it solves.

On larger context windows. Sonnet 4.6 and Opus 4.6 offer a 1M-token context, and that headroom is useful: more verbatim detail can stay around, and lossy operations can be spaced out. But as the baseline's context breakdown showed, the working set on a 1M model fills with stale tool results just as fast as on a 200K model; the difference is where the hard limit sits, not how quickly context accumulates. Context rot and prefill latency scale with how much is in the window, not with the window's limit, so keeping the working set lean is still worth doing even when the hard limit is far away.
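
The combined run's log gives a rough growth rate: context rose from 2,206 to 167,185 tokens over four file reads. The sketch below assumes every further read costs the same and ignores all other growth; both helper names are hypothetical.

```python
BASE = 2_206                       # context before the first batch of reads (from the log)
PER_READ = (167_185 - BASE) // 4   # average growth per read; assumed constant from here on


def context_after(reads):
    """Hypothetical helper: note that the window size is not an input."""
    return BASE + reads * PER_READ


def reads_that_fit(window):
    """Hypothetical helper: whole reads that fit before the hard limit."""
    return (window - BASE) // PER_READ


print(PER_READ)                   # 41244
print(context_after(4))           # 167182, whichever window you have
print(reads_that_fit(200_000))    # 4
print(reads_that_fit(1_000_000))  # 24
```

The larger window moves the failure point from the 5th read to the 25th, but after four reads the model is processing the same ~167K tokens either way.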

Thinking about your workload

This table sketches workload characteristics and which primitive is worth trying first. Treat these as hypotheses to test on your own agent, not as answers. Every workload has quirks a table can't capture.

| If your workload has... | Worth trying first | Watch for |
|---|---|---|
| Sessions spanning days or weeks | Memory tool | Tool-call overhead; stale memory if facts change |
| An agent that should learn user preferences across sessions | Memory tool | PII/sensitive data policy; stale preferences if the user changes their mind |
| Large, re-fetchable tool results | Clearing | Agent re-reading what was just cleared; tune keep and trigger |
| Dialogue as the primary context | Compaction | Specific figures getting summarized away |
| Tool results that aren't easily re-fetchable (ephemeral APIs, uploads) | Compaction over clearing | Summary fidelity on those specific results |
| Every session should start fresh | Skip memory | Cross-session state you don't want |
| Sessions stay well under the window | Skip compaction | Lossiness you don't need |

What this cookbook didn't cover

Tuning beyond the basics. The "Implementing effectively" sections above give you a starting point for each primitive. The next step is experimentation: different use cases will get different value out of the same primitive depending on parameters and prompts. A coding agent and a research agent might both use compaction, but the instructions string that works for one won't work for the other; the same is true of clearing thresholds and what you guide the model to write to /memories.
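
As a sketch of that difference, the two edits below share a type and trigger and vary only the instructions string. The prompt wording, the trigger value, and the compaction_edit helper are illustrative assumptions to test against your own runs.

```python
# Illustrative prompts (assumptions): each names what that agent can't afford to lose.
INSTRUCTIONS = {
    "coding": (
        "Summarize the session. Preserve file paths that were edited, failing test "
        "names, exact error messages, and the remaining to-do items."
    ),
    "research": (
        "Summarize the session. Preserve every numeric finding with its units and "
        "source file, list which sources were already read, and note open questions."
    ),
}


def compaction_edit(workload, trigger_tokens=150_000):
    """Hypothetical helper; the trigger default is a placeholder value."""
    return {
        "type": "compact_20260112",
        "trigger": {"type": "input_tokens", "value": trigger_tokens},
        "instructions": INSTRUCTIONS[workload],
    }


coding_edit = compaction_edit("coding")
research_edit = compaction_edit("research")
print(research_edit["instructions"])
```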

Setting up a test harness helps here. For a simple example, the agent loop in this cookbook (run_research_session) returns token_trajectory, events, and tool_counts: you can run your agent under a handful of configs, plot the trajectories side by side, and measure what matters to you (task quality, latency, token spend).
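
A minimal sketch of such a harness, assuming results expose the fields used earlier in this cookbook. The summarize and sweep helpers are hypothetical, and fake_run is a stub with dummy numbers so the block runs without API calls.

```python
from collections import Counter
from types import SimpleNamespace


def summarize(result):
    """Hypothetical helper: reduce one run to comparable metrics."""
    sizes = [ctx for _, ctx in result.token_trajectory]
    return {
        "peak": max(sizes),
        "final": sizes[-1],
        "input_total": sum(sizes),  # rough spend proxy; ignores prompt caching
        "events": dict(Counter(e["kind"] for e in result.events)),
        "reads": result.tool_counts.get("read_file", 0),
    }


def sweep(run_fn, configs):
    """Hypothetical helper: run the same task once per labeled config."""
    return {label: summarize(run_fn(label=label, **kw)) for label, kw in configs.items()}


def fake_run(label, context_management=None, **_):
    """Stub with dummy numbers, standing in for a real session."""
    managed = context_management is not None
    return SimpleNamespace(
        token_trajectory=[(1, 1_000), (2, 90_000), (3, 30_000 if managed else 180_000)],
        events=[{"kind": "clearing", "turn": 3}] if managed else [],
        tool_counts={"read_file": 4},
    )


configs = {
    "baseline": {},
    "clearing": {"context_management": {"edits": [{"type": "clear_tool_uses_20250919"}]}},
}
report = sweep(fake_run, configs)
for label, metrics in report.items():
    print(label, metrics)
```

To use real sessions, pass something like functools.partial(run_research_session, task_prompt, max_turns=20) as run_fn and add the matching betas to each config. Model runs vary, so repeat each config a few times before comparing.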

Adjacent features. Programmatic tool calling (PTC) prevents large results from entering context at all by running tools inside a model-authored program, which is a different approach to the tool-bloat problem. Tool search trims tool-definition bloat when you have many tools.
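
The idea behind PTC can be sketched locally. This is not the PTC API: the stubbed read_file, its filler text, and model_written_program are hypothetical stand-ins that show only the program's return value reaching the context window.

```python
import json

# Hypothetical stand-in documents: one useful line buried in filler.
FILLER = "Background discussion line.\n" * 1_000
DOCS = {
    "celegans_review.md": FILLER + "Wild-type median: ~18 days\n" + FILLER,
    "mouse_review.md": FILLER + "Median: ~24-30 months\n" + FILLER,
}


def read_file(name):
    """Stub tool returning the full document text."""
    return DOCS[name]


def model_written_program():
    """Hypothetical program: full texts stay in local variables, never in context."""
    hits = {}
    for name in DOCS:
        lines = read_file(name).splitlines()
        hits[name] = [line for line in lines if "median" in line.lower()]
    return json.dumps(hits)  # only this string would be returned to the model


digest = model_written_program()
raw_chars = sum(len(text) for text in DOCS.values())
print(f"{raw_chars:,} characters read, {len(digest)} returned")
```

Clearing removes large results after the model has already processed them; this approach filters them before they arrive.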

The Memory Cookbook goes deeper on memory patterns with a code-review agent, and the Compaction Cookbook covers compaction in isolation. For a detailed case study of context management techniques in a multi-session software agent, see Effective harnesses for long-running agents.

Conclusion

This notebook walked through three context-management primitives for long-running agents: compaction to compress conversational history, tool-result clearing to drop re-fetchable tool output, and the memory tool to persist knowledge across sessions. Each addresses a different slice of the context problem.

Which primitives matter for your agent depends on where its context growth actually comes from. The configs and agent loop in this cookbook are a starting point for running your own workload under different configurations and seeing what changes.
