Claude Cookbook

Creating a customer service agent with client-side tools

Build a customer service chatbot with Claude, using tools for customer lookup and order management.

Alex Albert
@alexalbertt
Published on April 3, 2024

In this recipe, we'll build a customer service chatbot using Claude and client-side tools. The chatbot will look up customer information, retrieve order details, and cancel orders on the customer's behalf. We'll define the tools and back them with simulated data to show the chatbot in action.

Step 1: Set up the environment

First, let's install the anthropic library and set up the Claude API client. By default, the client reads your API key from the ANTHROPIC_API_KEY environment variable.

%pip install anthropic

import anthropic

client = anthropic.Client()
MODEL_NAME = "claude-opus-5-5"
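
If the API key is missing, it helps to find out during setup rather than partway through the notebook. Here's a minimal sketch of an early check. The require_api_key helper is hypothetical and not part of the anthropic package.

```python
import os


def require_api_key(env=None):
    """Return the API key, or fail early with a readable message."""
    # Hypothetical helper; `env` can be overridden to make the check testable.
    env = os.environ if env is None else env
    key = env.get("ANTHROPIC_API_KEY", "").strip()
    if not key:
        raise RuntimeError("Set ANTHROPIC_API_KEY before creating the client.")
    return key
```

You could then create the client with anthropic.Client(api_key=require_api_key()).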

Step 2: Define the client-side tools

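Next, we'll define three client-side tools for the chatbot: get_customer_info, get_order_details, and cancel_order. "Client-side" means that Claude only requests a tool call; our code runs the tool and sends back the result. Each definition gives Claude a name, a description, and a JSON Schema for the tool's input.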

tools = [
{
"name": "get_customer_info",
"description": "Retrieves customer information based on their customer ID. Returns the customer's name, email, and phone number.",
"input_schema": {
"type": "object",
"properties": {
"customer_id": {
"type": "string",
"description": "The unique identifier for the customer.",
}
},
"required": ["customer_id"],
},
},
{
"name": "get_order_details",
"description": "Retrieves the details of a specific order based on the order ID. Returns the order ID, product name, quantity, price, and order status.",
"input_schema": {
"type": "object",
"properties": {
"order_id": {
"type": "string",
"description": "The unique identifier for the order.",
}
},
"required": ["order_id"],
},
},
{
"name": "cancel_order",
"description": "Cancels an order based on the provided order ID. Returns a confirmation message if the cancellation is successful.",
"input_schema": {
"type": "object",
"properties": {
"order_id": {
"type": "string",
"description": "The unique identifier for the order to be cancelled.",
}
},
"required": ["order_id"],
},
},
]
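
The same input_schema that guides Claude can also be used to check a tool call before we run it. Here's a minimal sketch, assuming every property is a string, as in the three tools above. The validate_tool_input helper is hypothetical and covers only required fields and string types, not the whole JSON Schema specification.

```python
def validate_tool_input(schema, tool_input):
    """Return a list of problems; an empty list means the input looks valid."""
    # Hypothetical helper: checks only "required" and the "string" type.
    errors = [
        f"missing required field: {name}"
        for name in schema.get("required", [])
        if name not in tool_input
    ]
    for name, value in tool_input.items():
        # Fields not listed in "properties" are ignored, not rejected.
        spec = schema.get("properties", {}).get(name, {})
        if spec.get("type") == "string" and not isinstance(value, str):
            errors.append(f"{name} must be a string")
    return errors


# Same shape as the cancel_order schema, without the description.
order_schema = {
    "type": "object",
    "properties": {"order_id": {"type": "string"}},
    "required": ["order_id"],
}

print(validate_tool_input(order_schema, {"order_id": "O1"}))  # []
print(validate_tool_input(order_schema, {}))  # ['missing required field: order_id']
print(validate_tool_input(order_schema, {"order_id": 1}))  # ['order_id must be a string']
```

For richer schemas, a dedicated JSON Schema validator is a better fit than a hand-written check.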

Step 3: Simulate tool responses

Since we don't have real customer or order data, our tools will return simulated responses. In production, these functions would query your customer database and order management system.

def get_customer_info(customer_id):
    # Simulated customer data
    customers = {
        "C1": {"name": "John Doe", "email": "john@example.com", "phone": "123-456-7890"},
        "C2": {"name": "Jane Smith", "email": "jane@example.com", "phone": "987-654-3210"},
    }
    return customers.get(customer_id, "Customer not found")


def get_order_details(order_id):
    # Simulated order data
    orders = {
        "O1": {
            "id": "O1",
            "product": "Widget A",
            "quantity": 2,
            "price": 19.99,
            "status": "Shipped",
        },
        "O2": {
            "id": "O2",
            "product": "Gadget B",
            "quantity": 1,
            "price": 49.99,
            "status": "Processing",
        },
    }
    return orders.get(order_id, "Order not found")


def cancel_order(order_id):
    # Simulated order cancellation
    return order_id in ["O1", "O2"]
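
The simulated cancel_order accepts any known order, including O1, which has already shipped, and it never updates the order's status. Here's a minimal sketch of a stricter version, assuming a business rule that only "Processing" orders can be cancelled. That rule, the "Cancelled" status, and the names ORDERS, CANCELLABLE, and cancel_order_checked are all hypothetical.

```python
# Hypothetical shared store, so a cancellation persists between calls.
ORDERS = {
    "O1": {"id": "O1", "status": "Shipped"},
    "O2": {"id": "O2", "status": "Processing"},
}

# Assumption: only orders that are still processing can be cancelled.
CANCELLABLE = {"Processing"}


def cancel_order_checked(order_id):
    """Cancel an order if allowed, and explain why when it is not."""
    order = ORDERS.get(order_id)
    if order is None:
        return {"cancelled": False, "reason": "Order not found"}
    if order["status"] not in CANCELLABLE:
        return {"cancelled": False, "reason": f"Order status is {order['status']}"}
    order["status"] = "Cancelled"
    return {"cancelled": True}


shipped_result = cancel_order_checked("O1")
processing_result = cancel_order_checked("O2")
print(shipped_result)  # {'cancelled': False, 'reason': 'Order status is Shipped'}
print(processing_result)  # {'cancelled': True}
```

Returning a reason instead of a bare False gives Claude something concrete to tell the customer. If you swap this version in, update the tool description to match the new return value.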

Step 4: Process tool calls and return results

Next, we'll write a function that routes each tool call from Claude to the matching Python function and returns its result.

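def process_tool_call(tool_name, tool_input):
    # Route the call to the function that implements the requested tool
    if tool_name == "get_customer_info":
        return get_customer_info(tool_input["customer_id"])
    elif tool_name == "get_order_details":
        return get_order_details(tool_input["order_id"])
    elif tool_name == "cancel_order":
        return cancel_order(tool_input["order_id"])
    # Fail loudly instead of silently returning None
    raise ValueError(f"Unknown tool: {tool_name}")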
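
An if/elif chain grows with every new tool, and an exception inside a tool would stop the conversation. One alternative is a dispatch table that reports failures back to Claude through the optional is_error field of a tool_result block. Here's a minimal sketch, assuming each handler's parameter names match the properties in its input_schema. The run_tool helper, demo_handlers, and the tool use IDs are hypothetical.

```python
import json


def run_tool(handlers, tool_use_id, name, tool_input):
    """Run one tool call and wrap the outcome in a tool_result block."""
    # Hypothetical helper, not part of the anthropic package.
    block = {"type": "tool_result", "tool_use_id": tool_use_id}
    handler = handlers.get(name)
    if handler is None:
        return {**block, "content": f"Unknown tool: {name}", "is_error": True}
    try:
        # Assumption: schema property names match the handler's parameters.
        result = handler(**tool_input)
    except Exception as exc:
        # Report the failure to Claude instead of raising it.
        return {**block, "content": f"{type(exc).__name__}: {exc}", "is_error": True}
    return {**block, "content": json.dumps(result)}


# Stand-in handler with the same behavior as the simulated cancel_order.
demo_handlers = {"cancel_order": lambda order_id: order_id in ("O1", "O2")}

ok = run_tool(demo_handlers, "toolu_demo_1", "cancel_order", {"order_id": "O1"})
unknown = run_tool(demo_handlers, "toolu_demo_2", "refund_order", {"order_id": "O1"})
print(ok["content"])  # true
print(unknown["content"])  # Unknown tool: refund_order
```

With this layout, adding a tool means adding one schema and one dictionary entry.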

Step 5: Interact with the chatbot

Now, let's write the function that drives the conversation. It sends the user's message, runs any tools Claude requests, sends the results back, and repeats until the stop reason is no longer tool_use. It then returns Claude's final text response.
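
It helps to see what the message list looks like after one tool round. In this minimal sketch, the assistant turn carries a tool_use block and the following user turn answers it with a tool_result block that has the same ID. The ID toolu_example and the name example_messages are placeholders.

```python
import json

# Hypothetical ID; the API generates a real one for each tool call.
tool_use_id = "toolu_example"

example_messages = [
    # 1. The customer's question.
    {"role": "user", "content": "What is the status of order O2?"},
    # 2. Claude's request to call a tool.
    {
        "role": "assistant",
        "content": [
            {
                "type": "tool_use",
                "id": tool_use_id,
                "name": "get_order_details",
                "input": {"order_id": "O2"},
            }
        ],
    },
    # 3. Our tool output (shortened here), linked to the request by its ID.
    {
        "role": "user",
        "content": [
            {
                "type": "tool_result",
                "tool_use_id": tool_use_id,
                "content": json.dumps({"id": "O2", "status": "Processing"}),
            }
        ],
    },
]

print([m["role"] for m in example_messages])  # ['user', 'assistant', 'user']
```

The chatbot_interaction function builds messages of this shape: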

import json
def chatbot_interaction(user_message):
print(f"\n{'=' * 50}\nUser Message: {user_message}\n{'=' * 50}")
messages = [{"role": "user", "content": user_message}]
response = client.messages.create(
model=MODEL_NAME, max_tokens=4096, tools=tools, messages=messages
)
print("\nInitial Response:")
print(f"Stop Reason: {response.stop_reason}")
print(f"Content: {response.content}")
while response.stop_reason == "tool_use":
tool_use = next(block for block in response.content if block.type == "tool_use")
tool_name = tool_use.name
tool_input = tool_use.input
print(f"\nTool Used: {tool_name}")
print("Tool Input:")
print(json.dumps(tool_input, indent=2))
tool_result = process_tool_call(tool_name, tool_input)
print("\nTool Result:")
print(json.dumps(tool_result, indent=2))
messages = [
{"role": "user", "content": user_message},
{"role": "assistant", "content": response.content},
{
"role": "user",
"content": [
{
"type": "tool_result",
"tool_use_id": tool_use.id,
"content": str(tool_result),
}
],
},
]
response = client.messages.create(
model=MODEL_NAME, max_tokens=4096, tools=tools, messages=messages
)
print("\nResponse:")
print(f"Stop Reason: {response.stop_reason}")
print(f"Content: {response.content}")
final_response = next(
(block.text for block in response.content if hasattr(block, "text")),
None,
)
print(f"\nFinal Response: {final_response}")
return final_response
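
The while loop has no upper bound, so a model that keeps requesting tools would keep making API calls. Here's a minimal sketch of a bounded loop that we can also run offline. The names run_tool_loop, max_requests, and fake_create are hypothetical, the limit of 5 is arbitrary, and the scripted responses only mimic the fields the loop reads.

```python
import json
from types import SimpleNamespace as NS


def run_tool_loop(create, handle, user_message, max_requests=5):
    """Hypothetical helper: run the tool loop with at most max_requests model calls."""
    messages = [{"role": "user", "content": user_message}]
    for _ in range(max_requests):
        response = create(messages)
        if response.stop_reason != "tool_use":
            return "".join(b.text for b in response.content if b.type == "text")
        # Answer every tool_use block from this turn in a single user message.
        results = [
            {
                "type": "tool_result",
                "tool_use_id": b.id,
                "content": json.dumps(handle(b.name, b.input)),
            }
            for b in response.content
            if b.type == "tool_use"
        ]
        messages.append({"role": "assistant", "content": response.content})
        messages.append({"role": "user", "content": results})
    raise RuntimeError(f"No final answer after {max_requests} requests")


# Scripted stand-ins for API responses: two tool calls, then a final answer.
script = iter([
    NS(stop_reason="tool_use", content=[
        NS(type="tool_use", id="t1", name="get_customer_info", input={"customer_id": "C1"}),
        NS(type="tool_use", id="t2", name="get_order_details", input={"order_id": "O2"}),
    ]),
    NS(stop_reason="end_turn", content=[NS(type="text", text="Done.")]),
])
sent = []


def fake_create(messages):
    # Record a snapshot of each request, then return the next scripted response.
    sent.append(list(messages))
    return next(script)


answer = run_tool_loop(fake_create, lambda name, args: {"tool": name}, "Look up C1 and O2.")
print(answer)  # Done.
print([r["tool_use_id"] for r in sent[-1][-1]["content"]])  # ['t1', 't2']
```

To run it against the real API, pass process_tool_call as handle and a small function wrapping client.messages.create as create.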

Step 6: Test the chatbot

Let's test the chatbot with three sample queries, one per tool. Claude's wording and the tool use IDs will vary from run to run.

chatbot_interaction("Can you tell me the email address for customer C1?")
chatbot_interaction("What is the status of order O2?")
chatbot_interaction("Please cancel order O1 for me.")

Output:

==================================================
User Message: Can you tell me the email address for customer C1?
==================================================

Initial Response:
Stop Reason: tool_use
Content: [ContentBlock(text='<thinking>The get_customer_info function retrieves a customer\'s name, email, and phone number given their customer ID. To call this function, I need the customer_id parameter. The user provided the customer ID "C1" in their request, so I have the necessary information to make the API call.</thinking>', type='text'), ContentBlockToolUse(id='toolu_019F9JHokMkJ1dHw5BEh28sA', input={'customer_id': 'C1'}, name='get_customer_info', type='tool_use')]

Tool Used: get_customer_info
Tool Input:
{
  "customer_id": "C1"
}

Tool Result:
{
  "name": "John Doe",
  "email": "john@example.com",
  "phone": "123-456-7890"
}

Response:
Stop Reason: end_turn
Content: [ContentBlock(text='The email address for customer C1 (John Doe) is john@example.com.', type='text')]

Final Response: The email address for customer C1 (John Doe) is john@example.com.

==================================================
User Message: What is the status of order O2?
==================================================

Initial Response:
Stop Reason: tool_use
Content: [ContentBlock(text='<thinking>\nBased on the provided functions, the most relevant one for this request is get_order_details, which takes an order_id parameter and returns details about that specific order, including the order status.\n\nThe user has provided an order ID in their request - "O2". So the required order_id parameter can be filled with this value.\n\nSince the required parameter is available, I can proceed with calling the get_order_details function to retrieve the order status for order O2.\n</thinking>', type='text'), ContentBlockToolUse(id='toolu_01K1u68uC94edXx8MVT35eR3', input={'order_id': 'O2'}, name='get_order_details', type='tool_use')]

Tool Used: get_order_details
Tool Input:
{
  "order_id": "O2"
}

Tool Result:
{
  "id": "O2",
  "product": "Gadget B",
  "quantity": 1,
  "price": 49.99,
  "status": "Processing"
}

Response:
Stop Reason: end_turn
Content: [ContentBlock(text='Based on the details returned from the get_order_details function, the status of order O2 is "Processing".', type='text')]

Final Response: Based on the details returned from the get_order_details function, the status of order O2 is "Processing".

==================================================
User Message: Please cancel order O1 for me.
==================================================

Initial Response:
Stop Reason: tool_use
Content: [ContentBlock(text='<thinking>\nThe relevant tool to cancel an order is the cancel_order function. \nThis function requires an order_id parameter.\nThe user provided the order ID "O1" in their request, so we have the necessary parameter to call the cancel_order function.\n</thinking>', type='text'), ContentBlockToolUse(id='toolu_01W3ZkP2QCrjHf5bKM6wvT2s', input={'order_id': 'O1'}, name='cancel_order', type='tool_use')]

Tool Used: cancel_order
Tool Input:
{
  "order_id": "O1"
}

Tool Result:
true

Response:
Stop Reason: end_turn
Content: [ContentBlock(text='Based on the confirmation received, your order O1 has been successfully cancelled. Please let me know if there is anything else I can assist you with.', type='text')]

Final Response: Based on the confirmation received, your order O1 has been successfully cancelled. Please let me know if there is anything else I can assist you with.

'Based on the confirmation received, your order O1 has been successfully cancelled. Please let me know if there is anything else I can assist you with.'
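
Because the text of a reply can change between runs, an automated check is usually more reliable when it compares tool calls instead of wording. Here's a minimal sketch, assuming each query should trigger exactly the call seen in the output above. EXPECTED_CALLS and extract_tool_calls are hypothetical, and the recorded blocks are stand-ins for response.content.

```python
from types import SimpleNamespace as NS

# Hypothetical expectations, taken from the three sample queries.
EXPECTED_CALLS = {
    "Can you tell me the email address for customer C1?": [
        ("get_customer_info", {"customer_id": "C1"})
    ],
    "What is the status of order O2?": [("get_order_details", {"order_id": "O2"})],
    "Please cancel order O1 for me.": [("cancel_order", {"order_id": "O1"})],
}


def extract_tool_calls(content):
    """Return (name, input) pairs for every tool_use block, ignoring text."""
    return [(b.name, b.input) for b in content if b.type == "tool_use"]


# Stand-in for the content of an initial response.
recorded = [
    NS(type="text", text="Checking that order."),
    NS(type="tool_use", name="get_order_details", input={"order_id": "O2"}),
]

matches = extract_tool_calls(recorded) == EXPECTED_CALLS["What is the status of order O2?"]
print(matches)  # True
```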

And that's it! We've built a customer service chatbot with Claude and client-side tools. It can look up customer information, retrieve order details, and cancel orders on request. Clear tool descriptions and input schemas are what let Claude pick the right tool and fill in its parameters.

Feel free to expand on this example by connecting it to your own customer database and order management system, and by adding tools for a wider range of customer service tasks.
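
As a starting point for a database integration, here's a minimal sketch of a customer lookup backed by SQLite. The in-memory database, the customers table layout, and the name get_customer_info_db are assumptions; your schema and database driver will likely differ.

```python
import sqlite3

# Assumption: an in-memory SQLite table stands in for your customer database.
conn = sqlite3.connect(":memory:")
conn.row_factory = sqlite3.Row  # Lets rows be converted to dicts.
conn.execute(
    "CREATE TABLE customers (id TEXT PRIMARY KEY, name TEXT, email TEXT, phone TEXT)"
)
conn.executemany(
    "INSERT INTO customers VALUES (?, ?, ?, ?)",
    [
        ("C1", "John Doe", "john@example.com", "123-456-7890"),
        ("C2", "Jane Smith", "jane@example.com", "987-654-3210"),
    ],
)


def get_customer_info_db(customer_id):
    """Hypothetical drop-in replacement for get_customer_info."""
    # The ? placeholder binds customer_id as a value, never as SQL text.
    row = conn.execute(
        "SELECT name, email, phone FROM customers WHERE id = ?", (customer_id,)
    ).fetchone()
    return dict(row) if row is not None else "Customer not found"


print(get_customer_info_db("C1")["email"])  # john@example.com
print(get_customer_info_db("C9"))  # Customer not found
```

Tool inputs ultimately come from what the user typed, so treat them as untrusted and use parameterized queries.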
