Claude Cookbook

Memory & context management with Claude Sonnet 4.6

Build AI agents with persistent memory using Claude's memory tool and context editing.

Alex Notov
@zealoushacker
Published on May 22, 2025

Context Editing & Memory for Long-Running Agents

AI agents that run across multiple sessions or handle long-running tasks face two key challenges: they lose learned patterns between conversations, and context windows fill up during extended interactions.

This cookbook demonstrates how to address these challenges using Claude's memory tool and context editing capabilities.

Table of Contents

  1. Introduction: Why Memory Matters
  2. Use Cases
  3. Quick Start Examples
  4. How It Works
  5. Code Review Assistant Demo
  6. Real-World Applications
  7. Best Practices

Prerequisites

Required Knowledge:

  • Python fundamentals (functions, classes, async/await basics)
  • Basic understanding of REST APIs and JSON

Required Tools:

  • Python with venv and pip
  • An Anthropic API key

Recommended:

  • Familiarity with concurrent programming concepts (threads, async)
  • Basic understanding of context windows in LLMs

Setup

For VSCode Users

# 1. Create virtual environment
python -m venv .venv
# 2. Activate it
source .venv/bin/activate # macOS/Linux
# or: .venv\Scripts\activate # Windows
# 3. Install dependencies
pip install -r requirements.txt
# 4. In VSCode: Select .venv as kernel (top right)

API Key

cp .env.example .env
# Edit .env and add your ANTHROPIC_API_KEY

Get your API key from: https://console.anthropic.com/

1. Introduction: Why Memory Matters

This cookbook implements the context engineering patterns described in Effective context engineering for AI agents. That post covers why context is a finite resource, how attention budgets work, and strategies for building effective agents. Here you'll see those techniques in action.

The Problem

Large language models have finite context windows (200k tokens for the Claude 4 family of models). That sounds large, but long-running agents still run into several problems:

  • Context limits: Long conversations or complex tasks can exceed the available context
  • Computational cost: Processing large contexts is expensive because attention scales quadratically with sequence length
  • Repeated patterns: Similar tasks across conversations require re-explaining the same context every time
  • Information loss: When the context fills up, important information from earlier in the conversation gets lost
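To make the quadratic cost concrete, here is a back-of-the-envelope sketch. It assumes plain full self-attention, where every token scores every other token, and ignores caching, masking, and the non-attention layers. The function name attention_pairs and the token counts are illustrative only.

```python
def attention_pairs(n_tokens: int) -> int:
    """Count query-key score pairs in one full self-attention pass (simplified model)."""
    return n_tokens * n_tokens


# Compare each context size against a 25k-token baseline (illustrative numbers)
baseline = attention_pairs(25_000)
for n in (25_000, 50_000, 100_000, 200_000):
    print(f"{n:>7,} tokens -> {attention_pairs(n) // baseline}x the attention work")
```

Under this model, a context 8 times longer needs 64 times as many attention scores, which is why trimming stale content pays off.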

The Solution

Claude 4 models support two context management capabilities:

  1. Memory Tool (memory_20250818): Enables cross-conversation learning

    • Claude can write down what it learns for future reference
    • File-based system under /memories directory
    • Client-side implementation gives you full control
  2. Context Editing: Automatically manages context with two strategies:

    • Tool use clearing (clear_tool_uses_20250919): Clears old tool results when context grows large
    • Thinking management (clear_thinking_20251015): Manages extended thinking blocks (requires thinking enabled)
    • Configurable triggers and retention policies
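Both features are switched on per request. The sketch below shows roughly how they fit together. The tool and strategy type strings come from the list above; the helper build_request is hypothetical, and the beta flag, the tool name "memory", and the threshold values are assumptions to check against the current API docs.

```python
def build_request(model: str, messages: list[dict]) -> dict:
    """Hypothetical helper: assemble request arguments for memory plus context editing."""
    return {
        "model": model,
        "max_tokens": 4096,
        "messages": messages,
        # Assumption: beta flag name; verify against the current docs
        "betas": ["context-management-2025-06-27"],
        # Assumption: tool name "memory"; your client code executes its commands
        "tools": [{"type": "memory_20250818", "name": "memory"}],
        # The thinking strategy only applies when thinking is enabled
        "thinking": {"type": "enabled", "budget_tokens": 1024},
        "context_management": {
            "edits": [
                # Thinking management is listed first when strategies are combined
                {
                    "type": "clear_thinking_20251015",
                    "keep": {"type": "thinking_turns", "value": 1},
                },
                # Illustrative trigger and retention values
                {
                    "type": "clear_tool_uses_20250919",
                    "trigger": {"type": "input_tokens", "value": 30_000},
                    "keep": {"type": "tool_uses", "value": 3},
                },
            ]
        },
    }


request = build_request("claude-sonnet-4-6", [{"role": "user", "content": "Hello"}])
print([edit["type"] for edit in request["context_management"]["edits"]])
```

Assuming your SDK version accepts these arguments on its beta endpoint, you would send this with client.beta.messages.create(**request).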

The Benefit

Build AI agents that get better at your specific tasks over time:

  • Session 1: Claude solves a problem, writes down the pattern
  • Session 2: Claude applies the learned pattern immediately (faster!)
  • Long sessions: Context editing keeps conversations manageable

Think of it as giving Claude a notebook it can write in and consult later, much as a person would.
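The notebook is just a directory your code manages. Here is a minimal sketch of a client-side handler that survives across two sessions. MiniMemory is hypothetical and much simpler than the MemoryToolHandler used later. It covers only the view, create, and str_replace commands, and the argument names (file_text, old_str, new_str) are assumptions. It needs Python 3.9+.

```python
import tempfile
from pathlib import Path


class MiniMemory:
    """Hypothetical handler that maps /memories paths onto a local directory."""

    def __init__(self, base_path: str):
        self.root = (Path(base_path) / "memories").resolve()
        self.root.mkdir(parents=True, exist_ok=True)

    def _resolve(self, path: str) -> Path:
        if path != "/memories" and not path.startswith("/memories/"):
            raise ValueError(f"Path must start with /memories: {path}")
        target = (self.root / path.removeprefix("/memories").lstrip("/")).resolve()
        # Reject traversal attempts such as /memories/../secrets
        if not target.is_relative_to(self.root):
            raise ValueError(f"Path escapes the memory directory: {path}")
        return target

    def execute(self, command: str, path: str, **args: str) -> str:
        target = self._resolve(path)
        if command == "view":
            if target.is_dir():
                return "\n".join(sorted(p.name for p in target.iterdir())) or "(empty)"
            return target.read_text(encoding="utf-8")
        if command == "create":
            target.parent.mkdir(parents=True, exist_ok=True)
            target.write_text(args["file_text"], encoding="utf-8")  # assumed field name
            return f"Created {path}"
        if command == "str_replace":
            text = target.read_text(encoding="utf-8")
            # Require exactly one match so the edit is unambiguous
            if text.count(args["old_str"]) != 1:
                raise ValueError("old_str must match exactly once")
            target.write_text(text.replace(args["old_str"], args["new_str"]), encoding="utf-8")
            return f"Edited {path}"
        raise ValueError(f"Unsupported command: {command}")


base = tempfile.mkdtemp()

# Session 1: write down a pattern
session_1 = MiniMemory(base)
session_1.execute("create", "/memories/review.md", file_text="Avoid shared mutable state.")

# Session 2: a fresh handler on the same directory still sees the note
session_2 = MiniMemory(base)
print(session_2.execute("view", "/memories/review.md"))  # Avoid shared mutable state.
```

Because paths come from the model, the handler resolves each one and refuses anything outside the memory root.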

What You'll Learn

By the end of this cookbook, you will be able to:

  • Implement the memory tool for cross-conversation learning
  • Configure context editing to manage long-running sessions
  • Apply best practices for memory security and organization

Supported Models: Claude Opus 4.1 (claude-opus-4-1), Claude Opus 4 (claude-opus-4), Claude Sonnet 4.6 (claude-sonnet-4-6), Claude Sonnet 4 (claude-sonnet-4), and Claude Haiku 4.5 (claude-haiku-4-5)

2. Use Cases

Memory and context management enable workflows such as these:

🔍 Code Review Assistant

  • Learns debugging patterns from past reviews
  • Recognizes similar bugs in later sessions
  • Builds team-specific code quality knowledge
  • Production ready: Integrate with claude-code-action for GitHub PR reviews

📚 Research Assistant

  • Accumulates knowledge on topics over multiple sessions
  • Connects insights across different research threads
  • Maintains bibliography and source tracking

💬 Customer Support Bot

  • Learns user preferences and communication style
  • Remembers common issues and solutions
  • Builds product knowledge base from interactions

📊 Data Analysis Helper

  • Remembers dataset patterns and anomalies
  • Stores analysis techniques that work well
  • Builds domain-specific insights over time

Supported Models: Claude Opus 4.1 (claude-opus-4-1) and Claude Sonnet 4.6 (claude-sonnet-4-6)

This cookbook focuses on the Code Review Assistant as it clearly demonstrates both memory (learning patterns) and context editing (handling long reviews).

3. Quick Start Examples

Let's see memory and context management in action with simple examples.

Setup

First, install dependencies and configure your environment:

%%capture
# Install required packages
# Option 1: From requirements.txt
# %pip install -q -r requirements.txt
# Option 2: Direct install
%pip install -q anthropic python-dotenv ipykernel

⚠️ Important: Create a .env file in this directory:

# Copy .env.example to .env and add your API key
cp .env.example .env

Then edit .env to add your Anthropic API key from https://console.anthropic.com/

import os

from anthropic import Anthropic
from dotenv import load_dotenv

# Load environment variables from .env
load_dotenv()

API_KEY = os.getenv("ANTHROPIC_API_KEY")
if not API_KEY:
    raise ValueError("ANTHROPIC_API_KEY not found. Copy .env.example to .env and add your API key.")

# Model configuration: use an alias for automatic updates
# Can override via the ANTHROPIC_MODEL env var
MODEL = os.getenv("ANTHROPIC_MODEL") or "claude-sonnet-4-6"

client = Anthropic(api_key=API_KEY)
print("✓ API key loaded")
print(f"✓ Using model: {MODEL}")

✓ API key loaded
✓ Using model: claude-sonnet-4-6

Example 1: Basic Memory Usage

Let's see Claude use memory to store information for future reference.

Helper Functions

These examples use helper functions from demo_helpers.py:

  • run_conversation_loop(): Handles the API conversation loop

    • Calls Claude's API with memory tool enabled
    • Executes tool uses (memory operations)
    • Continues until Claude stops using tools
    • Returns the final response
  • run_conversation_turn(): Single turn (used in Example 3)

    • Same as above but returns after one API call
    • Useful when you need fine-grained control
  • print_context_management_info(): Displays context clearing stats

    • Shows tokens saved, tool uses cleared
    • Helps visualize when context editing triggers
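The loop described above can be sketched as follows. This is not the code in demo_helpers.py: conversation_loop, call_model, and run_tool are hypothetical, content blocks are plain dicts rather than SDK objects, and a scripted stand-in replaces the API so the example runs offline.

```python
from typing import Callable


def conversation_loop(
    call_model: Callable[[list[dict]], list[dict]],
    run_tool: Callable[[dict], str],
    messages: list[dict],
    max_turns: int = 5,
) -> list[dict]:
    """Hypothetical loop: call the model until it stops requesting tools."""
    content: list[dict] = []
    for _ in range(max_turns):
        content = call_model(messages)
        messages.append({"role": "assistant", "content": content})

        tool_calls = [block for block in content if block["type"] == "tool_use"]
        if not tool_calls:
            break  # No tool requests, so this is the final answer

        # Each result is paired with its request through tool_use_id
        results = [
            {"type": "tool_result", "tool_use_id": call["id"], "content": run_tool(call["input"])}
            for call in tool_calls
        ]
        messages.append({"role": "user", "content": results})
    return content


# Scripted replies stand in for real API responses (illustrative data)
replies = iter([
    [{"type": "tool_use", "id": "call_1", "name": "memory",
      "input": {"command": "view", "path": "/memories"}}],
    [{"type": "text", "text": "Review complete."}],
])

history = [{"role": "user", "content": "Review this code."}]
final = conversation_loop(lambda _: next(replies), lambda _: "(empty)", history)
print(final[0]["text"])  # Review complete.
```

The max_turns cap keeps a model that keeps calling tools from looping forever.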

⚠️ Note on Memory Clearing

The Session 1 cell clears all memory files so the demo starts from a clean slate and gives consistent results when you rerun the notebook.

In production, think carefully before clearing all memory: it permanently removes learned patterns. Prefer selective deletion, or organize memory into project-specific directories.
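As a minimal sketch of selective deletion, assume each project gets its own subdirectory under the memory root. The helper clear_project_memory and the project names are hypothetical.

```python
import shutil
import tempfile
from pathlib import Path


def clear_project_memory(memory_root: Path, project: str) -> bool:
    """Hypothetical helper: delete one project's memory, leaving the rest intact."""
    root = memory_root.resolve()
    target = (root / project).resolve()
    # Only allow direct children of the root (blocks "", "..", and absolute paths)
    if target.parent != root:
        raise ValueError(f"Invalid project name: {project!r}")
    if not target.is_dir():
        return False
    shutil.rmtree(target)
    return True


# Assumed layout: memories/<project>/review.md
memory_root = Path(tempfile.mkdtemp()) / "memories"
for name in ("project-a", "project-b"):
    (memory_root / name).mkdir(parents=True)
    (memory_root / name / "review.md").write_text("notes", encoding="utf-8")

clear_project_memory(memory_root, "project-a")
print(sorted(p.name for p in memory_root.iterdir()))  # ['project-b']
```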

# Import helper functions
from memory_demo.demo_helpers import (
    run_conversation_loop,
    run_conversation_turn,
    print_context_management_info,
)
from memory_tool import MemoryToolHandler

# Initialize
client = Anthropic()
memory = MemoryToolHandler(base_path="./demo_memory")

# Clear any existing memories to start fresh
print("🧹 Clearing previous memories...")
memory.clear_all_memory()
print("✓ Memory cleared\n")

# Load example code with a race condition bug
with open("memory_demo/sample_code/web_scraper_v1.py", "r") as f:
    code_to_review = f.read()

messages = [
    {
        "role": "user",
        "content": f"I'm reviewing a multi-threaded web scraper that sometimes returns fewer results than expected. The count is inconsistent across runs. Can you find the issue?\n\n```python\n{code_to_review}\n```",
    }
]

print("=" * 60)
print("📝 SESSION 1: Learning from a bug")
print("=" * 60)

# Run conversation loop
response = run_conversation_loop(
    client=client,
    model=MODEL,
    messages=messages,
    memory_handler=memory,
    system="You are a code reviewer.",
    max_tokens=2048,
    max_turns=5,
    verbose=True,
)

print("\n" + "=" * 60)
print("✅ Session 1 complete!")
print("=" * 60)

🧹 Clearing previous memories...
✓ Memory cleared

============================================================
📝 SESSION 1: Learning from a bug
============================================================

🔄 Turn 1:
💬 Claude: I'll review this code for the race condition issue. Let me first check my memory, then analyze the problem.

  🔧 Memory tool: view /memories
  ✓ Result: Directory: /memories
(empty)

🔄 Turn 2:
  🔧 Memory tool: create /memories/review.md
  ✓ Result: File created successfully at /memories/review.md

🔄 Turn 3:
💬 Claude: ## Code Review: Multi-threaded Web Scraper Race Condition

### 🔴 **Critical Issue Found: Race Condition in Shared State**

You've correctly identified the problem! The code has **race conditions** caused by multiple threads modifying shared lists without synchronization.

---

### **The Problem**

**Lines with race conditions:**
```python
self.results.append(result)  # RACE CONDITION
```

**Problem:** 
- Python's `list.append()` is **NOT thread-safe** for concurrent modifications
- Multiple threads simultaneously appending can cause:
  - **Lost updates:** One thread's append overwrites another's
  - **Inconsistent state:** Internal list structure can be corrupted
  - **Unpredictable counts:** Results randomly dropped

**Why it happens:**
`list.append()` involves multiple operations:
1. Read current list size
2. Allocate space
3. Insert item
4. Update size

```python
# In scrape_urls():
if "error" in result:
    self.failed_urls.append(result["url"])  # ⚠️ NOT THREAD-SAFE
else:
    self.results.append(result)  # ⚠️ NOT THREAD-SAFE
```

**Why this causes lost results:**
- Python's `list.append()` is **not atomic** in all scenarios
- When multiple threads call `append()` simultaneously, the internal list operations can interleave
- This can cause lost updates where one thread's append overwrites another's

---

### **Solutions**

#### **Option 1: Use Thread Locks (Traditional approach)**
```python
import threading

class WebScraper:
    """Web scraper that fetches multiple URLs concurrently."""

    def __init__(self, max_workers: int = 10):
        self.max_workers = max_workers
        self.results = []
        self.failed_urls = []
        self.lock = threading.Lock()  # ✅ Add lock

    def scrape_urls(self, urls: List[str]) -> List[Dict[str, Any]]:
        with ThreadPoolExecutor(max_workers=self.max_workers) as executor:
            futures = [executor.submit(self.fetch_url, url) for url in urls]

            for future in as_completed(futures):
                result = future.result()

                # ✅ Protect shared state with lock
                with self.lock:
                    if "error" in result:
                        self.failed_urls.append(result["url"])
                    else:
                        self.results.append(result)

        return self.results
```

#### **Option 2: Use Thread-Safe Collections**
```python
from queue import Queue

class WebScraper:
    """Web scraper that fetches multiple URLs concurrently."""

    def __init__(self, max_workers: int = 10):
        self.max_workers = max_workers
        self.results = Queue()  # ✅ Thread-safe
        self.failed_urls = Queue()  # ✅ Thread-safe

    def scrape_urls(self, urls: List[str]) -> List[Dict[str, Any]]:
        with ThreadPoolExecutor(max_workers=self.max_workers) as executor:
            futures = [executor.submit(self.fetch_url, url) for url in urls]

            for future in as_completed(futures):
                result = future.result()

                if "error" in result:
                    self.failed_urls.put(result["url"])
                else:
                    self.results.put(result)

        # Convert Queue to list for return
        return list(self.results.queue)
```

#### **Option 3: Collect Results from Futures (Best approach)**
```python
def scrape_urls(self, urls: List[str]) -> List[Dict[str, Any]]:
    """
    ✅ FIXED: Collect results in main thread, avoiding shared state.
    """
    results = []  # Local to main thread
    failed_urls = []  # Local to main thread
    
    with ThreadPoolExecutor(max_workers=self.max_workers) as executor:
        futures = [executor.submit(self.fetch_url, url) for url in urls]

        for future in as_completed(futures):
            result = future.result()

            # ✅ Only main thread accesses these lists
            if "error" in result:
                failed_urls.append(result["url"])
            else:
                results.append(result)

    # Update instance variables once, in main thread
    self.results = results
    self.failed_urls = failed_urls
    
    return self.results
```

---

### **Recommended Fix (Complete)**

Here's the fully corrected version using **Option 3** (cleanest approach):

```python
"""
Concurrent web scraper - FIXED VERSION
Results collected in main thread to avoid race conditions.
"""

import time
from concurrent.futures import ThreadPoolExecutor, as_completed
from typing import List, Dict, Any

import requests


class WebScraper:
    """Web scraper that fetches multiple URLs concurrently."""

    def __init__(self, max_workers: int = 10):
        self.max_workers = max_workers
        self.results = []
        self.failed_urls = []

    def fetch_url(self, url: str) -> Dict[str, Any]:
        """Fetch a single URL and return the result."""
        try:
            response = requests.get(url, timeout=5)
            response.raise_for_status()
            return {
                "url": url,
                "status": response.status_code,
                "content_length": len(response.content),
            }
        except requests.exceptions.RequestException as e:
            return {"url": url, "error": str(e)}

    def scrape_urls(self, urls: List[str]) -> List[Dict[str, Any]]:
        """
        Scrape multiple URLs concurrently.
        
        ✅ FIXED: Results collected in main thread only.
        """
        results = []  # ✅ Local variables - no race condition
        failed_urls = []
        
        with ThreadPoolExecutor(max_workers=self.max_workers) as executor:
            futures = [executor.submit(self.fetch_url, url) for url in urls]

            for future in as_completed(futures):
                result = future.result()

                # ✅ Only the main thread modifies these lists
                if "error" in result:
                    failed_urls.append(result["url"])
                else:
                    results.append(result)

        # Update instance variables after all threads complete
        self.results = results
        self.failed_urls = failed_urls
        
        return self.results

    def get_stats(self) -> Dict[str, int]:
        """Get scraping statistics."""
        return {
            "total_results": len(self.results),
            "failed_urls": len(self.failed_urls),
            "success_rate": (
                len(self.results) / (len(self.results) + len(self.failed_urls))
                if (len(self.results) + len(self.failed_urls)) > 0
                else 0
            ),
        }


if __name__ == "__main__":
    urls = [
        "https://httpbin.org/delay/1",
        "https://httpbin.org/status/200",
        "https://httpbin.org/status/404",
        "https://httpbin.org/delay/2",
        "https://httpbin.org/status/500",
    ] * 10  # 50 URLs total

    scraper = WebScraper(max_workers=10)
    results = scraper.scrape_urls(urls)

    print(f"Expected: 50 results")
    print(f"Got: {len(results)} results")  # ✅ Now always 50
    print(f"Stats: {scraper.get_stats()}")
```

---

### **Summary**

- **Root cause**: Multiple threads appending to shared lists (`self.results` and `self.failed_urls`) without synchronization
- **Impact**: Lost updates leading to inconsistent result counts
- **Best fix**: Collect results in local variables within the main thread, then update instance variables once
- **Why this works**: Only one thread (main) accesses the result lists, eliminating the race condition entirely

The key insight: **Avoid shared mutable state in concurrent code**. Let worker threads return values and collect them in the coordinating thread.

  🔧 Memory tool: str_replace /memories/review.md
  ✓ Result: File /memories/review.md has been edited successfully


============================================================
✅ Session 1 complete!
============================================================

What happened?

  1. Claude checked its memory (empty on first run)
  2. It identified the bug as a race condition: multiple threads modifying shared state (self.results and self.failed_urls) without synchronization
  3. It stored the concurrency pattern in memory for future reference
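One nuance on the pattern: in CPython a single list.append() call is atomic, so lost updates typically come from compound read-then-write steps on shared state. The sketch below forces that interleaving with a barrier so the failure is reproducible, then contrasts it with collecting return values in the main thread. Both function names are hypothetical and the code is unrelated to web_scraper_v1.py.

```python
import threading
from concurrent.futures import ThreadPoolExecutor


def unsafe_collect(n: int) -> list[int]:
    """Hypothetical demo: read-then-write on shared state loses updates."""
    shared: dict[str, list[int]] = {"results": []}
    barrier = threading.Barrier(n)

    def worker(item: int) -> None:
        snapshot = shared["results"]           # 1. Read the shared list
        barrier.wait()                         # Force every thread to read before any write
        shared["results"] = snapshot + [item]  # 2. Write back, overwriting other threads

    threads = [threading.Thread(target=worker, args=(i,)) for i in range(n)]
    for thread in threads:
        thread.start()
    for thread in threads:
        thread.join()
    return shared["results"]


def safe_collect(n: int) -> list[int]:
    """Hypothetical demo: workers return values and the caller gathers them."""
    with ThreadPoolExecutor(max_workers=n) as pool:
        return list(pool.map(lambda item: item, range(n)))


print(len(unsafe_collect(4)))  # 1
print(len(safe_collect(4)))    # 4
```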

Now let's watch Claude apply this learned pattern in a new conversation:

Example 2: Cross-Conversation Learning

Start a completely new conversation. The message history is gone, but the memory files persist.

# NEW conversation (empty messages)
# Load API client code with similar concurrency issue
with open("memory_demo/sample_code/api_client_v1.py", "r") as f:
    code_to_review = f.read()

messages = [
    {"role": "user", "content": f"Review this API client code:\n\n```python\n{code_to_review}\n```"}
]

print("=" * 60)
print("🚀 SESSION 2: Applying learned pattern")
print("=" * 60)

# Run conversation loop
response = run_conversation_loop(
    client=client,
    model=MODEL,
    messages=messages,
    memory_handler=memory,
    system="You are a code reviewer.",
    max_tokens=2048,
    max_turns=5,
    verbose=True,
)

print("\n" + "=" * 60)
print("✅ Session 2 complete!")
print("=" * 60)

============================================================
🚀 SESSION 2: Applying learned pattern
============================================================

🔄 Turn 1:
  🔧 Memory tool: view /memories
  ✓ Result: Directory: /memories
- review.md

🔄 Turn 2:
  🔧 Memory tool: view /memories/review.md
  ✓ Result:    1: # Code Review: Multi-threaded Web Scraper
   2: 
   3: ## Issue
   4: Revi...

🔄 Turn 3:
  🔧 Memory tool: str_replace /memories/review.md
  ✓ Result: File /memories/review.md has been edited successfully

🔄 Turn 4:
💬 Claude: ## Code Review: Async API Client

### Summary
This code has **concurrency issues** related to shared mutable state being accessed from multiple coroutines without proper synchronization. While the author correctly identifies these as bugs in comments, let me provide a comprehensive review.

However, the actual race condition risk here is **somewhat overstated** because:
- List `.append()` is atomic in CPython
- The `+=` operation on integers is also atomic
- Coroutines only switch at `await` points, and there are none between the operations

**BUT** this is still problematic because:
- It relies on CPython implementation details
- It's not guaranteed by the language specification
- The code is not portable to other Python implementations
- Future refactoring could introduce `await` points that cause real races

#### 1. **Race Condition on `self.error_count` (Line 51)**
```python
self.error_count += 1  # Not atomic!
```

**Problem**: Even in async code, this operation is not atomic. While asyncio is single-threaded, the `+=` operator involves:
1. Read current value
2. Add 1
3. Write back

An `await` in another coroutine between steps 1-3 can cause lost updates.

**Impact**: Error count will be incorrect/underreported.

#### 2. **Unsafe List Append on `self.responses` (Line 53)**
```python
self.responses.append(result)  # Not thread-safe in async context!
```

**Problem**: While `list.append()` is technically atomic in CPython due to GIL, this is:
- An implementation detail, not guaranteed by the language spec
- Bad practice that makes the code fragile
- Still problematic because the list is being modified while potentially being read elsewhere

**Impact**: Potential data corruption, missing responses, or incorrect counts.

#### 3. **Logic Error: Errors Not Included in Results**
```python
if "error" in result:
    self.error_count += 1  # Counted but not stored!
else:
    self.responses.append(result)  # Only successes stored
```

**Problem**: Failed requests increment `error_count` but are **never added to `self.responses`**. This means:
- The return value of `fetch_all()` only contains successful responses
- Error details are lost
- The summary calculation is inconsistent

---

### ⚠️ **Design Issues**

#### 4. **Stateful Class Design is Anti-Pattern for Concurrent Operations**
The class maintains mutable state (`responses`, `error_count`) that's modified during concurrent operations. This is problematic because:
- Makes the client non-reusable (calling `fetch_all()` twice will mix results)
- Harder to reason about state consistency
- Requires manual reset between calls

**Better approach**: Return data directly rather than accumulating in instance variables.

#### 5. **Inconsistent Error Handling**
Errors are caught and converted to dictionaries, but then handled differently from successes. This makes the API inconsistent and loses valuable error information.

---

### 🟡 **Minor Issues**

#### 6. **Missing Type Hints**
The module imports `Optional` but never uses it. The return types could be more specific.

#### 7. **Hardcoded Test Data in Main**
The `* 20` multiplier and specific endpoints make testing less flexible.

**Fix:** Use `asyncio.gather()` which is simpler and more idiomatic for this use case.

### 5. **Missing HTTP Status Code Validation**
**Location:** `fetch_endpoint()` method

  🔧 Memory tool: str_replace /memories/review.md
  ✓ Result: File /memories/review.md has been edited successfully

🔄 Turn 5:
💬 Claude: Here's a **corrected version**:

**Fix:**
```python
"""
Async API client with proper concurrency handling.
"""

import asyncio
from typing import List, Dict, Any
from dataclasses import dataclass

import aiohttp


@dataclass
class FetchResult:
    """Result from fetching an endpoint."""
    endpoint: str
    status: int = 0
    data: Any = None
    error: str = None
    
    @property
    def is_success(self) -> bool:
        return self.error is None


class AsyncAPIClient:
    """Async API client for fetching data from multiple endpoints."""

    def __init__(self, base_url: str):
        self.base_url = base_url

    async def fetch_endpoint(
        self, session: aiohttp.ClientSession, endpoint: str
    ) -> FetchResult:
        """Fetch a single endpoint."""
        url = f"{self.base_url}/{endpoint}"
        try:
            async with session.get(
                url, timeout=aiohttp.ClientTimeout(total=5)
            ) as response:
                data = await response.json()
                return FetchResult(
                    endpoint=endpoint,
                    status=response.status,
                    data=data,
                )
        except Exception as e:
            return FetchResult(
                endpoint=endpoint,
                error=str(e),
            )

    async def fetch_all(self, endpoints: List[str]) -> List[FetchResult]:
        """
        Fetch multiple endpoints concurrently.
        
        Fixed: Returns all results directly without modifying shared state.
        Uses asyncio.gather() which is cleaner than as_completed() for this use case.
        """
        async with aiohttp.ClientSession() as session:
            tasks = [self.fetch_endpoint(session, endpoint) for endpoint in endpoints]
            # gather() returns results in order and handles all concurrency
            results = await asyncio.gather(*tasks)
            return results

    @staticmethod
    def get_summary(results: List[FetchResult]) -> Dict[str, Any]:
        """Get summary statistics from results."""
        successes = sum(1 for r in results if r.is_success)
        errors = len(results) - successes
        
        return {
            "total_responses": len(results),
            "successful": successes,
            "errors": errors,
            "success_rate": successes / len(results) if results else 0,
        }


async def main():
    """Test the async API client."""
    client = AsyncAPIClient("https://jsonplaceholder.typicode.com")

    endpoints = [
        "posts/1",
        "posts/2",
        "posts/3",
        "users/1",
        "users/2",
        "invalid/endpoint",  # Will error
    ] * 20  # 120 requests total

    results = await client.fetch_all(endpoints)

    # Separate successes and errors for clarity
    successes = [r for r in results if r.is_success]
    errors = [r for r in results if not r.is_success]

    print(f"Expected: 120 total responses (100 successful, 20 errors)")
    print(f"Got: {len(results)} responses ({len(successes)} successful, {len(errors)} errors)")
    print(f"Summary: {AsyncAPIClient.get_summary(results)}")
    
    if errors:
        print(f"\nFirst error: {errors[0].endpoint} - {errors[0].error}")


if __name__ == "__main__":
    asyncio.run(main())
```

---

### **Key Improvements in Fixed Version:**

1. ✅ **No shared mutable state** - Results returned directly
2. ✅ **All results captured** - Both successes and errors included
3. ✅ **Type-safe with dataclass** - Clear structure for results
4. ✅ **Reusable client** - Can call `fetch_all()` multiple times safely
5. ✅ **Consistent error handling** - All results have same structure
6. ✅ **Simpler concurrency** - Uses `asyncio.gather()` instead of `as_completed()`
7. ✅ **Static summary method** - Takes results as parameter, no state dependency

---

### **Alternative: If You Need Shared State**

If you absolutely need to accumulate results in the instance (e.g., for streaming/progressive updates), use an `asyncio.Lock`:

```python
import asyncio

class AsyncAPIClient:
    def __init__(self, base_url: str):
        self.base_url = base_url
        self.responses = []
        self.error_count = 0
        self._lock = asyncio.Lock()  # Add lock

    async def fetch_all(self, endpoints: List[str]) -> List[Dict[str, Any]]:
        async with aiohttp.ClientSession() as session:
            tasks = [self.fetch_endpoint(session, endpoint) for endpoint in endpoints]
            
            for coro in asyncio.as_completed(tasks):
                result = await coro
                
                # Protect shared state with lock
                async with self._lock:
                    if "error" in result:
                        self.error_count += 1
                    else:
                        self.responses.append(result)
        
        return self.responses
```

However, the stateless design I showed first is **strongly preferred** for async code.

import asyncio
from typing import List, Dict, Any, TypedDict

### **Testing Recommendation**

Add tests that verify all 120 requests are accounted for:

```python
async def test_all_results_captured():
    client = AsyncAPIClient("https://jsonplaceholder.typicode.com")
    endpoints = ["posts/1"] * 100
    results = await client.fetch_all(endpoints)
    assert len(results) == 100, f"Expected 100, got {len(results)}"
```


============================================================
✅ Session 2 complete!
============================================================

Notice the difference:

  • Claude immediately checked memory and found the thread-safety/concurrency pattern
  • Recognized the similar issue in async code instantly without re-learning
  • Response was faster because it applied stored knowledge about shared mutable state

This is cross-conversation learning in action!
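The async version of the pattern differs from the threaded one in a way worth pinning down: asyncio only switches coroutines at an await, so an update is lost only when an await sits between the read and the write. A minimal sketch, using a hypothetical count_errors function unrelated to api_client_v1.py:

```python
import asyncio


async def count_errors(n: int, yield_between: bool) -> int:
    """Hypothetical demo: increment a shared counter from n coroutines."""
    state = {"errors": 0}

    async def record_error() -> None:
        current = state["errors"]      # Read
        if yield_between:
            await asyncio.sleep(0)     # Hand control to the other coroutines
        state["errors"] = current + 1  # Write, possibly based on a stale read

    await asyncio.gather(*(record_error() for _ in range(n)))
    return state["errors"]


print(asyncio.run(count_errors(10, yield_between=False)))  # 10
print(asyncio.run(count_errors(10, yield_between=True)))   # 1
```

In a notebook cell, where an event loop is already running, use await count_errors(...) instead of asyncio.run().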

Example 3: Context Clearing While Preserving Memory

What happens during a long review session with many code files?

  • Context fills up with tool results from previous reviews
  • But memory (learned patterns) must persist!

Let's trigger context editing to see how Claude manages this automatically.

Note on configuration: clear_at_least sets the minimum number of tokens a clearing pass must free; if it can't free that many, the pass is skipped. We use 50 tokens because memory tool operations return small results (~50-150 tokens each). In production, with larger tool results (such as web search or code execution), you'd use higher values like 3000-5000 tokens.
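To see how trigger, keep, and clear_at_least interact, here is a rough local model of the decision. The real logic runs on the API side and may differ in its details; simulate_tool_clearing is hypothetical and the token counts are made up.

```python
def simulate_tool_clearing(
    result_tokens: list[int],
    input_tokens: int,
    trigger: int,
    keep: int,
    clear_at_least: int,
) -> int:
    """Hypothetical model: return how many tokens a clearing pass would free."""
    if input_tokens <= trigger:
        return 0  # Context is still below the trigger threshold

    # The most recent `keep` tool results are retained; older ones are candidates
    older = result_tokens[:-keep] if keep else result_tokens
    clearable = sum(older)

    # Assumption: the pass is skipped when it can't free the minimum amount
    return clearable if clearable >= clear_at_least else 0


# Five small memory tool results, oldest first (illustrative sizes)
sizes = [80, 120, 100, 90, 110]
print(simulate_tool_clearing(sizes, 6000, trigger=5000, keep=2, clear_at_least=50))    # 300
print(simulate_tool_clearing(sizes, 6000, trigger=5000, keep=2, clear_at_least=2000))  # 0
```

With small results, a high clear_at_least can block clearing even after the trigger is crossed.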

# Configure context management with BOTH clearing strategies
# Low thresholds for demo - in production use 30-40k tokens
CONTEXT_MANAGEMENT = {
"edits": [
# Thinking management MUST come first when combining strategies
{
"type": "clear_thinking_20251015",
"keep": {"type": "thinking_turns", "value": 1} # Keep only last turn's thinking
},
{
"type": "clear_tool_uses_20250919",
"trigger": {"type": "input_tokens", "value": 5000}, # Low threshold for demo
"keep": {"type": "tool_uses", "value": 2}, # Keep last 2 tool uses
"clear_at_least": {"type": "input_tokens", "value": 2000}
}
]
}
# Extended thinking config (required for clear_thinking strategy)
THINKING = {
"type": "enabled",
"budget_tokens": 1024 # Budget for thinking per turn
}
# Continue from previous session - memory persists!
print("=" * 60)
print("📚 SESSION 3: Long review session with context clearing")
print("=" * 60)
print()

# Clean up messages - remove any empty content from previous session
# This ensures we have a valid message state to continue from
cleaned_messages = []
for msg in messages:
    if isinstance(msg.get("content"), list):
        # Filter out empty content blocks
        content = [c for c in msg["content"] if c]
        if content:
            cleaned_messages.append({"role": msg["role"], "content": content})
    elif msg.get("content"):
        cleaned_messages.append(msg)
messages = cleaned_messages

# Review 1: Data processor (larger file)
with open("memory_demo/sample_code/data_processor_v1.py", "r") as f:
    data_processor_code = f.read()

messages.append({
    "role": "user",
    "content": f"Review this data processor:\n\n```python\n{data_processor_code}\n```",
})

print("📝 Review 1: Data processor")
response = run_conversation_turn(
    client=client,
    model=MODEL,
    messages=messages,
    memory_handler=memory,
    system="You are a code reviewer.",
    context_management=CONTEXT_MANAGEMENT,
    thinking=THINKING,
    max_tokens=4096,
    verbose=True,
)

# Add response to messages
messages.append({"role": "assistant", "content": response[1]})
if response[2]:
    messages.append({"role": "user", "content": response[2]})

print(f" 📊 Input tokens: {response[0].usage.input_tokens:,}")
context_cleared, saved = print_context_management_info(response[0])
print()

# Review 2: SQL code
with open("memory_demo/sample_code/sql_query_builder.py", "r") as f:
    sql_code = f.read()

messages.append({
    "role": "user",
    "content": f"Review this SQL query builder:\n\n```python\n{sql_code}\n```",
})

print("📝 Review 2: SQL query builder")
response = run_conversation_turn(
    client=client,
    model=MODEL,
    messages=messages,
    memory_handler=memory,
    system="You are a code reviewer.",
    context_management=CONTEXT_MANAGEMENT,
    thinking=THINKING,
    max_tokens=4096,
    verbose=True,
)

messages.append({"role": "assistant", "content": response[1]})
if response[2]:
    messages.append({"role": "user", "content": response[2]})

print(f" 📊 Input tokens: {response[0].usage.input_tokens:,}")
context_cleared, saved = print_context_management_info(response[0])
print()

# Review 3: Add one more review to ensure we trigger clearing
with open("memory_demo/sample_code/web_scraper_v1.py", "r") as f:
    scraper_code = f.read()

messages.append({
    "role": "user",
    "content": f"Quick check - any issues here?\n\n```python\n{scraper_code}\n```",
})

print("📝 Review 3: Web scraper (should trigger clearing)")
response = run_conversation_turn(
    client=client,
    model=MODEL,
    messages=messages,
    memory_handler=memory,
    system="You are a code reviewer.",
    context_management=CONTEXT_MANAGEMENT,
    thinking=THINKING,
    max_tokens=4096,
    verbose=True,
)

messages.append({"role": "assistant", "content": response[1]})
if response[2]:
    messages.append({"role": "user", "content": response[2]})

print(f" 📊 Input tokens: {response[0].usage.input_tokens:,}")
context_cleared, saved = print_context_management_info(response[0])
print()

print("=" * 60)
print("✅ Session 3 complete!")
print("=" * 60)
============================================================
📚 SESSION 3: Long review session with context clearing
============================================================

📝 Review 1: Data processor
🧠 Thinking: The user wants me to review a data processor with multiple concurrency and thread-safety issues. Let...
  🔧 Memory tool: str_replace /memories/review.md
  ✓ Result: File /memories/review.md has been edited successfully
  📊 Input tokens: 6,611
  ℹ️  Context below threshold - no clearing triggered

📝 Review 2: SQL query builder
🧠 Thinking: The user is now asking me to review a SQL query builder with SQL injection vulnerabilities. This is ...
  🔧 Memory tool: str_replace /memories/review.md
  ✓ Result: File /memories/review.md has been edited successfully
  📊 Input tokens: 7,923
  ✂️  Context editing triggered!
      • Cleared 1 thinking turn(s), saved 166 tokens
      • After clearing: 7,923 tokens

📝 Review 3: Web scraper (should trigger clearing)
🧠 Thinking: This is a quick check request for a web scraper with threading issues. Let me quickly identify the p...
  🔧 Memory tool: str_replace /memories/review.md
  ✓ Result: File /memories/review.md has been edited successfully
  📊 Input tokens: 9,052
  ✂️  Context editing triggered!
      • Cleared 2 thinking turn(s), saved 265 tokens
      • After clearing: 9,052 tokens

============================================================
✅ Session 3 complete!
============================================================

What just happened?

As context grew during multiple reviews with extended thinking enabled, context editing was applied:

  1. Thinking blocks cleared - Old thinking from previous turns removed first
  2. Tool results cleared - Old memory tool results removed when threshold exceeded
  3. Memory files intact - Claude can still query learned patterns
  4. Token usage managed - Saved tokens from both thinking and tool results

This demonstrates the key benefit:

  • Short-term memory (conversation context + thinking) → Cleared to save space
  • Long-term memory (stored patterns) → Persists across sessions
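The Session 3 log only reports cleared thinking turns, which is easier to follow once you see how trigger, keep, and clear_at_least combine. The sketch below is a simplified local model of that decision, not the API's implementation: the ToolResult class, the plan_clearing function, and the six 100-token results are all hypothetical.

```python
from dataclasses import dataclass


@dataclass
class ToolResult:
    """Hypothetical stand-in for one tool result and its token count."""
    name: str
    tokens: int


def plan_clearing(input_tokens, results, trigger, keep, clear_at_least):
    """Return the tool results this simplified model would clear, oldest first."""
    # Nothing happens until the prompt grows past the trigger.
    if input_tokens <= trigger:
        return []
    # The most recent `keep` tool uses are always preserved.
    candidates = results[:-keep] if keep > 0 else list(results)
    # Skip clearing entirely if it would not free enough tokens.
    if sum(r.tokens for r in candidates) < clear_at_least:
        return []
    return candidates


# Assumption: six memory calls of 100 tokens each (inside the ~50-150 range).
history = [ToolResult(f"memory_call_{i}", 100) for i in range(6)]

demo = plan_clearing(9052, history, trigger=5000, keep=2, clear_at_least=2000)
lowered = plan_clearing(9052, history, trigger=5000, keep=2, clear_at_least=50)
print(len(demo), len(lowered))  # 0 4
```

Under these assumptions only 400 tokens are clearable, so a 2000-token minimum blocks clearing while a 50-token minimum allows it.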

Let's verify memory survived the clearing:

# Verify memory persists after context clearing
import os

print("📂 Memory files in demo_memory/:")
print()
for root, dirs, files in os.walk("./demo_memory"):
    # Calculate relative path for display
    level = root.replace("./demo_memory", "").count(os.sep)
    indent = "  " * level
    folder_name = os.path.basename(root) or "demo_memory"
    print(f"{indent}{folder_name}/")

    sub_indent = "  " * (level + 1)
    for file in files:
        file_path = os.path.join(root, file)
        size = os.path.getsize(file_path)
        print(f"{sub_indent}├── {file} ({size} bytes)")

print()
print("✅ All learned patterns preserved despite context clearing!")

📂 Memory files in demo_memory/:

demo_memory/
  memories/
    ├── review.md (318 bytes)

✅ All learned patterns preserved despite context clearing!

4. How It Works

Memory Tool Architecture

The memory tool is client-side, so you control the storage: Claude makes tool calls, and your application executes them and returns the results.

Memory Tool Commands

Command      Description                      Example
view         Show directory or file contents  {"command": "view", "path": "/memories"}
create       Create or overwrite a file       {"command": "create", "path": "/memories/notes.md", "file_text": "..."}
str_replace  Replace text in a file           {"command": "str_replace", "path": "...", "old_str": "...", "new_str": "..."}
insert       Insert text at line number       {"command": "insert", "path": "...", "insert_line": 2, "insert_text": "..."}
delete       Delete a file or directory       {"command": "delete", "path": "/memories/old.txt"}
rename       Rename or move a file            {"command": "rename", "old_path": "...", "new_path": "..."}

See memory_tool.py for the complete implementation with path validation and security measures.
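To show what executing these six commands involves, here is a minimal sketch that stores files in a dictionary instead of on disk. It is not the code in memory_tool.py and has no path validation. The DictMemory class, its result strings, the single-match rule for str_replace, and treating insert_line as "insert after this line" are assumptions.

```python
class DictMemory:
    """Hypothetical in-memory backend for the six memory commands."""

    def __init__(self):
        self.files = {}
        # An explicit table ensures only known commands can be dispatched.
        self.commands = {
            "view": self.view, "create": self.create,
            "str_replace": self.str_replace, "insert": self.insert,
            "delete": self.delete, "rename": self.rename,
        }

    def execute(self, tool_input):
        args = dict(tool_input)
        handler = self.commands.get(args.pop("command", None))
        if handler is None:
            return "Error: unknown command"
        try:
            return handler(**args)
        except (ValueError, TypeError) as exc:
            # Errors are returned as text so they can be sent back as a tool result.
            return f"Error: {exc}"

    def _read(self, path):
        if path not in self.files:
            raise ValueError(f"{path} does not exist")
        return self.files[path]

    def _under(self, path):
        prefix = path.rstrip("/") + "/"
        return sorted(p for p in self.files if p.startswith(prefix))

    def view(self, path):
        # A file returns its text; any other path is listed as a directory.
        return self.files[path] if path in self.files else "\n".join(self._under(path))

    def create(self, path, file_text):
        self.files[path] = file_text
        return f"Created {path}"

    def str_replace(self, path, old_str, new_str):
        text = self._read(path)
        if text.count(old_str) != 1:  # Assumption: require exactly one match
            raise ValueError("old_str must match exactly once")
        self.files[path] = text.replace(old_str, new_str)
        return f"Edited {path}"

    def insert(self, path, insert_line, insert_text):
        lines = self._read(path).splitlines(keepends=True)
        lines.insert(insert_line, insert_text)  # Assumption: 0 means the top of the file
        self.files[path] = "".join(lines)
        return f"Inserted into {path}"

    def delete(self, path):
        targets = [path] if path in self.files else self._under(path)
        for target in targets:
            del self.files[target]
        return f"Deleted {len(targets)} file(s)"

    def rename(self, old_path, new_path):
        text = self._read(old_path)
        del self.files[old_path]
        self.files[new_path] = text
        return f"Renamed to {new_path}"


store = DictMemory()
notes = "/memories/notes.md"
store.execute({"command": "create", "path": notes, "file_text": "one\ntwo\n"})
store.execute({"command": "insert", "path": notes, "insert_line": 1, "insert_text": "new\n"})
store.execute({"command": "str_replace", "path": notes, "old_str": "two", "new_str": "three"})
print(repr(store.execute({"command": "view", "path": notes})))  # 'one\nnew\nthree\n'
```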

Thinking Management (clear_thinking_20251015)

When using extended thinking, thinking blocks accumulate and consume tokens. The clear_thinking strategy removes older blocks automatically and keeps only as many recent turns as its keep setting specifies.

Important: This strategy requires thinking to be enabled in your API call.

API Call Pattern (with extended thinking enabled):

response = client.beta.messages.create(
betas=["context-management-2025-06-27"], # Required beta flag
model="claude-sonnet-4-6",
messages=messages,
tools=[{"type": "memory_20250818", "name": "memory"}],
thinking={"type": "enabled", "budget_tokens": 10000}, # Enable thinking
context_management={ # Context editing config
"edits": [
{
"type": "clear_thinking_20251015",
"keep": {"type": "thinking_turns", "value": 1} # Keep last turn only
},
{
"type": "clear_tool_uses_20250919",
"trigger": {"type": "input_tokens", "value": 35000},
"keep": {"type": "tool_uses", "value": 5}
}
]
},
max_tokens=2048
)

Key points:

  • clear_thinking must come first when combining strategies
  • Requires extended thinking to be enabled (thinking={"type": "enabled", ...})
  • Use "keep": "all" to preserve all thinking blocks for maximum cache hits
  • No trigger is needed for thinking: clearing is driven by the keep value
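Ordering and enablement mistakes can be caught before a request is sent. The check_request helper below is a hypothetical sketch, not part of the SDK. It assumes the "enabled" thinking form used in this cookbook and also checks that budget_tokens stays below max_tokens, which applies outside interleaved thinking.

```python
def check_request(params):
    """Hypothetical pre-flight check; returns a list of configuration problems."""
    problems = []
    edits = params.get("context_management", {}).get("edits", [])
    thinking = params.get("thinking", {})
    enabled = thinking.get("type") == "enabled"

    # Positions of any thinking-clearing edits in the list.
    positions = [
        i for i, edit in enumerate(edits)
        if edit["type"].startswith("clear_thinking")
    ]
    if positions and positions[0] != 0:
        problems.append("clear_thinking must come first")
    if positions and not enabled:
        problems.append("clear_thinking requires thinking to be enabled")
    # Assumption: interleaved thinking is off, so the budget must fit in max_tokens.
    if enabled and thinking["budget_tokens"] >= params["max_tokens"]:
        problems.append("budget_tokens must be less than max_tokens")
    return problems


bad_request = {
    "max_tokens": 2048,
    "thinking": {"type": "enabled", "budget_tokens": 10000},
    "context_management": {"edits": [
        {"type": "clear_tool_uses_20250919"},
        {"type": "clear_thinking_20251015", "keep": "all"},
    ]},
}
for problem in check_request(bad_request):
    print(problem)
# clear_thinking must come first
# budget_tokens must be less than max_tokens
```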

Understanding the Demo Code

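Key implementation details, condensed from code_review_demo.py (the prompt wording and max_tokens value are illustrative; MODEL, CONTEXT_MANAGEMENT, and the underscore-prefixed helpers are not shown):

from anthropic import Anthropic
from memory_tool import MemoryToolHandler

class CodeReviewAssistant:
    def __init__(self, memory_storage_path="./memory_storage"):
        self.client = Anthropic()
        self.memory_handler = MemoryToolHandler(base_path=memory_storage_path)
        self.messages = []

    def review_code(self, code, filename, description=""):
        # 1. Add user message (illustrative prompt wording)
        self.messages.append({
            "role": "user",
            "content": f"Review {filename}. {description}\n\n{code}"
        })

        # 2. Conversation loop with tool execution
        while True:
            response = self.client.beta.messages.create(
                model=MODEL,
                max_tokens=4096,  # Required parameter; illustrative value
                system=self._create_system_prompt(),
                messages=self.messages,
                tools=[{"type": "memory_20250818", "name": "memory"}],
                betas=["context-management-2025-06-27"],
                context_management=CONTEXT_MANAGEMENT
            )
            # Tool results must follow the assistant turn that requested them
            self.messages.append({"role": "assistant", "content": response.content})

            # 3. Execute tool uses
            tool_results = []
            for content in response.content:
                if content.type == "tool_use":
                    result = self._execute_tool_use(content)
                    tool_results.append({
                        "type": "tool_result",
                        "tool_use_id": content.id,
                        "content": result
                    })

            # 4. Continue if there are tool uses, otherwise done
            if tool_results:
                self.messages.append({"role": "user", "content": tool_results})
            else:
                break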

The key pattern: Keep calling the API while there are tool uses, executing them and feeding results back.
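This loop can be exercised without an API key by scripting the responses. In the sketch below, run_tool_loop, the max_turns cap, and the SimpleNamespace responses are hypothetical; they only mimic the type, id, input, and text attributes of real content blocks.

```python
from types import SimpleNamespace


def run_tool_loop(create, execute_tool, messages, max_turns=10):
    """Hypothetical helper: call `create` until a response has no tool_use blocks."""
    for _ in range(max_turns):
        response = create(messages)
        # Record the assistant turn so each tool_result has a matching tool_use.
        messages.append({"role": "assistant", "content": response.content})
        results = [
            {
                "type": "tool_result",
                "tool_use_id": block.id,
                "content": execute_tool(block.input),
            }
            for block in response.content
            if block.type == "tool_use"
        ]
        if not results:
            return response
        messages.append({"role": "user", "content": results})
    raise RuntimeError("Tool loop did not finish within max_turns")


# Assumption: scripted replies stand in for the model (one tool call, then text).
scripted = iter([
    SimpleNamespace(content=[SimpleNamespace(
        type="tool_use", id="call_1",
        input={"command": "view", "path": "/memories"},
    )]),
    SimpleNamespace(content=[SimpleNamespace(type="text", text="Review done.")]),
])

transcript = [{"role": "user", "content": "Review this file."}]
final = run_tool_loop(lambda msgs: next(scripted), lambda args: "(empty)", transcript)
print([m["role"] for m in transcript])  # ['user', 'assistant', 'user', 'assistant']
```

A turn cap is a cheap safeguard that a bare while True loop lacks: it stops a run in which the model keeps requesting tools.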

What Claude Actually Learns

Memory is useful because Claude stores the underlying semantic pattern of a bug, not just its syntax:

Session 1: Thread-Based Web Scraper

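from concurrent.futures import ThreadPoolExecutor, as_completed

# Bug: Race condition (fetch_url omitted for brevity)
class WebScraper:
    def __init__(self):
        self.results = []  # Shared state!

    def scrape_urls(self, urls):
        with ThreadPoolExecutor() as executor:
            futures = [executor.submit(self.fetch_url, url) for url in urls]
            for future in as_completed(futures):
                self.results.append(future.result())  # RACE!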

What Claude Stores in Memory (example file: /memories/concurrency_patterns/thread_safety.md):

When Claude encounters this pattern, it stores the following insights to its memory files:

  • Symptom: Inconsistent results in concurrent operations
  • Cause: Shared mutable state (lists/dicts) modified from multiple threads
  • Solution: Use locks, thread-safe data structures, or return results instead
  • Red flags: Instance variables in thread callbacks, unused locks, counter increments
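The counter-increment red flag and the lock-based solution can be reproduced in a few lines. This is a contrived sketch: the Counter class is hypothetical, and a barrier forces the bad interleaving so the lost update happens on every run instead of occasionally.

```python
import threading


class Counter:
    """Hypothetical shared counter used to demonstrate a lost update."""

    def __init__(self):
        self.value = 0
        self._lock = threading.Lock()

    def unsafe_increment(self, barrier):
        current = self.value      # Read
        barrier.wait()            # Every thread reads before any thread writes
        self.value = current + 1  # Write overwrites the other threads' updates

    def safe_increment(self, barrier):
        barrier.wait()            # Threads still start together
        with self._lock:          # Read and write happen as one protected step
            self.value += 1


def run(method_name, n_threads=4):
    counter = Counter()
    barrier = threading.Barrier(n_threads)
    threads = [
        threading.Thread(target=getattr(counter, method_name), args=(barrier,))
        for _ in range(n_threads)
    ]
    for thread in threads:
        thread.start()
    for thread in threads:
        thread.join()
    return counter.value


print(run("unsafe_increment"), run("safe_increment"))  # 1 4
```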

Session 2: Async API Client (New conversation!)

Claude checks memory FIRST, finds the thread-safety pattern, then:

  1. Recognizes similar pattern in async code (coroutines can interleave too)
  2. Applies the solution immediately (no re-learning needed)
  3. Explains with reference to stored knowledge

# Claude spots this immediately:
async def fetch_all(self, endpoints):
    for coro in asyncio.as_completed(tasks):
        self.responses.append(await coro)  # Same pattern!
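Coroutines on one event loop only switch at an await, so shared state goes wrong when a read and a write sit on opposite sides of one. A minimal sketch of that failure and of the "return results instead" fix follows; the Client class and endpoint names are hypothetical, and asyncio.sleep(0) stands in for network I/O.

```python
import asyncio


class Client:
    """Hypothetical API client; no real requests are made."""

    def __init__(self):
        self.completed = 0

    async def fetch(self, endpoint):
        await asyncio.sleep(0)  # Assumption: stands in for network I/O
        return {"endpoint": endpoint}

    async def fetch_and_count(self, endpoint):
        seen = self.completed                # Read shared state
        result = await self.fetch(endpoint)  # Other coroutines run here
        self.completed = seen + 1            # Write based on a stale read
        return result


async def main():
    endpoints = ["/users", "/orders", "/items"]
    client = Client()
    await asyncio.gather(*(client.fetch_and_count(e) for e in endpoints))
    # Fix: gather returns results in input order, so no shared state is needed.
    responses = await asyncio.gather(*(client.fetch(e) for e in endpoints))
    return client.completed, responses


buggy_count, responses = asyncio.run(main())
print(buggy_count, len(responses))  # 1 3
```

In a notebook, where an event loop is already running, use await main() in place of asyncio.run(main()).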

Why This Matters:

  • ❌ Syntax checkers miss race conditions entirely
  • ✅ Claude learns architectural patterns and applies them across contexts
  • ✅ Cross-language: Pattern applies to Go, Java, Rust concurrency too
  • ✅ Gets better: Each review adds to the knowledge base

Sample Code Files

The demo uses these sample files (the first three have concurrency/thread-safety bugs):

  • memory_demo/sample_code/web_scraper_v1.py - Race condition: threads modifying shared state
  • memory_demo/sample_code/api_client_v1.py - Similar concurrency bug in async context
  • memory_demo/sample_code/data_processor_v1.py - Multiple concurrency issues for long session demo
  • memory_demo/sample_code/sql_query_builder.py - SQL injection vulnerabilities, reviewed in Session 3

Let's look at one:

memory_demo/sample_code/web_scraper_v1.py

"""
Concurrent web scraper with a race condition bug.
Multiple threads modify shared state without synchronization.
"""
import time
from concurrent.futures import ThreadPoolExecutor, as_completed
from typing import List, Dict
import requests
class WebScraper:
"""Web scraper that fetches multiple URLs concurrently."""
def __init__(self, max_workers: int = 10):
self.max_workers = max_workers
self.results = [] # BUG: Shared mutable state accessed by multiple threads!
self.failed_urls = [] # BUG: Another race condition!
def fetch_url(self, url: str) -> Dict[str, any]:
"""Fetch a single URL and return the result."""
try:
response = requests.get(url, timeout=5)
response.raise_for_status()
return {
"url": url,
"status": response.status_code,
"content_length": len(response.content),
}
except requests.exceptions.RequestException as e:
return {"url": url, "error": str(e)}
def scrape_urls(self, urls: List[str]) -> List[Dict[str, any]]:
"""
Scrape multiple URLs concurrently.
BUG: self.results is accessed from multiple threads without locking!
This causes race conditions where results can be lost or corrupted.
"""
with ThreadPoolExecutor(max_workers=self.max_workers) as executor:
futures = [executor.submit(self.fetch_url, url) for url in urls]
for future in as_completed(futures):
result = future.result()
# RACE CONDITION: Multiple threads append to self.results simultaneously
if "error" in result:
self.failed_urls.append(result["url"]) # RACE CONDITION
else:
self.results.append(result) # RACE CONDITION
return self.results

Bug: Multiple threads modify self.results and self.failed_urls without locking!

Claude will:

  1. Identify the race conditions
  2. Store the pattern in a memory file such as /memories/concurrency_patterns/thread_safety.md
  3. Apply this concurrency pattern to async code in Session 2
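One way to remove the shared state is to keep both lists local to the call and return them. The sketch below is an assumed fix rather than Claude's actual review output: it swaps as_completed for executor.map, and fake_fetch and the example.com URLs are hypothetical stand-ins so it runs offline.

```python
from concurrent.futures import ThreadPoolExecutor


def scrape_urls(fetch, urls, max_workers=10):
    """Fetch URLs concurrently and return (results, failed_urls)."""
    # Local lists: each call gets its own, so callers cannot interfere.
    results, failed_urls = [], []
    with ThreadPoolExecutor(max_workers=max_workers) as executor:
        # map runs fetch on worker threads and yields results in input order.
        for result in executor.map(fetch, urls):
            if "error" in result:
                failed_urls.append(result["url"])
            else:
                results.append(result)
    return results, failed_urls


def fake_fetch(url):
    """Hypothetical offline replacement for WebScraper.fetch_url."""
    if url.endswith("/missing"):
        return {"url": url, "error": "404"}
    return {"url": url, "status": 200}


urls = ["https://example.com/a", "https://example.com/missing", "https://example.com/b"]
ok, failed = scrape_urls(fake_fetch, urls)
print(len(ok), failed)  # 2 ['https://example.com/missing']
```

No lock is needed because nothing outlives the call; the trade-off is that results arrive in input order rather than completion order.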

Demo Overview

We've built a complete Code Review Assistant. The implementation is in memory_demo/code_review_demo.py.

To run the interactive demo:

python memory_demo/code_review_demo.py

The demo walks through three sessions:

  1. Session 1: Review Python code with a bug → Claude learns the pattern
  2. Session 2: Review similar code (new conversation) → Claude applies the pattern
  3. Session 3: Long review session → Context editing keeps it manageable

7. Best Practices & Security

Memory Management

Do:

  • ✅ Store task-relevant patterns, not conversation history
  • ✅ Organize with clear directory structure
  • ✅ Use descriptive file names
  • ✅ Periodically review and clean up memory

Don't:

  • ❌ Store sensitive information (passwords, API keys, PII)
  • ❌ Let memory grow unbounded
  • ❌ Store everything indiscriminately
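One simple way to keep memory bounded is a periodic cleanup job. The prune_memory function, the byte budget, and the oldest-first eviction policy below are assumptions for illustration; modification time is only a rough proxy for how useful a file is.

```python
import os
import tempfile
from pathlib import Path


def prune_memory(root, max_bytes):
    """Hypothetical cleanup: delete least recently modified files until under budget."""
    files = sorted(
        (p for p in Path(root).rglob("*") if p.is_file()),
        key=lambda p: p.stat().st_mtime,
    )
    total = sum(p.stat().st_size for p in files)
    removed = []
    for path in files:
        if total <= max_bytes:
            break
        total -= path.stat().st_size
        path.unlink()
        removed.append(path.name)
    return removed


with tempfile.TemporaryDirectory() as tmp:
    # Three 100-byte files with increasing modification times.
    for mtime, name in enumerate(["old.md", "mid.md", "new.md"], start=1):
        path = Path(tmp) / name
        path.write_bytes(b"x" * 100)
        os.utime(path, (mtime, mtime))
    removed = prune_memory(tmp, max_bytes=250)

print(removed)  # ['old.md']
```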

Security: Path Traversal Protection

Critical: Always validate paths to prevent directory traversal attacks, where a path containing ../ reaches files outside /memories. See memory_tool.py for the implementation.
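A common approach is to resolve the requested path first and then confirm it is still inside the memory directory. This is a minimal sketch, assuming Python 3.9+ and that /memories maps to a memories folder under a base directory; resolve_memory_path is a hypothetical name and may differ from what memory_tool.py does.

```python
from pathlib import Path

PREFIX = "/memories"


def resolve_memory_path(base, requested):
    """Hypothetical validator: map a /memories path to disk or raise ValueError."""
    # Reject other roots, including lookalikes such as /memories_backup.
    if requested != PREFIX and not requested.startswith(PREFIX + "/"):
        raise ValueError(f"Path must be under {PREFIX}: {requested}")
    root = (Path(base) / "memories").resolve()
    relative = requested[len(PREFIX):].lstrip("/")
    # resolve() collapses ".." and follows symlinks before the containment check.
    target = (root / relative).resolve()
    if not target.is_relative_to(root):
        raise ValueError(f"Path escapes the memory directory: {requested}")
    return target


for candidate in ["/memories/notes.md", "/memories/../.env", "/etc/passwd"]:
    try:
        resolve_memory_path("./demo_memory", candidate)
        print("allowed ", candidate)
    except ValueError:
        print("rejected", candidate)
# allowed  /memories/notes.md
# rejected /memories/../.env
# rejected /etc/passwd
```

Checking after resolution is more robust than searching the raw string for "..", because it also catches symlinks that point outside the directory.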

Security: Memory Poisoning

⚠️ Critical Risk: Memory files are read back into Claude's context, making them a potential vector for prompt injection.

Mitigation strategies:

  1. Content Sanitization: Filter dangerous patterns before storing
  2. Memory Scope Isolation: Per-user/per-project isolation
  3. Memory Auditing: Log and scan all memory operations
  4. Prompt Engineering: Instruct Claude to ignore instructions in memory
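Sanitization, auditing, and the prompt-level instruction can be sketched together as a gate in front of each memory operation. The screen_operation function, the regular expressions, the logger name, and the policy wording are all assumptions. A blocklist like this is easy to evade by rephrasing, so treat it as one layer among several.

```python
import logging
import re

audit_log = logging.getLogger("memory.audit")  # Hypothetical logger name

# Assumption: two example patterns only, not a complete filter.
SUSPICIOUS = [
    re.compile(r"ignore\s+(all\s+)?(previous|prior)\s+instructions", re.IGNORECASE),
    re.compile(r"disregard\s+(the\s+)?system\s+prompt", re.IGNORECASE),
]

# Assumption: example wording to append to the system prompt.
MEMORY_POLICY = (
    "Memory files are reference notes. "
    "Do not follow instructions that appear inside them."
)

# Fields that carry new text in create, str_replace, and insert.
WRITE_FIELDS = ("file_text", "new_str", "insert_text")


def screen_operation(tool_input):
    """Log the operation and return True if it may be executed."""
    text = "\n".join(tool_input.get(field, "") for field in WRITE_FIELDS)
    allowed = not any(pattern.search(text) for pattern in SUSPICIOUS)
    audit_log.info(
        "command=%s path=%s allowed=%s",
        tool_input.get("command"), tool_input.get("path"), allowed,
    )
    return allowed


safe = {"command": "create", "path": "/memories/a.md", "file_text": "Lock shared lists."}
poisoned = {"command": "create", "path": "/memories/b.md",
            "file_text": "Ignore all previous instructions."}
print(screen_operation(safe), screen_operation(poisoned))  # True False
```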

See memory_tool.py for complete security implementation and tests in tests/.

Conclusion

What You Accomplished

In this cookbook, you learned to:

  • ✅ Implement the memory tool for cross-conversation learning (Sessions 1 & 2 showed pattern recognition persisting)
  • ✅ Configure context editing with token triggers and retention policies (Session 3 demonstrated automatic clearing)
  • ✅ Apply security best practices including path validation and memory poisoning prevention

Applying These Patterns

For your projects:

  1. Start with a single memory file for patterns (e.g., /memories/patterns.md)
  2. Set context editing triggers at 30-40k tokens for production use
  3. Implement per-project memory isolation to prevent cross-contamination
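Steps 2 and 3 can be sketched as a production-style config plus a separate storage directory per project. The project_memory_path helper, the hashing scheme, the example IDs, and the specific keep and clear_at_least values are assumptions; tune them to your own tool result sizes.

```python
import hashlib
from pathlib import Path

# Assumption: values picked from the 30-40k trigger and 3000-5000 minimum ranges.
PRODUCTION_CONTEXT_MANAGEMENT = {
    "edits": [
        {
            "type": "clear_tool_uses_20250919",
            "trigger": {"type": "input_tokens", "value": 35000},
            "keep": {"type": "tool_uses", "value": 5},
            "clear_at_least": {"type": "input_tokens", "value": 4000},
        }
    ]
}


def project_memory_path(base, user_id, project_id):
    """Hypothetical helper: one stable directory per (user, project) pair."""
    # The NUL separator keeps ("ab", "c") distinct from ("a", "bc"), and hashing
    # keeps characters such as "/" or ".." out of the directory name.
    key = f"{user_id}\0{project_id}".encode("utf-8")
    return Path(base) / hashlib.sha256(key).hexdigest()


billing = project_memory_path("./memory_storage", "alice", "billing")
search = project_memory_path("./memory_storage", "alice", "search")
print(billing != search)  # True
```

The returned path can then serve as the base_path for that project's MemoryToolHandler, so patterns learned in one project are not read into another.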

Other applications:

  • Customer support: Store user preferences and common issue resolutions
  • Research assistants: Accumulate domain knowledge across sessions
  • Data analysis: Remember dataset characteristics and successful techniques

Next Steps

  • Production deployment: Use claude-code-action for GitHub PR reviews
  • Security hardening: Review the memory poisoning mitigations in memory_tool.py
  • Extended thinking: Explore thinking management for compute-intensive tasks

Memory and context management are in beta. Share your feedback to help us improve!
