Claude Cookbook

Encouraging parallel tool calls with a batch tool

Use a batch tool meta-pattern to encourage Claude to make parallel tool calls in a single turn.

Anthropic
@Anthropic
Published on March 5, 2025

By default, Claude can call several tools in a single assistant turn (parallel tool use is on unless you set disable_parallel_tool_use), and current models usually do so on their own when a request clearly needs more than one tool. A model may still choose to call tools one at a time on some prompts, which costs an extra round trip per call. One way to make batching explicit is a "batch tool": a meta-tool whose only job is to wrap several invocations of your other tools, which your code then unpacks and executes together.
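
To put a rough number on that cost, here is a minimal sketch. It assumes the tool calls are independent of each other, that each tool-calling turn carries up to calls_per_turn calls, and that one final request produces the text answer. The helper requests_needed and its parameters are hypothetical names used only for illustration.

```python
def requests_needed(num_calls: int, calls_per_turn: int) -> int:
    """Hypothetical helper: count the API requests needed to finish a task.

    Assumes independent calls, up to `calls_per_turn` calls per assistant turn,
    and one last request for the final text answer.
    """
    tool_turns = -(-num_calls // calls_per_turn)  # ceiling division
    return tool_turns + 1


print(requests_needed(2, calls_per_turn=1))  # 3: one call at a time
print(requests_needed(2, calls_per_turn=2))  # 2: both calls in one turn
```

Under these assumptions the request count grows linearly with the number of calls when they arrive one at a time, and stays at two when they all arrive in one turn.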

This notebook first shows the plain multi-tool case and a loop that answers every tool_use block in a turn, then adds the batch tool so you can compare. Treat the batch tool as an optional pattern: if the model already returns all the calls you need in one turn (as it does in the recorded run below), you don't need it.

from anthropic import Anthropic

client = Anthropic()
MODEL_NAME = "claude-sonnet-5-5"

Performing a query with multiple tool calls

Recall that parallel tool calls are allowed by default. Combined with the default tool_choice of auto, this means Claude decides whether to call any of the specified tools, and may call more than one of them in a single assistant turn.
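
As a small sketch of where that setting lives, the function below builds the tool_choice value for both modes. It assumes disable_parallel_tool_use is passed as a field inside tool_choice; build_tool_choice and allow_parallel are hypothetical names.

```python
def build_tool_choice(allow_parallel: bool = True) -> dict:
    """Hypothetical helper: build the `tool_choice` argument for a request."""
    tool_choice = {"type": "auto"}  # the model decides whether to use tools
    if not allow_parallel:
        # Assumption: the flag is set inside tool_choice to opt out of parallel calls.
        tool_choice["disable_parallel_tool_use"] = True
    return tool_choice


print(build_tool_choice())  # {'type': 'auto'}
print(build_tool_choice(allow_parallel=False))
```

Turning parallel calls off can be a handy way to reproduce one-call-at-a-time behavior when testing your client code.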

Let's set Claude up with two tools, get_weather and get_time.

def get_weather(location):
    # Pretend to get the weather, and just return a fixed value.
    return f"The weather in {location} is 72 degrees and sunny."


def get_time(location):
    # Pretend to get the time, and just return a fixed value.
    return f"The time in {location} is 12:32 PM."


weather_tool = {
    "name": "get_weather",
    "description": "Gets the weather in a given location",
    "input_schema": {
        "type": "object",
        "properties": {
            "location": {
                "type": "string",
                "description": "The city and state, e.g. San Francisco, CA",
            },
        },
        "required": ["location"],
    },
}

time_tool = {
    "name": "get_time",
    "description": "Gets the time in a given location",
    "input_schema": {
        "type": "object",
        "properties": {
            "location": {
                "type": "string",
                "description": "The city and state, e.g. San Francisco, CA",
            },
        },
        "required": ["location"],
    },
}


def process_tool_call(tool_name, tool_input):
    # Route a tool call to the matching Python function.
    if tool_name == "get_weather":
        return get_weather(tool_input["location"])
    elif tool_name == "get_time":
        return get_time(tool_input["location"])
    else:
        raise ValueError(f"Unexpected tool name: {tool_name}")

Next, let's provide Claude with these tools and perform a query.

def make_query_and_print_result(messages, tools=None):
    response = client.messages.create(
        model=MODEL_NAME,
        messages=messages,
        max_tokens=1000,
        tool_choice={"type": "auto"},
        tools=tools or [weather_tool, time_tool],
    )

    for block in response.content:
        match block.type:
            case "text":
                print(block.text)
            case "tool_use":
                print(f"Tool: {block.name}({block.input})")
            case "thinking" | "redacted_thinking":
                pass  # the model may emit a leading thinking block; nothing to print
            case _:
                raise ValueError(f"Unexpected block type: {block.type}")

    return response


MESSAGES = [{"role": "user", "content": "What's the weather and time in San Francisco?"}]
response = make_query_and_print_result(MESSAGES)

Tool: get_weather({'location': 'San Francisco, CA'})
Tool: get_time({'location': 'San Francisco, CA'})

In the recorded run Claude asked for both tools in the same turn, which is the common case on current models. On other prompts or models you may get a single call here and the second one only after you return the first result, costing an extra round trip.

Either way, the right client pattern is the same: answer every tool_use block in the turn with a matching tool_result, all in one user message, then continue.

# Answer every tool_use block in the turn (there may be one or several)
tool_calls = [block for block in response.content if block.type == "tool_use"]
MESSAGES.append({"role": "assistant", "content": response.content})
MESSAGES.append(
    {
        "role": "user",
        "content": [
            {
                "type": "tool_result",
                "tool_use_id": tool_call.id,
                "content": process_tool_call(tool_call.name, tool_call.input),
            }
            for tool_call in tool_calls
        ],
    }
)
response = make_query_and_print_result(MESSAGES)

In San Francisco, CA it's 12:32 PM. The weather is sunny and 72°F.
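
In the cell above, one tool raising an exception would abort the whole list and leave every tool_use block unanswered. A minimal sketch that still answers each block is shown here, assuming failures are reported with the is_error field of a tool_result. The function names, the ids, the unknown get_tides tool, and the SimpleNamespace stand-ins for response blocks are all hypothetical.

```python
from types import SimpleNamespace


def build_tool_result_message(content, run_tool):
    """Hypothetical helper: return one user message answering every tool_use block."""
    results = []
    for block in content:
        if block.type != "tool_use":
            continue  # text and thinking blocks need no answer
        result = {"type": "tool_result", "tool_use_id": block.id}
        try:
            result["content"] = run_tool(block.name, block.input)
        except Exception as exc:
            # Assumption: report the failure to the model instead of raising.
            result["content"] = f"Error: {exc}"
            result["is_error"] = True
        results.append(result)
    return {"role": "user", "content": results}


def demo_run_tool(name, tool_input):
    # Hypothetical dispatcher that only knows get_time.
    if name == "get_time":
        return f"The time in {tool_input['location']} is 12:32 PM."
    raise ValueError(f"Unexpected tool name: {name}")


# Hypothetical stand-ins for response.content, with made-up ids.
demo_args = {"location": "San Francisco, CA"}
demo_content = [
    SimpleNamespace(type="tool_use", id="call_1", name="get_time", input=demo_args),
    SimpleNamespace(type="tool_use", id="call_2", name="get_tides", input=demo_args),
]
demo_message = build_tool_result_message(demo_content, demo_run_tool)
```

Both ids get a tool_result, so the conversation can continue even though the second call failed.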

With both results returned together, Claude answers in a single follow-up. If your run produced the calls one at a time instead, you paid for an extra request/response cycle: that sequential "back and forth" is what the batch tool below is designed to discourage.
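
Since you can't know in advance whether the calls will arrive together, it helps to repeat the request until a turn contains no tool_use blocks. This is a minimal sketch of such a loop, run against scripted replies instead of the real API so the request counts can be compared offline. The names run_until_done, scripted, send, and max_requests, along with the ids and canned replies, are hypothetical.

```python
from types import SimpleNamespace


def run_until_done(send, messages, run_tool, max_requests=10):
    """Hypothetical loop: return (final reply, number of requests made)."""
    for count in range(1, max_requests + 1):
        reply = send(messages)
        calls = [block for block in reply.content if block.type == "tool_use"]
        if not calls:
            return reply, count  # no tool calls left, so this is the answer
        messages.append({"role": "assistant", "content": reply.content})
        messages.append(
            {
                "role": "user",
                "content": [
                    {
                        "type": "tool_result",
                        "tool_use_id": call.id,
                        "content": run_tool(call.name, call.input),
                    }
                    for call in calls
                ],
            }
        )
    raise RuntimeError("Model was still calling tools after max_requests")


def scripted(turns):
    # Hypothetical stand-in for the API: ignores the messages, replays canned turns.
    remaining = iter(turns)
    return lambda messages: SimpleNamespace(content=next(remaining))


weather_call = SimpleNamespace(type="tool_use", id="call_1", name="get_weather", input={})
time_call = SimpleNamespace(type="tool_use", id="call_2", name="get_time", input={})
answer = SimpleNamespace(type="text", text="Done.")


def echo_tool(name, tool_input):
    return f"ran {name}"  # placeholder result


_, sequential = run_until_done(scripted([[weather_call], [time_call], [answer]]), [], echo_tool)
_, parallel = run_until_done(scripted([[weather_call, time_call], [answer]]), [], echo_tool)
print(sequential, parallel)  # 3 2
```

To try it against the API, you could pass make_query_and_print_result as send and process_tool_call as run_tool. The max_requests cap keeps a misbehaving conversation from looping forever.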

Introducing a batch tool

Let's introduce a batch_tool that Claude can use to combine multiple tool calls into one.

import json
batch_tool = {
"name": "batch_tool",
"description": "Invoke multiple other tool calls simultaneously",
"input_schema": {
"type": "object",
"properties": {
"invocations": {
"type": "array",
"description": "The tool calls to invoke",
"items": {
"types": "object",
"properties": {
"name": {
"types": "string",
"description": "The name of the tool to invoke",
},
"arguments": {
"types": "string",
"description": "The arguments to the tool",
},
},
"required": ["name", "arguments"],
},
}
},
"required": ["invocations"],
},
}
def process_tool_with_maybe_batch(tool_name, tool_input):
if tool_name == "batch_tool":
results = []
for invocation in tool_input["invocations"]:
results.append(
process_tool_call(invocation["name"], json.loads(invocation["arguments"]))
)
return "\n".join(results)
else:
return process_tool_call(tool_name, tool_input)
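
Note that process_tool_with_maybe_batch saves round trips to the API but still runs the wrapped invocations one after another. If your tools are I/O-bound, independent, and thread-safe (all assumptions here), one option is to swap the loop for a thread pool. In this sketch run_batch_concurrently, demo_batch_tool_runner, max_workers, and the sample payload are hypothetical.

```python
import json
from concurrent.futures import ThreadPoolExecutor


def run_batch_concurrently(tool_input, run_tool, max_workers=4):
    """Hypothetical variant: run batch_tool invocations in a thread pool.

    Assumes the invocations are independent and run_tool is thread-safe.
    """

    def run_one(invocation):
        # "arguments" arrives as a JSON-encoded string, so decode it first.
        return run_tool(invocation["name"], json.loads(invocation["arguments"]))

    with ThreadPoolExecutor(max_workers=max_workers) as pool:
        # Executor.map yields results in input order, not completion order.
        return "\n".join(pool.map(run_one, tool_input["invocations"]))


def demo_batch_tool_runner(name, args):
    return f"{name}: {args['location']}"  # placeholder result


# Hypothetical batch_tool input matching the schema.
demo_batch_input = {
    "invocations": [
        {"name": "get_weather", "arguments": json.dumps({"location": "San Francisco, CA"})},
        {"name": "get_time", "arguments": json.dumps({"location": "San Francisco, CA"})},
    ]
}
print(run_batch_concurrently(demo_batch_input, demo_batch_tool_runner))
# get_weather: San Francisco, CA
# get_time: San Francisco, CA
```

Keeping the results in input order matters because the whole batch is returned as a single string, and position is what ties each line to its invocation.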

Now let's give Claude the existing weather and time tools along with the new batch tool, and repeat the query that needs both the weather and the time.

MESSAGES = [{"role": "user", "content": "What's the weather and time in San Francisco?"}]
response = make_query_and_print_result(MESSAGES, tools=[weather_tool, time_tool, batch_tool])

Tool: get_weather({'location': 'San Francisco, CA'})
Tool: get_time({'location': 'San Francisco, CA'})

With the batch tool available, Claude can either wrap the calls in a single batch_tool invocation or, as in the recorded run, simply call get_weather and get_time in parallel directly. Both give you every call in one turn. The code below handles either shape, using process_tool_with_maybe_batch to unpack batch_tool invocations when they appear.

# Answer every tool_use block in the turn; batch_tool invocations are unpacked by the helper
tool_calls = [block for block in response.content if block.type == "tool_use"]
MESSAGES.append({"role": "assistant", "content": response.content})
MESSAGES.append(
{
"role": "user",
"content": [
{
"type": "tool_result",
"tool_use_id": tool_call.id,
"content": process_tool_with_maybe_batch(tool_call.name, tool_call.input),
}
for tool_call in tool_calls
],
}
)
response = make_query_and_print_result(MESSAGES)
In San Francisco, CA, it's 12:32 PM, and the weather is sunny and 72°F.
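
Since the recorded run never used batch_tool, a small offline sketch can show that the two shapes carry the same underlying calls. It flattens a turn into (name, arguments) pairs, which may be useful for logging or for comparing runs. The helper flatten_tool_calls, the ids, and the SimpleNamespace stand-ins for response blocks are hypothetical.

```python
import json
from types import SimpleNamespace


def flatten_tool_calls(content):
    """Hypothetical helper: list the (name, arguments) pairs requested in a turn."""
    calls = []
    for block in content:
        if block.type != "tool_use":
            continue
        if block.name == "batch_tool":
            # One tool_use block wrapping several JSON-encoded invocations.
            calls.extend(
                (invocation["name"], json.loads(invocation["arguments"]))
                for invocation in block.input["invocations"]
            )
        else:
            calls.append((block.name, block.input))
    return calls


sf = {"location": "San Francisco, CA"}

# Hypothetical turn with two direct, parallel calls.
direct_turn = [
    SimpleNamespace(type="tool_use", id="call_1", name="get_weather", input=sf),
    SimpleNamespace(type="tool_use", id="call_2", name="get_time", input=sf),
]

# Hypothetical turn with the same calls wrapped in one batch_tool block.
batched_turn = [
    SimpleNamespace(
        type="tool_use",
        id="call_3",
        name="batch_tool",
        input={
            "invocations": [
                {"name": "get_weather", "arguments": json.dumps(sf)},
                {"name": "get_time", "arguments": json.dumps(sf)},
            ]
        },
    )
]

print(flatten_tool_calls(direct_turn) == flatten_tool_calls(batched_turn))  # True
```

The reply still differs: the direct turn needs two tool_result blocks (one per id), while the batched turn has a single id and gets one tool_result holding both outputs.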