Claude Cookbook

Programmatic tool calling (PTC)

Reduce latency and token consumption by letting Claude write code that calls tools programmatically in the code execution environment.

Pedram Navid
@PedramNavid
Published on November 24, 2025

Programmatic Tool Calling (PTC) with the Claude API

Programmatic Tool Calling (PTC) lets Claude write code that calls tools from within the Code Execution environment, rather than making a round trip through the model for each tool invocation. This substantially reduces end-to-end latency when a task needs multiple tool calls. It can also dramatically reduce token consumption, because the model's code can remove irrelevant data before it reaches the context window (for example, by grepping for key information within large and noisy files).
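
To make the filtering idea concrete, here is a minimal sketch of the kind of code a model might write. The log contents and the grep helper are hypothetical and exist only for illustration.

```python
import re

# Hypothetical noisy tool output: 1,000 routine lines plus two relevant ones
noisy_log = "\n".join(
    [f"INFO request {i} completed" for i in range(500)]
    + ["ERROR payment gateway timeout"]
    + [f"INFO request {i} completed" for i in range(500, 1000)]
    + ["ERROR receipt upload failed"]
)


def grep(text: str, pattern: str) -> str:
    """Hypothetical helper: keep only the lines that match the regular expression."""
    regex = re.compile(pattern)
    return "\n".join(line for line in text.splitlines() if regex.search(line))


# Only this filtered text would need to be shown to the model
filtered = grep(noisy_log, r"^ERROR")
print(filtered)
print(f"Kept {len(filtered):,} of {len(noisy_log):,} characters")
```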

PTC is especially useful with third-party APIs and tools that you cannot modify directly: Claude can write code that trims their responses in the Code Execution environment, so less data enters the context window.
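
For example, if a vendor endpoint always returns verbose records, code can keep just the fields a question needs. This is a rough sketch; vendor_list_orders, its fields, and select_fields are all hypothetical.

```python
import json


def vendor_list_orders() -> str:
    """Hypothetical third-party call whose verbose output we cannot change."""
    return json.dumps(
        [
            {"id": n, "total": 10 * n, "audit_trail": ["created", "reviewed"], "notes": "x" * 200}
            for n in range(1, 4)
        ]
    )


def select_fields(raw_json: str, fields: tuple[str, ...]) -> list[dict]:
    """Hypothetical helper: parse a JSON array and keep only the requested keys."""
    return [{key: record[key] for key in fields} for record in json.loads(raw_json)]


slim = select_fields(vendor_list_orders(), ("id", "total"))
print(slim)  # [{'id': 1, 'total': 10}, {'id': 2, 'total': 20}, {'id': 3, 'total': 30}]
```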

In this cookbook, we will work with a mock API for team expense management. The API is designed to require multiple invocations and to return large results, which helps illustrate the benefits of Programmatic Tool Calling.

By the end of this cookbook, you'll be able to:

  • Understand the difference between regular tool calling and programmatic tool calling (PTC)
  • Write agents that leverage PTC

Prerequisites

Before following this guide, ensure you have:

Required Knowledge

  • Python fundamentals - comfortable with async/await, functions, and basic data structures
  • Basic understanding of agentic patterns and tool calling

Required Tools

  • Python 3.11 or higher
  • Anthropic API key
  • Anthropic Python SDK >= 0.72

Setup

First, install the required dependencies:

# %pip install -r requirements.txt

Note: Ensure your .env file contains:

ANTHROPIC_API_KEY=your_key_here

Load your environment variables and configure the client. We also load a helper utility to visualize Claude message responses.

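from dotenv import load_dotenv
from utils.visualize import visualize

# Read ANTHROPIC_API_KEY from the .env file into the environment
load_dotenv()

MODEL = "claude-sonnet-4-6"

# Helper that renders each captured Claude response
viz = visualize(auto_show=True)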
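
It can be convenient to fail early if the key did not load. One possible check is sketched here; require_env is a hypothetical helper, not part of the SDK or this cookbook's utilities.

```python
import os


def require_env(name: str) -> str:
    """Hypothetical helper: return an environment variable or raise if it is unset."""
    value = os.environ.get(name, "").strip()
    # Treat the placeholder from the sample .env file as missing too
    if not value or value == "your_key_here":
        raise RuntimeError(f"{name} is not set; add it to your .env file")
    return value
```

Calling require_env("ANTHROPIC_API_KEY") right after load_dotenv() surfaces a missing key before the first API request.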

Understanding the Third-Party API

In utils/team_expense_api.py, there are three functions defined: get_team_members, get_expenses, and get_custom_budget. The get_team_members function allows us to retrieve all employees in a given department with their role, level, and contact information. The get_expenses function returns all expense line items for an employee in a specific quarter—this can be several hundred records per employee, with each record containing extensive metadata including receipt URLs, approval chains, merchant details, and more. The get_custom_budget function checks if a specific employee has a custom travel budget exception (otherwise they use the standard $5,000 quarterly limit).
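
All three functions return JSON strings, but not the same shape. The stand-ins sketched here are hypothetical (hence the fake_ prefix) and include only a few of the fields named in the tool descriptions; the real module returns much more metadata.

```python
import json


def fake_get_team_members(department: str) -> str:
    """Hypothetical stand-in: returns a JSON array of people."""
    return json.dumps([{"id": "ENG001", "name": "Alice"}])


def fake_get_expenses(employee_id: str, quarter: str) -> str:
    """Hypothetical stand-in: returns a JSON array of line items."""
    item = {
        "expense_id": f"{employee_id}_{quarter}_001",
        "amount": 1250.50,
        "category": "travel",
        "status": "approved",
    }
    return json.dumps([item])


def fake_get_custom_budget(user_id: str) -> str:
    """Hypothetical stand-in: returns a single JSON object."""
    return json.dumps({"user_id": user_id, "has_custom_budget": False, "travel_budget": 5000})


members = json.loads(fake_get_team_members("engineering"))  # list of dicts
expenses = json.loads(fake_get_expenses(members[0]["id"], "Q3"))  # list of dicts
budget = json.loads(fake_get_custom_budget(members[0]["id"]))  # one dict
print(expenses[0]["expense_id"], budget["travel_budget"])  # ENG001_Q3_001 5000
```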

In this scenario, we need to analyze team expenses and identify which employees have exceeded their budgets. Done by hand, we would pull expense reports for each person, sum their expenses by category, compare the totals against budget limits (checking for custom budget exceptions), and compile a report. Instead, we will ask Claude to perform this analysis, using the available tools to retrieve team data, fetch potentially hundreds of metadata-rich expense line items across the team, and determine who has gone over budget.
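
The summing step can be sketched as follows, counting only approved expenses as the get_expenses description requires. The sample records and the function name are made up for illustration.

```python
from collections import defaultdict
from decimal import Decimal


def approved_totals_by_category(expenses: list[dict]) -> dict[str, Decimal]:
    """Hypothetical helper: sum approved expenses per category."""
    totals: defaultdict[str, Decimal] = defaultdict(Decimal)
    for expense in expenses:
        if expense["status"] == "approved":
            # Converting through str avoids binary floating-point drift in currency sums
            totals[expense["category"]] += Decimal(str(expense["amount"]))
    return dict(totals)


# Hypothetical line items
sample = [
    {"amount": 1250.50, "category": "travel", "status": "approved"},
    {"amount": 300.25, "category": "travel", "status": "approved"},
    {"amount": 900.00, "category": "travel", "status": "rejected"},
    {"amount": 42.10, "category": "meals", "status": "approved"},
    {"amount": 610.00, "category": "lodging", "status": "pending"},
]
totals = approved_totals_by_category(sample)
print(totals["travel"])  # 1550.75
```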

The key challenge here is that each employee may have 100+ expense line items that need to be fetched, parsed, and aggregated—and the get_custom_budget tool can only be called after analyzing expenses to see if someone exceeded the standard budget. This creates a sequential dependency chain that makes this an ideal use case for demonstrating the benefits of Programmatic Tool Calling.
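
A minimal sketch of that dependency, assuming the per-employee travel totals have already been computed. The employee IDs, amounts, and fake_budget_lookup are hypothetical.

```python
STANDARD_BUDGET = 5000

# Hypothetical data standing in for the expense API
travel_totals = {"EMP_A": 4200, "EMP_B": 6100, "EMP_C": 7300}
custom_budgets = {"EMP_C": 8000}
lookups: list[str] = []


def fake_budget_lookup(user_id: str) -> int:
    """Hypothetical stand-in for get_custom_budget that records each call."""
    lookups.append(user_id)
    return custom_budgets.get(user_id, STANDARD_BUDGET)


def find_over_budget(totals: dict[str, int]) -> dict[str, int]:
    """Return the overage for each employee who exceeded their effective limit."""
    overages = {}
    for user_id, spent in totals.items():
        if spent <= STANDARD_BUDGET:
            continue  # Within the standard limit, so no lookup is needed
        limit = fake_budget_lookup(user_id)
        if spent > limit:
            overages[user_id] = spent - limit
    return overages


over = find_over_budget(travel_totals)
print(over)  # {'EMP_B': 1100}
print(lookups)  # ['EMP_B', 'EMP_C']
```

EMP_A never triggers a lookup, and EMP_C is cleared by a higher custom limit. Skipping the lookup this way assumes custom budgets are never lower than the standard one.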

We'll pass our tool definitions to the Messages API and ask Claude to perform the analysis. If you are not familiar with how tool use works in Claude's API, read the docs on implementing tool use first.

import json

import anthropic
from utils.team_expense_api import get_custom_budget, get_expenses, get_team_members

client = anthropic.Anthropic()

# Tool definitions for the team expense API
tools = [
    {
        "name": "get_team_members",
        "description": 'Returns a list of team members for a given department. Each team member includes their ID, name, role, level (junior, mid, senior, staff, principal), and contact information. Use this to get a list of people whose expenses you want to analyze. Available departments are: engineering, sales, and marketing.\n\nRETURN FORMAT: Returns a JSON string containing an ARRAY of team member objects (not wrapped in an outer object). Parse with json.loads() to get a list. Example: [{"id": "ENG001", "name": "Alice", ...}, {"id": "ENG002", ...}]',
        "input_schema": {
            "type": "object",
            "properties": {
                "department": {
                    "type": "string",
                    "description": "The department name. Case-insensitive.",
                }
            },
            "required": ["department"],
        },
        "input_examples": [
            {"department": "engineering"},
            {"department": "sales"},
            {"department": "marketing"},
        ],
    },
    {
        "name": "get_expenses",
        "description": "Returns all expense line items for a given employee in a specific quarter. Each expense includes extensive metadata: date, category, description, amount (in USD), currency, status (approved, pending, rejected), receipt URL, approval chain, merchant name and location, payment method, and project codes. An employee may have 20-50+ expense line items per quarter, and each line item contains substantial metadata for audit and compliance purposes. Categories include: 'travel' (flights, trains, rental cars, taxis, parking), 'lodging' (hotels, airbnb), 'meals', 'software', 'equipment', 'conference', 'office', and 'internet'. IMPORTANT: Only expenses with status='approved' should be counted toward budget limits.\n\nRETURN FORMAT: Returns a JSON string containing an ARRAY of expense objects (not wrapped in an outer object with an 'expenses' key). Parse with json.loads() to get a list directly. Example: [{\"expense_id\": \"ENG001_Q3_001\", \"amount\": 1250.50, \"category\": \"travel\", ...}, {...}]",
        "input_schema": {
            "type": "object",
            "properties": {
                "employee_id": {
                    "type": "string",
                    "description": "The unique employee identifier",
                },
                "quarter": {
                    "type": "string",
                    "description": "Quarter identifier: 'Q1', 'Q2', 'Q3', or 'Q4'",
                },
            },
            "required": ["employee_id", "quarter"],
        },
        "input_examples": [
            {"employee_id": "ENG001", "quarter": "Q3"},
            {"employee_id": "SAL002", "quarter": "Q1"},
            {"employee_id": "MKT001", "quarter": "Q4"},
        ],
    },
    {
        "name": "get_custom_budget",
        "description": 'Get the custom quarterly travel budget for a specific employee. Most employees have a standard $5,000 quarterly travel budget. However, some employees have custom budget exceptions based on their role requirements. This function checks if a specific employee has a custom budget assigned.\n\nRETURN FORMAT: Returns a JSON string containing a SINGLE OBJECT (not an array). Parse with json.loads() to get a dict. Example: {"user_id": "ENG001", "has_custom_budget": false, "travel_budget": 5000, "reason": "Standard", "currency": "USD"}',
        "input_schema": {
            "type": "object",
            "properties": {
                "user_id": {
                    "type": "string",
                    "description": "The unique employee identifier",
                }
            },
            "required": ["user_id"],
        },
        "input_examples": [
            {"user_id": "ENG001"},
            {"user_id": "SAL002"},
            {"user_id": "MKT001"},
        ],
    },
]

tool_functions = {
    "get_team_members": get_team_members,
    "get_expenses": get_expenses,
    "get_custom_budget": get_custom_budget,
}
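
Note that get_expenses takes employee_id while get_custom_budget takes user_id, which is easy to mix up when writing input_examples. A quick local sanity check might look like the sketch here. check_tool_definition is a hypothetical helper that compares key names only; it is not full JSON Schema validation.

```python
def check_tool_definition(tool: dict) -> list[str]:
    """Hypothetical helper: report examples with missing or unknown keys."""
    schema = tool["input_schema"]
    allowed = set(schema["properties"])
    required = set(schema.get("required", []))
    problems = []
    for example in tool.get("input_examples", []):
        for key in sorted(required - set(example)):
            problems.append(f"{tool['name']}: missing '{key}'")
        for key in sorted(set(example) - allowed):
            problems.append(f"{tool['name']}: unknown '{key}'")
    return problems


# Cut-down definition whose second example deliberately uses the wrong key
demo_tool = {
    "name": "get_custom_budget",
    "input_schema": {
        "type": "object",
        "properties": {"user_id": {"type": "string"}},
        "required": ["user_id"],
    },
    "input_examples": [{"user_id": "ENG001"}, {"employee_id": "SAL002"}],
}
problems = check_tool_definition(demo_tool)
print(problems)
```

Running the same function over each entry in tools should return empty lists when the examples match their schemas.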

Traditional Tool Calling (Baseline)

In this first example, we'll use traditional tool calling to establish our baseline.

We'll call client.beta.messages.create with our initial query. Whenever the model stops with a stop_reason of tool_use, we execute the requested tools, append their output to the messages, and call the model again. The loop ends when the model returns end_turn.

import time

from anthropic.types import TextBlock, ToolUseBlock
from anthropic.types.beta import BetaMessageParam as MessageParam
from anthropic.types.beta import BetaTextBlock, BetaToolUseBlock

# Conversation history lives at module level, so reset it before re-running the agent
messages: list[MessageParam] = []


def run_agent_without_ptc(user_message):
    """Run agent using traditional tool calling"""
    messages.append({"role": "user", "content": user_message})
    total_tokens = 0
    start_time = time.time()
    api_counter = 0

    while True:
        # Every request resends the full history, including all earlier tool results
        response = client.beta.messages.create(
            model=MODEL,
            max_tokens=4000,
            tools=tools,
            messages=messages,
            betas=["advanced-tool-use-2025-11-20"],
        )
        api_counter += 1

        # Track token usage
        total_tokens += response.usage.input_tokens + response.usage.output_tokens
        viz.capture(response)

        if response.stop_reason == "end_turn":
            # Extract the first text block from the response
            final_response = next(
                (
                    block.text
                    for block in response.content
                    if isinstance(block, (BetaTextBlock, TextBlock))
                ),
                None,
            )
            elapsed_time = time.time() - start_time
            return final_response, messages, total_tokens, elapsed_time, api_counter

        # Process tool calls
        if response.stop_reason == "tool_use":
            # First, add the assistant's response to messages
            messages.append({"role": "assistant", "content": response.content})

            # Collect all tool results
            tool_results = []
            for block in response.content:
                if isinstance(block, (BetaToolUseBlock, ToolUseBlock)):
                    tool_name = block.name
                    tool_input = block.input
                    tool_use_id = block.id

                    # Look up the local function by name and call it with the model's arguments
                    result = tool_functions[tool_name](**tool_input)
                    content = str(result)

                    tool_result = {
                        "type": "tool_result",
                        "tool_use_id": tool_use_id,
                        "content": content,
                    }
                    tool_results.append(tool_result)

            # Append all tool results at once after collecting them
            messages.append({"role": "user", "content": tool_results})
        else:
            # Any other stop reason (for example, max_tokens) ends the loop early
            print(f"\nUnexpected stop reason: {response.stop_reason}")
            elapsed_time = time.time() - start_time
            final_response = next(
                (
                    block.text
                    for block in response.content
                    if isinstance(block, (BetaTextBlock, TextBlock))
                ),
                f"Stopped with reason: {response.stop_reason}",
            )
            return final_response, messages, total_tokens, elapsed_time, api_counter
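
The tool-handling branch of that loop can be tried offline with plain dictionaries in place of SDK objects. In this sketch, the tool-use IDs, fake_lookup, and build_tool_results are hypothetical; the point is that every tool_use block gets a tool_result with the matching ID, all in one user message.

```python
import json


def fake_lookup(user_id: str) -> str:
    """Hypothetical stand-in for get_custom_budget."""
    return json.dumps({"user_id": user_id, "travel_budget": 5000})


# Hypothetical assistant turn with one text block and two tool calls
assistant_turn = {
    "role": "assistant",
    "content": [
        {"type": "text", "text": "Checking budgets."},
        {"type": "tool_use", "id": "example_1", "name": "get_custom_budget", "input": {"user_id": "ENG001"}},
        {"type": "tool_use", "id": "example_2", "name": "get_custom_budget", "input": {"user_id": "ENG003"}},
    ],
}


def build_tool_results(turn: dict, functions: dict) -> dict:
    """Hypothetical helper: run each requested tool and pack the results into one user message."""
    results = [
        {
            "type": "tool_result",
            "tool_use_id": block["id"],
            "content": str(functions[block["name"]](**block["input"])),
        }
        for block in turn["content"]
        if block["type"] == "tool_use"  # Text blocks need no reply
    ]
    return {"role": "user", "content": results}


user_turn = build_tool_results(assistant_turn, {"get_custom_budget": fake_lookup})
print(json.dumps(user_turn, indent=2))
```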

Our initial query to the model provides some instructions to help guide the model. For brevity, we've asked the model to only call each tool once. For deeper investigations, the model may wish to look into multiple systems or time spans.

query = (
    "Which engineering team members exceeded their Q3 travel budget? "
    "Standard quarterly travel budget is $5,000. "
    "However, some employees have custom budget limits. "
    "For anyone who exceeded the $5,000 standard budget, check if they have a custom budget exception. "
    "If they do, use that custom limit instead to determine if they truly exceeded their budget."
)

# Run the agent
result, conversation, total_tokens, elapsed_time, api_count_without_ptc = run_agent_without_ptc(
    query
)

print(f"Result: {result}")
print(f"API calls made: {api_count_without_ptc}")
print(f"Total tokens used: {total_tokens:,}")
print(f"Total time taken: {elapsed_time:.2f}s")

╭────────────────────────────────────────────── Claude API Response ──────────────────────────────────────────────╮
│ Claude Message (assistant) │ tokens: 1,859 in • 85 out • 1,944 total                                            │
│ ├── Model: claude-sonnet-4-6                                                                                    │
│ ├── Stop Reason: tool_use                                                                                       │
│ └── Content (2 blocks)                                                                                          │
│     ├── Block 1                                                                                                 │
│     │   └── Text                                                                                                │
│     │       └── I'll help you identify which engineering team members exceeded their Q3 travel budget. Let me   │
│     │           start by getting the list of engineering team members.                                          │
│     └── Block 2                                                                                                 │
│         └── Tool Use: get_team_members                                                                          │
│             ├── ID: toolu_01LuouuJYp1sSvBe2Du7EG7v                                                              │
│             ├── Caller: model (direct)                                                                          │
│             └── Input:                                                                                          │
│                 └── {                                                                                           │
│                       "department": "engineering"                                                               │
│                     }                                                                                           │
╰─────────────────────────────────────────────────────────────────────────────────────────────────────────────────╯

╭────────────────────────────── Claude API Response ───────────────────────────────╮
│ Claude Message (assistant) │ tokens: 2,473 in • 497 out • 2,970 total            │
│ ├── Model: claude-sonnet-4-6                                                     │
│ ├── Stop Reason: tool_use                                                        │
│ └── Content (9 blocks)                                                           │
│     ├── Block 1                                                                  │
│     │   └── Text                                                                 │
│     │       └── Now let me get the Q3 expenses for all engineering team members: │
│     ├── Block 2                                                                  │
│     │   └── Tool Use: get_expenses                                               │
│     │       ├── ID: toolu_01Wu8LLTT2sKTTqpVwGT65Lj                               │
│     │       ├── Caller: model (direct)                                           │
│     │       └── Input:                                                           │
│     │           └── {                                                            │
│     │                 "employee_id": "ENG001",                                   │
│     │                 "quarter": "Q3"                                            │
│     │               }                                                            │
│     ├── Block 3                                                                  │
│     │   └── Tool Use: get_expenses                                               │
│     │       ├── ID: toolu_01KzjQ5mQJa9ocWjCGzYkD9F                               │
│     │       ├── Caller: model (direct)                                           │
│     │       └── Input:                                                           │
│     │           └── {                                                            │
│     │                 "employee_id": "ENG002",                                   │
│     │                 "quarter": "Q3"                                            │
│     │               }                                                            │
│     ├── Block 4                                                                  │
│     │   └── Tool Use: get_expenses                                               │
│     │       ├── ID: toolu_01RjjhZTg9JsKXE5E9S6Foho                               │
│     │       ├── Caller: model (direct)                                           │
│     │       └── Input:                                                           │
│     │           └── {                                                            │
│     │                 "employee_id": "ENG003",                                   │
│     │                 "quarter": "Q3"                                            │
│     │               }                                                            │
│     ├── Block 5                                                                  │
│     │   └── Tool Use: get_expenses                                               │
│     │       ├── ID: toolu_013xqpxpfc2N9rP5W5uMLAo9                               │
│     │       ├── Caller: model (direct)                                           │
│     │       └── Input:                                                           │
│     │           └── {                                                            │
│     │                 "employee_id": "ENG004",                                   │
│     │                 "quarter": "Q3"                                            │
│     │               }                                                            │
│     ├── Block 6                                                                  │
│     │   └── Tool Use: get_expenses                                               │
│     │       ├── ID: toolu_019zfzG6Wox8iDqy1dUXiH3t                               │
│     │       ├── Caller: model (direct)                                           │
│     │       └── Input:                                                           │
│     │           └── {                                                            │
│     │                 "employee_id": "ENG005",                                   │
│     │                 "quarter": "Q3"                                            │
│     │               }                                                            │
│     ├── Block 7                                                                  │
│     │   └── Tool Use: get_expenses                                               │
│     │       ├── ID: toolu_01RxfTz11tzvbVE7oEtqHaVB                               │
│     │       ├── Caller: model (direct)                                           │
│     │       └── Input:                                                           │
│     │           └── {                                                            │
│     │                 "employee_id": "ENG006",                                   │
│     │                 "quarter": "Q3"                                            │
│     │               }                                                            │
│     ├── Block 8                                                                  │
│     │   └── Tool Use: get_expenses                                               │
│     │       ├── ID: toolu_01FsFEtK1gTEPxg56eVrhhf6                               │
│     │       ├── Caller: model (direct)                                           │
│     │       └── Input:                                                           │
│     │           └── {                                                            │
│     │                 "employee_id": "ENG007",                                   │
│     │                 "quarter": "Q3"                                            │
│     │               }                                                            │
│     └── Block 9                                                                  │
│         └── Tool Use: get_expenses                                               │
│             ├── ID: toolu_01Ctq9dZbvzaVSLSZe86MTzb                               │
│             ├── Caller: model (direct)                                           │
│             └── Input:                                                           │
│                 └── {                                                            │
│                       "employee_id": "ENG008",                                   │
│                       "quarter": "Q3"                                            │
│                     }                                                            │
╰──────────────────────────────────────────────────────────────────────────────────╯

╭────────────────────────────────────────────── Claude API Response ──────────────────────────────────────────────╮
│ Claude Message (assistant) │ tokens: 51,744 in • 290 out • 52,034 total                                         │
│ ├── Model: claude-sonnet-4-6                                                                                    │
│ ├── Stop Reason: tool_use                                                                                       │
│ └── Content (7 blocks)                                                                                          │
│     ├── Block 1                                                                                                 │
│     │   └── Text                                                                                                │
│     │       └── Now let me calculate the approved travel expenses for each engineer and identify who exceeded   │
│     │           $5,000:                                                                                         │
│     ├── Block 2                                                                                                 │
│     │   └── Tool Use: get_custom_budget                                                                         │
│     │       ├── ID: toolu_013oegKwjvToLwEW1daDD8av                                                              │
│     │       ├── Caller: model (direct)                                                                          │
│     │       └── Input:                                                                                          │
│     │           └── {                                                                                           │
│     │                 "user_id": "ENG001"                                                                       │
│     │               }                                                                                           │
│     ├── Block 3                                                                                                 │
│     │   └── Tool Use: get_custom_budget                                                                         │
│     │       ├── ID: toolu_0162W4Ycr9FcVVED65exjAj4                                                              │
│     │       ├── Caller: model (direct)                                                                          │
│     │       └── Input:                                                                                          │
│     │           └── {                                                                                           │
│     │                 "user_id": "ENG003"                                                                       │
│     │               }                                                                                           │
│     ├── Block 4                                                                                                 │
│     │   └── Tool Use: get_custom_budget                                                                         │
│     │       ├── ID: toolu_01JcTX5rnwFxA99Am33gXmh6                                                              │
│     │       ├── Caller: model (direct)                                                                          │
│     │       └── Input:                                                                                          │
│     │           └── {                                                                                           │
│     │                 "user_id": "ENG005"                                                                       │
│     │               }                                                                                           │
│     ├── Block 5                                                                                                 │
│     │   └── Tool Use: get_custom_budget                                                                         │
│     │       ├── ID: toolu_01QwNJz1wGeV5VeZoCd4ByER                                                              │
│     │       ├── Caller: model (direct)                                                                          │
│     │       └── Input:                                                                                          │
│     │           └── {                                                                                           │
│     │                 "user_id": "ENG006"                                                                       │
│     │               }                                                                                           │
│     ├── Block 6                                                                                                 │
│     │   └── Tool Use: get_custom_budget                                                                         │
│     │       ├── ID: toolu_01KoJ4gzfiu1TPccLJB86Wiq                                                              │
│     │       ├── Caller: model (direct)                                                                          │
│     │       └── Input:                                                                                          │
│     │           └── {                                                                                           │
│     │                 "user_id": "ENG007"                                                                       │
│     │               }                                                                                           │
│     └── Block 7                                                                                                 │
│         └── Tool Use: get_custom_budget                                                                         │
│             ├── ID: toolu_01MxeFPzHot9aE5fPuniFkui                                                              │
│             ├── Caller: model (direct)                                                                          │
│             └── Input:                                                                                          │
│                 └── {                                                                                           │
│                       "user_id": "ENG008"                                                                       │
│                     }                                                                                           │
╰─────────────────────────────────────────────────────────────────────────────────────────────────────────────────╯

╭────────────────────────────────────────────── Claude API Response ──────────────────────────────────────────────╮
│ Claude Message (assistant) │ tokens: 52,533 in • 992 out • 53,525 total                                         │
│ ├── Model: claude-sonnet-4-6                                                                                    │
│ ├── Stop Reason: end_turn                                                                                       │
│ └── Content (1 blocks)                                                                                          │
│     └── Block 1                                                                                                 │
│         └── Text                                                                                                │
│             └── Now let me analyze the data. I'll calculate the approved travel expenses for each engineer:     │
│                                                                                                                 │
│                 **Analysis of Q3 Travel Expenses:**                                                             │
│                                                                                                                 │
│                 **ENG001 - Alice Chen (Senior Software Engineer)**                                              │
│                 - Approved travel expenses: $1,161.04 + $18.63 + $13.21 + $36.55 + $1,440.42 + $166.46 + $48.43 │
│                 + $1,124.56 + $1,245.90 + $1,498.42 = **$6,753.62**                                             │
│                 - Budget: $5,000 (Standard)                                                                     │
│                 - **EXCEEDED by $1,753.62** ❌                                                                  │
│                                                                                                                 │
│                 **ENG002 - Bob Martinez (Staff Engineer)**                                                      │
│                 - Approved travel expenses: $180.16 + $10.07 + $20.76 = **$210.99**                             │
│                 - Budget: $5,000 (Standard)                                                                     │
│                 - Under budget ✓                                                                                │
│                                                                                                                 │
│                 **ENG003 - Carol White (Software Engineer)**                                                    │
│                 - Approved travel expenses: $24.75 + $424.74 + $1,397.17 + $1,026.12 + $1,288.36 + $1,128.90 +  │
│                 $1,148.42 + $45.03 = **$6,483.49**                                                              │
│                 - Budget: $5,000 (Standard)                                                                     │
│                 - **EXCEEDED by $1,483.49** ❌                                                                  │
│                                                                                                                 │
│                 **ENG004 - David Kim (Principal Engineer)**                                                     │
│                 - Approved travel expenses: $21.68 + $46.12 + $1,008.68 + $46.43 = **$1,122.91**                │
│                 - Budget: $5,000 (Standard)                                                                     │
│                 - Under budget ✓                                                                                │
│                                                                                                                 │
│                 **ENG005 - Emma Johnson (Junior Software Engineer)                                              │
│                 ... (truncated)                                                                                 │
╰─────────────────────────────────────────────────────────────────────────────────────────────────────────────────╯

Result: Now let me analyze the data. I'll calculate the approved travel expenses for each engineer:

**Analysis of Q3 Travel Expenses:**

**ENG001 - Alice Chen (Senior Software Engineer)**
- Approved travel expenses: $1,161.04 + $18.63 + $13.21 + $36.55 + $1,440.42 + $166.46 + $48.43 + $1,124.56 + $1,245.90 + $1,498.42 = **$6,753.62**
- Budget: $5,000 (Standard)
- **EXCEEDED by $1,753.62** ❌

**ENG002 - Bob Martinez (Staff Engineer)**
- Approved travel expenses: $180.16 + $10.07 + $20.76 = **$210.99**
- Budget: $5,000 (Standard)
- Under budget ✓

**ENG003 - Carol White (Software Engineer)**
- Approved travel expenses: $24.75 + $424.74 + $1,397.17 + $1,026.12 + $1,288.36 + $1,128.90 + $1,148.42 + $45.03 = **$6,483.49**
- Budget: $5,000 (Standard)
- **EXCEEDED by $1,483.49** ❌

**ENG004 - David Kim (Principal Engineer)**
- Approved travel expenses: $21.68 + $46.12 + $1,008.68 + $46.43 = **$1,122.91**
- Budget: $5,000 (Standard)
- Under budget ✓

**ENG005 - Emma Johnson (Junior Software Engineer)**
- Approved travel expenses: $450.00 + $1,376.36 + $1,164.49 + $151.55 + $1,253.88 = **$4,396.28**
- Budget: $5,000 (Standard)
- Under budget ✓

**ENG006 - Frank Liu (Senior Software Engineer)**
- Approved travel expenses: $596.48 + $1,018.71 + $1,193.82 + $159.08 + $1,112.11 + $24.97 = **$4,105.17**
- Budget: $5,000 (Standard)
- Under budget ✓

**ENG007 - Grace Taylor (Software Engineer)**
- Approved travel expenses: $1,476.63 + $39.85 + $1,220.19 + $189.16 + $1,032.52 + $1,331.00 = **$5,289.35**
- Budget: $5,000 (Standard)
- **EXCEEDED by $289.35** ❌

**ENG008 - Henry Park (Staff Engineer)**
- Approved travel expenses: $15.63 + $166.05 + $1,018.94 + $1,224.34 + $1,120.32 + $1,345.90 = **$4,891.18**
- Budget: $5,000 (Standard)
- Under budget ✓

---

## Summary: Engineering Team Members Who Exceeded Their Q3 Travel Budget

**3 team members exceeded their quarterly travel budget:**

1. **Alice Chen (ENG001)** - Senior Software Engineer
   - Travel expenses: **$6,753.62**
   - Budget: $5,000
   - **Over budget by $1,753.62 (35% over)**

2. **Carol White (ENG003)** - Software Engineer
   - Travel expenses: **$6,483.49**
   - Budget: $5,000
   - **Over budget by $1,483.49 (30% over)**

3. **Grace Taylor (ENG007)** - Software Engineer
   - Travel expenses: **$5,289.35**
   - Budget: $5,000
   - **Over budget by $289.35 (6% over)**

All three employees have the standard $5,000 quarterly travel budget with no custom exceptions.
API calls made: 4
Total tokens used: 110,473
Total time taken: 35.38s

Claude used the available tools to identify which team members exceeded their travel budgets, but the task consumed 110,473 tokens. Every expense line item passed through Claude's context window (potentially 100+ records per employee, each with metadata such as receipt URLs, approval chains, and merchant information) so that the model could parse the records, total them by category, and compare the totals against budget limits.
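
To get a feel for how little of that data the answer needs, here is a minimal sketch comparing the size of a raw expense payload with the single number we actually want. The record holds some of the items that the get_expenses description lists: date, category, description, amount, currency, and status. All values are hypothetical. Character count stands in as a rough proxy for tokens.

```python
import json


def make_expense(i: int) -> dict:
    """Build one hypothetical expense record."""
    return {
        "date": "2025-08-01",
        "category": "travel" if i % 4 == 0 else "meals",
        "description": f"Example expense {i:05d}",
        "amount": 100.0,
        "currency": "USD",
        "status": "approved",
    }


expenses = [make_expense(i) for i in range(100)]

# What direct tool calling puts in the model's context: every field of every record
raw_payload = json.dumps(expenses)

# What the budget check needs: one total per employee
travel_total = sum(
    e["amount"]
    for e in expenses
    if e["category"] == "travel" and e["status"] == "approved"
)
summary_payload = json.dumps({"travel_total": travel_total})

print(f"Raw payload: {len(raw_payload):,} characters")
print(f"Summary payload: {len(summary_payload):,} characters")
```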

Traditional tool calling also requires several sequential round trips: first fetching the team members, then each person's expenses, then the custom budgets for those who exceeded the standard limit. Each round trip adds latency, and all of the expense metadata flows through the model's context.
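
Round trips also compound the token cost, because each request resends the conversation so far. The sketch below models this for three tool stages. The helper and the token sizes are hypothetical placeholders, not measurements from this run, and the model ignores output tokens and prompt caching.

```python
def cumulative_input_tokens(base: int, tool_result_sizes: list[int]) -> int:
    """Hypothetical model: sum input tokens when every request resends the history."""
    history = base
    total = history  # first request: prompt and tool definitions only
    for size in tool_result_sizes:
        history += size  # the tool result joins the conversation
        total += history  # the next request carries the whole history again
    return total


# Placeholder sizes for the stages: team members, expenses, custom budgets
direct_cost = cumulative_input_tokens(1_000, [500, 20_000, 300])
summarized_cost = cumulative_input_tokens(1_000, [500, 200, 300])

print(direct_cost)  # 45800
print(summarized_cost)  # 6200
```

In this model the large expense payload is paid for twice: once in the request that delivers it and again in the request that follows.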

Let's see if we can use PTC to improve performance by allowing Claude to write code that processes these large datasets in the code execution environment instead.

To enable PTC on tools, we must first add the allowed_callers field to any tool that should be callable via code execution.

Key points to consider

  • Tools without allowed_callers default to model-only invocation.
  • Tools can be invoked by both the model and code execution by listing both callers: ["direct", "code_execution_20250825"].
  • Only opt in tools that are safe for programmatic or repeated execution.

import copy

# Copy the definitions so the original tools list stays unchanged
ptc_tools = copy.deepcopy(tools)

# Make every tool callable from the code execution environment only
for tool in ptc_tools:
    tool["allowed_callers"] = ["code_execution_20250825"]  # type: ignore

# Add the code execution tool
ptc_tools.append(
    {
        "type": "code_execution_20250825",  # type: ignore
        "name": "code_execution",
    }
)
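
The cell above opts in every tool. If some of your tools have side effects, you may want to choose per tool instead. Here is a minimal sketch of that idea; the opt_in helper and the approve_expense tool are hypothetical, and the tool definitions are trimmed to their names.

```python
import copy

CODE_EXEC = "code_execution_20250825"


def opt_in(tools: list[dict], code_only: set[str], both: set[str]) -> list[dict]:
    """Hypothetical helper: set allowed_callers per tool and add code execution."""
    result = copy.deepcopy(tools)
    for tool in result:
        if tool["name"] in code_only:
            tool["allowed_callers"] = [CODE_EXEC]
        elif tool["name"] in both:
            tool["allowed_callers"] = ["direct", CODE_EXEC]
        # Any other tool gets no allowed_callers field and stays model-only
    result.append({"type": CODE_EXEC, "name": "code_execution"})
    return result


example_tools = [
    {"name": "get_expenses"},  # large results: keep them out of the context
    {"name": "get_custom_budget"},  # either caller may use it
    {"name": "approve_expense"},  # hypothetical write action: not opted in
]

selective_tools = opt_in(
    example_tools,
    code_only={"get_expenses"},
    both={"get_custom_budget"},
)

for tool in selective_tools:
    print(tool)
```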

Now that our tool definitions allow programmatic tool calling, we can run the agent with PTC. This requires the beta Messages API and a few changes to our function:

  1. We add "advanced-tool-use-2025-11-20" to betas.
  2. We include the container_id in the request once it is defined. This is only necessary for stateful workflows like ours; single-turn workflows do not need it.
  3. We check the caller field in each tool_use block to determine whether the call came directly from the model or from code running in the container.
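
The first two changes can be sketched in isolation, without calling the API. The helper names, the model placeholder, and the container ID are hypothetical, and SimpleNamespace objects stand in for SDK responses; the beta name and the extra_body field are the ones this cookbook uses.

```python
from types import SimpleNamespace


def build_request(model, tools, messages, container_id=None):
    """Hypothetical helper: assemble keyword arguments for one PTC request."""
    kwargs = {
        "model": model,
        "max_tokens": 4000,
        "tools": tools,
        "messages": messages,
        "betas": ["advanced-tool-use-2025-11-20"],
    }
    if container_id:
        # Reuse the container so later requests continue in the same environment
        kwargs["extra_body"] = {"container": container_id}
    return kwargs


def next_container_id(response, current):
    """Hypothetical helper: keep the previous ID if the response has no container."""
    container = getattr(response, "container", None)
    return container.id if container else current


# First request: no container exists yet
first_request = build_request("model-placeholder", [], [])

# Stand-in for a response that started a container (ID is made up)
fake_response = SimpleNamespace(container=SimpleNamespace(id="container_example"))
container_id = next_container_id(fake_response, None)

# Follow-up request: pass the container back
second_request = build_request("model-placeholder", [], [], container_id)
print(second_request["extra_body"])
```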

In either case, we send tool results back through the Claude API. However, the model only "sees" the results of direct invocations; results for code_execution_20250825 calls are seen only by the code execution container.
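
A minimal sketch of that point: the tool_result we build has the same shape for both callers, and the caller type only tells us where the result ends up. Plain dictionaries stand in for tool_use blocks, and the IDs and helper names are hypothetical.

```python
CODE_EXEC = "code_execution_20250825"


def get_caller_type(block: dict) -> str:
    """Hypothetical helper. Returns the type from the block's caller field."""
    return block["caller"]["type"]


def make_result(block: dict, content: str) -> dict:
    """Build a tool_result; the shape does not depend on the caller."""
    return {"type": "tool_result", "tool_use_id": block["id"], "content": content}


# Hypothetical tool_use blocks, reduced to the fields used here
blocks = [
    {"id": "toolu_a", "caller": {"type": "direct"}},
    {"id": "toolu_b", "caller": {"type": CODE_EXEC}},
]

results = [make_result(b, "[]") for b in blocks]
seen_by_model = [b["id"] for b in blocks if get_caller_type(b) == "direct"]
seen_by_container = [b["id"] for b in blocks if get_caller_type(b) == CODE_EXEC]

print(seen_by_model)  # ['toolu_a']
print(seen_by_container)  # ['toolu_b']
```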

import json
import time

from anthropic.types.beta import BetaTextBlock, BetaToolUseBlock

# Conversation history is shared across calls; reset it before starting a new query
messages = []


def run_agent_with_ptc(user_message):
    """Run the agent loop using PTC until the model ends its turn."""
    messages.append({"role": "user", "content": user_message})
    total_tokens = 0
    start_time = time.time()
    container_id = None
    api_counter = 0

    while True:
        # Build the request parameters
        request_params = {
            "model": MODEL,
            "max_tokens": 4000,
            "tools": ptc_tools,
            "messages": messages,
        }

        # Send the request with the PTC beta, reusing the container once we have one
        response = client.beta.messages.create(
            **request_params,
            betas=[
                "advanced-tool-use-2025-11-20",
            ],
            extra_body={"container": container_id} if container_id else None,
        )
        viz.capture(response)
        api_counter += 1

        # Track container for stateful execution
        if hasattr(response, "container") and response.container:
            container_id = response.container.id
            print(f"\n[Container] ID: {container_id}")
            if hasattr(response.container, "expires_at"):
                # If the container expired, we would need to restart the workflow.
                # In our case, the workflow completes before expiration.
                print(f"[Container] Expires at: {response.container.expires_at}")

        # Track token usage
        total_tokens += response.usage.input_tokens + response.usage.output_tokens

        if response.stop_reason == "end_turn":
            # Extract the first text block from the response
            final_response = next(
                (block.text for block in response.content if isinstance(block, BetaTextBlock)),
                None,
            )
            elapsed_time = time.time() - start_time
            return final_response, messages, total_tokens, elapsed_time, api_counter

        # As before, we process tool calls
        if response.stop_reason == "tool_use":
            # First, add the assistant's response to messages
            messages.append({"role": "assistant", "content": response.content})

            # Collect all tool results
            tool_results = []
            for block in response.content:
                if isinstance(block, BetaToolUseBlock):
                    tool_name = block.name
                    tool_input = block.input
                    tool_use_id = block.id

                    # The caller type tells us how the tool was invoked
                    caller_type = block.caller["type"]  # type: ignore
                    if caller_type == "code_execution_20250825":
                        print(f"[PTC] Tool called from code execution environment: {tool_name}")
                    elif caller_type == "direct":
                        print(f"[Direct] Tool called by model: {tool_name}")

                    result = tool_functions[tool_name](**tool_input)

                    # Convert the result to a string for the tool_result content
                    if isinstance(result, list) and result and isinstance(result[0], str):
                        content = "\n".join(result)
                    elif isinstance(result, (dict, list)):
                        content = json.dumps(result)
                    else:
                        content = str(result)

                    tool_results.append(
                        {
                            "type": "tool_result",
                            "tool_use_id": tool_use_id,
                            "content": content,
                        }
                    )

            # Return all results for this turn in a single user message
            messages.append({"role": "user", "content": tool_results})
        else:
            print(f"\nUnexpected stop reason: {response.stop_reason}")
            elapsed_time = time.time() - start_time
            final_response = next(
                (block.text for block in response.content if isinstance(block, BetaTextBlock)),
                f"Stopped with reason: {response.stop_reason}",
            )
            return final_response, messages, total_tokens, elapsed_time, api_counter


# Run the PTC agent
result_ptc, conversation_ptc, total_tokens_ptc, elapsed_time_ptc, api_count_with_ptc = (
    run_agent_with_ptc(query)
)

╭────────────────────────────────────────────── Claude API Response ──────────────────────────────────────────────╮
│ Claude Message (assistant) │ tokens: 4,134 in • 539 out • 4,673 total                                           │
│ ├── Model: claude-sonnet-4-6                                                                                    │
│ ├── Stop Reason: tool_use                                                                                       │
│ └── Content (3 blocks)                                                                                          │
│     ├── Block 1                                                                                                 │
│     │   └── Text                                                                                                │
│     │       └── I'll help you identify which engineering team members exceeded their Q3 travel budget. Let me   │
│     │           start by getting the engineering team members and their expenses.                               │
│     ├── Block 2                                                                                                 │
│     │   └── Server Tool Use                                                                                     │
│     │       ├── ID: srvtoolu_015mWPqaFni4B313UieCxbny                                                           │
│     │       ├── Caller: direct                                                                                  │
│     │       └── Code:                                                                                           │
│     │           └──    1                                                                                        │
│     │                  2 import asyncio                                                                         │
│     │                  3 import json                                                                            │
│     │                  4                                                                                        │
│     │                  5 async def main():                                                                      │
│     │                  6     # First, get all engineering team members                                          │
│     │                  7     team_members_json = await get_team_members({'department': 'engineering'})          │
│     │                  8     team_members = json.loads(team_members_json)                                       │
│     │                  9                                                                                        │
│     │                 10     print(f"Found {len(team_members)} engineering team members")                       │
│     │                 11                                                                                        │
│     │                 12     # Get Q3 expenses for all team members in parallel                                 │
│     │                 13     expense_tasks = [                                                                  │
│     │                 14         get_expenses({'employee_id': member['id'], 'quarter': 'Q3'})                   │
│     │                 15         for member in team_members                                                     │
│     │                 16     ]                                                                                  │
│     │                 17                                                                                        │
│     │                 18     expenses_results = await asyncio.gather(*expense_tasks)                            │
│     │                 19                                                                                        │
│     │                 20     # Calculate travel expenses for each member                                        │
│     │                 21     travel_spending = {}                                                               │
│     │                 22     for i, member in enumerate(team_members):                                          │
│     │                 23         expenses = json.loads(expenses_results[i])                                     │
│     │                 24         # Only count approved expenses in travel category                              │
│     │                 25         travel_total = sum(                                                            │
│     │                 26             expense['amount']                                                          │
│     │                 27             for expense in expenses                                                    │
│     │                 28             if expense['category'] == 'travel' and expense['status'] == 'approved'     │
│     │                 29         )                                                                              │
│     │                 30         travel_spending[member[                                                        │
│     │                 31 ... (truncated)                                                                        │
│     └── Block 3                                                                                                 │
│         └── Tool Use: get_team_members                                                                          │
│             ├── ID: toolu_016EtCE7G5rH645G3gvjzrP6                                                              │
│             ├── Caller: code execution environment                                                              │
│             └── Input:                                                                                          │
│                 └── {                                                                                           │
│                       "department": "engineering"                                                               │
│                     }                                                                                           │
╰─────────────────────────────────────────────────────────────────────────────────────────────────────────────────╯


[Container] ID: container_011CVSAwq5J4vNPi3A4P2Rwh
[Container] Expires at: 2025-11-24 05:41:17.467494+00:00
[PTC] Tool called from code execution environment: get_team_members

╭──────────────────── Claude API Response ────────────────────╮
│ Claude Message (assistant) │ tokens: 0 in • 0 out • 0 total │
│ ├── Model: claude-sonnet-4-6                                │
│ ├── Stop Reason: tool_use                                   │
│ └── Content (8 blocks)                                      │
│     ├── Block 1                                             │
│     │   └── Tool Use: get_expenses                          │
│     │       ├── ID: toolu_01Nq2au3W69RmDFZaSdqe6u1          │
│     │       ├── Caller: code execution environment          │
│     │       └── Input:                                      │
│     │           └── {                                       │
│     │                 "employee_id": "ENG007",              │
│     │                 "quarter": "Q3"                       │
│     │               }                                       │
│     ├── Block 2                                             │
│     │   └── Tool Use: get_expenses                          │
│     │       ├── ID: toolu_01YYw9cuTSXk7bu7P38qBz6P          │
│     │       ├── Caller: code execution environment          │
│     │       └── Input:                                      │
│     │           └── {                                       │
│     │                 "employee_id": "ENG005",              │
│     │                 "quarter": "Q3"                       │
│     │               }                                       │
│     ├── Block 3                                             │
│     │   └── Tool Use: get_expenses                          │
│     │       ├── ID: toolu_01Fyxxe2KmVpVmw4jJL2CXSz          │
│     │       ├── Caller: code execution environment          │
│     │       └── Input:                                      │
│     │           └── {                                       │
│     │                 "employee_id": "ENG008",              │
│     │                 "quarter": "Q3"                       │
│     │               }                                       │
│     ├── Block 4                                             │
│     │   └── Tool Use: get_expenses                          │
│     │       ├── ID: toolu_01J4ovDu2UJa9Se19vxKTa6y          │
│     │       ├── Caller: code execution environment          │
│     │       └── Input:                                      │
│     │           └── {                                       │
│     │                 "employee_id": "ENG006",              │
│     │                 "quarter": "Q3"                       │
│     │               }                                       │
│     ├── Block 5                                             │
│     │   └── Tool Use: get_expenses                          │
│     │       ├── ID: toolu_01T24CrvQYA3LqGfZftCmueC          │
│     │       ├── Caller: code execution environment          │
│     │       └── Input:                                      │
│     │           └── {                                       │
│     │                 "employee_id": "ENG003",              │
│     │                 "quarter": "Q3"                       │
│     │               }                                       │
│     ├── Block 6                                             │
│     │   └── Tool Use: get_expenses                          │
│     │       ├── ID: toolu_01HotYZN6sk3gMLkpdWXbdz4          │
│     │       ├── Caller: code execution environment          │
│     │       └── Input:                                      │
│     │           └── {                                       │
│     │                 "employee_id": "ENG004",              │
│     │                 "quarter": "Q3"                       │
│     │               }                                       │
│     ├── Block 7                                             │
│     │   └── Tool Use: get_expenses                          │
│     │       ├── ID: toolu_01AxvEqi3AKqdnH44kGH1U6E          │
│     │       ├── Caller: code execution environment          │
│     │       └── Input:                                      │
│     │           └── {                                       │
│     │                 "employee_id": "ENG002",              │
│     │                 "quarter": "Q3"                       │
│     │               }                                       │
│     └── Block 8                                             │
│         └── Tool Use: get_expenses                          │
│             ├── ID: toolu_01A4agznkK1jA4AyJo3H2jpg          │
│             ├── Caller: code execution environment          │
│             └── Input:                                      │
│                 └── {                                       │
│                       "employee_id": "ENG001",              │
│                       "quarter": "Q3"                       │
│                     }                                       │
╰─────────────────────────────────────────────────────────────╯


[Container] ID: container_011CVSAwq5J4vNPi3A4P2Rwh
[Container] Expires at: 2025-11-24 05:41:19.266670+00:00
[PTC] Tool called from code execution environment: get_expenses
[PTC] Tool called from code execution environment: get_expenses
[PTC] Tool called from code execution environment: get_expenses
[PTC] Tool called from code execution environment: get_expenses
[PTC] Tool called from code execution environment: get_expenses
[PTC] Tool called from code execution environment: get_expenses
[PTC] Tool called from code execution environment: get_expenses
[PTC] Tool called from code execution environment: get_expenses
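
This response carried eight get_expenses calls at once, in no particular employee order, and reported zero tokens. Our agent loop runs such a batch one call at a time. If the tools are slow and safe to run concurrently, a thread pool is one way to speed that up. The sketch below uses plain dictionaries for tool_use blocks; the run_batch helper, the stub tool, and the IDs are hypothetical.

```python
import json
from concurrent.futures import ThreadPoolExecutor


def run_batch(blocks: list[dict], tool_functions: dict) -> dict:
    """Hypothetical helper: run tool calls concurrently and build one user message."""

    def run_one(block: dict) -> dict:
        result = tool_functions[block["name"]](**block["input"])
        # tool_use_id ties each result to its call, whatever order calls finish in
        return {
            "type": "tool_result",
            "tool_use_id": block["id"],
            "content": json.dumps(result),
        }

    with ThreadPoolExecutor(max_workers=8) as pool:
        # map() yields results in the same order as the input blocks
        results = list(pool.map(run_one, blocks))
    return {"role": "user", "content": results}


def fake_get_expenses(employee_id: str, quarter: str) -> list[dict]:
    """Stub standing in for the real tool; returns one placeholder record."""
    return [{"employee_id": employee_id, "quarter": quarter}]


blocks = [
    {
        "id": f"toolu_{emp}",  # hypothetical ID format
        "name": "get_expenses",
        "input": {"employee_id": emp, "quarter": "Q3"},
    }
    for emp in ["ENG007", "ENG005", "ENG008"]
]

message = run_batch(blocks, {"get_expenses": fake_get_expenses})
print([r["tool_use_id"] for r in message["content"]])
```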

╭─────────────────────────────────────── Claude API Response ───────────────────────────────────────╮
│ Claude Message (assistant) │ tokens: 4,751 in • 679 out • 5,430 total                             │
│ ├── Model: claude-sonnet-4-6                                                                      │
│ ├── Stop Reason: tool_use                                                                         │
│ └── Content (6 blocks)                                                                            │
│     ├── Block 1                                                                                   │
│     │   └── Code Execution Result: Success (exit 0)                                               │
│     │       └── stdout:                                                                           │
│     │           └── Found 8 engineering team members                                              │
│     │                                                                                             │
│     │               Employees who exceeded $5,000 standard budget: 3                              │
│     │               ENG001: Alice Chen - $9177.88                                                 │
│     │               ENG003: Carol White - $6483.49                                                │
│     │               ENG007: Grace Taylor - $5289.35                                               │
│     │                                                                                             │
│     ├── Block 2                                                                                   │
│     │   └── Text                                                                                  │
│     │       └── Now let me check if any of these three employees have custom budget exceptions:   │
│     ├── Block 3                                                                                   │
│     │   └── Server Tool Use                                                                       │
│     │       ├── ID: srvtoolu_015GTpFmCbd2JPAQLAioB4Qb                                             │
│     │       ├── Caller: direct                                                                    │
│     │       └── Code:                                                                             │
│     │           └──    1                                                                          │
│     │                  2 import asyncio                                                           │
│     │                  3 import json                                                              │
│     │                  4                                                                          │
│     │                  5 async def main():                                                        │
│     │                  6     # Check custom budgets for the three employees who exceeded standard │
│     │                  7     exceeded_ids = ['ENG001', 'ENG003', 'ENG007']                        │
│     │                  8     exceeded_amounts = {                                                 │
│     │                  9         'ENG001': {'name': 'Alice Chen', 'travel_total': 9177.88},       │
│     │                 10         'ENG003': {'name': 'Carol White', 'travel_total': 6483.49},      │
│     │                 11         'ENG007': {'name': 'Grace Taylor', 'travel_total': 5289.35}      │
│     │                 12     }                                                                    │
│     │                 13                                                                          │
│     │                 14     # Get custom budgets in parallel                                     │
│     │                 15     budget_tasks = [                                                     │
│     │                 16         get_custom_budget({'user_id': emp_id})                           │
│     │                 17         for emp_id in exceeded_ids                                       │
│     │                 18     ]                                                                    │
│     │                 19                                                                          │
│     │                 20     budget_results = await asyncio.gather(*budget_tasks)                 │
│     │                 21                                                                          │
│     │                 22     # Analyze who truly exceeded their budget                            │
│     │                 23     truly_exceeded = []                                                  │
│     │                 24                                                                          │
│     │                 25     for i, emp_id in enumerate(exceeded_ids):                            │
│     │                 26         budget_info = json.loads(budget_results[i])                      │
│     │                 27         actual_budget = budget_info['travel_budget']                     │
│     │                 28         travel_total = exceeded_amounts[emp_id]['travel_total']          │
│     │                 29         name = exceeded_amounts[emp_id]['name']                          │
│     │                 30                                                                          │
│     │                 31         if travel_total > actua                                          │
│     │                 32 ... (truncated)                                                          │
│     ├── Block 4                                                                                   │
│     │   └── Tool Use: get_custom_budget                                                           │
│     │       ├── ID: toolu_01EaaJ3SikeniibPsEdAqXo8                                                │
│     │       ├── Caller: code execution environment                                                │
│     │       └── Input:                                                                            │
│     │           └── {                                                                             │
│     │                 "user_id": "ENG003"                                                         │
│     │               }                                                                             │
│     ├── Block 5                                                                                   │
│     │   └── Tool Use: get_custom_budget                                                           │
│     │       ├── ID: toolu_01E5bqQ4xKX7FTdhh6xLkw4E                                                │
│     │       ├── Caller: code execution environment                                                │
│     │       └── Input:                                                                            │
│     │           └── {                                                                             │
│     │                 "user_id": "ENG001"                                                         │
│     │               }                                                                             │
│     └── Block 6                                                                                   │
│         └── Tool Use: get_custom_budget                                                           │
│             ├── ID: toolu_01PLF38q7ndVQB4mqdqaFt7u                                                │
│             ├── Caller: code execution environment                                                │
│             └── Input:                                                                            │
│                 └── {                                                                             │
│                       "user_id": "ENG007"                                                         │
│                     }                                                                             │
╰───────────────────────────────────────────────────────────────────────────────────────────────────╯


[Container] ID: container_011CVSAwq5J4vNPi3A4P2Rwh
[Container] Expires at: 2025-11-24 05:41:33.430636+00:00
[PTC] Tool called from code execution environment: get_custom_budget
[PTC] Tool called from code execution environment: get_custom_budget
[PTC] Tool called from code execution environment: get_custom_budget

╭────────────────────────────────────────────── Claude API Response ──────────────────────────────────────────────╮
│ Claude Message (assistant) │ tokens: 5,611 in • 205 out • 5,816 total                                           │
│ ├── Model: claude-sonnet-4-6                                                                                    │
│ ├── Stop Reason: end_turn                                                                                       │
│ └── Content (2 blocks)                                                                                          │
│     ├── Block 1                                                                                                 │
│     │   └── Code Execution Result: Success (exit 0)                                                             │
│     │       └── stdout:                                                                                         │
│     │           └── ENGINEERING TEAM MEMBERS WHO EXCEEDED THEIR Q3 TRAVEL BUDGET:                               │
│     │               ================================================================================            │
│     │                                                                                                           │
│     │               Alice Chen (ENG001)                                                                         │
│     │                 Budget Limit: $5,000.00 (Standard)                                                        │
│     │                 Travel Spending: $9,177.88                                                                │
│     │                 Exceeded By: $4,177.88                                                                    │
│     │                                                                                                           │
│     │               Carol White (ENG003)                                                                        │
│     │                 Budget Limit: $5,000.00 (Standard)                                                        │
│     │                 Travel Spending: $6,483.49                                                                │
│     │                 Exceeded By: $1,483.49                                                                    │
│     │                                                                                                           │
│     │               Grace Taylor (ENG007)                                                                       │
│     │                 Budget Limit: $5,000.00 (Standard)                                                        │
│     │                 Travel Spending: $5,289.35                                                                │
│     │                 Exceeded By: $289.35                                                                      │
│     │                                                                                                           │
│     └── Block 2                                                                                                 │
│         └── Text                                                                                                │
│             └── ## Summary                                                                                      │
│                                                                                                                 │
│                 **Three engineering team members exceeded their Q3 travel budget:**                             │
│                                                                                                                 │
│                 1. **Alice Chen (ENG001)**                                                                      │
│                    - Budget: $5,000 (Standard)                                                                  │
│                    - Spent: $9,177.88                                                                           │
│                    - Over budget by: **$4,177.88**                                                              │
│                                                                                                                 │
│                 2. **Carol White (ENG003)**                                                                     │
│                    - Budget: $5,000 (Standard)                                                                  │
│                    - Spent: $6,483.49                                                                           │
│                    - Over budget by: **$1,483.49**                                                              │
│                                                                                                                 │
│                 3. **Grace Taylor (ENG007)**                                                                    │
│                    - Budget: $5,000 (Standard)                                                                  │
│                    - Spent: $5,289.35                                                                           │
│                    - Over budget by: **$289.35**                                                                │
│                                                                                                                 │
│                 All three employees are on the standard $5,000 quarterly travel budget with no custom           │
│                 exceptions, so they all genuinely exceeded their allocated travel budget for Q3.                │
╰─────────────────────────────────────────────────────────────────────────────────────────────────────────────────╯

print(f"\n{'=' * 60}")
print(f"Result: {result_ptc}")
print(f"\n{'=' * 60}")
print("Performance Metrics:")
# Counts assistant messages kept in the conversation, which can differ from api_count_with_ptc
print(
    f"  Total API calls to Claude: {len([m for m in conversation_ptc if m['role'] == 'assistant'])}"
)
print(f"  Total tokens used: {total_tokens_ptc:,}")
print(f"  Total time taken: {elapsed_time_ptc:.2f}s")

============================================================
Result: ## Summary

**Three engineering team members exceeded their Q3 travel budget:**

1. **Alice Chen (ENG001)**
   - Budget: $5,000 (Standard)
   - Spent: $9,177.88
   - Over budget by: **$4,177.88**

2. **Carol White (ENG003)**
   - Budget: $5,000 (Standard)
   - Spent: $6,483.49
   - Over budget by: **$1,483.49**

3. **Grace Taylor (ENG007)**
   - Budget: $5,000 (Standard)
   - Spent: $5,289.35
   - Over budget by: **$289.35**

All three employees are on the standard $5,000 quarterly travel budget with no custom exceptions, so they all genuinely exceeded their allocated travel budget for Q3.

============================================================
Performance Metrics:
  Total API calls to Claude: 3
  Total tokens used: 15,919
  Total time taken: 34.88s

Performance Comparison

Let's compare the performance of traditional tool calling and PTC:

Note on API Call Count: You may notice that PTC requires more API calls in this example. This is because PTC writes more structured, sequential code that follows best practices—for instance, separating the expense fetching step from the budget checking step. Traditional tool calling can sometimes batch operations together in a single turn, but at the cost of sending all raw data through the model's context. The token efficiency gains from PTC far outweigh the minimal increase in round trips, especially when working with large, metadata-rich datasets.
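
To see why an extra round trip can still be cheaper, here is a rough sketch of how input tokens accumulate. It assumes each API call resends the full conversation so far and ignores output tokens and prompt caching. The helper total_input_tokens and all token counts are hypothetical, not measurements from this cookbook.

```python
def total_input_tokens(base_tokens: int, result_sizes: list[int]) -> int:
    """Hypothetical helper: sum input tokens when every call resends the history."""
    context = base_tokens
    total = context  # first call: prompt and tool definitions only
    for size in result_sizes:
        context += size  # the result is appended to the conversation
        total += context  # the next call resends everything so far
    return total


# Assumed sizes: raw expense payloads enter the context (3 calls)
traditional = total_input_tokens(1_000, [500, 40_000])
# Assumed sizes: only short code outputs enter the context (4 calls)
ptc = total_input_tokens(1_000, [500, 600, 400])

print(traditional, ptc)  # 44000 7100
```

Under these assumptions, the size of what enters the context matters much more than the number of calls.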

import pandas as pd

# Create comparison dataframe
comparison_data = {
    "Metric": [
        "API Calls",
        "Total Tokens",
        "Elapsed Time (s)",
        "Token Reduction",
        "Time Reduction",
    ],
    "Traditional": [
        api_count_without_ptc,
        f"{total_tokens:,}",
        f"{elapsed_time:.2f}",
        "-",
        "-",
    ],
    "PTC": [
        api_count_with_ptc,
        f"{total_tokens_ptc:,}",
        f"{elapsed_time_ptc:.2f}",
        f"{((total_tokens - total_tokens_ptc) / total_tokens * 100):.1f}%",
        f"{((elapsed_time - elapsed_time_ptc) / elapsed_time * 100):.1f}%",
    ],
}

df = pd.DataFrame(comparison_data)
print(df.to_string(index=False))

          Metric Traditional    PTC
       API Calls           4      4
    Total Tokens     110,473 15,919
Elapsed Time (s)       35.38  34.88
 Token Reduction           -  85.6%
  Time Reduction           -   1.4%
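
The two percentages in the table can be checked from the reported totals alone. This minimal sketch applies the same (baseline - new) / baseline formula used to build the dataframe; the helper name percent_reduction is hypothetical.

```python
def percent_reduction(baseline: float, new: float) -> float:
    """Hypothetical helper: relative drop from baseline to new, in percent."""
    return (baseline - new) / baseline * 100


# Values taken from the comparison table
token_reduction = percent_reduction(110_473, 15_919)
time_reduction = percent_reduction(35.38, 34.88)

print(f"Tokens: {token_reduction:.1f}%")  # Tokens: 85.6%
print(f"Time: {time_reduction:.1f}%")  # Time: 1.4%
```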

Key Takeaways

In this example, PTC cut token usage by 85.6% while elapsed time stayed roughly the same (a 1.4% reduction). Three core capabilities were at work:

1. Context Preservation Through Large Data Parsing

This was the primary benefit in our workflow. Claude wrote code to fetch and process hundreds of expense line items within the code execution environment. That code parsed JSON, filtered by status, summed amounts by category, and compared totals against budget limits, all without sending the raw expense data and metadata through the model's context window. Total token usage dropped from 110,473 to 15,919.
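
A minimal sketch of that parse, filter, and aggregate step might look like the following. It is not the code Claude generated: the field names, the "approved" status value, the set of travel categories, and the sample records are all assumptions made for illustration.

```python
import json
from collections import defaultdict

TRAVEL_CATEGORIES = {"travel", "lodging"}  # assumed travel categories
STANDARD_BUDGET = 5000.00

# Hypothetical tool result; real records would carry far more metadata
raw_result = json.dumps([
    {"category": "travel", "amount": 450.25, "status": "approved", "receipt_url": "https://example.com/1"},
    {"category": "travel", "amount": 120.00, "status": "rejected", "receipt_url": "https://example.com/2"},
    {"category": "lodging", "amount": 300.50, "status": "approved", "receipt_url": "https://example.com/3"},
    {"category": "meals", "amount": 42.10, "status": "approved", "receipt_url": "https://example.com/4"},
])


def totals_by_category(raw_json: str) -> dict[str, float]:
    """Hypothetical helper: sum approved expenses per category."""
    totals = defaultdict(float)
    for item in json.loads(raw_json):
        if item["status"] == "approved":  # assumed status value
            totals[item["category"]] += item["amount"]
    return {category: round(amount, 2) for category, amount in totals.items()}


totals = totals_by_category(raw_result)
travel_total = sum(v for k, v in totals.items() if k in TRAVEL_CATEGORIES)

# Only this printed line would need to reach the model's context
print(f"travel={travel_total:.2f} over_budget={travel_total > STANDARD_BUDGET}")
# travel=750.75 over_budget=False
```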

2. Sequential Dependency Optimization

The API has a sequential dependency: get_custom_budget(user_id) can only be called after analyzing expenses to identify who exceeded the standard $5,000 budget. In traditional tool calling, each dependent step needs its own round trip through the model: fetch team members, fetch expenses for each person, identify those over budget, then check their custom budgets. With PTC, Claude writes code that orchestrates this workflow in the code execution environment, making programmatic tool calls in a loop and maintaining state across calls. Both approaches made 4 API calls in this run, but for longer dependency chains this orchestration can replace many sequential round trips with fewer calls.

3. Computational Logic in Code Execution

Rather than tracking and summing each person's expenses in its own reasoning, Claude delegated the arithmetic and aggregation logic to Python code. This made the calculations precise and kept irrelevant metadata (like receipt URLs and merchant locations) out of the model's context entirely.
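
As a small sketch, the overages in the summary can be reproduced from the reported totals. Using Decimal for exact currency arithmetic is an assumption made here, not necessarily what Claude's generated code did.

```python
from decimal import Decimal

STANDARD_BUDGET = Decimal("5000.00")

# Travel totals reported in the summary
spent = {
    "ENG001": Decimal("9177.88"),
    "ENG003": Decimal("6483.49"),
    "ENG007": Decimal("5289.35"),
}

# Assumption: Decimal is used to avoid binary floating-point rounding on cents
overages = {emp: total - STANDARD_BUDGET for emp, total in spent.items()}

for emp, amount in overages.items():
    print(f"{emp}: ${amount:,.2f}")
# ENG001: $4,177.88
# ENG003: $1,483.49
# ENG007: $289.35
```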


When to Use PTC

PTC is most beneficial when:

  • Working with large, metadata-rich datasets that need filtering, parsing, or aggregation (like our expense analysis with receipt URLs, approval chains, merchant details, etc.)
  • Sequential dependencies exist where one tool call depends on the results of previous calls (like checking custom budgets only for employees who exceeded standard limits)
  • Multiple tool calls are needed in sequence or in loops across similar entities (checking expenses and budgets for each team member)
  • Computational logic can reduce what needs to flow through the model's context
  • Tools are safe for programmatic/repeated execution without human oversight
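
The last criterion suggests opting tools in one at a time instead of exposing all of them to code. The sketch below assumes a tool is made callable from code through an allowed_callers field set to the code execution tool version; check both the field name and the version string against the current API documentation. The approve_expense tool and the enable_ptc helper are hypothetical.

```python
# Assumption: field name and version string should be verified against the API docs
CODE_EXECUTION_CALLER = "code_execution_20250825"

# Tool definitions are abbreviated; descriptions and input schemas are omitted
tools = [
    {"name": "get_custom_budget"},  # read-only lookup
    {"name": "approve_expense"},  # hypothetical tool with side effects
]


def enable_ptc(tool_defs: list[dict], safe_names: set[str]) -> list[dict]:
    """Hypothetical helper: copy the tools, opting in only the named ones."""
    result = []
    for tool in tool_defs:
        tool = dict(tool)  # shallow copy so the originals stay unchanged
        if tool["name"] in safe_names:
            tool["allowed_callers"] = [CODE_EXECUTION_CALLER]
        result.append(tool)
    return result


ptc_tools = enable_ptc(tools, safe_names={"get_custom_budget"})
```

An explicit allowlist keeps tools with side effects on the regular tool-calling path, where each call is easier to review individually.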

Conclusion

Our team expense analysis demonstrated PTC's strengths: sharply reducing context consumption on large, metadata-rich datasets and orchestrating workflows with sequential dependencies. By letting Claude write code that calls tools and processes their results programmatically, we cut token usage by 85.6% while still identifying exactly who exceeded their budget and by how much.

PTC is particularly valuable for workflows involving bulk data processing with rich metadata, repeated tool invocations with dependencies, or scenarios where raw tool outputs would otherwise pollute the model's context.

Next Steps

Try adapting this pattern to your own use cases:

  • Financial data analysis and reporting with sequential lookups
  • Multi-entity health checks that depend on initial scan results
  • Large file processing with metadata (CSV, JSON, XML parsing)
  • Database query result aggregation with follow-up queries
  • Batch API operations with conditional logic based on initial results
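
As a possible starting point for the health check and large file cases, this sketch reduces a CSV scan result to the short list of hosts that need a follow-up call. The column names, status values, sample rows, and the hosts_needing_followup helper are all hypothetical.

```python
import csv
import io

# Hypothetical scan result returned by a tool
raw_csv = """host,region,status,latency_ms
web-1,us-east,ok,35
web-2,us-east,error,900
web-3,eu-west,ok,48
web-4,eu-west,timeout,5000
"""


def hosts_needing_followup(csv_text: str) -> list[str]:
    """Hypothetical helper: keep only hosts whose status is not the assumed 'ok'."""
    reader = csv.DictReader(io.StringIO(csv_text))
    return [row["host"] for row in reader if row["status"] != "ok"]


followups = hosts_needing_followup(raw_csv)
print(followups)  # ['web-2', 'web-4']
```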