Claude Cookbook

Tool choice

Control how Claude selects tools by using the tool_choice parameter for forced or automatic selection.

Alex Albert
@alexalbertt
Published on May 15, 2024

Tool use supports a parameter called tool_choice that lets you control whether Claude calls a tool and which one it calls. In this notebook, we'll look at how it works and when to use it. Before going any further, make sure you are comfortable with the basics of tool use with Claude.

This notebook covers three options for the tool_choice parameter:

  • auto allows Claude to decide whether to call any provided tools or not
  • tool allows us to force Claude to always use a particular tool
  • any tells Claude that it must use one of the provided tools, but doesn't force a particular tool
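
Each option is passed as a small dictionary with a type key, and only tool needs a second key. Here is a minimal sketch of the three shapes; make_tool_choice is a hypothetical helper written for illustration, not part of the Anthropic SDK.

```python
def make_tool_choice(mode, name=None):
    """Build a tool_choice dict. Hypothetical helper, not an SDK function."""
    if mode in ("auto", "any"):
        # These two modes need only the "type" key.
        return {"type": mode}
    if mode == "tool":
        # Forcing a tool also requires the name of the tool to force.
        if not name:
            raise ValueError("mode 'tool' needs a tool name")
        return {"type": "tool", "name": name}
    raise ValueError(f"mode not covered by this helper: {mode}")


print(make_tool_choice("auto"))  # {'type': 'auto'}
print(make_tool_choice("any"))  # {'type': 'any'}
print(make_tool_choice("tool", "web_search"))  # {'type': 'tool', 'name': 'web_search'}
```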

Let's take a look at each option in detail. We'll start by importing the Anthropic SDK:

from anthropic import Anthropic

client = Anthropic()  # Reads the API key from the ANTHROPIC_API_KEY environment variable
MODEL_NAME = "claude-haiku-5-5"

Model note: this notebook uses claude-haiku-5-5 because forced tool_choice ({"type": "tool"} / {"type": "any"}) is accepted on Claude Haiku 5.5 but rejected with a 400 by Claude Opus 5.5, Claude Sonnet 5.5, and Claude Fable 5.1. On those models use tool_choice: {"type": "auto"} with an explicit instruction naming the tool, add "strict": true to the tool definition, or use structured outputs (output_config.format). Haiku 5.5 may return thinking blocks before the tool_use block, so read blocks by type rather than by position.
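
One way to apply this note is to choose the request options based on whether the model accepts a forced tool_choice. The sketch below combines two of the fallbacks named above (auto with an explicit instruction, plus "strict": true). The helper request_options, its supports_forced_choice flag, the demo tool, and the instruction wording are all assumptions made for illustration.

```python
def request_options(tool, prompt, supports_forced_choice):
    """Hypothetical helper: build tools, tool_choice, and messages arguments."""
    if supports_forced_choice:
        return {
            "tools": [tool],
            "tool_choice": {"type": "tool", "name": tool["name"]},
            "messages": [{"role": "user", "content": prompt}],
        }
    # Fallback: copy the tool with "strict" set and name it in the prompt.
    # The instruction wording is an assumption; tune it for your use case.
    instruction = f"Use the {tool['name']} tool to respond."
    return {
        "tools": [{**tool, "strict": True}],
        "tool_choice": {"type": "auto"},
        "messages": [{"role": "user", "content": f"{instruction}\n\n{prompt}"}],
    }


# Hypothetical tool definition used only for this example.
demo_tool = {
    "name": "lookup",
    "description": "Looks up a topic",
    "input_schema": {
        "type": "object",
        "properties": {"topic": {"type": "string"}},
        "required": ["topic"],
        "additionalProperties": False,
    },
}

forced = request_options(demo_tool, "Tell me about tides.", True)
fallback = request_options(demo_tool, "Tell me about tides.", False)
print(forced["tool_choice"])  # {'type': 'tool', 'name': 'lookup'}
print(fallback["tool_choice"])  # {'type': 'auto'}
```

Either dictionary could be unpacked into client.messages.create alongside model and max_tokens. The fallback asks for the tool rather than guaranteeing it, so the caller should still check that a tool_use block came back.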

Auto

Setting tool_choice to auto lets the model decide whether to use a tool. This is the default behavior when you provide tools.

To demonstrate this, we're going to provide Claude with a fake web search tool. We will ask Claude questions, some that require calling the web search tool and others that Claude should be able to answer on its own.

Let's start by defining a tool called web_search. To keep this demo simple, the function only prints a message and does not actually search the web:

def web_search(topic):
    print(f"pretending to search the web for {topic}")


web_search_tool = {
    "name": "web_search",
    "description": "A tool to retrieve up to date information on a given topic by searching the web",
    "input_schema": {
        "type": "object",
        "properties": {
            "topic": {"type": "string", "description": "The topic to search the web for"},
        },
        "required": ["topic"],
    },
}
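
The input_schema describes the arguments Claude is expected to send when it calls the tool. As a rough illustration of what the schema asks for, here is a hand-rolled check that covers only required keys and the string and number types. The helper input_errors is hypothetical, and a real application would likely use a full JSON Schema validator instead.

```python
# Only the JSON Schema types used in this notebook are mapped here.
JSON_TYPES = {"string": str, "number": (int, float)}


def input_errors(schema, tool_input):
    """Hypothetical partial validator: list the problems found in tool_input."""
    errors = [
        f"missing: {key}" for key in schema.get("required", []) if key not in tool_input
    ]
    for key, value in tool_input.items():
        spec = schema["properties"].get(key)
        if spec is None:
            # Stricter than JSON Schema's default: an extra key would break
            # a call such as web_search(**tool_input).
            errors.append(f"unexpected: {key}")
        elif isinstance(value, bool) or not isinstance(value, JSON_TYPES[spec["type"]]):
            # bool is checked separately because it is a subclass of int.
            errors.append(f"wrong type: {key}")
    return errors


search_schema = {
    "type": "object",
    "properties": {"topic": {"type": "string"}},
    "required": ["topic"],
}

print(input_errors(search_schema, {"topic": "weather"}))  # []
print(input_errors(search_schema, {}))  # ['missing: topic']
print(input_errors(search_schema, {"topic": 42}))  # ['wrong type: topic']
```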

Next, we write a function that accepts a user_query and sends it to Claude along with the web_search_tool.

We also set tool_choice to auto:

tool_choice={"type": "auto"}

Here's the complete function:

from datetime import date
def chat_with_web_search(user_query):
messages = [{"role": "user", "content": user_query}]
system_prompt = f"""
Answer as many questions as you can using your existing knowledge.
Only search the web for queries that you can not confidently answer.
Today's date is {date.today().strftime("%B %d %Y")}
If you think a user's question involves something in the future that hasn't happened yet, use the search tool.
"""
response = client.messages.create(
system=system_prompt,
model=MODEL_NAME,
messages=messages,
max_tokens=2048,
tool_choice={"type": "auto"},
tools=[web_search_tool],
)
last_content_block = response.content[-1]
if last_content_block.type == "text":
print("Claude did NOT call a tool")
print(f"Assistant: {last_content_block.text}")
elif last_content_block.type == "tool_use":
print("Claude wants to use a tool")
print(last_content_block)
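
A response's content list can mix thinking, text, and tool_use blocks, which is why the model note recommends reading blocks by type. The offline sketch below shows the difference without calling the API. The SimpleNamespace objects and their values are made-up stand-ins for the SDK's content blocks, and blocks_of_type is a hypothetical helper.

```python
from types import SimpleNamespace


def blocks_of_type(content, block_type):
    """Hypothetical helper: return every block whose type matches."""
    return [block for block in content if block.type == block_type]


# Made-up stand-ins for SDK content blocks, not real model output.
sample_content = [
    SimpleNamespace(type="thinking", thinking="This needs current data."),
    SimpleNamespace(type="text", text="Let me look that up."),
    SimpleNamespace(type="tool_use", name="web_search", input={"topic": "weather"}),
]

# Position 0 holds the thinking block here, not the text or the tool call.
print(sample_content[0].type)  # thinking

# Filtering by type finds the tool call wherever it sits in the list.
tool_calls = blocks_of_type(sample_content, "tool_use")
print([block.name for block in tool_calls])  # ['web_search']
```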

Let's start with a question Claude should be able to answer without using the tool:

chat_with_web_search("What color is the sky?")
Claude did NOT call a tool
Assistant: The sky is usually blue during the day. This happens because of Rayleigh scattering: sunlight passes through the atmosphere, and shorter blue wavelengths scatter off air molecules more than longer red wavelengths do, so blue light reaches our eyes from all directions.

The sky can look different under other conditions. At sunrise and sunset it often looks orange, pink, or red, because light travels through more atmosphere and the blue is scattered out. On cloudy days it can look gray or white, and at night it is dark.

When we ask "What color is the sky?", Claude does not use the tool. Let's try asking something that Claude should use the web search tool to answer:

chat_with_web_search("Who won the most recent Miami Grand Prix?")
Claude wants to use a tool
ToolUseBlock(id='toolu_01SpdeYBZfEhEMHUgC45MLau', caller=DirectCaller(type='direct'), input={'topic': 'Miami Grand Prix 2026 race winner'}, name='web_search', type='tool_use')

When we ask about the most recent Miami Grand Prix, Claude cannot be sure its knowledge is current, so it uses the web search tool!
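
Claude only requests the call; our code is responsible for running the tool and reporting back. Here is a minimal sketch of the messages a follow-up request might carry, reusing the id and input from the output above. The helpers fake_web_search and follow_up_messages are hypothetical, and SimpleNamespace stands in for the SDK's ToolUseBlock.

```python
from types import SimpleNamespace


def fake_web_search(topic):
    # Hypothetical variant of web_search that returns its message as a string.
    return f"pretending to search the web for {topic}"


def follow_up_messages(user_query, content):
    """Hypothetical helper: run each tool call and build the next message list."""
    results = [
        {
            "type": "tool_result",
            "tool_use_id": block.id,  # Links the result to the call it answers
            "content": fake_web_search(**block.input),
        }
        for block in content
        if block.type == "tool_use"
    ]
    return [
        {"role": "user", "content": user_query},
        # Send the assistant turn back unchanged, including any thinking blocks.
        {"role": "assistant", "content": content},
        {"role": "user", "content": results},
    ]


# Stand-in for the ToolUseBlock printed above.
search_call = SimpleNamespace(
    type="tool_use",
    id="toolu_01SpdeYBZfEhEMHUgC45MLau",
    name="web_search",
    input={"topic": "Miami Grand Prix 2026 race winner"},
)
next_messages = follow_up_messages(
    "Who won the most recent Miami Grand Prix?", [search_call]
)
print([message["role"] for message in next_messages])  # ['user', 'assistant', 'user']
```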

Let's try a few more examples:

# Claude should NOT need to use the tool for this:
chat_with_web_search("Who won the superbowl in 2022?")
Claude did NOT call a tool
Assistant: The **Los Angeles Rams** won Super Bowl LVI in February 2022, beating the Cincinnati Bengals 23–20 at SoFi Stadium in Inglewood, California.

# Claude SHOULD use the tool for this:
chat_with_web_search("Who won the most recent Super Bowl?")
Claude wants to use a tool
ToolUseBlock(id='toolu_01538T8powgXWLgxc53avSnj', caller=DirectCaller(type='direct'), input={'topic': 'Super Bowl LX winner February 2026'}, name='web_search', type='tool_use')
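
The four questions above, each paired with whether a search is expected, make a small regression set for auto mode. Here is one possible way to check them, assuming a calls_tool function that sends a query to Claude and returns True when a tool_use block comes back. The names CASES, mismatches, and always_searches are hypothetical, and always_searches is a stub rather than a real model call.

```python
# (query, whether we expect Claude to call web_search)
CASES = [
    ("What color is the sky?", False),
    ("Who won the most recent Miami Grand Prix?", True),
    ("Who won the superbowl in 2022?", False),
    ("Who won the most recent Super Bowl?", True),
]


def mismatches(calls_tool, cases):
    """Hypothetical helper: list queries where tool use differs from expectation."""
    return [query for query, expected in cases if calls_tool(query) != expected]


def always_searches(query):
    # Stub that imitates a model calling the tool for every query.
    return True


print(mismatches(always_searches, CASES))
# ['What color is the sky?', 'Who won the superbowl in 2022?']
```

Rerunning a set like this after each prompt change gives a quick signal of whether Claude is searching too often or too rarely.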

Your Prompt Matters!

When tool_choice is set to auto, it's important to spend time writing a detailed prompt. Claude can often be over-eager to call tools, and a detailed prompt helps it determine when to call a tool and when not to. In the example above, we included specific instructions in the system prompt:

system_prompt = f"""
Answer as many questions as you can using your existing knowledge.
Only search the web for queries that you can not confidently answer.
Today's date is {date.today().strftime("%B %d %Y")}
If you think a user's question involves something in the future that hasn't happened yet, use the search tool.
"""

Forcing a specific tool

We can force Claude to use a particular tool using tool_choice. In the example below, we've defined two simple tools:

tools = [
    {
        "name": "print_sentiment_scores",
        "description": "Prints the sentiment scores of a given tweet or piece of text.",
        "input_schema": {
            "type": "object",
            "properties": {
                "positive_score": {
                    "type": "number",
                    "description": "The positive sentiment score, ranging from 0.0 to 1.0.",
                },
                "negative_score": {
                    "type": "number",
                    "description": "The negative sentiment score, ranging from 0.0 to 1.0.",
                },
                "neutral_score": {
                    "type": "number",
                    "description": "The neutral sentiment score, ranging from 0.0 to 1.0.",
                },
            },
            "required": ["positive_score", "negative_score", "neutral_score"],
        },
    },
    {
        "name": "calculator",
        "description": "Adds two numbers",
        "input_schema": {
            "type": "object",
            "properties": {
                "num1": {"type": "number", "description": "first number to add"},
                "num2": {"type": "number", "description": "second number to add"},
            },
            "required": ["num1", "num2"],
        },
    },
]
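
These definitions describe the tools to Claude but do not implement them. A minimal sketch of matching Python functions might look like the following; the function bodies, the output format, and the HANDLERS and run_tool names are assumptions, while the parameter names come from the schemas above.

```python
def print_sentiment_scores(positive_score, negative_score, neutral_score):
    # Assumed implementation: print the three scores and return the same line.
    line = (
        f"positive={positive_score:.2f} "
        f"negative={negative_score:.2f} "
        f"neutral={neutral_score:.2f}"
    )
    print(line)
    return line


def calculator(num1, num2):
    # Assumed implementation of the "add two numbers" tool.
    return num1 + num2


# Hypothetical lookup table from tool name to Python function.
HANDLERS = {
    "print_sentiment_scores": print_sentiment_scores,
    "calculator": calculator,
}


def run_tool(name, tool_input):
    """Hypothetical dispatcher: call the named tool with Claude's input."""
    if name not in HANDLERS:
        raise ValueError(f"unknown tool: {name}")
    # The schema property names match the function parameter names.
    return HANDLERS[name](**tool_input)


print(run_tool("calculator", {"num1": 4, "num2": 2}))  # 6
```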

Our goal is to write a function called analyze_tweet_sentiment that takes a tweet and prints a basic sentiment analysis of that tweet. Eventually we will "force" Claude to use our sentiment analysis tool, but we'll start by showing what happens when we do not force the tool use.

In this first "bad" version of the analyze_tweet_sentiment function, we provide Claude with both tools and, for the sake of comparison, set tool_choice to "auto":

tool_choice={"type": "auto"}

We are deliberately not giving Claude a well-written prompt, so that the impact of forcing a particular tool is easier to see.

def analyze_tweet_sentiment(query):
    response = client.messages.create(
        model=MODEL_NAME,
        max_tokens=4096,
        tools=tools,
        tool_choice={"type": "auto"},
        messages=[{"role": "user", "content": query}],
    )
    print(response)

Let's see what happens when we call the function with the tweet "Holy cow, I just made the most incredible meal!"

analyze_tweet_sentiment("Holy cow, I just made the most incredible meal!")
Message(id='msg_011Cg4UE1eK9vKN67pFtQGAE', container=None, content=[ThinkingBlock(signature='CAQS3wQKVAgSGAIiQMDKvq1uCMHUFMYMLRqz9mc8ezXulDzkMGkuTQHJIrvlB06LzRbMsiGV9wrypeySQOKKwY0o/2Ue/a3Y58uWy0coATgBQgh0aGlua2luZxIMce+sUvV2rOuYXjsCGgz/XltMeJn60CZXp5wiMIA8qT8ZyWA5Kus+50RkRuihJ1IK0DW/cuTU6uqTVQWd02B9p+ck0VGPe2A1ElNw0yq4Axt7+RN5Ah7vznLvh/csm6LWn73juCvwYET8rIl1EArIVDdU24vIb3Ot5CVsRh16xSMsrvuF1MPvQ52nLZy7y7B47ZgNxHE8SxwQ9xMbtwyb5Y3fWqetr+YfzJ1R1Siz2u6+21D4+QRQQYhyUyjBO7M2XwpQsM1Hxw8J5u3CUFQTyde3aj2pR+p6fmR8Xct/+/YjBlTvkr9vr3dnOqmUZ8O7AuRA8WhG3EB6Ja1pLPXqD/cvp8gc5AT4/hVohJymzSvCG4lS+bwXAz5q7d1EiVnW1xYeCwepie3FEEBr4h7z2ZBbG/6NBcA+ATyUiprE+sfaPM0/1dO//tSzgmqElfgXaFskT2j4veYlOdTqN1sYYkFLr2q9CWC+m66oxEKlILZuv75J70mGscNdzSNmpj9U6ZP9XF1fDBShCayoD4ldplrmBYVoIytxhtXK5uK0DWE+ZMhTznOPgaN/pTcXtxxH+JDxTKAia9R8Ybt3lHzmo1Xe+rpMb+c7y3VZ4LPZLLOeN/bBvGCT3UrHzPThmup2iC4Cv/TPfYdCDuMzsblC9pYmsCza1Lm6zgeeBkVIflyviJvP9ynaGAI=', thinking="The user says a sentence. They didn't ask for sentiment analysis explicitly. The tool prints sentiment scores of a given text, but the tool takes scores as input, not text. Odd tool: it takes positive/negative/neutral scores as parameters. I could compute the sentiment myself and call the tool. But is that appropriate? The user just made an exclamation. Perhaps they want a reply. I should respond warmly and ask what meal. Maybe don't call tools. Keep short.", type='thinking'), TextBlock(citations=None, text="That sounds like a great cooking win! What did you make? 
I'd love to hear about it, whether it was a new recipe or something you improvised.", type='text')], model='claude-haiku-5-5', role='assistant', stop_details=None, stop_reason='end_turn', stop_sequence=None, type='message', usage=Usage(cache_creation=CacheCreation(ephemeral_1h_input_tokens=0, ephemeral_5m_input_tokens=0), cache_creation_input_tokens=0, cache_read_input_tokens=0, inference_geo='global', input_tokens=641, output_tokens=204, output_tokens_details=OutputTokensDetails(thinking_tokens=159), server_tool_use=None, service_tier='standard', iterations=[{'input_tokens': 641, 'output_tokens': 204, 'cache_read_input_tokens': 0, 'cache_creation_input_tokens': 0, 'cache_creation': {'ephemeral_5m_input_tokens': 0, 'ephemeral_1h_input_tokens': 0}, 'type': 'message'}]), diagnostics=None)

Claude does not call our sentiment analysis tool:

"That's awesome! It sounds like you're really excited about what you cooked up! ... What did you make?"

Next, let's imagine someone tweets this: "I love my cats! I had four and just adopted 2 more! Guess how many I have now?"

analyze_tweet_sentiment(
"I love my cats! I had four and just adopted 2 more! Guess how many I have now?"
)
Message(id='msg_011Cg4UE7w5FcmGvkmnTu5VZ', container=None, content=[ThinkingBlock(signature='CAQS3wQKVAgSGAIiQJ7UaMKDMvsTIn1kJ0Te9nRzODOnCAoYHJi+CGhKk5UDoE4DeWUxufJOoIxpqttyVQh7wM92v7yThy+IoTtd03MoATgBQgh0aGlua2luZxIMNFG7YQbnyz2X1D/TGgxXg2nr0W4L8ZstJwkiMF5b0+gbQPn/feXqPS2jpUzsr6t1S4yFIHieCLh57xTWkooGV20IQe+UNKWUZaUVHCq4A3Cui6nrsekoJzDtQwDbsS88joumwS8jQIkBE4IaLYXQ5egQn55YJg1vdo7jWHU2+YgpfwNoZ+D/dKDbYxtvxkKZLyyo8ZL8caV9COfVJlcIbyWiL7QImqjJ58elKjt9ylwb1W6ML6mgLVt3UX/RKwA/eXXDUgHlAzn7MGM869AdSRbI6vuA9+8PgXgwWJQCa9Uo7WwwtJ4NYILHYUdyYWA43fDb5raTKAEFZ638DnupUnsL9SpRU0k24iInBxEoOoshgQsWpwayrFjgBzvsUtv6BCU5VnJYF09P+QPq05xYj/ssE0J/XL9Yu8M3HXJtuzFirD5YTI8R9D5H/GrvzkM5dXhmXobacc4zC5YC6MZ3CveLLPMJ2D2WRf/SBo1t3+0N25Gp+yZ2Tc4Gu37jWykiNDLZaSPrOvgAVBmPT+h0IIfFxsNjK3xaq7xeOiUMbbWdUzW0FlxkdjTUW4ZUJep9JksYQglCuGLmyuidnyIdb+XwadKO/GWglT1hNX15S+3Mi3BmQGojGfUNmvawbfuwmdvsFXZpCZyiaZLcNsqxu1axCgCvpWmVgiEwEQKRLvvLaFdS3BeQGAI=', thinking="The user asks a simple math question: 4 + 2 = 6. I can use calculator tool. Should I? It's simple; could just answer. The tool exists; using it is fine. I'll call calculator with 4 and 2.", type='thinking'), ToolUseBlock(id='toolu_01DoLR6PzfydqVfjbS9iRgQ6', caller=DirectCaller(type='direct'), input={'num1': 4, 'num2': 2}, name='calculator', type='tool_use')], model='claude-haiku-5-5', role='assistant', stop_details=None, stop_reason='tool_use', stop_sequence=None, type='message', usage=Usage(cache_creation=CacheCreation(ephemeral_1h_input_tokens=0, ephemeral_5m_input_tokens=0), cache_creation_input_tokens=0, cache_read_input_tokens=0, inference_geo='global', input_tokens=652, output_tokens=144, output_tokens_details=OutputTokensDetails(thinking_tokens=73), server_tool_use=None, service_tier='standard', iterations=[{'input_tokens': 652, 'output_tokens': 144, 'cache_read_input_tokens': 0, 'cache_creation_input_tokens': 0, 'cache_creation': {'ephemeral_5m_input_tokens': 0, 'ephemeral_1h_input_tokens': 0}, 'type': 'message'}]), diagnostics=None)

Claude wants to call the calculator tool:

ToolUseBlock(id='toolu_01...', input={'num1': 4, 'num2': 2}, name='calculator', type='tool_use')

Clearly, this implementation is not doing what we want (mostly because we set it up to fail): neither tweet produced sentiment scores.

Next, let's force Claude to always use the print_sentiment_scores tool by updating tool_choice:

tool_choice={"type": "tool", "name": "print_sentiment_scores"}

In addition to setting type to tool, we must provide a particular tool name.

def analyze_tweet_sentiment(query):
    response = client.messages.create(
        model=MODEL_NAME,
        max_tokens=4096,
        tools=tools,
        tool_choice={"type": "tool", "name": "print_sentiment_scores"},
        messages=[{"role": "user", "content": query}],
    )
    print(response)

Now, if we send Claude the same tweets as before, it will always call the print_sentiment_scores tool:

analyze_tweet_sentiment("Holy cow, I just made the most incredible meal!")
Message(id='msg_011Cg4UECUfkHso53Kieoabs', container=None, content=[ToolUseBlock(id='toolu_01WJoB9kA8sjR17wJ8vK4VCq', caller=DirectCaller(type='direct'), input={'positive_score': 0.95, 'negative_score': 0.02, 'neutral_score': 0.03}, name='print_sentiment_scores', type='tool_use')], model='claude-haiku-5-5', role='assistant', stop_details=None, stop_reason='tool_use', stop_sequence=None, type='message', usage=Usage(cache_creation=CacheCreation(ephemeral_1h_input_tokens=0, ephemeral_5m_input_tokens=0), cache_creation_input_tokens=0, cache_read_input_tokens=0, inference_geo='global', input_tokens=772, output_tokens=90, output_tokens_details=OutputTokensDetails(thinking_tokens=0), server_tool_use=None, service_tier='standard', iterations=[{'input_tokens': 772, 'output_tokens': 90, 'cache_read_input_tokens': 0, 'cache_creation_input_tokens': 0, 'cache_creation': {'ephemeral_5m_input_tokens': 0, 'ephemeral_1h_input_tokens': 0}, 'type': 'message'}]), diagnostics=None)

Claude calls our print_sentiment_scores tool:

ToolUseBlock(id='toolu_01...', input={'positive_score': 0.95, 'negative_score': 0.02, 'neutral_score': 0.03}, name='print_sentiment_scores', type='tool_use')
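
Because the forced call arrives with structured input, we can read the scores directly instead of parsing free text. Here is a minimal sketch using the scores from the output above; sentiment_from is a hypothetical helper, SimpleNamespace stands in for the SDK's ToolUseBlock, and picking the highest score as the label is our own assumption.

```python
from types import SimpleNamespace


def sentiment_from(content):
    """Hypothetical helper: return (label, scores) from a forced tool call."""
    call = next(
        block
        for block in content
        if block.type == "tool_use" and block.name == "print_sentiment_scores"
    )
    scores = call.input
    # Assumption: the label is the category with the highest score.
    label = max(scores, key=scores.get).replace("_score", "")
    return label, scores


# Stand-in for the ToolUseBlock shown above.
meal_content = [
    SimpleNamespace(
        type="tool_use",
        name="print_sentiment_scores",
        input={"positive_score": 0.95, "negative_score": 0.02, "neutral_score": 0.03},
    )
]

label, scores = sentiment_from(meal_content)
print(label)  # positive
```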

Even if we try to trip up Claude with a "math-y" tweet, it still calls the print_sentiment_scores tool:

analyze_tweet_sentiment(
"I love my cats! I had four and just adopted 2 more! Guess how many I have now?"
)
Message(id='msg_011Cg4UEHS5DckQXLEsK4bp5', container=None, content=[ToolUseBlock(id='toolu_01B4Pdo9ceA6PAqtGNufwPyy', caller=DirectCaller(type='direct'), input={'positive_score': 0.95, 'negative_score': 0.01, 'neutral_score': 0.04}, name='print_sentiment_scores', type='tool_use'), ToolUseBlock(id='toolu_01Rciej4xSiLg62Ff4fumQTk', caller=DirectCaller(type='direct'), input={'num1': 4, 'num2': 2}, name='calculator', type='tool_use')], model='claude-haiku-5-5', role='assistant', stop_details=None, stop_reason='tool_use', stop_sequence=None, type='message', usage=Usage(cache_creation=CacheCreation(ephemeral_1h_input_tokens=0, ephemeral_5m_input_tokens=0), cache_creation_input_tokens=0, cache_read_input_tokens=0, inference_geo='global', input_tokens=783, output_tokens=157, output_tokens_details=OutputTokensDetails(thinking_tokens=0), server_tool_use=None, service_tier='standard', iterations=[{'input_tokens': 783, 'output_tokens': 157, 'cache_read_input_tokens': 0, 'cache_creation_input_tokens': 0, 'cache_creation': {'ephemeral_5m_input_tokens': 0, 'ephemeral_1h_input_tokens': 0}, 'type': 'message'}]), diagnostics=None)

Forcing a tool guarantees that the named tool is called, but it does not stop Claude from calling other tools in the same turn: in the run above, it also called calculator in parallel. If you need exactly one tool call, also add "disable_parallel_tool_use": True to the tool_choice dictionary.
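
Here is a minimal sketch of that tool_choice value, plus a defensive check for code that expects a single call. The helper only_tool_call is hypothetical, and the SimpleNamespace objects stand in for the two ToolUseBlock objects from the run above.

```python
from types import SimpleNamespace

# Pass this as tool_choice to force the named tool and disallow parallel calls.
single_tool_choice = {
    "type": "tool",
    "name": "print_sentiment_scores",
    "disable_parallel_tool_use": True,
}


def only_tool_call(content):
    """Hypothetical guard: return the single tool_use block or raise."""
    calls = [block for block in content if block.type == "tool_use"]
    if len(calls) != 1:
        raise ValueError(f"expected 1 tool call, got {len(calls)}")
    return calls[0]


# Stand-ins for the two parallel calls in the cat tweet response.
parallel_content = [
    SimpleNamespace(type="tool_use", name="print_sentiment_scores"),
    SimpleNamespace(type="tool_use", name="calculator"),
]

try:
    only_tool_call(parallel_content)
except ValueError as err:
    print(err)  # expected 1 tool call, got 2
```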

Even though we're forcing Claude to call our print_sentiment_scores tool, we should still employ some basic prompt engineering:

def analyze_tweet_sentiment(query):
prompt = f"""
Analyze the sentiment in the following tweet:
<tweet>{query}</tweet>
"""
response = client.messages.create(
model=MODEL_NAME,
max_tokens=4096,
tools=tools,
tool_choice={"type": "auto"},
messages=[{"role": "user", "content": prompt}],
)
print(response)

Any

The final option for tool_choice is any which allows us to tell Claude "you must call a tool, but you can pick which one". Imagine we want to create a SMS chatbot using Claude. The only way for this chatbot to actually "communicate" with a user is via SMS text message.

In the example below, we make a very simple text-messaging assistant that has access to two tools:

  • send_text_to_user sends a text message to a user
  • get_customer_info looks up customer data based on a username

The idea is to create a chatbot that always calls one of these tools and never gives a non-tool response. In every situation, Claude should either call send_text_to_user to send a text message or call get_customer_info to get more customer information.

Most importantly, we set tool_choice to "any":

tool_choice={"type": "any"}
def send_text_to_user(text):
# Sends a text to the user
# We'll just print out the text to keep things simple:
print(f"TEXT MESSAGE SENT: {text}")
def get_customer_info(username):
return {
"username": username,
"email": f"{username}@email.com",
"purchases": [
{"id": 1, "product": "computer mouse"},
{"id": 2, "product": "screen protector"},
{"id": 3, "product": "usb charging cable"},
],
}
tools = [
{
"name": "send_text_to_user",
"description": "Sends a text message to a user",
"input_schema": {
"type": "object",
"properties": {
"text": {
"type": "string",
"description": "The piece of text to be sent to the user via text message",
},
},
"required": ["text"],
},
},
{
"name": "get_customer_info",
"description": "gets information on a customer based on the customer's username. Response includes email, username, and previous purchases. Only call this tool once a user has provided you with their username",
"input_schema": {
"type": "object",
"properties": {
"username": {
"type": "string",
"description": "The username of the user in question. ",
},
},
"required": ["username"],
},
},
]
system_prompt = """
All your communication with a user is done via text message.
Only call tools when you have enough information to accurately call them.
Do not call the get_customer_info tool until a user has provided you with their username. This is important.
If you do not know a user's username, simply ask a user for their username.
"""
def sms_chatbot(user_message):
messages = [{"role": "user", "content": user_message}]
response = client.messages.create(
system=system_prompt,
model=MODEL_NAME,
max_tokens=4096,
tools=tools,
tool_choice={"type": "any"},
messages=messages,
)
if response.stop_reason == "tool_use":
last_content_block = response.content[-1]
if last_content_block.type == "tool_use":
tool_name = last_content_block.name
tool_inputs = last_content_block.input
print(f"=======Claude Wants To Call The {tool_name} Tool=======")
if tool_name == "send_text_to_user":
send_text_to_user(tool_inputs["text"])
elif tool_name == "get_customer_info":
print(get_customer_info(tool_inputs["username"]))
else:
print("Oh dear, that tool doesn't exist!")
else:
print("No tool was called. This shouldn't happen!")

Let's start simple:

sms_chatbot("Hey there! How are you?")
=======Claude Wants To Call The send_text_to_user Tool=======
TEXT MESSAGE SENT: Hey there! I'm doing well, thanks for asking. How can I help you today? If you need help with your account or a previous purchase, please send me your username.

Claude responds by calling the send_text_to_user tool.

Next, we'll ask Claude something a bit trickier:

sms_chatbot("I need help looking up an order")
=======Claude Wants To Call The send_text_to_user Tool=======
TEXT MESSAGE SENT: I'd be happy to help you look up your order. Could you please provide your username?

Claude sends a text message asking the user for their username.

Now, let's see what happens when we provide Claude with our username:

sms_chatbot("I need help looking up an order. My username is jenny76")
=======Claude Wants To Call The get_customer_info Tool=======
{'username': 'jenny76', 'email': 'jenny76@email.com', 'purchases': [{'id': 1, 'product': 'computer mouse'}, {'id': 2, 'product': 'screen protector'}, {'id': 3, 'product': 'usb charging cable'}]}

Claude calls the get_customer_info tool, just as we hoped!
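
At this point the user has not received a reply, because sms_chatbot stops after one request. Since any requires a tool call on every request, a loop that feeds results back needs its own stopping rule. The sketch below assumes we stop once send_text_to_user has been called. The names run_sms_turn, create, handlers, and max_steps are hypothetical, and the scripted responses are made-up stand-ins for real model output.

```python
import json
from types import SimpleNamespace


def run_sms_turn(create, handlers, user_message, max_steps=5):
    """Hypothetical loop; create(messages) returns a list of content blocks."""
    messages = [{"role": "user", "content": user_message}]
    for _ in range(max_steps):
        content = create(messages)
        calls = [block for block in content if block.type == "tool_use"]
        if not calls:
            raise RuntimeError("expected a tool call with tool_choice 'any'")
        results = [
            {
                "type": "tool_result",
                "tool_use_id": call.id,
                "content": json.dumps(handlers[call.name](**call.input)),
            }
            for call in calls
        ]
        messages.append({"role": "assistant", "content": content})
        messages.append({"role": "user", "content": results})
        # Assumed stopping rule: the turn ends once a text has been sent.
        if any(call.name == "send_text_to_user" for call in calls):
            return messages
    raise RuntimeError("no text was sent within max_steps")


outbox = []


def record_text(text):
    # Stub for send_text_to_user that stores the message instead of sending it.
    outbox.append(text)
    return "sent"


demo_handlers = {
    "send_text_to_user": record_text,
    "get_customer_info": lambda username: {"username": username},  # Trimmed stub
}

# Made-up responses: first a lookup, then a text to the user.
script = iter([
    [SimpleNamespace(type="tool_use", id="call_1", name="get_customer_info",
                     input={"username": "jenny76"})],
    [SimpleNamespace(type="tool_use", id="call_2", name="send_text_to_user",
                     input={"text": "Which order do you need help with?"})],
])

history = run_sms_turn(
    lambda messages: next(script),
    demo_handlers,
    "I need help looking up an order. My username is jenny76",
)
print(outbox)  # ['Which order do you need help with?']
```

In a live version, create would wrap client.messages.create with tool_choice={"type": "any"} and return response.content. The max_steps cap keeps the loop from running indefinitely if Claude keeps choosing the lookup tool.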

Even if we send Claude a gibberish message, it will still call one of our tools:

sms_chatbot("askdj aksjdh asjkdbhas kjdhas 1+1 ajsdh")
=======Claude Wants To Call The send_text_to_user Tool=======
TEXT MESSAGE SENT: Hi! I'm not sure I understood your message. It looks like it may have been sent by mistake. Could you tell me what you need help with? If you have an account question, please share your username so I can look up your information.