Claude Cookbook

Tool search with embeddings

Scale Claude applications to thousands of tools using semantic embeddings for dynamic tool discovery.

Henry Keetay
@henrykeetay
Published on November 24, 2025

Tool Search with Embeddings: Scaling Claude to Thousands of Tools

Building Claude applications with dozens of specialized tools quickly hits a wall: providing all tool definitions upfront consumes your context window, increases latency and costs, and makes it harder for Claude to find the right tool. Beyond ~100 tools, this approach becomes impractical.

Semantic tool search solves this by treating tools as discoverable resources. Instead of front-loading hundreds of definitions, you give Claude a single tool_search tool that returns relevant capabilities on demand. For large libraries, this can cut the context spent on tool definitions by 90%+ and lets an application scale to thousands of tools.
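
How much context you save depends on the size of the library. The estimate below is a rough model, not a measurement. It assumes every definition (including tool_search) costs about the same t tokens, the library holds N tools, and Claude runs one search that loads k tools.

```latex
% Assumption: all definitions cost t tokens; one search loads k of N tools
\text{savings} \approx 1 - \frac{(1 + k)\,t}{N\,t} = 1 - \frac{1 + k}{N}

% Worked values for k = 5
N = 8:    \quad 1 - \tfrac{6}{8}    = 25\%
N = 100:  \quad 1 - \tfrac{6}{100}  = 94\%
N = 1000: \quad 1 - \tfrac{6}{1000} = 99.4\%
```

Under these assumptions the benefit is modest for a handful of tools and reaches 90% once the library holds about 60.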

By the end of this cookbook, you'll be able to:

  • Implement client-side tool search to scale Claude applications from dozens to thousands of tools
  • Use semantic embeddings to dynamically discover relevant tools based on task context
  • Apply this pattern to domain-specific tool libraries (APIs, databases, internal systems)

This pattern is used in production by teams managing large tool ecosystems where context efficiency is critical. We demonstrate it with a small set of tools for clarity, but the same approach applies to libraries with hundreds or thousands of tools.

Prerequisites

Before following this guide, ensure you have:

Required Knowledge

  • Python fundamentals - comfortable with functions, dictionaries, and basic data structures
  • Basic understanding of Claude tool use - we recommend reading the Tool Use Guide first

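Required Tools

  • A Jupyter environment with Python 3.10 or later (required by the Anthropic Python SDK)
  • An Anthropic API key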

Setup

First, install the required dependencies:

# Note: we use -q to avoid printing too much to stdout
# Use --only-binary to avoid build issues with pythran
%pip install --only-binary :all: -q anthropic sentence-transformers numpy python-dotenv

Ensure your .env file contains:

ANTHROPIC_API_KEY=your_key_here

Load your environment variables and configure the client:

import json
import random
from datetime import datetime, timedelta
from typing import Any

import anthropic
import numpy as np
from dotenv import load_dotenv
from sentence_transformers import SentenceTransformer

# Load environment variables from .env file
load_dotenv()

# Define model constant for easy updates
MODEL = "claude-sonnet-5-5"

# Initialize Claude client (API key loaded from environment)
claude_client = anthropic.Anthropic()

# Load the SentenceTransformer model
# all-MiniLM-L6-v2 is a lightweight model with 384-dimensional embeddings
# It will be downloaded from HuggingFace on first use
print("Loading SentenceTransformer model...")
embedding_model = SentenceTransformer("sentence-transformers/all-MiniLM-L6-v2")

print("✓ Clients initialized successfully")

Loading SentenceTransformer model...
✓ Clients initialized successfully

Define Tool Library

Before we can implement semantic search, we need tools to search through. We'll create a library of 8 tools across two categories: Weather and Finance.

In production, you might manage hundreds or thousands of tools spanning internal APIs, database operations, and third-party integrations. The search code does not depend on the number of tools, so it runs unchanged on these larger libraries; the small set here simply keeps the demonstration readable.

# Define our tool library with 2 domains
TOOL_LIBRARY = [
    # Weather Tools
    {
        "name": "get_weather",
        "description": "Get the current weather in a given location",
        "input_schema": {
            "type": "object",
            "properties": {
                "location": {
                    "type": "string",
                    "description": "The city and state, e.g. San Francisco, CA",
                },
                "unit": {
                    "type": "string",
                    "enum": ["celsius", "fahrenheit"],
                    "description": "The unit of temperature",
                },
            },
            "required": ["location"],
        },
    },
    {
        "name": "get_forecast",
        "description": "Get the weather forecast for multiple days ahead",
        "input_schema": {
            "type": "object",
            "properties": {
                "location": {
                    "type": "string",
                    "description": "The city and state",
                },
                "days": {
                    "type": "number",
                    "description": "Number of days to forecast (1-10)",
                },
            },
            "required": ["location", "days"],
        },
    },
    {
        "name": "get_timezone",
        "description": "Get the current timezone and time for a location",
        "input_schema": {
            "type": "object",
            "properties": {
                "location": {
                    "type": "string",
                    "description": "City name or timezone identifier",
                }
            },
            "required": ["location"],
        },
    },
    {
        "name": "get_air_quality",
        "description": "Get current air quality index and pollutant levels for a location",
        "input_schema": {
            "type": "object",
            "properties": {
                "location": {
                    "type": "string",
                    "description": "City name or coordinates",
                }
            },
            "required": ["location"],
        },
    },
    # Finance Tools
    {
        "name": "get_stock_price",
        "description": "Get the current stock price and market data for a given ticker symbol",
        "input_schema": {
            "type": "object",
            "properties": {
                "ticker": {
                    "type": "string",
                    "description": "Stock ticker symbol (e.g., AAPL, GOOGL)",
                },
                "include_history": {
                    "type": "boolean",
                    "description": "Include historical data",
                },
            },
            "required": ["ticker"],
        },
    },
    {
        "name": "convert_currency",
        "description": "Convert an amount from one currency to another using current exchange rates",
        "input_schema": {
            "type": "object",
            "properties": {
                "amount": {
                    "type": "number",
                    "description": "Amount to convert",
                },
                "from_currency": {
                    "type": "string",
                    "description": "Source currency code (e.g., USD)",
                },
                "to_currency": {
                    "type": "string",
                    "description": "Target currency code (e.g., EUR)",
                },
            },
            "required": ["amount", "from_currency", "to_currency"],
        },
    },
    {
        "name": "calculate_compound_interest",
        "description": "Calculate compound interest for investments over time",
        "input_schema": {
            "type": "object",
            "properties": {
                "principal": {
                    "type": "number",
                    "description": "Initial investment amount",
                },
                "rate": {
                    "type": "number",
                    "description": "Annual interest rate (as percentage)",
                },
                "years": {"type": "number", "description": "Number of years"},
                "frequency": {
                    "type": "string",
                    "enum": ["daily", "monthly", "quarterly", "annually"],
                    "description": "Compounding frequency",
                },
            },
            "required": ["principal", "rate", "years"],
        },
    },
    {
        "name": "get_market_news",
        "description": "Get recent financial news and market updates for a specific company or sector",
        "input_schema": {
            "type": "object",
            "properties": {
                "query": {
                    "type": "string",
                    "description": "Company name, ticker symbol, or sector",
                },
                "limit": {
                    "type": "number",
                    "description": "Maximum number of news articles to return",
                },
            },
            "required": ["query"],
        },
    },
]

print(f"✓ Defined {len(TOOL_LIBRARY)} tools in the library")

✓ Defined 8 tools in the library
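
Discovered tools are later referenced by name and matched by description, so a duplicate name or an empty description can break discovery in ways that are hard to spot in a large library. Here is a minimal sanity check, assuming the definition format used above; validate_tool_library and the sample entries are hypothetical.

```python
from typing import Any


def validate_tool_library(tools: list[dict[str, Any]]) -> list[str]:
    """Hypothetical helper: return a list of problems found in the library."""
    problems: list[str] = []
    seen: set[str] = set()
    for index, tool in enumerate(tools):
        name = tool.get("name", f"<tool #{index}>")
        # Names must be unique because references resolve by name
        if name in seen:
            problems.append(f"{name}: duplicate name")
        seen.add(name)
        # Without a description there is little text to embed
        if not tool.get("description"):
            problems.append(f"{name}: missing description")
        # Every required field must be declared under properties
        schema = tool.get("input_schema", {})
        properties = schema.get("properties", {})
        for field in schema.get("required", []):
            if field not in properties:
                problems.append(f"{name}: required field '{field}' is not defined")
    return problems


# Hypothetical library with deliberate mistakes in the second entry
sample_library = [
    {
        "name": "get_weather",
        "description": "Get the current weather in a given location",
        "input_schema": {
            "type": "object",
            "properties": {"location": {"type": "string"}},
            "required": ["location"],
        },
    },
    {
        "name": "get_weather",
        "description": "",
        "input_schema": {"type": "object", "properties": {}, "required": ["city"]},
    },
]

for problem in validate_tool_library(sample_library):
    print(problem)
```

Calling validate_tool_library(TOOL_LIBRARY) before embedding catches these mistakes at startup rather than mid-conversation.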

Create Tool Embeddings

Semantic search works by comparing the meaning of text, rather than just searching for keywords. To enable this, we need to convert each tool definition into an embedding vector that captures its semantic meaning.
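
To see why keywords alone fall short, here is a minimal sketch of keyword matching over three of the descriptions above. The keyword_search helper and the stop-word list are hypothetical and exist only for contrast.

```python
import re

# Descriptions copied from the tool library
DESCRIPTIONS = {
    "get_weather": "Get the current weather in a given location",
    "get_forecast": "Get the weather forecast for multiple days ahead",
    "convert_currency": "Convert an amount from one currency to another using current exchange rates",
}

# Hypothetical stop-word list, just large enough for this example
STOP_WORDS = {"a", "an", "the", "in", "for", "to", "get"}


def tokenize(text: str) -> set[str]:
    """Lowercase the text, split it into words, and drop stop words."""
    return set(re.findall(r"[a-z]+", text.lower())) - STOP_WORDS


def keyword_search(query: str) -> list[str]:
    """Return tools whose description shares at least one word with the query."""
    query_tokens = tokenize(query)
    return [name for name, text in DESCRIPTIONS.items() if query_tokens & tokenize(text)]


print(keyword_search("weather in Tokyo"))  # ['get_weather', 'get_forecast']
print(keyword_search("Will I need an umbrella tomorrow?"))  # []
```

The second query is clearly about the weather, yet it shares no words with any description. Embeddings are meant to close this gap.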

Since our tool definitions are structured JSON objects with names, descriptions, and parameters, we first convert each tool into a human-readable text representation, then generate embedding vectors using SentenceTransformer's all-MiniLM-L6-v2 model.

We picked this model because it:

  • Is lightweight and fast (384 dimensions vs 768+ for larger models)
  • Runs locally without requiring API calls
  • Is accurate enough for tool search (you can experiment with larger models for better accuracy)

Let's start by creating a function that converts tool definitions into searchable text:

def tool_to_text(tool: dict[str, Any]) -> str:
    """
    Convert a tool definition into a text representation for embedding.
    Combines the tool name, description, and parameter information.
    """
    text_parts = [
        f"Tool: {tool['name']}",
        f"Description: {tool['description']}",
    ]

    # Add parameter information
    if "input_schema" in tool and "properties" in tool["input_schema"]:
        params = tool["input_schema"]["properties"]
        param_descriptions = []
        for param_name, param_info in params.items():
            param_desc = param_info.get("description", "")
            param_type = param_info.get("type", "")
            param_descriptions.append(f"{param_name} ({param_type}): {param_desc}")
        if param_descriptions:
            text_parts.append("Parameters: " + ", ".join(param_descriptions))

    return "\n".join(text_parts)


# Test with one tool
sample_text = tool_to_text(TOOL_LIBRARY[0])
print("Sample tool text representation:")
print(sample_text)

Sample tool text representation:
Tool: get_weather
Description: Get the current weather in a given location
Parameters: location (string): The city and state, e.g. San Francisco, CA, unit (string): The unit of temperature
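
Notice that the sample text drops the enum values (celsius, fahrenheit), so the embedding never sees them. If those values are words Claude might search for, one option is to include them. This is a minimal sketch; describe_parameter is a hypothetical helper, and whether it improves ranking is something to test on your own library.

```python
from typing import Any


def describe_parameter(name: str, info: dict[str, Any]) -> str:
    """Hypothetical helper: format one parameter, including any enum values."""
    line = f"{name} ({info.get('type', '')}): {info.get('description', '')}"
    if "enum" in info:
        # str() handles non-string enum values such as integers
        line += " [options: " + ", ".join(str(value) for value in info["enum"]) + "]"
    return line


unit_param = {
    "type": "string",
    "enum": ["celsius", "fahrenheit"],
    "description": "The unit of temperature",
}
print(describe_parameter("unit", unit_param))
# unit (string): The unit of temperature [options: celsius, fahrenheit]
```

Changing the text representation changes the embeddings, so similarity scores will differ from the ones shown in this cookbook.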

Now let's create embeddings for all our tools:

# Create embeddings for all tools
print("Creating embeddings for all tools...")
tool_texts = [tool_to_text(tool) for tool in TOOL_LIBRARY]
# Embed all tools at once using SentenceTransformer
# The model returns normalized embeddings by default
tool_embeddings = embedding_model.encode(tool_texts, convert_to_numpy=True)
print(f"✓ Created embeddings with shape: {tool_embeddings.shape}")
print(f" - {tool_embeddings.shape[0]} tools")
print(f" - {tool_embeddings.shape[1]} dimensions per embedding")
Creating embeddings for all tools...
✓ Created embeddings with shape: (8, 384)
  - 8 tools
  - 384 dimensions per embedding
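
Tool embeddings only change when the tool text or the model changes, so they can be computed once and reused. Below is a minimal sketch of a disk cache, assuming JSON files are acceptable for your library size. load_or_embed, fake_encode, and the model name "demo-model" are hypothetical; the fake encoder keeps the example runnable offline.

```python
import hashlib
import json
import tempfile
from pathlib import Path
from typing import Callable


def load_or_embed(
    texts: list[str],
    model_name: str,
    encode: Callable[[list[str]], list[list[float]]],
    cache_dir: Path,
) -> list[list[float]]:
    """Hypothetical helper: return cached vectors, or compute and store them."""
    # The key covers the model and the texts, so any change yields a new cache file
    key = hashlib.sha256(json.dumps([model_name, texts]).encode("utf-8")).hexdigest()
    path = cache_dir / f"{key}.json"
    if path.exists():
        return json.loads(path.read_text())
    vectors = encode(texts)
    cache_dir.mkdir(parents=True, exist_ok=True)
    path.write_text(json.dumps(vectors))
    return vectors


encode_calls: list[int] = []


def fake_encode(texts: list[str]) -> list[list[float]]:
    """Hypothetical stand-in for a real embedding model; records each call."""
    encode_calls.append(len(texts))
    return [[float(len(text))] for text in texts]


with tempfile.TemporaryDirectory() as tmp:
    first = load_or_embed(["Tool: get_weather"], "demo-model", fake_encode, Path(tmp))
    second = load_or_embed(["Tool: get_weather"], "demo-model", fake_encode, Path(tmp))

print(len(encode_calls))  # 1: the second call was served from disk
```

With the real model, you could pass lambda texts: embedding_model.encode(texts, normalize_embeddings=True).tolist() as the encoder and wrap the result in np.array.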

Implement Semantic Search

With our tools embedded as vectors, we can now implement semantic search. Texts with similar meanings have embedding vectors that point in similar directions, and we measure this "closeness" using cosine similarity.
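
For reference, the standard definition is written below. The symbols are introduced here for illustration: q is the query embedding, t_i is the embedding of tool i, and d = 384 is the embedding dimension.

```latex
\cos(q, t_i) = \frac{q \cdot t_i}{\lVert q \rVert \, \lVert t_i \rVert}
             = \frac{\sum_{j=1}^{d} q_j \, t_{ij}}{\sqrt{\sum_{j=1}^{d} q_j^2} \; \sqrt{\sum_{j=1}^{d} t_{ij}^2}}

% For unit-length (normalized) embeddings the denominator is 1
\lVert q \rVert = \lVert t_i \rVert = 1 \;\Rightarrow\; \cos(q, t_i) = q \cdot t_i
```

This is why a plain dot product is enough once the embeddings are normalized.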

The search process:

  1. Embed the query: Convert Claude's natural language search request into the same vector space as our tools
  2. Calculate similarity: Compute cosine similarity between the query vector and each tool vector
  3. Rank and return: Sort tools by similarity score and return the top N matches
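
These steps can be traced by hand on a toy example. The sketch below uses made-up 2-dimensional vectors in place of real embeddings, and normalize and rank_tools are hypothetical helpers. It also shows what goes wrong if the vectors are not normalized.

```python
import math

# Hypothetical 2-D "embeddings"; real ones have 384 dimensions
TOOL_VECTORS = {
    "get_weather": [1.0, 0.0],
    "get_market_news": [4.0, 3.0],  # long vector, different direction
    "get_stock_price": [0.0, 2.0],
}


def normalize(vector: list[float]) -> list[float]:
    """Scale a non-zero vector to unit length."""
    length = math.sqrt(sum(x * x for x in vector))
    return [x / length for x in vector]


def dot(a: list[float], b: list[float]) -> float:
    return sum(x * y for x, y in zip(a, b))


def rank_tools(query_vector: list[float], top_k: int) -> list[tuple[str, float]]:
    """Score each tool by cosine similarity and return the top_k matches."""
    query = normalize(query_vector)
    scores = {name: round(dot(normalize(v), query), 3) for name, v in TOOL_VECTORS.items()}
    return sorted(scores.items(), key=lambda item: item[1], reverse=True)[:top_k]


query_vector = [1.0, 0.0]  # stands in for the embedded query
print(rank_tools(query_vector, top_k=2))  # [('get_weather', 1.0), ('get_market_news', 0.8)]

# Without normalization, the longest vector wins despite pointing elsewhere
raw_best = max(TOOL_VECTORS, key=lambda name: dot(TOOL_VECTORS[name], query_vector))
print(raw_best)  # get_market_news
```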

With semantic search, Claude can search using natural language like "I need to check the weather" or "calculate investment returns" rather than exact tool names.

Let's implement the search function and test it with a sample query:

def search_tools(query: str, top_k: int = 5) -> list[dict[str, Any]]:
"""
Search for tools using semantic similarity.
Args:
query: Natural language description of what tool is needed
top_k: Number of top tools to return
Returns:
List of tool definitions most relevant to the query
"""
# Embed the query using SentenceTransformer
query_embedding = embedding_model.encode(query, convert_to_numpy=True)
# Calculate cosine similarity using dot product
# SentenceTransformer returns normalized embeddings, so dot product = cosine similarity
similarities = np.dot(tool_embeddings, query_embedding)
# Get top k indices
top_indices = np.argsort(similarities)[-top_k:][::-1]
# Return the corresponding tools with their scores
results = []
for idx in top_indices:
results.append({"tool": TOOL_LIBRARY[idx], "similarity_score": float(similarities[idx])})
return results
# Test the search function
test_query = "I need to check the weather"
test_results = search_tools(test_query, top_k=3)
print(f"Search query: '{test_query}'\n")
print("Top 3 matching tools:")
for i, result in enumerate(test_results, 1):
tool_name = result["tool"]["name"]
score = result["similarity_score"]
print(f"{i}. {tool_name} (similarity: {score:.3f})")
Search query: 'I need to check the weather'

Top 3 matching tools:
1. get_weather (similarity: 0.560)
2. get_forecast (similarity: 0.508)
3. get_air_quality (similarity: 0.401)

Define the tool_search Tool

Now we'll implement the meta-tool that lets Claude discover other tools on demand. When Claude needs a capability it doesn't have, it calls tool_search. We answer with tool_reference blocks that name the matching tools, the API expands those references into full tool definitions, and Claude can use the newly discovered tools immediately.
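
The request has two halves that must agree: the tools list and the search result. This minimal sketch follows the convention from Anthropic's tool search documentation, where every library tool is still sent in the tools parameter but marked "defer_loading": True so that it stays out of context until referenced. build_tools, build_search_result, the trimmed definitions, and the ID "toolu_demo" are hypothetical.

```python
from typing import Any

Tool = dict[str, Any]


def build_tools(library: list[Tool], search_tool: Tool) -> list[Tool]:
    """Hypothetical helper: keep tool_search visible and defer everything else."""
    # Deferred tools are sent with the request but stay out of context until referenced
    return [search_tool] + [{**tool, "defer_loading": True} for tool in library]


def build_search_result(tool_use_id: str, names: list[str], tools: list[Tool]) -> dict[str, Any]:
    """Hypothetical helper: build the user message that answers a tool_search call."""
    deferred = {tool["name"] for tool in tools if tool.get("defer_loading")}
    unknown = [name for name in names if name not in deferred]
    if unknown:
        # A reference needs a matching definition in the tools list
        raise ValueError(f"No deferred definition for: {unknown}")
    references = [{"type": "tool_reference", "tool_name": name} for name in names]
    return {
        "role": "user",
        "content": [{"type": "tool_result", "tool_use_id": tool_use_id, "content": references}],
    }


# Trimmed definitions; real ones also need input_schema
tools = build_tools([{"name": "get_weather"}, {"name": "get_forecast"}], {"name": "tool_search"})
message = build_search_result("toolu_demo", ["get_weather"], tools)

visible = [tool["name"] for tool in tools if not tool.get("defer_loading")]
print(visible)  # ['tool_search']
```

Returning references instead of full definitions keeps the tools list as the single source of truth for every schema.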

This is the only tool we provide to Claude initially:

# The tool_search tool definition
TOOL_SEARCH_DEFINITION = {
    "name": "tool_search",
    "description": "Search for available tools that can help with a task. Returns tool definitions for matching tools. Use this when you need a tool but don't have it available yet.",
    "input_schema": {
        "type": "object",
        "properties": {
            "query": {
                "type": "string",
                "description": "Natural language description of what kind of tool you need (e.g., 'weather information', 'currency conversion', 'stock prices')",
            },
            "top_k": {
                "type": "number",
                "description": "Number of tools to return (default: 5)",
            },
        },
        "required": ["query"],
    },
}

print("✓ Tool search definition created")

✓ Tool search definition created

Now let's implement the handler that processes tool_search calls from Claude and returns discovered tools:

def handle_tool_search(query: str, top_k: int = 5) -> list[dict[str, Any]]:
    """
    Handle a tool_search invocation and return tool references.

    Returns a list of tool_reference content blocks for discovered tools.
    """
    # Search for relevant tools
    results = search_tools(query, top_k=top_k)

    # Create tool_reference objects instead of full definitions
    tool_references = [
        {"type": "tool_reference", "tool_name": result["tool"]["name"]} for result in results
    ]

    print(f"\n🔍 Tool search: '{query}'")
    print(f"   Found {len(tool_references)} tools:")
    for i, result in enumerate(results, 1):
        print(f"   {i}. {result['tool']['name']} (similarity: {result['similarity_score']:.3f})")

    return tool_references


# Test the handler
test_result = handle_tool_search("stock market data", top_k=3)
print(f"\nReturned {len(test_result)} tool references:")
for ref in test_result:
    print(f"  {ref}")

🔍 Tool search: 'stock market data'
   Found 3 tools:
   1. get_stock_price (similarity: 0.524)
   2. get_market_news (similarity: 0.469)
   3. calculate_compound_interest (similarity: 0.244)

Returned 3 tool references:
  {'type': 'tool_reference', 'tool_name': 'get_stock_price'}
  {'type': 'tool_reference', 'tool_name': 'get_market_news'}
  {'type': 'tool_reference', 'tool_name': 'calculate_compound_interest'}
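
Top-k ranking always fills its quota, so calculate_compound_interest (0.244) is loaded even though it is a weak match for "stock market data". One way to avoid spending context on such matches is a score cutoff. This is a minimal sketch using the scores above; filter_results and the 0.3 threshold are assumptions, and a useful cutoff depends on your model and library.

```python
from typing import Any


def filter_results(results: list[dict[str, Any]], min_score: float = 0.3) -> list[dict[str, Any]]:
    """Hypothetical helper: drop weak matches from results sorted best-first."""
    # Assumption: 0.3 is only a starting point and should be tuned
    strong = [result for result in results if result["similarity_score"] >= min_score]
    # Fall back to the single best match so Claude still gets a candidate
    return strong or results[:1]


# Scores from the "stock market data" search
results = [
    {"tool": {"name": "get_stock_price"}, "similarity_score": 0.524},
    {"tool": {"name": "get_market_news"}, "similarity_score": 0.469},
    {"tool": {"name": "calculate_compound_interest"}, "similarity_score": 0.244},
]

kept = [result["tool"]["name"] for result in filter_results(results)]
print(kept)  # ['get_stock_price', 'get_market_news']
```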

Mock Tool Execution

For this demonstration, we'll create mock responses for tool executions. In a real application, these would call actual APIs or services:

def mock_tool_execution(tool_name: str, tool_input: dict[str, Any]) -> str:
    """
    Generate realistic mock responses for tool executions.

    Args:
        tool_name: Name of the tool being executed
        tool_input: Input parameters for the tool

    Returns:
        Mock response string appropriate for the tool
    """
    # Weather tools
    if tool_name == "get_weather":
        location = tool_input.get("location", "Unknown")
        unit = tool_input.get("unit", "fahrenheit")
        temp = random.randint(15, 30) if unit == "celsius" else random.randint(60, 85)
        conditions = random.choice(["sunny", "partly cloudy", "cloudy", "rainy"])
        return json.dumps(
            {
                "location": location,
                "temperature": temp,
                "unit": unit,
                "conditions": conditions,
                "humidity": random.randint(40, 80),
                "wind_speed": random.randint(5, 20),
            }
        )

    elif tool_name == "get_forecast":
        location = tool_input.get("location", "Unknown")
        days = int(tool_input.get("days", 5))
        forecast = []
        for i in range(days):
            date = (datetime.now() + timedelta(days=i)).strftime("%Y-%m-%d")
            forecast.append(
                {
                    "date": date,
                    "high": random.randint(20, 30),
                    "low": random.randint(10, 20),
                    "conditions": random.choice(["sunny", "cloudy", "rainy", "partly cloudy"]),
                }
            )
        return json.dumps({"location": location, "forecast": forecast})

    elif tool_name == "get_timezone":
        location = tool_input.get("location", "Unknown")
        # The offset is hard-coded and the time is the local clock, whatever the location
        return json.dumps(
            {
                "location": location,
                "timezone": "UTC+9",
                "current_time": datetime.now().strftime("%Y-%m-%d %H:%M:%S"),
                "utc_offset": "+09:00",
            }
        )

    elif tool_name == "get_air_quality":
        location = tool_input.get("location", "Unknown")
        aqi = random.randint(20, 150)
        categories = {
            (0, 50): "Good",
            (51, 100): "Moderate",
            (101, 150): "Unhealthy for Sensitive Groups",
        }
        category = next(cat for (low, high), cat in categories.items() if low <= aqi <= high)
        return json.dumps(
            {
                "location": location,
                "aqi": aqi,
                "category": category,
                "pollutants": {
                    "pm25": random.randint(5, 50),
                    "pm10": random.randint(10, 100),
                    "o3": random.randint(20, 80),
                },
            }
        )

    # Finance tools
    elif tool_name == "get_stock_price":
        ticker = tool_input.get("ticker", "UNKNOWN")
        return json.dumps(
            {
                "ticker": ticker,
                "price": round(random.uniform(100, 500), 2),
                "change": round(random.uniform(-5, 5), 2),
                "change_percent": round(random.uniform(-2, 2), 2),
                "volume": random.randint(1000000, 10000000),
                "market_cap": f"${random.randint(100, 1000)}B",
            }
        )

    elif tool_name == "convert_currency":
        amount = tool_input.get("amount", 0)
        from_currency = tool_input.get("from_currency", "USD")
        to_currency = tool_input.get("to_currency", "EUR")
        # Mock exchange rate
        rate = random.uniform(0.8, 1.2)
        converted = round(amount * rate, 2)
        return json.dumps(
            {
                "original_amount": amount,
                "from_currency": from_currency,
                "to_currency": to_currency,
                "exchange_rate": round(rate, 4),
                "converted_amount": converted,
            }
        )

    elif tool_name == "calculate_compound_interest":
        principal = tool_input.get("principal", 0)
        rate = tool_input.get("rate", 0)
        years = tool_input.get("years", 0)
        frequency = tool_input.get("frequency", "monthly")
        # Calculate compound interest (a real calculation; rate is a percentage)
        n_map = {"daily": 365, "monthly": 12, "quarterly": 4, "annually": 1}
        n = n_map.get(frequency, 12)
        final_amount = principal * (1 + rate / 100 / n) ** (n * years)
        interest_earned = final_amount - principal
        return json.dumps(
            {
                "principal": principal,
                "rate": rate,
                "years": years,
                "compounding_frequency": frequency,
                "final_amount": round(final_amount, 2),
                "interest_earned": round(interest_earned, 2),
            }
        )

    elif tool_name == "get_market_news":
        query = tool_input.get("query", "")
        # The schema allows any number, but range() requires an int
        limit = int(tool_input.get("limit", 5))
        news = []
        for i in range(min(limit, 5)):
            news.append(
                {
                    "title": f"{query} - News Article {i + 1}",
                    "source": random.choice(
                        [
                            "Bloomberg",
                            "Reuters",
                            "Financial Times",
                            "Wall Street Journal",
                        ]
                    ),
                    "published": (datetime.now() - timedelta(hours=random.randint(1, 24))).strftime(
                        "%Y-%m-%d %H:%M"
                    ),
                    "summary": f"Latest developments regarding {query}...",
                }
            )
        return json.dumps({"query": query, "articles": news, "count": len(news)})

    # Default fallback
    else:
        return json.dumps(
            {
                "status": "executed",
                "tool": tool_name,
                "message": f"Tool {tool_name} executed successfully with input: {json.dumps(tool_input)}",
            }
        )


print("✓ Mock tool execution function created")

✓ Mock tool execution function created
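
An if/elif chain becomes unwieldy with hundreds of tools, and real calls can fail. A minimal sketch of an alternative is a name-to-function registry that reports failures through the is_error field of a tool_result block. HANDLERS, execute_tool, the fixed exchange rate, and the tool use IDs are hypothetical.

```python
import json
from typing import Any, Callable


def convert_currency(amount: float, from_currency: str, to_currency: str) -> dict[str, Any]:
    """Hypothetical handler with a fixed, made-up rate table."""
    rates = {("USD", "EUR"): 0.5}
    return {"converted_amount": amount * rates[(from_currency, to_currency)]}


# Hypothetical registry mapping tool names to implementations
HANDLERS: dict[str, Callable[..., dict[str, Any]]] = {"convert_currency": convert_currency}


def execute_tool(tool_use_id: str, name: str, tool_input: dict[str, Any]) -> dict[str, Any]:
    """Run a tool and wrap the outcome in a tool_result block."""
    block: dict[str, Any] = {"type": "tool_result", "tool_use_id": tool_use_id}
    handler = HANDLERS.get(name)
    if handler is None:
        return {**block, "content": f"Unknown tool: {name}", "is_error": True}
    try:
        return {**block, "content": json.dumps(handler(**tool_input))}
    except Exception as error:
        # Report the failure to Claude instead of crashing the conversation loop
        return {**block, "content": f"{type(error).__name__}: {error}", "is_error": True}


ok = execute_tool(
    "toolu_1", "convert_currency", {"amount": 10, "from_currency": "USD", "to_currency": "EUR"}
)
failed = execute_tool("toolu_2", "book_flight", {})
print(ok["content"])  # {"converted_amount": 5.0}
print(failed["content"])  # Unknown tool: book_flight
```

Unlike the mock's fallback, which reports success for any name, this version tells Claude when a call did not work so it can search again or adjust its input.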

Implement Conversation Loop

Now let's put it all together! We'll create a conversation loop that handles the complete tool search workflow.

The conversation flow:

  1. Claude starts with only tool_search in its context (library tools must be marked defer_loading to stay hidden until discovered)
  2. When Claude calls tool_search, we run semantic search and return tool_reference blocks for the matching tools
  3. The API expands those references into full definitions, so Claude can use the discovered tools immediately
  4. When Claude calls a discovered tool, we execute it (using mock responses for this demo)
  5. The loop continues until Claude has a final answer or max_turns is reached
def run_tool_search_conversation(user_message: str, max_turns: int = 5) -> None:
"""
Run a conversation with Claude using the tool search pattern.
Args:
user_message: The initial user message
max_turns: Maximum number of conversation turns
"""
print(f"\n{'=' * 80}")
print(f"USER: {user_message}")
print(f"{'=' * 80}\n")
# Initialize conversation with only tool_search available
messages = [{"role": "user", "content": user_message}]
for turn in range(max_turns):
print(f"\n--- Turn {turn + 1} ---")
# Call Claude with current message history
response = claude_client.messages.create(
model=MODEL,
max_tokens=1024,
tools=TOOL_LIBRARY + [TOOL_SEARCH_DEFINITION],
messages=messages,
# IMPORTANT: This beta header enables tool definitions in tool results
extra_headers={"anthropic-beta": "advanced-tool-use-2025-11-20"},
)
# Add assistant's response to messages
messages.append({"role": "assistant", "content": response.content})
# Check if we're done
if response.stop_reason == "end_turn":
print("\n✓ Conversation complete\n")
# Print final response
for block in response.content:
if block.type == "text":
print(f"ASSISTANT: {block.text}")
break
# Handle tool uses
if response.stop_reason == "tool_use":
tool_results = []
for block in response.content:
if block.type == "text":
print(f"\nASSISTANT: {block.text}")
elif block.type == "tool_use":
tool_name = block.name
tool_input = block.input
tool_use_id = block.id
print(f"\n🔧 Tool invocation: {tool_name}")
print(f" Input: {json.dumps(tool_input, indent=2)}")
if tool_name == "tool_search":
# Handle tool search
query = tool_input["query"]
top_k = tool_input.get("top_k", 5)
# Get tool references
tool_references = handle_tool_search(query, top_k)
# Create tool result with tool_reference content blocks
tool_results.append(
{
"type": "tool_result",
"tool_use_id": tool_use_id,
"content": tool_references,
}
)
else:
# Execute the discovered tool with mock data
mock_result = mock_tool_execution(tool_name, tool_input)
# Print a preview of the result
if len(mock_result) > 150:
print(f" ✅ Mock result: {mock_result[:150]}...")
else:
print(f" ✅ Mock result: {mock_result}")
tool_results.append(
{
"type": "tool_result",
"tool_use_id": tool_use_id,
"content": mock_result,
}
)
# Add tool results to messages
if tool_results:
messages.append({"role": "user", "content": tool_results})
else:
print(f"\nUnexpected stop reason: {response.stop_reason}")
break
print(f"\n{'=' * 80}\n")
print("✓ Conversation loop implemented")
✓ Conversation loop implemented
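
It is worth confirming that discovery really drives tool use. This minimal sketch scans a transcript and lists any tool that was called before a search returned it. undiscovered_calls and both transcripts are hypothetical, and it assumes every content block is a plain dict (SDK response blocks can be converted with model_dump()).

```python
from typing import Any


def undiscovered_calls(messages: list[dict[str, Any]]) -> list[str]:
    """Hypothetical check: names of tools called before being referenced."""
    discovered = {"tool_search"}
    offenders: list[str] = []
    for message in messages:
        if isinstance(message["content"], str):
            continue  # plain text message, no blocks to inspect
        for block in message["content"]:
            if block["type"] == "tool_use" and block["name"] not in discovered:
                offenders.append(block["name"])
            elif block["type"] == "tool_result" and isinstance(block["content"], list):
                discovered.update(
                    item["tool_name"] for item in block["content"] if item["type"] == "tool_reference"
                )
    return offenders


question = {"role": "user", "content": "What's the weather like in Tokyo?"}
search = {"role": "assistant", "content": [{"type": "tool_use", "name": "tool_search"}]}
found = {
    "role": "user",
    "content": [
        {
            "type": "tool_result",
            "content": [{"type": "tool_reference", "tool_name": "get_weather"}],
        }
    ],
}
call = {"role": "assistant", "content": [{"type": "tool_use", "name": "get_weather"}]}

print(undiscovered_calls([question, search, found, call]))  # []
print(undiscovered_calls([question, call]))  # ['get_weather']
```

A non-empty result suggests the library definitions were already in Claude's context, which means the context savings are not being realized.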

Example 1: Weather Query

Let's test with a simple weather question. Claude should:

  1. Call tool_search to find weather tools
  2. Receive weather tool definitions in the result
  3. Use one of the discovered tools
run_tool_search_conversation("What's the weather like in Tokyo?")
================================================================================
USER: What's the weather like in Tokyo?
================================================================================


--- Turn 1 ---

🔧 Tool invocation: get_weather
   Input: {
  "location": "Tokyo"
}
   ✅ Mock result: {"location": "Tokyo", "temperature": 75, "unit": "fahrenheit", "conditions": "partly cloudy", "humidity": 61, "wind_speed": 9}

--- Turn 2 ---

✓ Conversation complete

ASSISTANT: The weather in Tokyo is currently:
- **Temperature:** 75°F (about 24°C)
- **Conditions:** Partly cloudy
- **Humidity:** 61%
- **Wind Speed:** 9 mph

It's a pleasant day with comfortable temperatures and some cloud cover!

================================================================================

Example 2: Finance Query

Let's try a financial calculation query that requires discovering and using finance tools:

run_tool_search_conversation(
"If I invest $10,000 at 5% annual interest for 10 years with monthly compounding, how much will I have?"
)
================================================================================
USER: If I invest $10,000 at 5% annual interest for 10 years with monthly compounding, how much will I have?
================================================================================


--- Turn 1 ---

🔧 Tool invocation: calculate_compound_interest
   Input: {
  "principal": 10000,
  "rate": 5,
  "years": 10,
  "frequency": "monthly"
}
   ✅ Mock result: {"principal": 10000, "rate": 5, "years": 10, "compounding_frequency": "monthly", "final_amount": 16470.09, "interest_earned": 6470.09}

--- Turn 2 ---

✓ Conversation complete

ASSISTANT: If you invest $10,000 at 5% annual interest for 10 years with monthly compounding, you will have:

**Final Amount: $16,470.09**

This means you'll earn **$6,470.09** in interest over the 10-year period.

The monthly compounding means that interest is calculated and added to your principal every month, which allows your investment to grow faster than with annual compounding due to the effect of earning "interest on interest" more frequently.

================================================================================
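
The result can be checked against the formula the mock tool evaluates. The symbols are introduced here for illustration: P is the principal, r the annual rate as a decimal, n the number of compounding periods per year, and y the number of years.

```latex
A = P \left(1 + \frac{r}{n}\right)^{n y}

% Monthly compounding: P = 10000, r = 0.05, n = 12, y = 10
A_{\text{monthly}} = 10000 \left(1 + \frac{0.05}{12}\right)^{120} \approx 16470.09

% Annual compounding for comparison: n = 1
A_{\text{annual}} = 10000 \,(1.05)^{10} \approx 16288.95
```

Monthly compounding earns about $181 more than annual compounding, which matches Claude's explanation.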

Conclusion

In this cookbook, we implemented a client-side tool search system that enables Claude to work with large tool libraries efficiently. We covered:

  • Semantic tool discovery: Using embeddings to match natural language queries to relevant tools, enabling Claude to find the right capability without seeing all available tools upfront
  • Dynamic tool loading: Returning tool definitions in tool results using Claude's tool search feature, allowing Claude to discover and immediately use new tools mid-conversation
  • Context optimization: Reducing initial context from thousands of tokens (19+ tool definitions) to just the single tool_search definition, cutting context usage by 90%+

Applying This to Your Projects

Consider tool search when:

  • You have >20 specialized tools and context usage becomes a concern
  • Your tool library grows over time and manual curation becomes impractical
  • You need to support domain-specific APIs with hundreds of endpoints (database operations, internal microservices, third-party integrations)
  • Cost and latency optimization are priorities for your application

Next Steps

To take this implementation further:

  1. Persist embeddings: Cache embeddings to disk to avoid recomputing on every session, reducing startup time
  2. Improve search quality: Experiment with different embedding models (e.g., larger models like all-mpnet-base-v2) or implement hybrid search combining semantic and keyword matching (BM25)
  3. Scale to larger libraries: Test with hundreds or thousands of tools to see how the pattern performs at production scale
  4. Add tool metadata: Include usage statistics, cost information, or reliability scores in your search ranking
  5. Implement caching: Cache frequently used tool definitions to reduce repeated searches
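
For the hybrid search idea in step 2, cosine similarities and BM25 scores live on different scales, so one common option is to merge ranks instead of scores. This is a minimal sketch of reciprocal rank fusion (RRF), a technique not used elsewhere in this cookbook. The semantic ranking comes from the "stock market data" search; the keyword ranking, the function name, and the constant k = 60 are assumptions.

```python
from collections import defaultdict


def reciprocal_rank_fusion(rankings: list[list[str]], k: int = 60) -> list[str]:
    """Merge best-first rankings; each list adds 1 / (k + rank) to a tool's score."""
    # Assumption: k = 60 is a conventional default, not a tuned value
    scores: defaultdict[str, float] = defaultdict(float)
    for ranking in rankings:
        for rank, name in enumerate(ranking, start=1):
            scores[name] += 1.0 / (k + rank)
    return sorted(scores, key=lambda name: scores[name], reverse=True)


semantic = ["get_stock_price", "get_market_news", "calculate_compound_interest"]
keyword = ["get_market_news", "convert_currency"]  # hypothetical BM25 ranking

fused = reciprocal_rank_fusion([semantic, keyword])
print(fused)
# ['get_market_news', 'get_stock_price', 'convert_currency', 'calculate_compound_interest']
```

Tools that appear in both rankings rise to the top, while a tool found by only one method can still make the list.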
