Claude Cookbook

Note-saving tool with Pydantic and Anthropic tool use

Create validated tools using Pydantic models for type-safe Claude tool use interactions.

Alex Albert
@alexalbertt
Published on April 12, 2024

In this example, we'll create a tool that saves a note along with its author and metadata, and use Pydantic to validate the input Claude supplies when it calls the tool. We'll define the Pydantic models, process the tool call, and confirm that the tool input conforms to the expected schema before the note is saved.

Step 1: Set up the environment

First, let's install the required libraries and set up the Claude API client.

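# The email extra provides the validator that EmailStr depends on.
%pip install anthropic pydantic 'pydantic[email]'

from anthropic import Anthropic
from pydantic import BaseModel, EmailStr, Field

# With no arguments, the client reads ANTHROPIC_API_KEY from the environment.
client = Anthropic()
MODEL_NAME = "claude-opus-5-5"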
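
Because the client is created without an explicit key, it helps to confirm that one is available before making any requests. Here is a minimal sketch, assuming the key lives in the ANTHROPIC_API_KEY environment variable; has_api_key is a hypothetical helper, not part of the SDK.

```python
import os
from collections.abc import Mapping


def has_api_key(env: Mapping[str, str] = os.environ) -> bool:
    """Hypothetical helper: True if a non-blank API key is present in env."""
    return bool(env.get("ANTHROPIC_API_KEY", "").strip())


# Warn early rather than failing on the first API request.
if not has_api_key():
    print("Set ANTHROPIC_API_KEY before calling the API.")
```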

Step 2: Define the Pydantic models

We'll define Pydantic models for the note, its author, and the result our tool returns. Note and Author let us validate and type-check the input Claude sends when it asks to save a note, and SaveNoteResponse gives the tool result a fixed shape.

class Author(BaseModel):
    name: str
    email: EmailStr  # Rejects strings that are not valid email addresses


class Note(BaseModel):
    note: str
    author: Author
    tags: list[str] | None = None
    priority: int = Field(ge=1, le=5, default=3)  # Must be between 1 and 5
    is_public: bool = False


class SaveNoteResponse(BaseModel):
    success: bool
    message: str

Step 3: Define the client-side tool

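Next, we'll define the client-side tool that our chatbot will use to save notes. The input_schema field is a JSON Schema that tells Claude which arguments the tool accepts and which of them are required.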

tools = [
    {
        "name": "save_note",
        "description": "A tool that saves a note with the author and metadata.",
        "input_schema": {
            "type": "object",
            "properties": {
                "note": {"type": "string", "description": "The content of the note to be saved."},
                "author": {
                    "type": "object",
                    "properties": {
                        "name": {"type": "string", "description": "The name of the author."},
                        "email": {
                            "type": "string",
                            "format": "email",
                            "description": "The email address of the author.",
                        },
                    },
                    "required": ["name", "email"],
                },
                "priority": {
                    "type": "integer",
                    "minimum": 1,
                    "maximum": 5,
                    "default": 3,
                    "description": "The priority level of the note (1-5).",
                },
                "is_public": {
                    "type": "boolean",
                    "default": False,
                    "description": "Indicates whether the note is publicly accessible.",
                },
            },
            "required": ["note", "author"],
        },
    }
]

Step 4: Implement the note-saving tool

We'll create a placeholder note-saving function that only prints a success message. To store notes for real, replace its body with your own persistence logic.

def save_note(note: str, author: dict, priority: int = 3, is_public: bool = False) -> None:
    # Placeholder: nothing is stored yet.
    print("Note saved successfully!")
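
As one possible implementation, the sketch below appends each note to a JSON Lines file. The storage format, the extra path parameter, the file name notes.jsonl, and the functions save_note_to_file and load_notes are all assumptions made for illustration.

```python
import json
import tempfile
from pathlib import Path


def save_note_to_file(
    path: Path, note: str, author: dict, priority: int = 3, is_public: bool = False
) -> None:
    """Hypothetical persistent variant: append the note as one line of JSON."""
    record = {"note": note, "author": author, "priority": priority, "is_public": is_public}
    with path.open("a", encoding="utf-8") as f:
        f.write(json.dumps(record) + "\n")


def load_notes(path: Path) -> list[dict]:
    """Hypothetical helper: read back every saved note, or [] if there is no file."""
    if not path.exists():
        return []
    with path.open(encoding="utf-8") as f:
        return [json.loads(line) for line in f if line.strip()]


# Use a temporary directory so the demo leaves no files behind.
with tempfile.TemporaryDirectory() as tmp:
    notes_path = Path(tmp) / "notes.jsonl"  # Assumption: illustrative file name
    save_note_to_file(
        notes_path,
        "Remember to buy milk and eggs.",
        {"name": "John Doe", "email": "johndoe@gmail.com"},
        priority=4,
    )
    saved = load_notes(notes_path)

print(len(saved), saved[0]["priority"])  # 1 4
```

Appending one record per line means each save avoids rewriting the whole file, though a database would be a better fit for concurrent writers.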

Step 5: Process the tool call and generate the response

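We'll create one function that validates and runs the tool call made by Claude, and another that formats the result as a message. Validation happens when the Note is constructed: if the tool input does not match the schema, Pydantic raises a ValidationError and nothing is saved.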

def process_tool_call(tool_name, tool_input):
    if tool_name == "save_note":
        # Constructing the models validates the input before anything is saved.
        note = Note(
            note=tool_input["note"],
            author=Author(name=tool_input["author"]["name"], email=tool_input["author"]["email"]),
            priority=tool_input.get("priority", 3),
            is_public=tool_input.get("is_public", False),
        )
        save_note(note.note, note.author.model_dump(), note.priority, note.is_public)
        return SaveNoteResponse(success=True, message="Note saved successfully!")


def generate_response(save_note_response):
    # Formats the tool result as a human-readable string.
    return f"Response: {save_note_response.message}"
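
As written, invalid input raises an exception and ends the interaction. An alternative is to catch the error and return it to Claude as a tool_result block with is_error set, so the model has a chance to correct its call. This is a minimal sketch, assuming Pydantic v2; build_tool_result and the tool use IDs are hypothetical, and email is simplified to a plain str.

```python
from pydantic import BaseModel, Field, ValidationError


class Author(BaseModel):
    name: str
    email: str  # Assumption: simplified from EmailStr for this sketch


class Note(BaseModel):
    note: str
    author: Author
    priority: int = Field(ge=1, le=5, default=3)
    is_public: bool = False


class SaveNoteResponse(BaseModel):
    success: bool
    message: str


def save_note(note: str, author: dict, priority: int = 3, is_public: bool = False) -> None:
    print("Note saved successfully!")


def build_tool_result(tool_use_id: str, tool_input: dict) -> dict:
    """Hypothetical helper: validate, save, and wrap the outcome as a tool_result."""
    try:
        # model_validate also reports missing keys, rather than raising KeyError.
        note = Note.model_validate(tool_input)
    except ValidationError as exc:
        problems = "; ".join(
            f"{'.'.join(map(str, err['loc']))}: {err['msg']}" for err in exc.errors()
        )
        response = SaveNoteResponse(success=False, message=f"Invalid input: {problems}")
    else:
        save_note(note.note, note.author.model_dump(), note.priority, note.is_public)
        response = SaveNoteResponse(success=True, message="Note saved successfully!")
    return {
        "type": "tool_result",
        "tool_use_id": tool_use_id,
        "content": response.model_dump_json(),
        "is_error": not response.success,
    }


author = {"name": "John Doe", "email": "johndoe@gmail.com"}

# The IDs below are placeholders, not real tool use IDs.
ok = build_tool_result("example_id_1", {"note": "Buy milk.", "author": author})
bad = build_tool_result("example_id_2", {"note": "Buy milk.", "author": author, "priority": 9})
print(ok["is_error"], bad["is_error"])  # False True
```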

Step 6: Interact with the chatbot

Now, let's create a function to interact with the chatbot. It sends the user message, validates and runs the tool call Claude makes, sends the tool result back to Claude, and returns Claude's final response to the user.

def chatbot_interaction(user_message):
    print(f"\n{'=' * 50}\nUser Message: {user_message}\n{'=' * 50}")

    messages = [{"role": "user", "content": user_message}]

    # First request: Claude either answers directly or asks to use a tool.
    message = client.messages.create(
        model=MODEL_NAME, max_tokens=4096, tools=tools, messages=messages
    )

    print("\nInitial Response:")
    print(f"Stop Reason: {message.stop_reason}")
    print(f"Content: {message.content}")

    if message.stop_reason == "tool_use":
        # Handle the first tool_use block in the reply.
        tool_use = next(block for block in message.content if block.type == "tool_use")
        tool_name = tool_use.name
        tool_input = tool_use.input

        print(f"\nTool Used: {tool_name}")
        print(f"Tool Input: {tool_input}")

        save_note_response = process_tool_call(tool_name, tool_input)
        print(f"Tool Result: {save_note_response}")

        # Second request: replay the conversation with the tool result attached.
        response = client.messages.create(
            model=MODEL_NAME,
            max_tokens=4096,
            messages=[
                {"role": "user", "content": user_message},
                {"role": "assistant", "content": message.content},
                {
                    "role": "user",
                    "content": [
                        {
                            "type": "tool_result",
                            "tool_use_id": tool_use.id,
                            "content": str(save_note_response),
                        }
                    ],
                },
            ],
            tools=tools,
        )
    else:
        response = message

    # Take the first text block, or None if the reply contains no text.
    final_response = next(
        (block.text for block in response.content if hasattr(block, "text")),
        None,
    )
    print(response.content)
    print(f"\nFinal Response: {final_response}")

    return final_response
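
chatbot_interaction handles only the first tool call and only one round of tool use. If a user asks to save several notes, the reply may contain more than one tool_use block. The sketch below shows one way to generalize the flow into a loop. run_tool_loop, max_rounds, and the scripted replies are hypothetical, and the stand-in objects only mimic the attributes used here rather than the SDK's real response types.

```python
from types import SimpleNamespace


def run_tool_loop(create, handle_tool, user_message, max_rounds=5):
    """Hypothetical loop: answer every tool call until Claude stops requesting tools."""
    messages = [{"role": "user", "content": user_message}]
    for _ in range(max_rounds):
        reply = create(messages)
        if reply.stop_reason != "tool_use":
            return "".join(block.text for block in reply.content if block.type == "text")
        messages.append({"role": "assistant", "content": reply.content})
        # Return one tool_result per tool_use block, all in a single user turn.
        results = [
            {
                "type": "tool_result",
                "tool_use_id": block.id,
                "content": str(handle_tool(block.name, block.input)),
            }
            for block in reply.content
            if block.type == "tool_use"
        ]
        messages.append({"role": "user", "content": results})
    raise RuntimeError("Tool loop did not finish within max_rounds")


# Assumption: scripted stand-ins for API replies, so the demo runs offline.
replies = iter(
    [
        SimpleNamespace(
            stop_reason="tool_use",
            content=[
                SimpleNamespace(type="tool_use", id="a", name="save_note", input={"note": "1"}),
                SimpleNamespace(type="tool_use", id="b", name="save_note", input={"note": "2"}),
            ],
        ),
        SimpleNamespace(
            stop_reason="end_turn",
            content=[SimpleNamespace(type="text", text="Both notes saved.")],
        ),
    ]
)
sent = []  # Snapshot of the messages passed on each request


def fake_create(messages):
    sent.append(list(messages))
    return next(replies)


answer = run_tool_loop(fake_create, lambda name, tool_input: "ok", "Save two notes.")
print(answer)  # Both notes saved.
```

To try it against the API, you could pass process_tool_call as handle_tool and wrap the request as lambda messages: client.messages.create(model=MODEL_NAME, max_tokens=4096, tools=tools, messages=messages). The round limit guards against a conversation that keeps requesting tools.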

Step 7: Test the chatbot

Let's test our chatbot with a sample query to save a note.

chatbot_interaction("""
Can you save a private note with the following details?
Note: Remember to buy milk and eggs.
Author: John Doe (johndoe@gmail.com)
Priority: 4
""")

Output:

==================================================
User Message: 
Can you save a private note with the following details?
Note: Remember to buy milk and eggs.
Author: John Doe (johndoe@gmail.com)
Priority: 4

==================================================

Initial Response:
Stop Reason: tool_use
Content: [ContentBlock(text='<thinking>\nThe relevant tool to use here is save_note, as the request is to save a note with specific details.\n\nLet\'s go through the parameters one-by-one:\n\nnote: The user provided the note content: "Remember to buy milk and eggs."\nauthor: The user provided the author details: \n{\n  "name": "John Doe",\n  "email": "johndoe@gmail.com"\n}\nis_public: While the user didn\'t explicitly specify, they asked for a "private note", so we can infer is_public should be false.\npriority: The user specified a priority of 4.\n\nAll the required parameters have been provided or can be reasonably inferred from the request. We have enough information to make the save_note call.\n</thinking>', type='text'), ContentBlockToolUse(id='toolu_015iteV2eC1C7aUodbkotfiS', input={'note': 'Remember to buy milk and eggs.', 'author': {'name': 'John Doe', 'email': 'johndoe@gmail.com'}, 'is_public': False, 'priority': 4}, name='save_note', type='tool_use')]

Tool Used: save_note
Tool Input: {'note': 'Remember to buy milk and eggs.', 'author': {'name': 'John Doe', 'email': 'johndoe@gmail.com'}, 'is_public': False, 'priority': 4}
Note saved successfully!
Tool Result: success=True message='Note saved successfully!'
[ContentBlock(text='Your private note has been saved successfully with the following details:\n\nNote: Remember to buy milk and eggs. \nAuthor: John Doe (johndoe@gmail.com)\nPriority: 4\nVisibility: Private\n\nPlease let me know if you need anything else!', type='text')]

Final Response: Your private note has been saved successfully with the following details:

Note: Remember to buy milk and eggs. 
Author: John Doe (johndoe@gmail.com)
Priority: 4
Visibility: Private

Please let me know if you need anything else!

'Your private note has been saved successfully with the following details:\n\nNote: Remember to buy milk and eggs. \nAuthor: John Doe (johndoe@gmail.com)\nPriority: 4\nVisibility: Private\n\nPlease let me know if you need anything else!'

In this example, we created a tool that saves a note along with its author and metadata. The chatbot calls the save_note tool, and Pydantic validates the input Claude provides before the note is saved. The Note and Author models ensure that the tool input conforms to the expected schema, and SaveNoteResponse does the same for the tool result.

By defining clear Pydantic models and validating each tool call against them, we catch malformed input, such as an invalid email address or an out-of-range priority, before it reaches the code that saves the note.
