Claude Cookbook

Using vision with tools

Combine Claude's vision with tools to extract structured data from images like nutrition labels.

Alex Albert
@alexalbertt
Published on May 15, 2024

Using Vision with Tools

In this recipe, we'll combine vision with tool use: Claude reads an image of a nutrition label and returns the nutrition information as structured data by calling a custom tool.

Setup

First, let's install the necessary libraries and set up the Claude API client. By default, the client reads your API key from the ANTHROPIC_API_KEY environment variable:

%pip install anthropic IPython

import base64

from anthropic import Anthropic
from IPython.display import Image

client = Anthropic()
MODEL_NAME = "claude-opus-5-5"

Defining the Nutrition Label Extraction Tool

Next, we'll define a custom tool called "print_nutrition_info". Its input schema describes the structured data we want back, and Claude fills in those fields from the image when it calls the tool. The schema has five required integer properties: calories, total fat, cholesterol, total carbs, and protein:

nutrition_tool = {
    "name": "print_nutrition_info",
    "description": "Extracts nutrition information from an image of a nutrition label",
    "input_schema": {
        "type": "object",
        "properties": {
            "calories": {"type": "integer", "description": "The number of calories per serving"},
            "total_fat": {
                "type": "integer",
                "description": "The amount of total fat in grams per serving",
            },
            "cholesterol": {
                "type": "integer",
                "description": "The amount of cholesterol in milligrams per serving",
            },
            "total_carbs": {
                "type": "integer",
                "description": "The amount of total carbohydrates in grams per serving",
            },
            "protein": {
                "type": "integer",
                "description": "The amount of protein in grams per serving",
            },
        },
        "required": ["calories", "total_fat", "cholesterol", "total_carbs", "protein"],
    },
}
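To see what this schema accepts, here is a minimal sketch of a local check against it. It covers only the two rules this schema uses (required fields and integer values), so it is not a full JSON Schema validator. The helper "find_schema_errors" and both sample payloads are hypothetical, and the schema is an abbreviated copy without the descriptions:

```python
FIELDS = ["calories", "total_fat", "cholesterol", "total_carbs", "protein"]

# Abbreviated copy of nutrition_tool["input_schema"] (descriptions omitted).
schema = {
    "type": "object",
    "properties": {name: {"type": "integer"} for name in FIELDS},
    "required": FIELDS,
}


def find_schema_errors(payload, schema):
    """Hypothetical helper: list missing required fields and non-integer values."""
    errors = [f"missing field: {name}" for name in schema["required"] if name not in payload]
    for name, spec in schema["properties"].items():
        if name not in payload or spec["type"] != "integer":
            continue
        value = payload[name]
        # bool is a subclass of int in Python, so reject it explicitly.
        if isinstance(value, bool) or not isinstance(value, int):
            errors.append(f"{name} must be an integer")
    return errors


# Made-up payloads, used only to exercise the check.
valid = {"calories": 100, "total_fat": 1, "cholesterol": 0, "total_carbs": 10, "protein": 2}
invalid = {"calories": 100, "total_fat": 0.5, "cholesterol": 0, "total_carbs": 10}

print(find_schema_errors(valid, schema))    # []
print(find_schema_errors(invalid, schema))  # ['missing field: protein', 'total_fat must be an integer']
```

The second payload shows a limit of "integer" fields: a label listing 0.5 g of fat cannot be represented exactly. If your labels include fractional amounts, the JSON Schema type "number" may be a better fit.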

Analyzing the Nutrition Label Image

Now, let's put it all together. We'll load a nutrition label image, send it to Claude as base64-encoded data along with a prompt, and let Claude call the "print_nutrition_info" tool. The tool call's input holds the extracted nutrition information as a JSON object, which the SDK exposes as a Python dictionary:

Image(filename="../images/tool_use/nutrition_label.png")

[Output image: nutrition label]
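
The request in this recipe hard-codes "image/png", which matches this file but not a JPEG photo of a label. Here is a minimal sketch of deriving the media type from the file name, assuming each extension matches the file's real format. The helper "make_image_block", the extension table, and the temporary "label.png" file are hypothetical:

```python
import base64
import tempfile
from pathlib import Path

# Assumption: the file extension matches the actual image format.
MEDIA_TYPES = {
    ".png": "image/png",
    ".jpg": "image/jpeg",
    ".jpeg": "image/jpeg",
    ".gif": "image/gif",
    ".webp": "image/webp",
}


def make_image_block(image_path):
    """Hypothetical helper: build a base64 image content block for a message."""
    path = Path(image_path)
    media_type = MEDIA_TYPES.get(path.suffix.lower())
    if media_type is None:
        raise ValueError(f"unsupported image extension: {path.suffix}")
    data = base64.b64encode(path.read_bytes()).decode("utf-8")
    return {
        "type": "image",
        "source": {"type": "base64", "media_type": media_type, "data": data},
    }


# Stand-in file holding only the 8-byte PNG signature (not a viewable image).
with tempfile.TemporaryDirectory() as tmp:
    sample = Path(tmp) / "label.png"
    sample.write_bytes(b"\x89PNG\r\n\x1a\n")
    block = make_image_block(sample)

print(block["source"]["media_type"])  # image/png
```

The returned dictionary has the same shape as the image entry in "message_list", so it could be used in its place.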

def get_base64_encoded_image(image_path):
    # Read the raw image bytes and return them as a base64 string
    with open(image_path, "rb") as image_file:
        binary_data = image_file.read()
        base_64_encoded_data = base64.b64encode(binary_data)
        base64_string = base_64_encoded_data.decode("utf-8")
        return base64_string


# A single user message containing the image followed by the prompt
message_list = [
    {
        "role": "user",
        "content": [
            {
                "type": "image",
                "source": {
                    "type": "base64",
                    "media_type": "image/png",
                    "data": get_base64_encoded_image("../images/tool_use/nutrition_label.png"),
                },
            },
            {
                "type": "text",
                "text": "Please print the nutrition information from this nutrition label image.",
            },
        ],
    }
]

response = client.messages.create(
    model=MODEL_NAME, max_tokens=4096, messages=message_list, tools=[nutrition_tool]
)

if response.stop_reason == "tool_use":
    # Take the first tool_use block, falling back to the last block in the response
    last_content_block = next(
        (b for b in response.content if b.type == "tool_use"), response.content[-1]
    )
    if last_content_block.type == "tool_use":
        tool_name = last_content_block.name
        tool_inputs = last_content_block.input
        print(f"=======Claude Wants To Call The {tool_name} Tool=======")
        print(tool_inputs)
else:
    print("No tool was called. This shouldn't happen!")

=======Claude Wants To Call The print_nutrition_info Tool=======
{'calories': 200, 'total_fat': 15, 'cholesterol': 30, 'total_carbs': 30, 'protein': 5}
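
The printed value is a Python dictionary, so it needs one more step before it can be saved or sent as JSON text. Here is a minimal sketch that finds the tool call by name and serializes its input. The helper "extract_tool_input" is hypothetical, and "fake_response" is an offline stand-in that mimics only the response fields used above, filled with the values from the output:

```python
import json
from types import SimpleNamespace


def extract_tool_input(response, tool_name):
    """Hypothetical helper: return the input of the first matching tool call, or None."""
    for block in response.content:
        if block.type == "tool_use" and block.name == tool_name:
            return block.input
    return None


# Stand-in for the API response; the text block's wording is made up.
fake_response = SimpleNamespace(
    content=[
        SimpleNamespace(type="text", text="Here is the nutrition information."),
        SimpleNamespace(
            type="tool_use",
            name="print_nutrition_info",
            input={"calories": 200, "total_fat": 15, "cholesterol": 30, "total_carbs": 30, "protein": 5},
        ),
    ]
)

nutrition = extract_tool_input(fake_response, "print_nutrition_info")
nutrition_json = json.dumps(nutrition)
print(nutrition_json)
# {"calories": 200, "total_fat": 15, "cholesterol": 30, "total_carbs": 30, "protein": 5}
```

By default Claude decides whether to call a tool, so the helper can return None. Where the model and request settings allow it, passing tool_choice={"type": "tool", "name": "print_nutrition_info"} to client.messages.create asks Claude to use that specific tool.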